What certifications has Anthropic obtained?

This article covers our commercial products, such as Claude for Work and the Anthropic API. For our consumer products, such as Claude Free, Pro, and Max (including Claude Code when used with accounts on those plans), see here.

Anthropic is committed to the safety and security of our users' information and maintains the following compliance credentials:

  • HIPAA-ready configuration (Business Associate Agreement, or BAA, available)

  • ISO 27001:2022 (Information Security Management)

  • ISO/IEC 42001:2023 (AI Management Systems)

  • SOC 2 Type I & Type II

For more information and to request copies of our compliance documentation, please visit our Trust Portal.
