Where can I learn more about Anthropic's privacy practices?
Updated over a month ago
Anthropic respects the privacy of everyone who engages with our products! For more information about our privacy practices, please visit our Privacy Center.