Install Claude Desktop

The Claude desktop apps bring Claude's capabilities directly to your computer, so you can use Claude alongside the rest of your workflow.

Availability

Claude Desktop is available on macOS, Windows, and Linux (beta). What you can do depends on your plan:

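Feature       | Free | Pro | Max | Ultra | Team | Enterprise
--------------|------|-----|-----|-------|------|-----------
Chat          | ✅   | ✅  | ✅  | ✅    | ✅   | ✅
Claude Code   |      | ✅  | ✅  | ✅    | ✅   | ✅
Claude Cowork |      | ✅  | ✅  | ✅    | ✅   | ✅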

System requirements

  • macOS: macOS 13 (Ventura) or higher

  • Windows: Windows 10 or higher

  • Linux: Ubuntu 22.04 LTS+ or Debian 12 (bookworm)+, on x64 or arm64
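
If you aren't sure whether your Linux computer qualifies, a short script can compare it against the list above. This is a minimal sketch, assuming your system provides /etc/os-release and a sort command that supports -V. The function names are hypothetical, and the script assumes that any Ubuntu release from 22.04 onward counts, LTS or not.

```shell
#!/bin/sh
# Hypothetical helper: succeeds when version $1 is greater than or equal to $2.
version_ge() {
  [ "$(printf '%s\n%s\n' "$1" "$2" | sort -V | head -n 1)" = "$2" ]
}

# Hypothetical helper. Usage: is_supported <distro id> <version id> <machine>
is_supported() {
  # uname -m reports x64 as x86_64 and arm64 as aarch64 on Linux.
  case "$3" in
    x86_64|aarch64) ;;
    *) return 1 ;;
  esac
  # Assumption: non-LTS Ubuntu releases newer than 22.04 are accepted too.
  case "$1" in
    ubuntu) version_ge "$2" 22.04 ;;
    debian) version_ge "$2" 12 ;;
    *) return 1 ;;
  esac
}

if [ -r /etc/os-release ]; then
  . /etc/os-release
  if is_supported "${ID:-unknown}" "${VERSION_ID:-0}" "$(uname -m)"; then
    echo "This system appears to meet the Linux requirements."
  else
    echo "This system doesn't match the listed Linux requirements."
  fi
fi
```

Distributions derived from Ubuntu or Debian report a different ID, so this sketch treats them as unlisted.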

Installation steps for macOS and Windows

  1. On the Claude downloads page, select the version for your operating system:

    • For Mac users, find macOS and click "Download."

    • For Windows users, find Windows and click "Download."

  2. Once the download is complete, open the file to finish installation.

  3. Launch Claude from your Applications folder (Mac) or Start menu (Windows).

  4. Sign in with your account to get started.

Installation steps for Linux

Install using apt

On Linux, you can install Claude Desktop from Anthropic’s apt repository instead of downloading a .deb file. Updates then arrive through your system's normal package updates rather than in-app.

1. On Ubuntu or Debian, open a terminal and run:

# Download the repository signing key
sudo curl -fsSLo /usr/share/keyrings/claude-desktop-archive-keyring.asc https://downloads.claude.ai/claude-desktop/key.asc
# Add the repository, trusting only that key for it
echo "deb [signed-by=/usr/share/keyrings/claude-desktop-archive-keyring.asc] https://downloads.claude.ai/claude-desktop/apt/stable stable main" | sudo tee /etc/apt/sources.list.d/claude-desktop.list
# Refresh the package lists and install the app
sudo apt update && sudo apt install claude-desktop

2. Launch Claude from your applications menu, or run claude-desktop from a terminal, and sign in.

Keeping Claude Desktop up to date on Linux

The app doesn't update itself. Updates arrive with your system's regular package updates (sudo apt update && sudo apt upgrade).
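
To see whether an update is waiting before you upgrade, you can compare the installed version with the one apt would install. This is a minimal sketch, assuming the usual English "Installed:" and "Candidate:" lines in apt-cache policy output. The update_status function is a hypothetical helper, not part of Claude Desktop.

```shell
#!/bin/sh
# Hypothetical helper: reads "apt-cache policy <package>" output on stdin
# and prints a one-line summary.
update_status() {
  awk '
    # Appending "" forces string comparison, so 1.1 and 1.10 stay distinct.
    $1 == "Installed:" { installed = $2 "" }
    $1 == "Candidate:" { candidate = $2 "" }
    END {
      if (installed == "") print "unknown package"
      else if (installed == "(none)") print "not installed"
      else if (installed == candidate) print "up to date"
      else print "update available: " installed " -> " candidate
    }'
}

if command -v apt-cache >/dev/null 2>&1; then
  # LC_ALL=C keeps the field labels in English (assumed by the awk patterns).
  LC_ALL=C apt-cache policy claude-desktop | update_status
fi
```

Run sudo apt update first so the candidate version is current. To upgrade only this package, you can run sudo apt install --only-upgrade claude-desktop. If the apt repository isn't set up, the candidate is the installed version, so the script reports "up to date" even when a newer release exists.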

Install using file download

Note: Installing from a downloaded .deb file doesn't opt you into regular package updates. We highly recommend that you install using apt, or set up the apt repository using the steps above.

If you can’t install Claude Desktop using apt, you can install it by downloading a .deb file instead:

  1. Find the .deb for your architecture (x64 or arm64) and click "Download."

  2. From the folder you downloaded the .deb file, run: sudo apt install ~/Downloads/claude-desktop_amd64.deb

  3. Launch Claude from your applications menu (or run claude-desktop), then sign in.
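
If you don't know which architecture you have, dpkg can tell you. This sketch prints the install command for you to review instead of running it. It assumes the file is in ~/Downloads. On arm64 it prints a placeholder file name, so replace it with the name of your download. The deb_name function is hypothetical.

```shell
#!/bin/sh
# Hypothetical helper: maps a dpkg architecture name to a .deb file name.
deb_name() {
  case "$1" in
    amd64) echo "claude-desktop_amd64.deb" ;;  # dpkg calls x64 "amd64"
    arm64) echo "<your-arm64-download>.deb" ;;  # placeholder: use your file's name
    *) echo "Unsupported architecture: $1" >&2; return 1 ;;
  esac
}

if command -v dpkg >/dev/null 2>&1; then
  if deb=$(deb_name "$(dpkg --print-architecture)"); then
    # Assumption: the file was saved to ~/Downloads.
    echo "sudo apt install $HOME/Downloads/$deb"
  fi
fi
```

The command uses a full path because apt needs a path containing a slash to treat the argument as a local file instead of a package name.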

Verify the download on Linux (optional)

If you set up the apt repository, verify the signing key's fingerprint before trusting the key:

  1. Run: gpg --show-keys /usr/share/keyrings/claude-desktop-archive-keyring.asc

  2. Confirm that the fingerprint in the output matches this value, ignoring spaces: 31DD DE24 DDFA B679 F42D 7BD2 BAA9 29FF 1A7E CACE
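
Comparing 40 characters by eye is error-prone, so you may prefer to script the check. This is a minimal sketch using GnuPG's machine-readable --with-colons output, where the fingerprint is field 10 of each fpr record. It assumes the key file should contain exactly one primary key, and the fingerprint_matches function is hypothetical.

```shell
#!/bin/sh
EXPECTED="31DD DE24 DDFA B679 F42D 7BD2 BAA9 29FF 1A7E CACE"
KEYRING=/usr/share/keyrings/claude-desktop-archive-keyring.asc

# Hypothetical helper: reads "gpg --with-colons" output on stdin and succeeds
# only if the primary key fingerprints consist of exactly the value in $1.
fingerprint_matches() {
  want=$(printf '%s' "$1" | tr -d ' ')
  # Print the fpr record that follows each pub record, skipping subkeys.
  got=$(awk -F: '
    $1 == "pub" { pending = 1; next }
    pending && $1 == "fpr" { print $10; pending = 0 }')
  # Assumption: one primary key is expected, so extra keys cause a mismatch.
  [ "$got" = "$want" ]
}

if [ -r "$KEYRING" ] && command -v gpg >/dev/null 2>&1; then
  if gpg --show-keys --with-colons "$KEYRING" | fingerprint_matches "$EXPECTED"; then
    echo "Fingerprint matches."
  else
    echo "Fingerprint mismatch. Don't trust this key." >&2
  fi
fi
```

Rejecting extra primary keys matters because apt accepts signatures from any key in the file named by signed-by.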

Current limitations when you use Claude Desktop on Linux

  • Computer use isn't available.

  • Dictation in chats works, but the "Dictate a new chat message" shortcut isn't available. On Free, Pro, Max, and Ultra plans, you can use quick write (beta) to dictate in almost any app on X11. Learn more about using quick write in Claude Desktop.

  • Quick Entry, the global hotkey, works on X11. On native Wayland, it relies on your desktop's GlobalShortcuts portal.
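
Because some of these limitations depend on your display server, it helps to know which one you're using. This is a minimal sketch, assuming your desktop session sets the XDG_SESSION_TYPE environment variable, as most systemd-based desktops do. The describe_session function is hypothetical.

```shell
#!/bin/sh
# Hypothetical helper: summarizes Quick Entry support for a session type.
describe_session() {
  case "$1" in
    x11) echo "X11: Quick Entry works" ;;
    wayland) echo "Wayland: Quick Entry relies on the GlobalShortcuts portal" ;;
    *) echo "Unknown session type" ;;
  esac
}

# Assumption: XDG_SESSION_TYPE is set in a terminal opened from the desktop.
describe_session "${XDG_SESSION_TYPE:-}"
```

Run it from a terminal in your desktop session. Over SSH or on a text console, the variable won't describe your graphical session.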


Choose a release channel

Release channels are available on all plans, in Claude for Mac and Claude for Windows. They aren’t available on Linux, on Microsoft Store installs, or on computers where your IT team has set a Claude policy.

A release channel sets which version of Claude Desktop you get when the app updates:

  • Stable: The default. Gets new versions less often, after more testing, so it's more reliable. Fixes and new features can reach you a few days later than on Latest.

  • Latest: Gets a new version about once a day, so fixes and new features reach you sooner. It can be less reliable than Stable.

Change your release channel to Latest

To get new versions sooner, change your release channel to Latest:

  1. Navigate to Settings > Desktop app.

  2. Under Release channel, select "Latest."

The change applies to the computer you're using and takes effect the next time Claude Desktop checks for updates. To check right away, close Settings, then select Claude > Check for Updates on Mac or Help > Check for Updates on Windows. While you're on Latest, About Claude shows "latest" after the version number.

Change your release channel to Stable

To change your release channel to Stable:

  1. Navigate to Settings > Desktop app.

  2. Next to Release channel, select "Stable."

Important: Going back to Stable doesn't replace the version you have. Claude Desktop only moves to newer versions, so you keep your Latest version until a newer Stable version comes out. Until then, you don't receive Stable updates, including urgent updates that can contain security fixes. If a Latest update has already downloaded, it still installs when you restart. Don't reinstall Claude Desktop to get back to Stable sooner, because reinstalling can put data stored on your computer at risk, especially on Windows.
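
The "only moves to newer versions" rule can be sketched as a simple comparison. This illustrates the behavior described above and isn't the app's actual updater. The next_version function and the version numbers are hypothetical, and it assumes a sort command that supports -V.

```shell
#!/bin/sh
# Hypothetical helper. Usage: next_version <installed> <offered by channel>
# Prints whichever version is newer, so a downgrade never happens.
next_version() {
  printf '%s\n%s\n' "$1" "$2" | sort -V | tail -n 1
}

# Made-up version numbers: you installed 4.31.2 from Latest, then chose Stable.
next_version 4.31.2 4.30.0   # prints 4.31.2 (Stable is older, so you stay put)
next_version 4.31.2 4.32.0   # prints 4.32.0 (Stable is now newer, so you update)
```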

If you can't choose a release channel

  • Your computer is managed: If your IT team has set any Claude policy on your computer, Release channel doesn't appear. Claude Desktop follows Stable, even if you chose Latest before.

  • You installed Claude for Windows with an older installer: Release channel is grayed out. To change your release channel, reinstall Claude Desktop from the Claude downloads page. Reinstalling can put data stored on your computer at risk, so save anything you need first.

  • Your version is out of date: Update to Claude Desktop 4.29.0 or later.

  • You use Claude Desktop on a cloud provider: Release channel doesn't appear. Your IT team sets the channel. Learn more about the release channel setting.


Desktop extensions

Desktop extensions connect Claude to your desktop applications and data. Similar to browser extensions, these secure, installable packages let you:

  • Connect Claude to your desktop apps with one click: Install extensions that integrate with your local files, calendars, emails, and messaging apps.

  • Access a curated directory of extensions: Browse verified extensions directly within Claude Desktop, including options like filesystem access and iMessage.

  • Enjoy enterprise-ready security: Extensions use code signing, encrypted storage for sensitive data like API keys, and enterprise policy controls.

To explore desktop extensions after installing Claude Desktop, navigate to Settings > Desktop app and select "Manage" next to Extensions. In the older Settings layout, navigate to Settings > Extensions instead.

Note: If you’re a developer who wants to list a desktop extension (a local MCP server for Claude Desktop) in the directory, submit it through the desktop extension submission form. To submit a plugin or a remote connector instead, use the developer portal. See Submitting your plugin for what each route accepts.

Read more about desktop extensions in our Getting Started with Local MCP Servers on Claude Desktop article.


Claude Cowork

Claude Cowork is available on all paid plans (Pro, Max, Ultra, Team, Enterprise) in the Claude Desktop app on macOS, Windows, and Linux (beta).

Cowork brings Claude Code's agentic capabilities to a visual interface, so you can hand off complex, multi-step tasks without using a terminal.

Note: If your message box doesn’t show "Chat" and "Cowork" options, you have the new Claude experience. Cowork's capabilities are available from any conversation, and tasks run in the cloud. Tasks that use files or apps on your computer require Claude Desktop to be open. Learn more in Claude Cowork and chat are one Claude.

With Cowork, Claude can:

  • Access your local files directly without manual uploads.

  • Work on long-running tasks like research synthesis, file organization, and document generation.

  • Coordinate parallel workstreams for complex projects.

  • Deliver professional outputs like spreadsheets with working formulas and formatted presentations.

When Cowork runs code on your computer, it uses an isolated virtual machine. File reads and writes are limited to folders you connect, and network access follows your egress settings.

To learn more, see Get started with Cowork.

Setup requirements for Claude Cowork and Unified Claude on Linux

Cowork and Unified Claude on Linux have their own setup requirements. Before they can start, your machine needs:

  • About 25 GB of free disk space for the workspace image, and at least 8 GB of RAM. The workspace uses 4 GB while it's running.

  • Virtualization (optional). With Unified Claude, tasks run in the cloud, so virtualization is only needed for Claude to run commands on your computer. To understand what runs on the local virtual machine, see this Trust Center article: Claude Cowork desktop security architecture overview.

    • Hardware virtualization (KVM). Most computers support this, but it's sometimes turned off in firmware. If Cowork says virtualization isn't available, enable it in your BIOS or UEFI settings and restart.

    • Permission to use virtualization. Add yourself to the kvm group with the following command, then log out and back in: sudo usermod -aG kvm $USER

    • QEMU and supporting packages. Installing Claude with apt install pulls these in automatically.

      • If you installed the .deb file directly on x64, run: sudo apt install qemu-system-x86 ovmf virtiofsd

      • If you installed the .deb file directly on arm64, run: sudo apt install qemu-system-arm qemu-efi-aarch64 virtiofsd
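
The requirements above can be checked with a read-only script. This is a minimal sketch with hypothetical function names. It measures free space on the disk that holds your home folder. It assumes that /dev/kvm exists when KVM is enabled, and that 7,000,000 kB is a reasonable cutoff for 8 GB of RAM, since Linux reports somewhat less than the installed amount.

```shell
#!/bin/sh
# Hypothetical helper. Usage: meets_resources <free disk in kB> <RAM in kB>
# Assumption: 7,000,000 kB of reported RAM indicates an 8 GB machine.
meets_resources() {
  [ "$1" -ge $((25 * 1024 * 1024)) ] && [ "$2" -ge 7000000 ]
}

# Hypothetical helper: succeeds if the space-separated list $1 contains "kvm".
in_kvm_group() {
  case " $1 " in
    *" kvm "*) return 0 ;;
    *) return 1 ;;
  esac
}

# Hypothetical helper: prints the QEMU packages for a dpkg architecture.
qemu_packages() {
  case "$1" in
    amd64) echo "qemu-system-x86 ovmf virtiofsd" ;;
    arm64) echo "qemu-system-arm qemu-efi-aarch64 virtiofsd" ;;
    *) return 1 ;;
  esac
}

# Measures free space on the disk that holds $HOME.
free_kb=$(df -Pk "${HOME:-/}" | awk 'NR == 2 { print $4 }')
mem_kb=$(awk '$1 == "MemTotal:" { print $2 }' /proc/meminfo)

meets_resources "${free_kb:-0}" "${mem_kb:-0}" || echo "Not enough free disk space or RAM."
[ -e /dev/kvm ] || echo "No /dev/kvm. Check virtualization in your BIOS or UEFI settings."
in_kvm_group "$(id -nG)" || echo "This session isn't in the kvm group."

if command -v dpkg >/dev/null 2>&1; then
  if pkgs=$(qemu_packages "$(dpkg --print-architecture)"); then
    echo "QEMU packages for this machine: $pkgs"
  fi
fi
```

Because id -nG lists the groups of the current session, the kvm message keeps appearing after you run usermod until you log out and back in.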
