Use dictation on Claude Mobile

Dictation lets you speak your prompts instead of typing them in Claude for iOS or Android.

Dictation is available to all Claude users (Free, Pro, Max, Ultra, Team, and Enterprise plans). Support for languages other than English is in beta.

Dictation is different from voice mode. Dictation turns your speech into a written prompt, and Claude replies in text. Voice mode is a full spoken conversation: you talk to Claude, Claude talks back, and it can use your connected tools. Learn more about voice mode.

Get started with dictation

  1. Open Claude for iOS or Android.

  2. Start a new chat with Claude.

  3. Tap the microphone icon on the right side of the chat input field.

    • The first time you use dictation, you'll need to select your preferred language. You can change it later in Settings.

  4. Dictate your prompt.

  5. Tap the arrow icon to send your prompt.

    • To cancel without sending, tap the "X" icon.

Your prompt automatically appears as text in the chat window, and Claude responds in text.

Supported languages

Dictation is currently available in these languages:

Amharic, Arabic, Armenian, Assamese, Belarusian, Bengali, Bosnian, Bulgarian, Cantonese, Catalan, Chinese (Mandarin), Croatian, Czech, Danish, Dutch, English, Estonian, Finnish, French, Galician, German, Greek, Gujarati, Hebrew, Hindi, Hungarian, Indonesian, Italian, Japanese, Kannada, Kazakh, Korean, Latvian, Lithuanian, Macedonian, Malay, Malayalam, Marathi, Norwegian, Persian, Polish, Portuguese, Punjabi, Romanian, Russian, Serbian, Slovak, Slovenian, Spanish, Swahili, Swedish, Tagalog, Tamil, Telugu, Thai, Turkish, Ukrainian, Urdu, Uzbek, Vietnamese

For some languages, we may ask for your feedback after you dictate.

Change your language settings

To change your dictation language on Claude for iOS or Android:

  1. Open the side menu and tap the gear (or your initials or photo) to open Settings.

  2. Tap "Voice and dictation," then tap "Language" under Dictation.

  3. Choose your preferred language.

Data privacy

By default, we delete your audio recording after converting your speech to text. Your prompt is saved as text in your chat history.

On Free, Pro, Max, and Ultra plans, you can choose to share your dictation recordings to help us improve dictation and voice mode. Learn more in Share your voice recordings with Anthropic.

Learn more about our privacy practices in our Privacy Policy and Privacy Center.
