# Use dictation on Claude Mobile

Dictation is available to all Claude users (Free, Pro, Max, Ultra, Team, and Enterprise plans). Support for languages other than English is in beta.

Dictation lets you speak your prompts instead of typing them in Claude for iOS or Android.

**Note:** Dictation is different from voice mode. Dictation turns your speech into text so you can send a written prompt, and Claude replies in text. Voice mode is a full spoken conversation: you talk to Claude, Claude talks back, and it can use your connected tools. Learn more about **[voice mode](https://support.claude.com/en/articles/11101966-use-voice-mode)**.

## Get started with dictation

1. Open Claude for iOS or Android.

2. Start a new chat with Claude.

3. Tap the microphone icon on the right side of the chat input field.

   - The first time you use dictation, you'll need to select your preferred language. You can change it later in Settings.

4. Dictate your prompt.

5. Tap the arrow icon to send your prompt.

   - To cancel without sending, tap the "X" icon.

Your prompt automatically appears as text in the chat window, and Claude responds in text.

## Supported languages

Dictation is currently available in these languages:

- English

- French

- German

- Hindi

- Italian

- Japanese

- Korean

- Portuguese

- Russian

- Spanish

- Turkish

- Ukrainian

## Change your language settings

To change your speech input language:

1. Tap your initials in the upper right corner.

2. Select "Speech Input Language."

3. Choose your preferred language from the dropdown.

## Data privacy

By default, we delete your audio recording after converting your speech to text. Your prompt is saved as text in your chat history.

On Free, Pro, Max, and Ultra plans, you can choose to share your dictation recordings to help us improve dictation and voice mode. Learn more in **[Share your voice recordings with Anthropic](https://support.claude.com/en/articles/17644704)**.

Learn more about our privacy practices in our **[Privacy Policy](https://www.anthropic.com/legal/privacy)** and **[Privacy Center](https://privacy.anthropic.com/en/)**.