Use Google Workspace connectors

Connect your Gmail, Google Calendar, and Google Drive to Claude so you can search and send emails, manage your calendar, work with documents, and save files, all without leaving the conversation.

Google Workspace connectors (Gmail, Google Calendar, and Google Drive) are available for all users on Claude and Claude Desktop.

Claude can edit Google Docs, Sheets, and Slides live in a pane beside the chat, on Claude on the web and Claude Desktop. You and Claude can edit the same file at the same time. See Current limitations for what isn't supported.

For Team and Enterprise plans, an Owner or Primary Owner must enable these connectors at the organization level before individual users can authenticate. For setup instructions, read Use connectors to extend Claude's capabilities.

What you can do

Gmail

  • Search and read emails using natural language queries.

  • Draft emails with proper formatting and context.

  • Send, reply to, and forward emails from Gmail. By default, outside Auto mode, Claude asks for your approval before each of these actions. On Team and Enterprise plans, owners decide whether members can allow these actions to run without asking each time.

  • Access email metadata, including attachment metadata (not attachment content).

  • Manage email organization with labels and threads.

  • List saved drafts in your Gmail account.

Google Calendar

  • View events and calendars, including shared calendars you have access to.

  • Create, customize, update, and delete events.

  • Find mutual availability across attendees.

  • Manage attendee lists and respond to invitations (accept, decline, or tentative).

  • Set up recurring meetings.

Google Drive

  • Search and retrieve Google Docs from your Drive.

  • Share, move, and trash files in Google Drive. By default, outside Auto mode, Claude asks for your approval before each of these actions. On Team and Enterprise plans, owners decide whether members can allow these actions to run without asking each time.

  • Look up file metadata and preview files directly, without searching first.

  • Read Sheets, Slides, PDFs, images, and MS Office files.

  • Upload any file type, with optional auto-convert to Google formats.

  • Create folders.

  • Add Google Docs directly to chats and projects by pasting URLs or selecting from recent documents.

  • View file permissions and list recent changes to your Drive.

  • Save Claude-generated files directly to your Drive (requires code execution and file creation to be enabled).

Note: When Claude reads a Google Drive file, it extracts text content only. Images embedded in documents are not processed.

Google Docs, Sheets, and Slides

  • Edit files live in a pane beside the chat. You and Claude can work in the same file at the same time.

  • Create new Google Docs, Sheets, and Slides files.

  • Read and work with comments and suggestions in Google Docs.

These connectors are separate from the Google Drive connector, which still handles searching, uploading, and sharing files.


How to use the connectors

Ask Claude a question that requires access to your Gmail, Calendar, or Drive. Claude automatically detects which tools it needs and uses them to respond.

By default, outside Auto mode, each action Claude takes on your behalf requires your explicit approval. In Auto mode, these actions can run without asking you unless an automated check flags them as risky or your organization requires approval. The check can miss risky actions, so use Manual mode if you want to approve actions yourself. On Team and Enterprise plans, owners decide whether members can allow certain actions to run without asking each time.
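
The approval rules above can be summarized as a small decision function. This is a minimal sketch, not Claude's actual logic. The names Mode, needs_approval, and its parameters are hypothetical, and it assumes that an organization-level approval requirement takes priority in both modes.

```python
from enum import Enum


class Mode(Enum):
    """Hypothetical labels for the two modes described in the article."""
    MANUAL = "manual"
    AUTO = "auto"


def needs_approval(mode, org_requires_approval=False,
                   flagged_risky=False, member_allowed=False):
    """Return True if an action would wait for approval (illustrative only)."""
    # Assumption: an organization requirement overrides everything else.
    if org_requires_approval:
        return True
    # In Auto mode, only a risk flag from the automated check triggers a prompt.
    if mode is Mode.AUTO:
        return flagged_risky
    # Outside Auto mode, ask unless the member allowed this action to run.
    return not member_allowed


print(needs_approval(Mode.MANUAL))                    # True
print(needs_approval(Mode.AUTO))                      # False
print(needs_approval(Mode.AUTO, flagged_risky=True))  # True
```

In this sketch, a risky action that the automated check fails to flag runs in Auto mode without a prompt.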

Claude's response includes citations indicating which emails, calendar events, or documents were used as sources, with links to the originals when available. You can ask follow-up questions to dig deeper into any source.

Add Google Drive files to chats

  1. Click the plus sign in the chat interface.

  2. Select "Add from Google Drive."

  3. Search through your recently accessed documents or paste the document's URL.

  4. Send your message. Claude accesses and processes the document to inform its response.

You can add multiple files to a single chat to give Claude comprehensive context. The files must fit within the conversation's context window.
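
For a rough sense of whether several files will fit, you can estimate their combined size. This is a minimal sketch, using about 2.5 characters per token (1M tokens is roughly 2.5M Unicode characters on the current tokenizer), which is only a rule of thumb and not how Claude counts tokens. The function names, window size, and file sizes are hypothetical.

```python
import math

CHARS_PER_TOKEN = 2.5  # Rough ratio for the current tokenizer, not an exact count.


def estimate_tokens(text):
    """Estimate the token count of a piece of text, rounding up."""
    return math.ceil(len(text) / CHARS_PER_TOKEN)


def files_fit(file_texts, window_tokens, used_tokens=0):
    """Check whether the files plus the existing chat fit in the window."""
    needed = sum(estimate_tokens(text) for text in file_texts)
    return used_tokens + needed <= window_tokens


# Hypothetical files of 25,000 and 12,500 characters (about 15,000 tokens).
docs = ["a" * 25_000, "b" * 12_500]
print(files_fit(docs, window_tokens=20_000, used_tokens=3_000))  # True
print(files_fit(docs, window_tokens=20_000, used_tokens=6_000))  # False
```

The used_tokens parameter reflects the assumption that earlier messages share the same window, so the same files may fit in a new chat but not in a long one.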

Add Google Drive files to projects

You can add Google Drive files to the Files section of private projects only. This option is disabled for shared projects.

  1. Open your project and find the Files section.

  2. Click the "+" button to add files.

  3. Select "Drive."

  4. Search through your recently accessed documents or paste the document's URL.

  5. The document is added to your project knowledge, where Claude can access it in any chat in that project.

Google Docs added to chats and projects sync directly from Google Drive, so you're always working with the latest version.

Edit Google Docs, Sheets, and Slides live

  1. Turn on the Docs, Sheets, and Slides connectors: click the plus sign in the chat, hover over "Connectors," and toggle them on. If the relevant connector isn't turned on when you ask Claude to edit a Google file, Claude prompts you to connect it, then continues with your request.

  2. Paste a Google Docs, Sheets, or Slides link into the chat, or ask Claude to create one by name (for example, "make a Google Slides deck from these notes"). Asking for a generic "doc" or "deck" without naming Google creates a local file instead.

  3. The file opens in a pane next to the conversation, and you can keep working in it while Claude edits.

    1. The pane works on Claude on the web in Chrome, and on Claude Desktop when the built-in browser is turned on. If the pane isn't available, select “Open in Google” on the file card to open the file in your regular browser.

  4. Use the pane header to copy the file's Google link or open it directly in Google.
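
Steps 2 and 3 each contain a rule: which kind of file you get, and where it opens. The sketch below restates those rules only. It is not how Claude interprets requests, and the function names, parameters, and string labels are hypothetical.

```python
def file_target(names_google, has_google_link):
    """Hypothetical helper: which kind of file a request leads to."""
    # Naming Google or pasting a Google link leads to a Google file.
    if names_google or has_google_link:
        return "google"
    return "local"


def open_method(platform, browser=None, builtin_browser_on=False):
    """Hypothetical helper: how a Google file can be opened."""
    # Assumption: platform is "web" or "desktop", browser is a lowercase name.
    if platform == "web" and browser == "chrome":
        return "pane"
    if platform == "desktop" and builtin_browser_on:
        return "pane"
    # Otherwise, fall back to the link on the file card.
    return "Open in Google"


print(file_target(names_google=False, has_google_link=False))  # local
print(open_method("web", browser="chrome"))                    # pane
print(open_method("desktop"))                                  # Open in Google
```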

Claude can only open and change files your Google account has access to. Your existing Google sharing permissions apply.

Each file Claude creates or edits appears as a card in the chat. Select the card to open the file in the pane, or select "Open in Google" to open it in Google. In the pane, you can copy the file's Google link or use the share dialog.

Sign in to Google in the pane: The pane needs a Google session to show your file. On Claude on the web, it uses the Google account already signed in to your browser. On Claude Desktop, Claude asks you to sign in to Google in the pane. If the account in the pane is different from the one you connected to Claude, Claude tells you and offers to switch.

Manage individual connectors

Live editing uses separate Google Docs, Google Sheets, and Google Slides connectors alongside Gmail, Google Calendar, and Google Drive. You can enable or disable specific connectors from below the chat interface:

  1. Click the plus sign in the chat interface.

  2. Hover over "Connectors."

  3. Toggle individual connectors on or off.


Privacy and data handling

  • You must authenticate directly with your Google account before using these connectors.

  • On Team and Enterprise plans, an Owner or Primary Owner must enable connectors at the organization level before individual users can authenticate.

  • Claude can only access the Gmail, Calendar, and Drive data for the Google account you've connected.

  • Claude accesses your data only when you explicitly ask a question or request an action that requires it, and it retrieves the minimum information needed.

  • Claude mirrors your existing permissions, so you can't use it to access information you don't already have access to in Google Workspace.

  • Data retrieved while using connectors is stored on Anthropic servers, protected by Anthropic's security infrastructure (see our Trust Center for details). This data is retained with its associated chat, so you can delete any retrieved data by deleting the chat.

  • We do not train our models on your Gmail, Drive, or Calendar connector data, ensuring your private information remains private.

    • Note: If you use our consumer products (e.g., Claude Free, Pro, Max, or Ultra, including Claude Code with those accounts) and have chosen to allow us to use your chats and coding sessions for model training, then any content you copy and paste from your Gmail, Drive, or Calendar, or Claude's responses that include specific information from these connectors, may be used to improve our models. For more information, refer to Is my data used for model training?

  • Data is encrypted at rest and in transit.

  • Claude Meetings (beta) also uses your Google Calendar connection, and works differently from the above. See Use Claude Meetings.
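
The access conditions in this list (organization approval, authentication, an explicit request, and existing permissions) can be read as checks that must all pass. This is a minimal sketch of that reading, not Anthropic's implementation. The Session class, can_access, the plan labels, and the email addresses are hypothetical.

```python
from dataclasses import dataclass
from typing import Optional


@dataclass
class Session:
    """Hypothetical summary of a user's connector state."""
    plan: str                         # Assumption: lowercase plan label.
    org_enabled: bool                 # Set by an Owner or Primary Owner.
    connected_account: Optional[str]  # None until the user authenticates.


def can_access(session, accounts_with_access, user_requested):
    """Return True only if every condition passes (illustrative only)."""
    # Team and Enterprise plans need the connector enabled for the organization.
    if session.plan in {"team", "enterprise"} and not session.org_enabled:
        return False
    # The user must have authenticated and asked for something that needs the data.
    if session.connected_account is None or not user_requested:
        return False
    # Existing Google permissions apply to the connected account.
    return session.connected_account in accounts_with_access


session = Session("team", org_enabled=True, connected_account="a@example.com")
print(can_access(session, {"a@example.com"}, user_requested=True))  # True
print(can_access(session, {"b@example.com"}, user_requested=True))  # False
```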

A note on Gmail permissions

During authentication, Google's OAuth screen mentions email sending permissions. Claude can send, reply to, and forward emails, but by default, outside Auto mode, it does so only with your explicit approval. On Team and Enterprise plans, owners decide whether members can allow these actions to run without asking each time.


Current limitations

  • Claude can't add charts to Google Slides, and Slides edits may not appear live in the pane.

  • Live editing in the pane works on Claude on the web in Chrome and on Claude Desktop with the built-in browser turned on. In other cases, use "Open in Google" on the file card.

  • Attachment content is not directly accessible through Gmail (metadata only).

  • Some advanced Gmail filters may not be supported.

  • Complex queries may require multiple API calls.

  • Rate limits apply per Google's API quotas.

  • Performance may vary for large mailboxes.


Troubleshooting

Reconnecting your Google account

If you see the error "Please try again. You may need to reconnect with your Google Drive account," follow these steps:

  1. Find your Google connector and click it to view its details.

  2. Click the "Disconnect" button.

  3. Click "Disconnect" in the confirmation message.

  4. The next time you use a Google Workspace feature in your chat, you'll be redirected to Google to re-authenticate.

If you're still having trouble, remove the connection from your Google account settings at myaccount.google.com/connections. Search for the Claude connection, open its settings, and choose "Delete all connections."

Google Workspace admin configuration

If your organization uses Google Workspace and the connectors aren't working (you may see the message "Access blocked: your institution's admin needs to review Claude for Google Drive"), your Google Workspace admin may need to allow Claude as a trusted application:

  1. In the Google Admin console, navigate to Security > Access and data control > API controls > Manage third-party app access.

  2. Click "Add app," then select "OAuth App Name."

  3. Search for "Claude" and set it as "Trusted."

  4. Wait approximately 15 minutes for Google's policy to propagate, then try connecting again.

Live editing for Docs, Sheets, and Slides uses the same Claude for Google Drive app. Admins approve it once, and no separate approval is needed for each file type.


Frequently asked questions

What happens if I update a Google Doc after adding it to a chat?

The document continues to sync with the most up-to-date version in Google Drive.

Can I add multiple files to a single chat?

Yes. You can add multiple Google Drive files to provide Claude with comprehensive context. The documents must fit within the conversation's context window.

What happens if I lose access to a document?

You won't be able to view its contents in conversations where it was previously added. The document preview is removed, but the conversation history is maintained.

Does Claude have access to images, comments, or suggestions in Google Docs?

Claude can see comments and suggestions in Google Docs, but it can't see images.

How do I get Claude to create a Google file instead of a local file?

Ask for a Google Doc, Google Sheet, or Google Slides deck by name, or paste a link to an existing Google file. If you ask for a document without mentioning Google, Claude creates a file you can download instead.

Can I edit the file while Claude is editing it?

Yes. You and Claude can work in the same file at the same time. Claude re-reads the current content before each change, but if the file is being edited heavily, check the result.

Why does Claude ask me to sign in to Google in the pane?

The connector lets Claude change your file, and the pane needs its own Google session to show it. Sign in with the same Google account you connected to Claude.

Can Claude send emails on my behalf?

Yes. Claude can send, reply to, and forward emails from Gmail. By default, outside Auto mode, it asks for your approval before each of these actions. In Auto mode, these actions can run without asking you unless an automated check flags them as risky or your organization requires approval. The check can miss risky actions, so use Manual mode if you want to approve actions yourself. On Team and Enterprise plans, owners decide whether members can allow these actions to run without asking each time.

Can I opt out of using these connectors?

On Team and Enterprise plans, Owners and Primary Owners can disable Google Workspace connectors for their organization in Organization settings > Connectors. Individual users can also disable specific tools from the chat interface.

Browse all available connectors in the Connectors Directory.
