# Use the GitHub integration

Connect your GitHub repositories directly to Claude to give it context for your software development tasks. Select repositories from a list, and Claude can read the files you choose to understand and help with your codebase.

To learn how to enable GitHub in your account, see **[Use connectors to extend Claude's capabilities](https://support.claude.com/en/articles/11176164-use-connectors-to-extend-claude-s-capabilities)**.

## How to add GitHub repositories

**Note:** If you haven't authenticated with GitHub yet, you'll be redirected to GitHub to do so before you can use this integration.

### Chats

1. Click the "+" button in the lower left corner of the chat interface.

2. Select "Add from GitHub" from the drop-down.

3. Use the file browser to select specific files and folders.

4. Send your message. Claude will read the selected content and use it to inform its response.

### Projects

1. Click the "+" button in the upper right corner of your project knowledge section.

2. Select "GitHub" from the drop-down.

3. Search through your accessible repositories, or paste a repository URL.

4. Use the file browser to select specific files and folders.

5. Your selected content is added to the project knowledge, where Claude can access and process it.

6. Use the "Sync" icon to make sure you're working with the latest version of your codebase.

7. Use the "Configure files" icon to change which files and folders Claude analyzes.

## Connect to private repositories

If Claude can't access a repository after you enter a valid URL, the repository is most likely private. Follow the link to our GitHub App, where you can grant access to repos if you're a GitHub administrator, or send a request to your GitHub organization's administrators.

- **Grant access yourself if you can**: You can let Claude access all repos or only specific ones.

- **Request access if you don't have the necessary permissions**: The administrators of your GitHub organization will receive an email notification about your request. Once they approve the request, you'll be able to sync and access the repository in Claude.

---

## Best practices

1. **Start small**: Begin with a small subset of your codebase to get familiar with how Claude interprets and discusses your code.

2. **Iterate and refine**: If Claude's first response doesn't fully address your question, ask follow-up questions or request clarification.

3. **Combine with human expertise**: Use Claude's insights as a starting point for further investigation and discussion with your team, and review Claude's work before relying on it.

4. **Select files thoughtfully**: When using "Configure files," include the files and directories central to your current task or project. Leave out unnecessary files to stay within token limits and keep Claude focused.

5. **Sync regularly**: Refresh your project's GitHub sync periodically so Claude works with the latest version of your codebase. This matters most before you start a new analysis or after significant changes to your repo.
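
If you have a local clone, a rough size estimate can help you decide which files and folders to select. The following is a minimal sketch, not how Claude counts tokens: the ratio of about 2.5 characters per token is only a rough figure for the current tokenizer, and the `SKIP_DIRS` list and function names are hypothetical choices made for this example.

```python
from pathlib import Path

# Roughly 2.5 characters per token on the current tokenizer. Real token counts will differ.
CHARS_PER_TOKEN = 2.5

# Hypothetical list of folders that are rarely worth selecting.
SKIP_DIRS = {".git", "node_modules", "dist"}


def estimate_tokens(root: Path) -> dict:
    """Return estimated tokens for each top-level file or folder in root."""
    totals = {}
    for path in root.rglob("*"):
        relative = path.relative_to(root)
        # Ignore directories themselves and anything inside a skipped folder.
        if not path.is_file() or SKIP_DIRS.intersection(relative.parts):
            continue
        try:
            text = path.read_text(encoding="utf-8")
        except UnicodeDecodeError:
            continue  # Not UTF-8 text (likely binary), so leave it out.
        top_level = relative.parts[0]
        totals[top_level] = totals.get(top_level, 0) + int(len(text) / CHARS_PER_TOKEN)
    return totals


def print_report(root: Path) -> None:
    """Print the estimates, largest first."""
    totals = estimate_tokens(root)
    for name, tokens in sorted(totals.items(), key=lambda item: item[1], reverse=True):
        print(f"{tokens:>10,}  {name}")
```

Calling `print_report(Path("my-repo"))` (with your own folder name in place of the placeholder `my-repo`) lists the largest entries first. Large entries unrelated to your task are usually the best candidates to deselect.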

---

## Troubleshooting

### Repositories from an organization don't appear after connecting

If GitHub shows as connected but private repositories from a specific organization don't appear, that organization may require single sign-on (SSO). When SSO is required, each user must separately authorize the Claude app for that organization. Until you authorize it, GitHub hides that organization's private repositories from your view, even though your connection is otherwise working.

When Claude detects this state, the repository picker shows a banner prompting you to authorize SSO. To authorize the Claude app for your organization:

1. Go to **[github.com/settings/applications](https://github.com/settings/applications)** and open the **Claude** entry.

2. Under **Organization access**, click "Grant" next to the relevant GitHub organization.

3. If the button reads "Request" instead of "Grant," you don't have permission to authorize the app yourself. A GitHub organization admin must approve your request from the organization's OAuth application policy settings.

**Important:** Disconnecting and reconnecting GitHub in your Claude settings won't fix this. A fresh connection doesn't automatically authorize organizations that require SSO, so you'll need to complete the authorization steps above.

If your organization uses GitHub Enterprise Cloud with Enterprise Managed Users (EMU), connect GitHub while you're signed in with your managed account and have an active SSO session. An organization owner can also open the Claude app under Settings > Third-party Access > GitHub Apps in your GitHub organization to confirm that it has access to the repositories you need and has no pending permission requests.
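
If you're comfortable with the GitHub REST API, you may be able to check whether an organization enforces SSO by looking for the `X-GitHub-SSO` response header. This is a minimal sketch, assuming you use a personal access token (classic) that you haven't authorized for that organization. It isn't necessarily how Claude detects this state, and the function names and sample value are hypothetical.

```python
import urllib.error
import urllib.request


def fetch_sso_header(token, owner, repo):
    """Request a repository and return the X-GitHub-SSO header, or None."""
    request = urllib.request.Request(
        f"https://api.github.com/repos/{owner}/{repo}",
        headers={
            "Authorization": f"Bearer {token}",
            "Accept": "application/vnd.github+json",
        },
    )
    try:
        with urllib.request.urlopen(request) as response:
            return response.headers.get("X-GitHub-SSO")
    except urllib.error.HTTPError as error:
        # Error responses such as 403 Forbidden still carry headers.
        return error.headers.get("X-GitHub-SSO")


def parse_sso_header(value):
    """Split a header of the assumed form 'status; key=value' into a dict."""
    if not value:
        return {}
    status, *params = [part.strip() for part in value.split(";")]
    parsed = {"status": status}
    for param in params:
        # Split on the first "=" only, because URLs can contain "=" too.
        key, _, item = param.partition("=")
        parsed[key] = item
    return parsed


# Hypothetical header value with a placeholder organization name.
sample = "required; url=https://github.com/orgs/example-org/sso?authorization_request=abc"
print(parse_sso_header(sample)["status"])  # prints "required"
```

The header describes your own token, not the Claude app, which needs its own authorization. A missing header also doesn't prove that SSO is off, since GitHub may answer with 404 Not Found instead.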

### Can't link GitHub to an organization with zero data retention

If your organization has zero data retention (ZDR) enabled for Claude Code, you can't link the Claude GitHub App to your Claude organization. This is a restriction of ZDR, not a GitHub permissions problem: linking requires Anthropic to store your organization's GitHub connection, which ZDR doesn't allow.

When you try to link GitHub in **[Organization settings > Git providers](https://claude.ai/admin-settings/source-control)**, you may see an error saying you need to be an owner of the GitHub organization, even if you already are one.

**Important:** Changing roles or app permissions on GitHub, or disconnecting and reconnecting GitHub, won't fix this. Contribution metrics in Claude Code analytics aren't available to ZDR organizations for the same reason.

If your organization needs GitHub linking, contact your Anthropic account team to discuss your ZDR configuration. Learn more about **[zero data retention for Claude Code](https://code.claude.com/docs/en/zero-data-retention#zero-data-retention)**.

---

## Frequently asked questions

### What information is retrieved from GitHub?

Only the names and contents of files on a specific branch of the repo are synced. We don't retrieve commit history, pull requests (PRs), or other metadata.
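
To get a feel for what "files on a branch" covers, you can list them from a local clone. This is a minimal sketch, assuming Git is installed and the branch exists locally. It approximates the set of file names rather than reproducing Claude's sync, and the function names are hypothetical.

```python
import subprocess


def parse_file_list(output):
    """Split NUL-separated Git output into a list of paths."""
    return [name for name in output.split("\0") if name]


def list_branch_files(repo_dir, branch):
    """Return the paths committed on a branch, without history or metadata."""
    # -r recurses into folders, -z separates names with NUL characters,
    # and --name-only omits modes and object IDs.
    result = subprocess.run(
        ["git", "-C", repo_dir, "ls-tree", "-r", "-z", "--name-only", branch],
        capture_output=True,
        text=True,
        check=True,
    )
    return parse_file_list(result.stdout)
```

For example, `list_branch_files("my-repo", "main")` (both names are placeholders) returns only committed paths. Uncommitted local changes don't appear, and commits you haven't pushed aren't on GitHub yet.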

### What happens if my repository is updated after adding it to a project?

The project keeps the version from your last sync until you refresh it. Click "Sync now" to fetch the latest changes from your repository and update all previously selected files and folders.
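
One way to picture this is that a sync only touches paths inside your selection. The sketch below is a simplified model rather than Claude's implementation: the snapshots, file names, and functions are hypothetical.

```python
def is_selected(path, selection):
    """Return True if path is a selected file or sits in a selected folder."""
    return any(
        path == entry or path.startswith(entry.rstrip("/") + "/")
        for entry in selection
    )


def changed_since_sync(old, new, selection):
    """List selected paths that were modified."""
    shared_paths = old.keys() & new.keys()
    return sorted(
        path
        for path in shared_paths
        if old[path] != new[path] and is_selected(path, selection)
    )


# Hypothetical snapshots that map each path to its contents.
last_sync = {"src/app.py": "v1", "docs/guide.md": "v1", "README.md": "v1"}
latest = {
    "src/app.py": "v2",
    "docs/guide.md": "v2",
    "README.md": "v1",
}

print(changed_since_sync(last_sync, latest, ["src", "README.md"]))
# prints ['src/app.py']
```

In this model, `docs/guide.md` changed but isn't picked up because `docs` was never selected. You would add it with "Configure files."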

### Can I add multiple repositories to a single project or chat?

Yes, you can add multiple repositories to give Claude broader context for your development tasks. The content you select from them must fit within Claude's context window.
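
The limit applies to the combined total, so a quick budget check can show whether another repository is likely to fit. This is a minimal sketch with made-up numbers: the window size, the amount reserved for the conversation, and the repository names and sizes are all hypothetical placeholders, not Claude's actual limits.

```python
def remaining_tokens(context_window, reserved, repo_tokens):
    """Return the tokens left over. A negative result means it doesn't fit."""
    return context_window - reserved - sum(repo_tokens.values())


# Hypothetical values for illustration only.
CONTEXT_WINDOW = 100_000
RESERVED = 20_000  # Assumed room for your messages and Claude's replies.

repos = {"api": 45_000, "web": 30_000}
print(remaining_tokens(CONTEXT_WINDOW, RESERVED, repos))  # prints 5000

# Adding a third repository exceeds the budget.
with_docs = {**repos, "docs": 12_000}
print(remaining_tokens(CONTEXT_WINDOW, RESERVED, with_docs))  # prints -7000
```

If the total runs over, selecting fewer files and folders from each repository may be enough to make room.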

### What happens if I lose access to a repository?

You won't be able to view the repository's contents in projects where it was previously added. The repository preview will be removed, but your conversation history will be kept.

Browse all available connectors in the **[Connectors Directory](https://claude.ai/directory)**.