Use Claude's personalization features

Claude offers several ways to personalize your experience. Each serves a different purpose in helping Claude better understand and meet your needs.

Instructions for Claude

Instructions are an account-wide setting where you describe the general preferences Claude should consider in its responses.

To set your instructions:

  1. Click your initials in the lower left corner.

  2. Select "Settings," then "Your Claude" (or "Account" in the older Settings layout).

  3. Under "Instructions" (or "Instructions for Claude" in the older Settings layout), describe what you want Claude to take into account, such as:

    • Your preferred approaches or methods

    • Common terms or concepts you use

    • Typical scenarios you encounter

    • General communication instructions

Any instructions you add here apply to all of your conversations with Claude.

If you used Global instructions in Claude Cowork, they become part of Instructions for Claude once you have the new Claude experience. Review this setting to confirm that it says what you want.


Project instructions

Project instructions help Claude understand the context and requirements of a particular project. They apply only to chats within that project.

Projects are available to all users, including those with free Claude accounts. Free users can create a maximum of five projects.

Use project instructions when you want to:

  • Provide project-specific context

  • Set guidelines for a particular workflow

  • Establish requirements for a specific set of tasks

  • Define roles or perspectives Claude should adopt within the project

Project instructions are particularly useful when you're working on focused tasks or need Claude to maintain consistent context across multiple conversations within the same project.

For detailed information on using projects, see our article on creating and managing projects.


Skills

Skills add specific behaviors or capabilities to your conversations with Claude. They can customize how Claude communicates, apply specialized expertise, or define repeatable behaviors you activate on demand.

Use skills when you want to:

  • Adjust the tone and format of Claude's responses

  • Apply communication patterns based on your own writing or preferences

  • Add specialized capabilities for particular tasks or topics

For more information, see What are skills?


Choose the right feature

  • Use Instructions for Claude for account-wide preferences that affect all your interactions with Claude.

  • Use project instructions when you need specific guidance or context for a particular project.

  • Use skills when you want to customize how Claude formats and delivers its responses, or to add specialized capabilities for particular tasks.

You can use these features independently or combine them to suit your needs.
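
If it helps to picture how the three scopes overlap, here is a minimal sketch of which settings are in scope for a given chat. It is only a mental model, not how Claude is implemented and not a Claude API. The names Personalization, in_scope, and all sample instruction text, project names, and skill names are hypothetical, and the order of the returned list is an assumption that says nothing about precedence.

```python
from dataclasses import dataclass, field
from typing import Dict, Iterable, List, Optional


# Hypothetical model for illustration only; not a real Claude API.
@dataclass
class Personalization:
    account_instructions: List[str] = field(default_factory=list)
    project_instructions: Dict[str, List[str]] = field(default_factory=dict)
    skills: Dict[str, str] = field(default_factory=dict)

    def in_scope(self, project: Optional[str] = None,
                 active_skills: Iterable[str] = ()) -> List[str]:
        """Return the guidance in scope for one chat."""
        # Account-wide instructions apply to every conversation.
        result = list(self.account_instructions)
        # Project instructions apply only to chats within that project.
        if project is not None:
            result += self.project_instructions.get(project, [])
        # Assumption: a skill counts only when it is active for this chat.
        result += [self.skills[name] for name in active_skills
                   if name in self.skills]
        # Assumption: list order is arbitrary and implies no precedence.
        return result


# Hypothetical sample settings.
settings = Personalization(
    account_instructions=["Use metric units."],
    project_instructions={"newsletter": ["Write for a general audience."]},
    skills={"short-replies": "Answer in three sentences or fewer."},
)

print(settings.in_scope())
print(settings.in_scope(project="newsletter", active_skills=["short-replies"]))
```

In this sketch, a chat outside any project picks up only the account-wide instruction, while a chat in the "newsletter" project with the skill active picks up all three.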
