How to change your Pro plan from monthly to annual billing

Save on your Pro plan subscription by switching from monthly to annual billing. When you switch, any remaining time on your current monthly subscription is credited to your first annual invoice.

To switch from monthly to annual billing

  1. Navigate to Settings > Billing.

  2. Click "Adjust plan" next to your Pro subscription details.

  3. From the upgrade page, select "Get Pro annual plan."

  4. Review the annual price on the next screen.

  5. Click "Confirm subscription."

What happens next?

  • Your subscription billing period switches from monthly to annual immediately.

  • Any unused time from your monthly subscription will be automatically credited to your first annual invoice. You’ll see this credit as a separate line item on your invoice.

  • Your next billing date will be set to one year from the date you switch.

  • You can cancel your subscription at any time from your billing settings. See How do I cancel my paid Claude subscription? for more information.
