# Claude Console roles and permissions

The Claude Console uses a role-based access system with six roles: User, Claude Code User, Limited Developer, Developer, Billing, and Admin. Each role grants a specific set of permissions so teams can manage their API access securely.

## Role types and permissions

### User

- Can only use the playground

- Can view MCP tunnels

- Cannot view API keys, usage logs, or billing details

### Claude Code User

- Can use the playground and **[Claude Code](https://code.claude.com/docs/en/overview)**

- Can access the Claude Code workspace in your organization

- Can view MCP tunnels

### Limited Developer

- Can use the playground and Claude Code

- Can manage API keys and webhook endpoints

- Can view usage and cost data

- Can manage vaults and credentials

- Can view MCP tunnels

### Developer

- Can use the playground and Claude Code

- Can manage API keys and webhook endpoints

- Can view usage and cost data

- Can manage vaults and credentials

- Can view session traces

- Can download files

- Can view MCP tunnels

### Billing

- Can use the playground

- Can manage billing details

- Can view usage and cost data

- Can view MCP tunnels

- Cannot access the Claude Code workspace in your organization

### Admin

- Can perform all actions available to the User, Developer, and Billing roles

- Can manage users and their role assignments

- Can send events to active (non-archived) sessions

- Can create MCP tunnels
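
To make the roles easier to compare, the lists above can be sketched as sets of permissions. This is a minimal illustration, not how the Console implements access control. The permission labels, `ROLE_PERMISSIONS`, and `roles_covering` are hypothetical names, not Console or API identifiers. The sketch records only the permissions this article lists for each role.

```python
# Hypothetical labels that mirror the "Can ..." bullets; not real API identifiers.
# Every role above lists the playground and viewing MCP tunnels.
USER = frozenset({"use_playground", "view_mcp_tunnels"})

CLAUDE_CODE_USER = USER | {"use_claude_code", "access_claude_code_workspace"}

LIMITED_DEVELOPER = USER | {
    "use_claude_code",
    "manage_api_keys",
    "manage_webhook_endpoints",
    "view_usage_and_cost",
    "manage_vaults_and_credentials",
}

DEVELOPER = LIMITED_DEVELOPER | {"view_session_traces", "download_files"}

BILLING = USER | {"manage_billing_details", "view_usage_and_cost"}

# Admin combines User, Developer, and Billing, then adds its own permissions.
ADMIN = USER | DEVELOPER | BILLING | {
    "manage_users_and_roles",
    "send_events_to_active_sessions",
    "create_mcp_tunnels",
}

ROLE_PERMISSIONS = {
    "User": USER,
    "Claude Code User": CLAUDE_CODE_USER,
    "Limited Developer": LIMITED_DEVELOPER,
    "Developer": DEVELOPER,
    "Billing": BILLING,
    "Admin": ADMIN,
}


def roles_covering(needed):
    """Hypothetical helper: return the roles that list every needed permission."""
    required = set(needed)
    return [role for role, granted in ROLE_PERMISSIONS.items() if required <= granted]


# What Developer lists beyond Limited Developer.
print(sorted(DEVELOPER - LIMITED_DEVELOPER))
# ['download_files', 'view_session_traces']

# Which roles list access to usage and cost data.
print(roles_covering({"view_usage_and_cost"}))
# ['Limited Developer', 'Developer', 'Billing', 'Admin']
```

A permission missing from a set means only that it is not listed for that role here, so confirm edge cases in the Console before assigning a role.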

## Workspace-level permissions

- Organization Admins automatically receive Workspace Admin permissions in all Workspaces.

- Organization Billing role holders can view cost, usage, and limit values across all Workspaces.

- Organization-level roles serve as a baseline, while Workspace roles can grant additional permissions.

  - For example, a User at the organization level can be granted Admin permissions within specific Workspaces.
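
One way to picture these rules is as a union: in a given Workspace, a member has whatever their organization role carries everywhere, plus whatever their Workspace role adds. The sketch below tracks only the two permissions named in this section and is an illustration under that assumption, not the Console's implementation. `Member`, `effective_permissions`, the permission labels, and the Workspace names are all hypothetical. It also assumes that Admins share the Billing role's cross-Workspace visibility, since Admins can perform all Billing actions.

```python
from dataclasses import dataclass, field

# Hypothetical labels; these apply in every Workspace for the given organization role.
ORG_BASELINE = {
    "Billing": frozenset({"view_cost_usage_limits"}),
    # Assumption: Admin also gets Billing's cross-Workspace visibility.
    "Admin": frozenset({"workspace_admin", "view_cost_usage_limits"}),
}

# Extra permissions granted by a Workspace role, in that Workspace only.
WORKSPACE_GRANTS = {
    "Admin": frozenset({"workspace_admin"}),
}


@dataclass
class Member:
    """Hypothetical record: one organization role plus per-Workspace roles."""

    org_role: str
    workspace_roles: dict = field(default_factory=dict)


def effective_permissions(member, workspace):
    """Return the organization baseline plus any grant from the Workspace role."""
    baseline = ORG_BASELINE.get(member.org_role, frozenset())
    workspace_role = member.workspace_roles.get(workspace)
    return baseline | WORKSPACE_GRANTS.get(workspace_role, frozenset())


# An organization-level User who is an Admin in one (hypothetical) Workspace.
user = Member("User", {"staging": "Admin"})
print(sorted(effective_permissions(user, "staging")))     # ['workspace_admin']
print(sorted(effective_permissions(user, "production")))  # []
```

Because the two sets are combined with a union, a Workspace role in this model can only add to the organization baseline.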

## Important notes

- Removing an Admin or Billing role does not automatically update the billing email in our payment processor.

- To change the primary billing email address or add more billing contact emails, please **[contact our Support Team](https://support.claude.com/en/articles/9015913-how-to-get-support)**.