# Use Claude app intents, shortcuts, and widgets on iOS

The features described in this guide require iOS 18 or later.

Claude for iOS integrates with the system in four ways: the Claude widget, the "Analyze Photo with Claude" control, the "Ask Claude" App Intent, and support for that intent in iOS Shortcuts. This guide explains each feature and how to use it.

## Ask Claude intent

The "Ask Claude" intent is a standalone feature that lets you interact with Claude directly from:

- Spotlight search

- Siri

- The Share menu

- Any app that supports iOS intents

You can use this intent on its own to ask Claude questions or give it tasks without opening the Claude app. For example, you can:

- Select text and use the Share menu to send it directly to Claude

- Tell Siri to "Ask Claude", then provide your message when prompted

- Type "Ask Claude" in Spotlight search to quickly send a query

## Use Ask Claude with shortcuts

While the "Ask Claude" intent is powerful on its own, you can also use it as a building block within the Shortcuts app to create more complex workflows. Shortcuts allow you to:

- Chain multiple "Ask Claude" actions together

- Combine Claude's capabilities with other apps and actions

- Create automated workflows

- Pass Claude's responses to other actions for further processing
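
Shortcuts are built visually rather than in code, but the idea of chaining can be sketched in a few lines of Python. This is only a conceptual model, assuming each "Ask Claude" action takes a text prompt and returns text that becomes the input of the next action. The names `run_chain` and `fake_ask_claude`, the `[Input]` placeholder, and the example prompts are hypothetical and are not part of the Claude app or Shortcuts.

```python
from typing import Callable, List


def run_chain(ask_claude: Callable[[str], str], templates: List[str], text: str) -> str:
    """Hypothetical model of chained actions: each reply feeds the next prompt."""
    result = text
    for template in templates:
        # "[Input]" is a made-up placeholder for the previous step's output.
        prompt = template.replace("[Input]", result)
        result = ask_claude(prompt)
    return result


def fake_ask_claude(prompt: str) -> str:
    # Hypothetical stand-in that echoes the prompt instead of contacting Claude.
    return f"<reply to: {prompt}>"


steps = ["Summarize: [Input]", "Translate into French: [Input]"]
print(run_chain(fake_ask_claude, steps, "Meeting notes"))
# <reply to: Translate into French: <reply to: Summarize: Meeting notes>>
```

In this model, order matters: the translation step only sees the summary, not the original notes.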

## Create your first Claude shortcut

You can build many custom workflows in the Shortcuts app. As an example, here is a short shortcut that summarizes text:

1. Open the Shortcuts app on your iOS device

2. Tap the "+" button to create a new shortcut

3. Add the "Share" action and select your preferred input type

4. Add the "Ask Claude" action

5. In the "Ask Claude" action, create a prompt like: "Please summarize the following text: [Shortcut Input]"

6. Name your shortcut (e.g., "Summarize with Claude")

7. Optional: Add the shortcut to your Share Sheet for easy access

Now you can select text anywhere in iOS, tap the Share button, and choose your "Summarize with Claude" shortcut to get an instant summary.
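
To see what Claude receives from this shortcut, here is a minimal sketch, assuming the `[Shortcut Input]` variable is simply replaced with the text you shared. The `build_prompt` helper and the sample sentence are hypothetical; the Shortcuts app performs this step for you.

```python
# The prompt from step 5, with the Shortcut Input variable as a placeholder.
PROMPT_TEMPLATE = "Please summarize the following text: [Shortcut Input]"


def build_prompt(shared_text: str) -> str:
    """Hypothetical helper: assumes plain substitution of the shared text."""
    return PROMPT_TEMPLATE.replace("[Shortcut Input]", shared_text)


print(build_prompt("The meeting moved to Friday."))
# Please summarize the following text: The meeting moved to Friday.
```

Under this assumption, the instruction stays fixed and only the shared text changes between runs, so editing the wording in step 5 (for example, asking for three bullet points) changes every future summary.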

When using "Ask Claude" intent and in shortcuts, the default model you see when opening the Claude app will be used.

More information on setting up shortcuts on your iOS device can be found [here](https://support.apple.com/guide/shortcuts/welcome/ios).
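
A saved shortcut can also be launched from a link. The sketch below builds such a link for "Summarize with Claude", assuming Apple's `shortcuts://run-shortcut` URL scheme with its `name`, `input`, and `text` parameters; check Apple's guide for the current details. The `shortcut_url` helper and the sample text are hypothetical.

```python
from urllib.parse import quote, urlencode


def shortcut_url(name: str, text: str) -> str:
    """Hypothetical helper: build a link that runs a shortcut with text input."""
    # Assumption: input=text tells Shortcuts to read its input from "text".
    params = {"name": name, "input": "text", "text": text}
    # quote_via=quote encodes spaces as %20 instead of "+".
    return "shortcuts://run-shortcut?" + urlencode(params, quote_via=quote)


print(shortcut_url("Summarize with Claude", "Q&A notes"))
# shortcuts://run-shortcut?name=Summarize%20with%20Claude&input=text&text=Q%26A%20notes
```

Percent-encoding keeps characters such as `&` inside the text from being read as the start of a new parameter.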

**Note:** When using the "Ask Claude" intent, messages to Claude will count towards your overall usage limit.

## Add the Claude widget

The Claude widget provides quick access to chat, voice, and photo features from your Home Screen or Today View. The widget includes buttons for:

- Starting a new chat

- Instantly opening the app in dictation mode

- Taking a photo to share with Claude

### Add the Claude widget to your Home Screen

1. From the Home Screen, touch and hold a widget or an empty area until the apps jiggle

2. Tap "Edit" in the upper-left corner

3. Tap "Add Widget"

4. Search for and select "Claude"

5. Tap "Add Widget"

6. Tap "Done"

### Add the Claude widget to your Today View

Swipe right from the Home Screen or Lock Screen to open Today View, then follow the same steps you would use to add the widget to the Home Screen.

### Use the widget

- Tap the chat button to start a new conversation with Claude.

- Tap the microphone button to open the app in dictation mode and start speaking to Claude right away.

- Tap the camera button to take a photo and share it with Claude for analysis.

**Note:** As with the "Ask Claude" intent, interactions started through the widget count toward your usage limit.

## The Analyze Photo with Claude control

The "Analyze Photo with Claude" control lets you quickly send images to Claude for analysis directly from Control Center or your Lock Screen.

### Add to Control Center

1. Open Control Center (swipe down from the top-right corner on iPhones with Face ID, or swipe up from the bottom on iPhones with a Home button)

2. Tap the Add button (plus sign) at the top left of Control Center to begin editing

3. Tap "Add a Control" at the bottom of the screen to open the controls gallery

4. Find and tap "Analyze Photo with Claude" to add it to Control Center

5. Optional: Drag the control to your preferred position

6. When finished, close Control Center by swiping up from the bottom center of the screen

Once the control is added, open Control Center and tap it to send a photo to Claude.

For more information on setting up and using controls, see [Apple's Control Center guide](https://support.apple.com/guide/iphone/use-and-customize-control-center-iph59095ec58/ios).

### Add to your Lock Screen

1. On your Lock Screen, touch and hold until the customization screen appears

2. Tap "Customize"

3. Select the Lock Screen you want to modify

4. Remove one of the controls at the bottom of the screen using the Remove button (minus sign), then tap the Add button (plus sign) to open the controls gallery

5. In the controls gallery, scroll to or search for "Analyze Photo with Claude"

6. Tap to select it

7. Tap "Done" to save your changes

You can now access the "Analyze Photo with Claude" control without unlocking your device or opening the Claude app first.