Important considerations before enabling single sign-on (SSO) and JIT/SCIM provisioning

Before setting up SSO for your Claude or Claude Console organization, review this guide to understand key concepts, plan your approach, and complete any prerequisite steps.

Understanding parent organizations

Our single sign-on feature uses the concept of a "parent organization": an entity that stores SSO settings so they can be shared across multiple Claude or Console organizations. Your plan type determines whether you have a parent organization by default:

Plan type         Parent organization
---------------   ------------------------------------------------------------------------------------------
Enterprise plan   Created automatically when the organization is set up
Team plan         Created automatically the first time you start domain setup, even if you never enable SSO
Claude Console    Not created automatically; requires action (see below)

Key things to know

  • Domain verification is required before you can configure SSO. Domains are verified at the parent organization level. Once a domain is verified, other parent organizations can't claim it.

  • Multiple organizations can be linked to the same parent organization to share domain verification and SSO configuration. This is useful if you have both Claude (Team/Enterprise plans) and Console organizations.

  • Each parent organization can be linked to only one Identity Provider (IdP), so every organization linked to it must be managed through the same IdP. The exception is a parent organization that's enrolled in Centralized Management and has a Claude Enterprise organization or an eligible Claude Platform organization.

  • Enabling group mappings allows you to control which users are provisioned to which organizations under your parent, and with which roles. See Configure groups and assign users in your IdP for details.

  • Parent organizations manage identity and access only: domain verification, SSO configuration, and user provisioning. Billing, invoicing, and usage tracking are handled at the individual organization level and aren't affected by parent organization relationships.
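
One way to picture these rules is as a small data model. The sketch below is for illustration only: ParentOrg, verify_domain, configure_sso, and the sample names are hypothetical and don't correspond to any Claude API. It assumes the default case of one IdP per parent organization (no Centralized Management).

```python
from dataclasses import dataclass, field
from typing import Optional


# Hypothetical model for illustration; not a Claude API.
@dataclass
class ParentOrg:
    name: str
    member_orgs: list[str] = field(default_factory=list)
    verified_domains: set[str] = field(default_factory=set)
    # A single field, so every member organization shares the same IdP.
    idp: Optional[str] = None


def verify_domain(parent: ParentOrg, domain: str, all_parents: list[ParentOrg]) -> None:
    """Record a verified domain unless another parent already holds it."""
    domain = domain.lower()
    if any(p is not parent and domain in p.verified_domains for p in all_parents):
        raise ValueError(f"{domain} is already verified by another parent organization")
    parent.verified_domains.add(domain)


def configure_sso(parent: ParentOrg, idp: str) -> None:
    """Set the IdP; at least one verified domain is required first."""
    if not parent.verified_domains:
        raise ValueError("verify a domain before configuring SSO")
    parent.idp = idp


# Placeholder organizations: one parent shared by a Claude org and a Console org.
acme = ParentOrg("Acme", member_orgs=["Acme Enterprise", "Acme Console"])
other = ParentOrg("Other")
verify_domain(acme, "example.com", [acme, other])
configure_sso(acme, "acme-idp")
```

Billing and usage fields are left off ParentOrg on purpose, since those belong to each individual organization.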

What this means for you

Your next step depends on your plan and whether a parent organization is already in place:

  • If you have a Team or Enterprise plan: You can proceed directly to the Set up single sign-on (SSO) guide. Your parent organization is already in place (or, for Team plans, will be created the first time you start domain setup).

  • If you have a Claude Console organization and an existing Team or Enterprise plan: Your Console organization may already be linked to your Team or Enterprise parent organization. To check, try to open platform.claude.com/settings/identity. If you can access it, the organization is linked to the parent organization and SSO is already configured. If you can't, an Owner on your Team or Enterprise plan can initiate a merge (see Merge organizations below) to link your Console organization to their parent organization and its existing SSO configuration.

  • If you have a Claude Console organization without a Team or Enterprise plan: Contact our Sales team to request a parent organization for your Console account. Once we create your parent organization, you'll see the Identity settings page in Claude Console and can proceed with SSO setup.
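
The three cases above can be sketched as a short decision function. The function name, its parameters, and the returned labels are hypothetical; identity_page_visible stands for whether you can open platform.claude.com/settings/identity.

```python
# Hypothetical helper that restates the three cases; not a Claude API.
def next_step(
    has_team_or_enterprise: bool,
    has_console: bool,
    identity_page_visible: bool = False,
) -> str:
    if has_team_or_enterprise and not has_console:
        return "set up SSO"
    if has_team_or_enterprise and has_console:
        # Access to the identity page means the Console org is already linked.
        return "already linked" if identity_page_visible else "ask an Owner to merge"
    if has_console:
        # The page appears once Anthropic has created the parent organization.
        return "set up SSO" if identity_page_visible else "contact Sales"
    raise ValueError("no Team, Enterprise, or Console organization")


print(next_step(has_team_or_enterprise=False, has_console=True))  # contact Sales
```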


Merge organizations

Team or Enterprise organizations can invite other organizations to join an existing parent organization and share SSO configuration.

Important: The Merge Organizations option is only available on Claude (claude.ai). Console organizations can't initiate a merge; they must be invited by a Team or Enterprise organization.

Requirements for merging

  • The Team or Enterprise organization initiating the proposal must have verified domains in their parent organization.

  • All members in the organization being invited must have email addresses matching those verified domains.

  • An Admin (Console) or Owner (Claude) for the invited organization needs to approve the merge.

  • The organization being invited can't already belong to another parent organization.
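
Three of these requirements can be checked before you send an invite (approval comes later). This is a minimal sketch, assuming you already have the invited organization's member emails as a list. The merge_blockers helper and the sample addresses are hypothetical.

```python
# Hypothetical pre-check; not a Claude API.
def merge_blockers(
    verified_domains: set[str],
    member_emails: list[str],
    has_other_parent: bool,
) -> list[str]:
    """Return the reasons a merge can't proceed; an empty list means none found."""
    domains = {d.lower() for d in verified_domains}
    blockers = []
    if not domains:
        blockers.append("parent organization has no verified domains")
    for email in member_emails:
        if email.rsplit("@", 1)[-1].lower() not in domains:
            blockers.append(f"member outside verified domains: {email}")
    if has_other_parent:
        blockers.append("invited organization already belongs to another parent")
    return blockers


# Placeholder addresses for illustration.
members = ["ana@example.com", "contractor@example.org"]
for reason in merge_blockers({"example.com"}, members, has_other_parent=False):
    print(reason)  # member outside verified domains: contractor@example.org
```

Listing every offending address, rather than stopping at the first, gives you the full set of members to follow up with.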

If an organization you want to invite doesn’t appear in the invite list, check the following:

  • The list shows a limited number of results at a time. Search for a distinctive part of the organization’s name. Search matches organization names, not organization IDs.

  • Every member needs a verified-domain email address. If any member has an email address outside your parent organization’s verified domains, the organization doesn’t appear.

  • The organization may already belong to another parent organization with separate verified domains and SSO. Contact support to have it detached. Detaching clears that organization’s existing domain verification and SSO/SCIM configuration, so confirm its admins are aware before you request it.

To initiate a merge proposal

  1. Click "Invite" under Merge Organizations.

  2. Search for and select the organization you want to invite, then click "Next."

  3. Review the member count and click "Invite."

  4. The merge proposal is emailed to the invited organization's Admins/Owners with the subject "Parent Organization Update: New Member Organization Proposed." It must be approved within 14 days.

Note: If the person initiating the merge is also an Admin/Owner in the invited organization, only one approval is required.

To approve a merge proposal

Approving a merge takes two steps, one on each side, and completes only after both are done:

  1. Invited organization: An organization Owner or Primary Owner accepts the proposal at claude.ai/settings/join-proposal.

  2. Parent organization: An Owner or Admin of an organization already under the parent approves from Organization settings > Organization and access > Pending Organizations, or from the link in the "Parent Organization Update: New Member Organization Proposed" email.
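
The approval flow, including the 14-day window and the single-approval case, can be sketched as follows. MergeProposal and its fields are hypothetical.

```python
from dataclasses import dataclass, field
from datetime import date, timedelta

APPROVAL_WINDOW = timedelta(days=14)


# Hypothetical model for illustration; not a Claude API.
@dataclass
class MergeProposal:
    sent_on: date
    initiator_is_invited_admin: bool = False
    approvals: set[str] = field(default_factory=set)

    @property
    def deadline(self) -> date:
        return self.sent_on + APPROVAL_WINDOW

    def approve(self, side: str, on: date) -> None:
        if side not in ("invited", "parent"):
            raise ValueError(f"unknown side: {side}")
        if on > self.deadline:
            raise ValueError("approval window has passed")
        self.approvals.add(side)

    @property
    def complete(self) -> bool:
        required = 1 if self.initiator_is_invited_admin else 2
        return len(self.approvals) >= required


proposal = MergeProposal(sent_on=date(2025, 3, 3))
print(proposal.deadline)  # 2025-03-17
proposal.approve("invited", on=date(2025, 3, 5))
print(proposal.complete)  # False
proposal.approve("parent", on=date(2025, 3, 6))
print(proposal.complete)  # True
```

Approvals are stored as a set, so two approvals from the same side still count as one step.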

Once a Console organization is merged, it gains access to the Identity and access page in Organization settings, where you can configure SSO and provisioning.


Authentication

You'll find settings you can use to configure SSO in the Authentication section. This is where you configure the primary SSO connection and policies that apply across multiple joined Claude or Console organizations.


Restrict new organization creation

Once your organization's domains are verified, owners will see a Restrict organization creation toggle under Security on the Organization and access page. Toggle this on to prevent users from creating new Claude or Console organizations, including personal accounts, using any of your verified domains.
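
The effect of the toggle can be sketched as a simple check. The function and parameter names are hypothetical.

```python
# Hypothetical restatement of the toggle's effect; not a Claude API.
def creation_blocked(email: str, verified_domains: set[str], restrict_creation: bool) -> bool:
    """True if the toggle stops this address from creating an org or personal account."""
    domain = email.rsplit("@", 1)[-1].lower()
    return restrict_creation and domain in {d.lower() for d in verified_domains}


print(creation_blocked("ana@example.com", {"example.com"}, restrict_creation=True))  # True
print(creation_blocked("ana@example.org", {"example.com"}, restrict_creation=True))  # False
```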


Provisioning options

Once SSO is configured, you can choose how users are provisioned to your organization.

Provisioning method   Team plan   Enterprise plan   Console org
-------------------   ---------   ---------------   -----------
Invite only           ✓           ✓                 ✓
JIT                   ✓           ✓                 ✓
SCIM                  ✗           ✓                 ✓*

*Note: Only Enterprise plan organizations and eligible Console organizations can enable SCIM provisioning; if a Console organization is merged with a Team plan's parent organization, it won't have access to SCIM provisioning.
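
The availability rules, including the SCIM exception, can be sketched as a lookup. The function and parameter names are hypothetical, and scim_eligible is a placeholder flag because the eligibility criteria for Console organizations aren't described here.

```python
from typing import Optional


# Hypothetical lookup for illustration; not a Claude API.
def provisioning_methods(
    org_type: str,
    parent_plan: Optional[str] = None,
    scim_eligible: bool = False,  # placeholder for Console eligibility
) -> list[str]:
    if org_type not in ("team", "enterprise", "console"):
        raise ValueError(f"unknown organization type: {org_type}")
    methods = ["Invite only", "JIT"]  # available to every organization type
    if org_type == "enterprise":
        methods.append("SCIM")
    elif org_type == "console" and scim_eligible and parent_plan != "team":
        # A Console org merged with a Team plan's parent doesn't get SCIM.
        methods.append("SCIM")
    return methods


print(provisioning_methods("console", parent_plan="team", scim_eligible=True))
# ['Invite only', 'JIT']
```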

For detailed information on how each provisioning method works, see Set up JIT or SCIM provisioning.


What happens to existing users when SSO is enabled

After you enable SSO for your organization, users who have individual accounts on your verified company domain fall into one of two groups:

Users with existing Free/Pro/Team/Max/Ultra accounts who ARE added to your SSO application

These users keep access to their existing Free/Pro/Team/Max/Ultra accounts. They can switch between the Team or Enterprise plan account and their previous accounts by clicking the profile icon with their initials in the bottom-left corner. They can also close their personal account and bring over whatever can be moved. Learn more in Move your personal Claude account to a Team or Enterprise organization.

On Enterprise plans, you can also close every personal account on your domain. Learn more in Claim and migrate accounts on your domain.

Users with existing Free/Pro/Team/Max/Ultra accounts who are NOT added to your SSO application

  • If "Require SSO for Claude" is NOT enabled: These users can still access their existing accounts using the "Continue with email" option.

  • If "Require SSO for Claude" IS enabled: These users will be unable to access their existing Free/Pro/Team/Max/Ultra accounts. Please note that these accounts are not deleted, but will be inaccessible as users are unable to log in via SSO.


How to view existing Claude / Console accounts associated with your verified domain

To view or download information about your verified domains and their usage across Claude organizations:

  1. Navigate to the Organization and access section in Claude (claude.ai/admin-settings/organization) or the Identity and access section in Console (platform.claude.com/settings/identity).

  2. Click "Domain memberships" in the Domains section.

  3. Review the information or download details in CSV or JSON format.
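
If you download the CSV, a few lines of code can summarize it. The export's column names aren't listed in this article, so the "domain" and "organization" headers and the sample rows below are made-up placeholders; check the header row of your own file and pass the column you want to group by. The count_by helper is hypothetical.

```python
import csv
import io
from collections import Counter
from typing import TextIO


def count_by(csv_file: TextIO, column: str) -> dict[str, int]:
    """Count the rows for each distinct value in the given column."""
    reader = csv.DictReader(csv_file)
    if column not in (reader.fieldnames or []):
        raise ValueError(f"column {column!r} not found in {reader.fieldnames}")
    return dict(Counter(row[column] for row in reader))


# Placeholder headers and rows; the real export's layout may differ.
SAMPLE = """domain,organization
example.com,Org A
example.com,Org A
example.org,Org B
"""

print(count_by(io.StringIO(SAMPLE), "organization"))  # {'Org A': 2, 'Org B': 1}
```

To use a downloaded file, open it with open(path, newline="") and pass the file object in place of io.StringIO(SAMPLE).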


Recommended steps before implementing SSO

Communicate clearly with your team

  • Notify all employees about the upcoming migration to SSO.

  • Provide a clear timeline for when the change will occur.

  • Advise employees who won't be added to the SSO application to save or export their conversation history if SSO will be enforced.
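
To work out who needs that last reminder, you could compare your employee list against the users assigned to the SSO application in your IdP. This is a minimal sketch, assuming you have both as lists of email addresses; the function name and sample addresses are hypothetical.

```python
# Hypothetical helper; how you export each list depends on your directory and IdP.
def needs_export_reminder(employees: list[str], sso_app_users: list[str]) -> list[str]:
    """Return employees who aren't assigned to the SSO application, sorted."""
    # Assumption: addresses are compared case-insensitively.
    assigned = {email.strip().lower() for email in sso_app_users}
    everyone = {email.strip().lower() for email in employees}
    return sorted(everyone - assigned)


# Placeholder addresses for illustration.
employees = ["ana@example.com", "Ben@example.com", "cai@example.com"]
sso_app_users = ["ben@example.com"]
print(needs_export_reminder(employees, sso_app_users))
# ['ana@example.com', 'cai@example.com']
```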

Plan for a smooth transition

  • Schedule the SSO implementation during a time that minimizes disruption.

  • Ensure your IT team is prepared to support employees with the transition.

  • Have a clear process in place for granting access to authorized users.

  • If possible, implement both SSO and provisioning features at the same time.

Testing, communicating, and planning before you enable domain verification and SSO helps the transition go smoothly for your organization.


Next steps

Once you've reviewed these considerations and completed any necessary prerequisite steps (such as merging organizations), proceed to Set up single sign-on (SSO) for detailed implementation instructions.
