How do I learn more about Amazon and Anthropic’s strategic collaboration?
March 16, 2026
Learn more by viewing this press release.