Where do I find Claude in Amazon Bedrock documentation?
March 16, 2026
Visit the Claude in Amazon Bedrock user guide.