Visit the Amazon Bedrock user guide to see which Claude models are available in each AWS Region.
For Claude via AWS AI Factories, access to Claude Fable models varies by geography. Contact your Anthropic account team for details.