Access Claude for iOS on your Lock Screen, Control Center, and Action button

The features described in this guide are available on iOS 18 and above.

You can open Claude for iOS directly from your Lock Screen, Control Center, or Action button. This article explains how to add the Claude app to each of these areas.

Add Claude for iOS to your Lock Screen

  1. Tap and hold your Lock Screen to open Customize Wallpaper.

  2. Tap “Customize.”

  3. Choose “Lock Screen.”

  4. Tap an empty area in either of the two circular slots at the bottom of the screen.

  5. Scroll to “Open Claude” and tap it to add it.

  6. Tap “Done” in the top-right corner.

You’ll now be able to tap and hold the control on your Lock Screen to open Claude for iOS.

Add Claude for iOS to the Control Center

  1. Swipe down from the top-right corner of your screen to open the Control Center.

  2. Tap and hold an empty area to start editing your controls.

  3. Tap “Add a Control.”

  4. Scroll to “Open Claude” and tap it to add it.

You’ll now be able to access Claude for iOS from your Control Center.

Use the Action button to open Claude for iOS

  1. Open the Settings app.

  2. Tap “Action Button.”

  3. Swipe until you see “Controls.”

  4. Tap “Choose a Control...”

  5. Scroll to “Open Claude” and tap it.

  6. Go back to Settings.

You’ll now be able to press and hold the Action button to open Claude for iOS.
