# How do I log out of all active sessions?

You can log out of your Claude account on all devices from **[Settings > Account](https://claude.ai/settings/account)** on the web version of Claude. This is useful if you forgot to log out on a shared device or suspect unauthorized access to your account.

**Note:** This option is not currently available in the Claude mobile apps for iOS or Android.

## How long are sessions on the Claude web app?

Logging in via **[claude.ai](https://claude.ai)** creates a session that lasts 28 days. This is how long you stay logged in to your Claude account if you are inactive on the web app. If you take any action on **[claude.ai](https://claude.ai)**, such as reloading the page, your session is automatically refreshed every hour so that it expires 28 days from the time of the refresh.
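
The short sketch below shows how activity can push the expiration date forward. It is a simplified model, not Claude's actual implementation, and it leaves out the hourly timing of the refresh. The function name `session_expiry` and the example dates are hypothetical.

```python
from datetime import datetime, timedelta

SESSION_LENGTH = timedelta(days=28)


def session_expiry(login: datetime, actions: list[datetime]) -> datetime:
    """Hypothetical helper: return when the session would expire."""
    last_refresh = login
    for action in sorted(actions):
        if action >= last_refresh + SESSION_LENGTH:
            break  # The session already expired, so later actions can't extend it.
        last_refresh = action  # Restart the 28-day window from this action.
    return last_refresh + SESSION_LENGTH


login = datetime(2025, 1, 1, 9, 0)  # Hypothetical login time.

# No activity: the session ends 28 days after login.
print(session_expiry(login, []))  # 2025-01-29 09:00:00

# A page reload nine days later restarts the 28-day window.
print(session_expiry(login, [datetime(2025, 1, 10, 9, 0)]))  # 2025-02-07 09:00:00
```

Under this model, you stay logged in as long as you use the web app at least once within each 28-day window.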

## How to log out of all active sessions

1. Visit **[claude.ai](https://claude.ai/)** in a web browser.

2. Sign in to your account.

3. Click your initials in the lower-left corner.

4. Select "Settings" from the menu.

5. Navigate to the "Account" section.

6. Click the "Log Out" button.

7. Confirm your choice when prompted.

This immediately logs you out of your account everywhere you were logged in, including:

- Web browsers

- Mobile devices

- Desktop applications

- Claude Code, including tokens created with `setup-token` for continuous integration (CI)

- Claude in your tools, such as Claude in Chrome and Claude in Slack

To regain access to your account on any device, log in again using either Google login or a login link sent to your email address.

**Note:** Logging out of all active sessions doesn't affect your API keys.

## How to log out from Claude Code only

Logging out of all active sessions also logs you out of Claude Code. To log out of Claude Code and stay signed in everywhere else, remove its authorization token instead.

If you used your Claude account to sign in to Claude Code, you can view and log out of those sign-ins in **Settings > Account**, where they're listed with your other sessions. If they aren't listed there, manage your authorization tokens in **Settings > Claude Code** instead. To remove a token and log out of Claude Code, click the trash can icon.

## Unable to access your account?

If you can't sign in to your account to log out of all sessions, contact our Support team by clicking the message icon in the bottom-right corner of any Help Center page. For more information, see **[How to get support](https://support.claude.com/en/articles/9015913)**.