How can I delete my Claude Console account?

This article explains how a Claude Console Admin can delete their organization from Console settings. Deletion affects all members of the organization.

Only Console Admins can request deletion. For a full overview of your role's capabilities, see Claude Console roles and permissions.

Before deletion

  • Confirm which Console organization you need to delete.

  • Notify all users in the organization beforehand, as deletion affects every one of them.

  • Back up any data you need, as deletion cannot be reversed after seven days.

How to delete your Console organization

  1. Log in to your Console Admin account.

  2. Go to the Organization page (platform.claude.com/settings/organization).

  3. Click the red “Delete organization” button.

  4. When the “Delete [your org name]” modal appears, click “Acknowledge & continue” to proceed.

  5. To confirm the deletion, type “delete [your org name]” as shown in the modal. This enables the “Delete this organization” button; click it to finish.

  6. You will see an “Organization deleted” confirmation in the upper right corner of your screen.


Frequently asked questions

I accidentally deleted my Console organization – what should I do?

If you deleted your Console organization using the steps above and want to undo it, our Support team can restore your account data within seven days of deletion. Please contact Support for assistance.

I have an outstanding balance; how can I delete my Console organization?

If you have an outstanding balance, a message during the deletion flow will prompt you to pay it and direct you to the Billing page (platform.claude.com/settings/billing).

You must pay the balance before you can continue with the deletion.

I’m seeing a message about contacting the Support team when I try to delete my Console organization.

In some cases, you will need to contact our Support team to delete your account. If this applies to you, a message will say so when you try to delete your organization.

This message means that your Console organization cannot be deleted through the self-service flow.
