How can I get higher rate limits on the Claude API?

Usage tiers are assigned automatically. No deposit or purchase moves you to a higher tier, and you don't need to take any action.

You can view your tier and current limits in the Claude Console. If you need higher limits, you can request them there once you're using at least 50% of your current limits.
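
If you want a rough sense of how close you are to the 50% mark, here is a minimal sketch that estimates usage from API response headers. The header names are an assumption (they aren't covered in this article, so check them against the docs), and the function names and sample values are hypothetical. This article doesn't say how the 50% is measured, so treat the result as a point-in-time estimate and rely on the Claude Console for eligibility.

```python
# The 50% figure comes from this article.
THRESHOLD = 0.50

# Assumption: responses carry headers named
# "anthropic-ratelimit-<name>-limit" and "anthropic-ratelimit-<name>-remaining".
LIMIT_NAMES = ("requests", "input-tokens", "output-tokens")


def utilization(limit: int, remaining: int) -> float:
    """Hypothetical helper: fraction of a limit currently in use."""
    if limit <= 0:
        raise ValueError("limit must be positive")
    return (limit - remaining) / limit


def usage_from_headers(headers: dict) -> dict:
    """Hypothetical helper: map each limit name to its utilization."""
    usage = {}
    for name in LIMIT_NAMES:
        limit = headers.get(f"anthropic-ratelimit-{name}-limit")
        remaining = headers.get(f"anthropic-ratelimit-{name}-remaining")
        # Skip any limit the response doesn't fully report.
        if limit is None or remaining is None:
            continue
        usage[name] = utilization(int(limit), int(remaining))
    return usage


# Hypothetical values for illustration only, not real tier limits.
sample_headers = {
    "anthropic-ratelimit-requests-limit": "1000",
    "anthropic-ratelimit-requests-remaining": "400",
    "anthropic-ratelimit-input-tokens-limit": "200000",
    "anthropic-ratelimit-input-tokens-remaining": "150000",
}

for name, used in usage_from_headers(sample_headers).items():
    status = "at or above" if used >= THRESHOLD else "below"
    print(f"{name}: {used:.0%} used ({status} {THRESHOLD:.0%})")
# requests: 60% used (at or above 50%)
# input-tokens: 25% used (below 50%)
```

A single response only shows one moment, so sampling across your busiest periods is likely to give a more useful picture.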

For custom limits or committed capacity, contact our sales team.

To learn more about rate limits and usage tiers, see our Claude Platform Docs.
