How does Claude handle mathematical equations and calculations?

Claude can process mathematical equations and perform calculations, but complex or mission-critical calculations should be verified using specialized mathematical software or manual methods.
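
As one illustration of this kind of check, the minimal sketch below substitutes proposed solutions back into the original equation using exact rational arithmetic, so rounding cannot hide a mistake. The equation, the proposed roots, and the helper names (evaluate_polynomial, is_exact_root) are hypothetical examples, and the approach assumes the roots being checked are rational numbers.

```python
from fractions import Fraction


def evaluate_polynomial(coefficients, x):
    """Hypothetical helper: evaluate a polynomial at x with Horner's method.

    Coefficients are ordered from the highest degree to the constant term.
    """
    result = Fraction(0)
    for coefficient in coefficients:
        result = result * x + coefficient
    return result


def is_exact_root(coefficients, candidate):
    """Hypothetical helper: True if the candidate makes the polynomial exactly zero."""
    # Fraction parses strings such as "1/3" without floating-point rounding.
    return evaluate_polynomial(coefficients, Fraction(candidate)) == 0


# Assumed example equation: 6x^2 - 5x + 1 = 0
equation = [6, -5, 1]

# Assumed answers to verify; the last one is deliberately wrong.
proposed_roots = ["1/2", "1/3", "1/4"]

for root in proposed_roots:
    print(root, is_exact_root(equation, root))
# 1/2 True
# 1/3 True
# 1/4 False
```

Substitution confirms that a proposed answer satisfies the equation, but it does not show that every solution was found. Irrational roots or symbolic results generally call for a computer algebra system or a check by hand.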
