I'm getting an API connection error. How can I fix it?

This error usually points to an issue on your end, such as a firewall, network restriction, or VPN that keeps your request from reaching the API. Try these steps:

  • Check whether any firewall rules or network restrictions are blocking the connection to the Claude API endpoint.

  • If they are, update your firewall or network settings to allow the connection.

  • Ensure you're not using a VPN when running the request.
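
To narrow down which of these steps applies to you, it can help to see where the connection breaks. Here is a minimal sketch that tests name resolution, the TCP connection, and the TLS handshake in order and reports the first stage that fails. It assumes the endpoint is api.anthropic.com on port 443 (use whatever host your client is configured to call), and the function name diagnose_connection is hypothetical, not part of any SDK.

```python
import socket
import ssl


def diagnose_connection(host, port=443, timeout=5.0):
    """Hypothetical helper: return the first failing stage, or "ok"."""
    # Stage 1: can the hostname be resolved to an address?
    try:
        socket.getaddrinfo(host, port, type=socket.SOCK_STREAM)
    except OSError:
        return "dns"

    # Stage 2: can a direct TCP connection be opened before the timeout?
    try:
        sock = socket.create_connection((host, port), timeout=timeout)
    except OSError:
        return "tcp"

    # Stage 3: does the TLS handshake, including certificate checks, succeed?
    # ssl.SSLError and socket timeouts are both subclasses of OSError.
    with sock:
        try:
            context = ssl.create_default_context()
            with context.wrap_socket(sock, server_hostname=host):
                return "ok"
        except OSError:
            return "tls"


if __name__ == "__main__":
    # Assumed endpoint: replace it with the host your client actually calls.
    print(diagnose_connection("api.anthropic.com"))
```

A "dns" result suggests a name resolution problem, "tcp" often means a firewall or network rule is blocking the port, and "tls" may mean something on the path (such as a VPN or traffic-inspecting proxy) is interfering with the encrypted connection. Running the check with your VPN on and then off can show whether the VPN is the cause. The check connects directly, so on a network that requires an HTTP proxy it may report "tcp" even when a proxy-configured client would get through.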

If you need further assistance, contact our Support team by clicking the message icon in the bottom right of our Help Center, or by clicking your initials in the lower left corner of the Claude Console and selecting "Get help."
