Official Anthropic marketing email addresses

All of our marketing emails are sent from addresses ending in anthropic.com or claude.com, which can help you identify legitimate marketing communications from Anthropic. Below are the official email addresses we use for marketing communications:

Please note that these addresses are outbound-only and their inboxes are not monitored.

Concerned about an email you received? Visit our How to Get Support guide to understand your options for further assistance.
