Configure custom data retention controls for Enterprise plans

Updated today

This feature is available to Enterprise plan customers. To set custom retention periods for your organization, you must have the Primary Owner or Owner role.

This article covers our commercial products, such as Claude for Work and the Anthropic API. For our consumer products, such as Claude Free, Pro, and Max (including when accounts on those plans use Claude Code), see here.

Custom data retention controls allow organizations to manage how long Claude stores conversation and project data. This article explains how to set up and manage data retention periods for your organization.

How data retention works

Data retention is based on the last observed activity:

  • For chats: The retention period starts at the time of the last message in the conversation.

  • For projects: The retention period starts at the time the project was last updated. Creating a chat in the project or modifying its knowledge base counts as an update.

    • Custom retention periods set for projects supersede custom retention periods set for any chats.

The minimum retention period is 30 days, and each month is counted as 30 days. For example, a three-month retention period equals 90 days.

What gets deleted

When data reaches the end of its retention period:

  • For chats: All expired chats (including chats within projects) are deleted, along with any artifacts in those chats.

  • For projects: All expired projects are deleted, along with any chats and artifacts in those projects.
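
The deletion scope cascades from projects to chats to artifacts. Here is a minimal sketch of that cascade, assuming each artifact belongs to a chat and each chat belongs to at most one project. The deletion_scope function, the data layout, and all IDs are hypothetical.

```python
def deletion_scope(chats, expired_chats, expired_projects):
    """Collect everything removed once the given items expire."""
    # A chat is removed if it expired itself or its project expired.
    removed_chats = {
        chat_id for chat_id, chat in chats.items()
        if chat_id in expired_chats or chat["project"] in expired_projects
    }
    # Assumption: artifacts are stored per chat and removed with that chat.
    removed_artifacts = {
        artifact for chat_id in removed_chats
        for artifact in chats[chat_id]["artifacts"]
    }
    return {
        "projects": set(expired_projects),
        "chats": removed_chats,
        "artifacts": removed_artifacts,
    }


# Hypothetical data: chat ID -> owning project (or None) and its artifacts.
chats = {
    "c1": {"project": None, "artifacts": ["a1"]},
    "c2": {"project": "p1", "artifacts": ["a2", "a3"]},
    "c3": {"project": "p2", "artifacts": ["a4"]},
}

scope = deletion_scope(chats, expired_chats={"c1"}, expired_projects={"p1"})
print(sorted(scope["chats"]))      # ['c1', 'c2']
print(sorted(scope["artifacts"]))  # ['a1', 'a2', 'a3']
```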

Important considerations

  • Deletion occurs at midnight UTC on the scheduled day.

  • If no custom retention period is set, data is retained indefinitely. This is the default.

  • When you modify retention settings, any data that falls outside the new retention period will be deleted immediately upon saving.

  • Data past its retention period will be permanently deleted and cannot be recovered.
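
Because shortening a period deletes older data as soon as you save, it can help to estimate the effect first. This sketch assumes you have your own record of last-activity times. The deleted_on_save function and the sample data are hypothetical, not a product feature.

```python
from datetime import datetime, timedelta, timezone
from typing import Dict, List, Optional


def deleted_on_save(last_activity: Dict[str, datetime],
                    new_days: Optional[int], now: datetime) -> List[str]:
    """List the items that fall outside a proposed retention period."""
    if new_days is None:
        return []  # no custom period: data is retained indefinitely
    cutoff = now - timedelta(days=new_days)
    return sorted(name for name, ts in last_activity.items() if ts < cutoff)


# Hypothetical last-activity times.
activity = {
    "january-chat": datetime(2025, 1, 15, tzinfo=timezone.utc),
    "april-chat": datetime(2025, 4, 20, tzinfo=timezone.utc),
    "may-chat": datetime(2025, 5, 20, tzinfo=timezone.utc),
}
now = datetime(2025, 6, 1, tzinfo=timezone.utc)

print(deleted_on_save(activity, 90, now))  # ['january-chat']
print(deleted_on_save(activity, 30, now))  # ['april-chat', 'january-chat']
```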

Setting up data retention

To set custom retention periods:

  1. Log in to your Enterprise plan account as a Primary Owner or Owner.

  2. Set your desired retention period (minimum 30 days).

  3. Save your changes.

Example retention calculation

If a conversation’s last message is at 3PM UTC on March 1 with a 30-day retention period, the deletion will occur at midnight UTC on March 31.
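
One way to reproduce this date is to take the UTC calendar date of the last activity and add the retention period. This is a sketch, not the product's scheduling logic. The deletion_day name and the year are hypothetical.

```python
from datetime import date, datetime, timedelta, timezone


def deletion_day(last_activity: datetime, days: int) -> date:
    """Estimate the deletion day; last_activity must be timezone-aware."""
    # Normalize to UTC first so the calendar date is the UTC date.
    utc_date = last_activity.astimezone(timezone.utc).date()
    return utc_date + timedelta(days=days)


last_message = datetime(2025, 3, 1, 15, 0, tzinfo=timezone.utc)
print(deletion_day(last_message, 30).isoformat())  # 2025-03-31

# 8 PM on March 1 at UTC-5 is already March 2 in UTC.
evening = datetime(2025, 3, 1, 20, 0, tzinfo=timezone(timedelta(hours=-5)))
print(deletion_day(evening, 30).isoformat())  # 2025-04-01
```

In this sketch the UTC date is what counts, so a message sent in the evening in a time zone behind UTC can be scheduled one day later than its local date suggests.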

Monitoring retention-related activities

All retention-related actions and changes are automatically tracked in audit logs. You can access these logs to monitor changes to retention settings and data deletion events.
