Manage user feedback settings on Team and Enterprise plans

Updated over a month ago

As a Primary Owner or Owner of a Team or Enterprise plan, you can control whether members of your organization can submit feedback to Anthropic via thumbs up / thumbs down.

  1. Use the toggle to turn the Rate chats setting on or off for your organization.

For more information on how Anthropic collects, uses, and stores feedback data, see our Privacy Center: How long do you store my organization’s data?
