Manage user feedback settings on Claude Console

As an Admin of your Claude Console account, you can control whether members of your organization can submit feedback to Anthropic via thumbs up / thumbs down.

To manage feedback for your Console organization:

  1. Go to the Data retention page (platform.claude.com/settings/privacy) and find Usage data and feedback.

  2. Toggle the feedback switch on to let members submit feedback, or off to prevent it.

For more information on how Anthropic collects, uses, and stores feedback data, see our Privacy Center: How long do you store my organization’s data?
