# Use the Claude widget on Android

The Claude Android widget is available on Android 8.0 Oreo and later.

The widget lets you start a new chat, capture an image, or begin voice dictation with a single tap from your home screen.
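
If you manage devices from a computer, you can check the Android 8.0 requirement (API level 26) with a short script. This is a minimal sketch, assuming `adb` is installed and one device is connected with USB debugging turned on. The function names `read_api_level` and `supports_widget` are hypothetical and are not part of the Claude app.

```python
import subprocess

# Android 8.0 Oreo corresponds to API level 26.
MIN_API_LEVEL = 26


def read_api_level() -> str:
    """Hypothetical helper: ask the connected device for its API level.

    Assumption: adb is on the PATH and exactly one device is connected.
    """
    result = subprocess.run(
        ["adb", "shell", "getprop", "ro.build.version.sdk"],
        capture_output=True,
        text=True,
        check=True,  # raise an error if adb exits with a failure
    )
    return result.stdout


def supports_widget(api_level_text: str) -> bool:
    """Hypothetical helper: True if the API level is Android 8.0 or later."""
    return int(api_level_text.strip()) >= MIN_API_LEVEL
```

With a device connected, `supports_widget(read_api_level())` returns `True` when the device meets the version requirement.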

## Add the Claude widget

To add the Claude widget to your home screen:

1. Touch and hold an empty area on your home screen

2. Tap "Widgets"

3. Find and tap "Claude"

4. Drag the widget to the spot where you want it

5. Release the widget to place it

6. Optional: Drag the edges of the widget to resize it

## Widget features

The widget offers three quick-access buttons:

- A main chat button (with Claude's spark icon) for starting a new conversation

- A camera button for capturing images and sharing them with Claude

- A microphone button for starting voice dictation

## Use the widget

### Start a chat

Tap the main chat button (with the spark icon) to start a new conversation with Claude.

### Take photos

Tap the camera button to start a new chat and open your camera. You can then capture an image and share it with Claude for analysis.

### Voice dictation

Tap the microphone button to start a new chat and begin voice dictation. The first time you use this feature, you'll see a brief explanation of how automatic recording works. You may also need to grant microphone permission if you haven't already.

**Note:** All interactions started from the widget count toward your usage limit.
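
The behavior of the three buttons can be summarized as a small model. This is an illustrative sketch, not the app's actual code: the function `tap_widget`, its parameters, and the step labels are hypothetical, and the list shows whether the first-time explanation and the permission request happen, not which of them comes first.

```python
def tap_widget(button, used_voice_before=True, mic_granted=True):
    """Hypothetical model: list what happens after tapping a widget button."""
    if button not in ("chat", "camera", "microphone"):
        raise ValueError(f"unknown button: {button}")

    # Every button starts a new chat, which counts toward the usage limit.
    steps = ["start new chat"]

    if button == "camera":
        steps.append("open camera")
    elif button == "microphone":
        if not used_voice_before:
            steps.append("explain automatic recording")
        if not mic_granted:
            steps.append("request voice permissions")
        steps.append("begin voice dictation")

    return steps


# First use of voice dictation, before permission has been granted.
print(tap_widget("microphone", used_voice_before=False, mic_granted=False))
```

In this model, the microphone button has extra first-time steps; after the first use with permission granted, it goes straight from the new chat to dictation.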