# Share and unshare chats

Learn how to create shareable links to your chats with Claude. Chats are private by default, but you can create a snapshot of a conversation and share it through a direct link. This guide explains how to share, unshare, and manage shared chats.

## Share chats

To share a chat:

1. Click the "Share" button in the upper right corner of your chat.

2. Click the "Share" button in the pop-up to create a shareable link.

Once you share a chat, anyone with the link can view its snapshot. The snapshot includes every message sent before you shared the chat, along with any artifacts. Messages sent after sharing stay private by default. If you unshare the chat and then share it again, the snapshot updates to include those newer messages.
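One way to picture this behavior is as a frozen copy of the conversation taken at the moment you share. The minimal sketch below models that idea. It is not how Claude is implemented: the `Chat` class and all of its methods are hypothetical names.

```python
from dataclasses import dataclass, field
from typing import List, Optional, Tuple


@dataclass
class Chat:
    """Hypothetical model of a chat and its shared snapshot (not a real API)."""

    messages: List[str] = field(default_factory=list)
    snapshot: Optional[Tuple[str, ...]] = None  # None means the chat is private

    def send(self, message: str) -> None:
        # New messages go into the live chat only, never into the snapshot.
        self.messages.append(message)

    def share(self) -> None:
        self.snapshot = tuple(self.messages)  # immutable copy of the chat so far

    def unshare(self) -> None:
        # Dropping the snapshot leaves link viewers with nothing to see.
        self.snapshot = None

    def view_link(self) -> Optional[Tuple[str, ...]]:
        # What someone holding the link would see.
        return self.snapshot


chat = Chat()
chat.send("first")
chat.share()
chat.send("second")
after_first_share = chat.view_link()  # ('first',)

chat.unshare()
while_private = chat.view_link()  # None

chat.share()
after_reshare = chat.view_link()  # ('first', 'second')
```

In this model, the "second" message reaches viewers after the chat is unshared and shared again.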

**Note:** Users on Team and Enterprise plans can't share chats publicly. By default, they can share only with other members of the same organization. An admin can also allow them to invite specific people from outside the organization. Learn more in **[Share a chat with specific people](https://support.claude.com/en/articles/16762496-share-a-chat-with-specific-people#h_c3551baed0)** and **[Project visibility and sharing](https://support.claude.com/en/articles/9519189-project-visibility-and-sharing)**.

### Share chats with files or MCP integrations

If a chat includes uploaded files or MCP (Model Context Protocol) integrations, some of its content is left out of the shared snapshot.

**Attached files:** If you share a chat that contains an attached file, the file itself is not included in the snapshot and stays private. People with the link see only the conversation, including Claude's responses.

**MCP tool calls:** If you share a chat that uses MCP integrations, the raw data retrieved by MCP tool calls is hidden from the snapshot and stays private. Viewers see only the conversation and the final chat output.

This keeps your attached files and raw tool data out of the snapshot.

If Claude used your linked accounts in Personal Finance, the snapshot shows your messages and Claude’s responses, including any figures from your accounts. It can also show a chart or artifact that Claude made, figures included. Learn more in **[Use Personal Finance in Claude](https://support.claude.com/en/articles/18185620-use-personal-finance-with-claude)**.
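These rules can be read as a filter on the kind of content, not on the values inside it. The minimal sketch below illustrates that reading and does not reflect Claude's actual implementation. The `ChatItem` class, the `build_snapshot` function, the kind labels, and the sample file name and dollar amount are all hypothetical.

```python
from dataclasses import dataclass
from typing import List


@dataclass(frozen=True)
class ChatItem:
    """Hypothetical piece of chat content (not a real API)."""

    kind: str
    content: str


# Hypothetical labels for the kinds of content that viewers can see.
VISIBLE_KINDS = frozenset({"user_message", "claude_response", "artifact"})


def build_snapshot(items: List[ChatItem]) -> List[ChatItem]:
    # Keep visible kinds in order; attached files and raw tool data are dropped.
    return [item for item in items if item.kind in VISIBLE_KINDS]


# Made-up sample chat for illustration only.
chat_items = [
    ChatItem("user_message", "What is my balance?"),
    ChatItem("attached_file", "statement.pdf"),
    ChatItem("tool_result", '{"balance": 1250}'),
    ChatItem("claude_response", "Your balance is $1,250."),
]

visible = [item.content for item in build_snapshot(chat_items)]
print(visible)  # ['What is my balance?', 'Your balance is $1,250.']
```

The file and the raw tool result are left out, but the balance is still visible because Claude's response repeats it.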

## Unshare chats

To unshare a chat:

1. Open the "Share" menu.

2. Click the visibility dropdown.

3. Change the chat from "Public" to "Private" to disable the direct link.

## Manage shared chats

Users on Free, Pro, Max, or Ultra plans can review a log of shared chats in **[Settings > Privacy](https://claude.ai/settings/data-privacy-controls)**. Find the **Privacy settings** section and click “Manage” next to **Shared chats**:

![](https://downloads.intercomcdn.com/i/o/lupk8zyo/1921669913/7cc7be48cfc7a18f9f469d6cd83c/CleanShot+2026-01-08+at+10_20_43%402x.png?expires=1795672800&amp;signature=1a475c63e4c6213801b48e957e3c3bc06d45ec2cbe273f6251377ce3fb735a56&amp;req=dSklF894lIheWvMW3nq%2Bgf%2BHUFYahtEirlXjKjOzfKa8E3bE7KqxowKXrpGl%0AVrxemGxxSMXb%2BWNzTEePu9Mbd%2BM%3D%0A)

This opens the **Shared chats** modal, which lists the title, date shared, and link for each chat so you can review and open everything you have previously shared. To revoke access to the last snapshot you shared of a chat, click “Unshare” next to it:

![](https://downloads.intercomcdn.com/i/o/lupk8zyo/1624243810/e6fe1d262597446c7fe21dff9f10/AD_4nXdW-GhByF8uKV7fCq9lTbkVB91FglSL6TSyXAOUk_MLcTV9YsEMBMkm9rgm1oXqv0k3sJh1JhlzZP6tHVkKbDJJ71pDRRtM3aVNG64MDuKDIzgmknh-XDZdNa7biTsTdwGoPr5GRg?expires=1795672800&amp;signature=5f1d1bd9467b715b100e28b59af881d56633736e76d6ad25b5b511b34333813c&amp;req=dSYlEst6noleWfMW3nq%2BgRse9HKmkuFaxB%2FgQ8VJ8zfVXOaiMrKVg5y0TW8o%0AneIYrjy6qTN7q3wkTkQqowM%2FOus%3D%0A)

If you don’t have any shared chat snapshots, the **Shared chats** modal will show “No shared content found”:

![](https://downloads.intercomcdn.com/i/o/lupk8zyo/1624243808/b025db8e598f0c88fb16d83d48d5/AD_4nXeUwCKnmFzzrjMHhfr5By4zk5pJlkEn3wbJ8-aNfu13Yl99IjBywpqPx9G07QRzpH1EwRY7uG7Q9m9fib98Gql1cIV7XwUCTzEgBNu79Ey8tCOS5CEVmwveIcEOxJ4fonBhe3g9MA?expires=1795672800&amp;signature=5b5746519d37740e4b1681273d45e2d5d6345d905dbfd9164ea0355f8c846615&amp;req=dSYlEst6nolfUfMW3nq%2BgX8ECo7rx5WYIrTrJPHbnxrFS6GEca4iDqnACfIg%0A8B3RpTRvDAZy0r%2FgorMJMz8YXHA%3D%0A)