# Enable and use web search

Claude can search the internet for up-to-date information when you use any of the following models:

- Fable 5.2

- Haiku 5.5

- Sonnet 5.5

- Opus 5.5

- Fable 5.1

- Opus 5

- Sonnet 5

- Fable 5

- Opus 4.8

- Opus 4.7

- Sonnet 4.6

- Opus 4.6

- Haiku 4.5

Web search supplements Claude's knowledge with real-time data, so you can base decisions on current information.

**To access this feature on a Team or Enterprise plan account:**

An Owner or Primary Owner must first enable web search for the entire workspace in **[Organization settings > Capabilities](https://claude.ai/admin-settings/capabilities)**.

Once web search is enabled at the workspace level, any member of the organization can turn it on when starting a chat by clicking the “+” button in the lower left corner of the chat window and selecting “Web search.” Members can turn it off for chats that don’t need it.

**Note:** If you have the new Claude experience, there's no web search toggle. Claude searches the web when it helps.
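
These settings combine into a simple rule for Team and Enterprise chats that have the web search toggle. Here is a minimal sketch of that rule. The function and parameter names are hypothetical.

```python
def search_available(workspace_enabled: bool, toggle_on: bool) -> bool:
    """Hypothetical model of when web search can be used in a Team or Enterprise chat."""
    # An Owner or Primary Owner must enable web search first.
    if not workspace_enabled:
        return False
    # Otherwise, the member's per-chat toggle decides.
    return toggle_on


print(search_available(workspace_enabled=False, toggle_on=True))  # False
print(search_available(workspace_enabled=True, toggle_on=True))  # True
```

The workspace check comes first because a member's toggle only matters after an Owner has enabled the feature.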

## Enable web search in a chat

1. Click on the “+” button in the lower left corner of the chat window.

2. Find “Web search” in the dropdown and click on it.

3. A checkmark will appear next to “Web search” when it’s enabled.

You can disable the feature at any time by clicking “Web search” again.

## How web search works

When you ask about topics that benefit from current information, Claude uses a search tool to ground its response in content from the live web. Every response that draws on search results includes citations, so you can verify the sources yourself.

### During a search

When Claude searches the web:

1. You'll see an indicator that a search is in progress.

2. Claude processes multiple sources to find relevant content.

3. Claude provides a conversational response that includes:

   - Direct citations to sources

   - Source links for further reading

   - Relevant quotes when appropriate
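
The filter-then-cite pattern in these steps can be illustrated with a toy sketch. It is not how Claude selects sources: it swaps in plain keyword overlap as a stand-in for relevance, and the `Source` type, function name, output format, and `example.com` pages are all hypothetical.

```python
from dataclasses import dataclass


@dataclass(frozen=True)
class Source:
    """Hypothetical search result: a link and a short excerpt."""
    url: str
    text: str


def answer_with_citations(query: str, sources: list[Source]) -> str:
    terms = set(query.lower().split())
    # Assumption: a source is "relevant" if it shares any word with the query.
    relevant = [s for s in sources if terms & set(s.text.lower().split())]
    # Quote each relevant source and give it a numbered citation.
    quotes = [f'"{s.text}" [{i}]' for i, s in enumerate(relevant, start=1)]
    # List the matching links so each citation can be checked.
    links = [f"[{i}] {s.url}" for i, s in enumerate(relevant, start=1)]
    return "\n".join(quotes + links)


# Placeholder results, not real pages.
results = [
    Source("https://example.com/sky", "placeholder text about a meteor shower"),
    Source("https://example.com/soup", "placeholder text about soup"),
]
print(answer_with_citations("meteor shower dates", results))
```

Because each quote and its link share a number, every claim in the output can be traced to its source.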

### Web fetch and direct links

When “Web search” is toggled on, Claude can also retrieve content directly from URLs you provide. This feature, called web fetch, lets Claude read and analyze the full content of articles, blog posts, and other web pages you want to discuss.

**Important note for free Claude accounts:** When you give Claude a direct link to a long article or document and ask it to analyze or summarize the contents, the entire text is loaded into Claude's context window. This can consume a significant portion of your usage limit. For example, summarizing a 10,000-word article uses substantially more of your context window than a regular web search query.

## Image results

When web search is enabled, Claude can also search for and display images directly in your conversation. Image results are part of web search, so you don't need to enable a separate setting.

For example, you might ask Claude to:

- Show you what a finished dish looks like before you start cooking

- Find photos of a product you're considering

- Help identify a plant, insect, or object by searching for visual matches

- Compare similar items side by side

Claude selects images from web search results and displays them alongside its text response. Each image includes a source link so you can visit the original page for more details.

Image search is powered by Bing (**[Microsoft Privacy Statement](https://www.microsoft.com/en-us/privacy/privacystatement)**).

Claude can also display interactive content in search results. For details, see **[Visual and interactive content](https://support.claude.com/en/articles/13641943-visual-responses-and-interactive-widgets)**.

## Manage usage on free Claude accounts

Free accounts have usage limits that reset every five hours. Web search and web fetch both count toward these limits, so these tips can help you make the most of your capacity:

- **Be mindful of direct links:** Before asking Claude to analyze a long article via its URL, consider whether you need the full analysis or just key points.

- **Toggle web search off when not needed:** If you're having a conversation that doesn't require current information, disable web search to conserve your usage.

- **Use web search strategically:** Focus on queries where up-to-date information is essential.

To disable web search and conserve your capacity:

1. Click on the “+” button in the lower left corner of the chat window.

2. Find “Web search” in the dropdown and click on it.

3. The checkmark next to “Web search” will disappear when it’s disabled.

You can re-enable it anytime you need current information.

## Tips for effective use

1. **Ask about recent information**: If you ask questions like "Are there any upcoming meteor showers?" or "What are the latest developments in quantum computing?", Claude will search the web for current data.

2. **Specify in your prompt**:

   - To make sure Claude uses web search, include "Search the web" or "Use web search" in your prompt.

   - You can also tell Claude in your prompt not to use web search.

3. **Request multiple sources**: Claude can gather and synthesize information from various sources to give you a comprehensive view.

4. **Verify important information**: Claude strives for accuracy, but you should still:

   - Cross-reference cited sources to understand the full picture.

   - Use authoritative sources for critical decisions.
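
One quick check when cross-referencing is whether the citations come from different sites or repeat the same one. A minimal sketch, assuming you have copied the cited links into a list. The function name and URLs are hypothetical, and treating each hostname as a separate source is a simplification.

```python
from urllib.parse import urlparse


def distinct_sites(urls: list[str]) -> set[str]:
    """Hypothetical helper: return the unique hostnames among cited links."""
    sites = set()
    for url in urls:
        host = urlparse(url).hostname  # Lowercased host, or None if the URL has none.
        if host:
            # Assumption: "www.example.com" and "example.com" are the same site.
            sites.add(host.removeprefix("www."))
    return sites


# Placeholder links standing in for citations from a response.
cited = [
    "https://www.example.com/report",
    "https://example.com/summary",
    "https://example.org/analysis",
]
print(sorted(distinct_sites(cited)))  # ['example.com', 'example.org']
```

Here, three links reduce to two sites. Different sites can still repeat the same underlying source, so read the pages before relying on them.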

## Limitations

- Search availability may vary based on connectivity.

- Occasionally, website links may not function.

- Claude may use your location (inferred from your IP address) when responding to a request for localized results.

- Search times may vary based on query complexity.

- Web search and web fetch count toward your usage limits.

## Support

- For web search questions or support, please visit our **[Online Safety Contacts](https://support.claude.com/en/articles/11174660-online-safety-contacts)** page.

- For content removal requests, please visit our **[Report, block, and remove content from Claude](https://support.claude.com/en/articles/10684638)** page.