Claude's interface is available in multiple languages in the web and desktop applications.
Supported languages
English
French
German
Hindi
Indonesian
Italian
Japanese
Korean
Portuguese (Brazilian)
Spanish (Latin America)
Spanish (Spain)
Changing your language setting
On web and desktop
Click your profile icon in the lower-left corner.
Go to the "Language" section.
Choose your preferred language.
The interface will update automatically.
Note: Whichever display language you choose, you can still chat with Claude in any language. Claude will respond in the language you use.
Voice mode languages
Voice mode has its own language setting, separate from your display language. To change the language Claude speaks and listens for in voice mode, go to Settings > General, find Voice > Language, and choose a language. Learn more in "Use voice mode."