The Model Context Protocol (MCP) is an open protocol for connecting LLM applications to external data sources and tools. Desktop extensions make installing and managing local MCP servers significantly easier.
Desktop Extensions
Desktop extensions provide a streamlined way to install and manage local MCP servers through single-click installable packages. Instead of manually configuring JSON files and managing dependencies, you can now install local MCP servers on your computer as easily as browser extensions.
Note: If you’re a developer who wants to list a desktop extension (a local MCP server for Claude Desktop) in the directory, submit it through the desktop extension submission form. To submit a plugin or a remote connector instead, use the developer portal. See Submitting your plugin for what each route accepts.
Installing desktop extensions from the directory
Navigate to Settings > Extensions on Claude Desktop.
Click “Browse extensions” to view our directory, then select the Anthropic-reviewed tool you want to use.
Click “Install” on the extension.
Configure any required settings (like API keys) in the extension’s configuration interface.
The extension is then automatically available in your conversations.
Installing custom desktop extensions
Navigate to Settings > Extensions on Claude Desktop.
Click “Advanced settings” and find the Extension Developer section.
Click “Install Extension…”
Select the .mcpb file and follow the prompts to install.
Admin Controls for Desktop Extensions
Owners and Primary Owners of Team and Enterprise plans can manage team access to desktop extensions using two controls:
Enable or disable public desktop extensions depending on your organization’s security standards.
Upload custom desktop extensions and make them available to your team for one-click install.
Together, these controls let organizations customize their registries by adding only the extensions the team needs and removing any others.
Enabling/disabling specific extensions on Team and Enterprise plans
Owners and Primary Owners of Team and Enterprise organizations can manage which desktop extensions are enabled for their organization and accessible to other members via Claude Desktop. See Enabling and using the desktop extension allowlist for specific instructions.
Create and upload custom extensions for your organization
Custom desktop extension uploads let Team and Enterprise organizations use organization-specific workflows that aren’t available in the public directory. After creating a custom desktop extension, Owners and Primary Owners can navigate to Settings > Extensions within Claude Desktop and click “Advanced settings” to access the Extension Developer section.
Click “Install Extension…” and select the .mcpb file, then follow the prompts to install and configure your custom desktop extension. For more in-depth information, please refer to our desktop extension developer documentation.
Enterprise Policy Controls
Note: Enterprise policy controls at the user-machine level will override any in-app controls (blocklist and allowlist). If you want to use an in-app control, ensure isDesktopExtensionEnabled and isDesktopExtensionDirectoryEnabled are not set to "false" so the allowlist can populate the available registry.
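As a minimal sketch of that check, the snippet below reports which of the two policy keys would prevent the allowlist from populating the registry. It assumes you have already read the machine's policy values into a dictionary. The function name is hypothetical.

```python
from collections.abc import Mapping

# The two policy keys that must not be set to "false".
POLICY_KEYS = ("isDesktopExtensionEnabled", "isDesktopExtensionDirectoryEnabled")


def blocking_policy_keys(policy: Mapping[str, object]) -> list[str]:
    """Hypothetical helper: list the keys that are explicitly disabled."""
    # A key that is absent is not treated as disabled.
    return [
        key
        for key in POLICY_KEYS
        if str(policy.get(key)).strip().lower() == "false"
    ]


example_policy = {
    "isDesktopExtensionEnabled": True,
    "isDesktopExtensionDirectoryEnabled": "false",
}
print(blocking_policy_keys(example_policy))  # ['isDesktopExtensionDirectoryEnabled']
```

An empty list means neither key is blocking the in-app controls.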
For controlling desktop extensions through system policies, please refer to our desktop enterprise configuration documentation.
Troubleshooting desktop extension installation issues
Extension won't install
Ensure you're running the latest version of Claude Desktop.
Check that the extension file isn't corrupted by re-downloading it.
Verify you have sufficient disk space for the installation.
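The corruption and disk space checks above can be roughly scripted. This is a minimal sketch, assuming the .mcpb file is a ZIP archive with manifest.json at its root. The function name, its parameters, and the 2x free-space margin are illustrative choices, not requirements from Claude Desktop.

```python
import shutil
import zipfile
import zlib
from pathlib import Path


def check_bundle(bundle: Path, target_dir: Path, margin: float = 2.0) -> list[str]:
    """Hypothetical helper: return problems found, or an empty list."""
    # Assumption: a .mcpb file is a ZIP archive.
    if not zipfile.is_zipfile(bundle):
        return ["file is missing or is not a ZIP archive; re-download it"]

    problems = []
    try:
        with zipfile.ZipFile(bundle) as archive:
            # testzip() reads every member and returns the first bad name, if any.
            damaged = archive.testzip()
            names = archive.namelist()
            unpacked_bytes = sum(info.file_size for info in archive.infolist())
    except (zipfile.BadZipFile, zlib.error) as exc:
        return [f"archive is corrupted ({exc}); re-download it"]

    if damaged is not None:
        problems.append(f"{damaged} is corrupted; re-download the file")
    # Assumption: the manifest sits at the archive root.
    if "manifest.json" not in names:
        problems.append("manifest.json not found at the archive root")
    # The margin is an arbitrary safety factor on the unpacked size.
    if shutil.disk_usage(target_dir).free < unpacked_bytes * margin:
        problems.append("not enough free disk space")
    return problems
```

For example, check_bundle(Path("my-extension.mcpb"), Path.home()) checks a hypothetical download against the free space on the drive that holds your home directory.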
Extension appears installed but tools aren't available
Restart Claude Desktop to refresh the extension registry.
Check the extension's configuration settings for missing required fields.
Verify any API keys or authentication credentials are entered correctly.
Extension configuration issues
Navigate to Settings > Extensions and click on the extension to review its settings.
Ensure all required configuration fields are completed.
Check that file paths (if applicable) point to existing directories you have access to.
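The last two checks can be sketched as a small script that flags empty required fields and unusable directories. It assumes each field is described by a dictionary with "required" and "type" keys, and that directory fields use the type "directory" with a single path as the value. The function and field names are hypothetical.

```python
import os
from pathlib import Path


def config_problems(fields: dict[str, dict], values: dict[str, str]) -> list[str]:
    """Hypothetical helper: compare entered values against field definitions."""
    problems = []
    for key, spec in fields.items():
        value = values.get(key, "")
        if not value:
            # Assumption: required fields are marked with "required": true.
            if spec.get("required"):
                problems.append(f"{key}: required but empty")
            continue
        # Assumption: directory fields use "type": "directory".
        if spec.get("type") == "directory":
            path = Path(value).expanduser()
            if not path.is_dir():
                problems.append(f"{key}: not an existing directory")
                continue
            try:
                os.listdir(path)  # Attempt a real read to confirm access.
            except PermissionError:
                problems.append(f"{key}: permission denied")
    return problems


# Hypothetical field definitions for an extension.
example_fields = {
    "api_key": {"type": "string", "required": True},
    "workspace": {"type": "directory", "required": False},
}
print(config_problems(example_fields, {}))  # ['api_key: required but empty']
```

The access check runs with the script's own permissions, which may differ from those the operating system grants Claude Desktop.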
Permission or security errors
On macOS, check System Preferences > Security & Privacy if you receive security warnings.
On Windows and Linux, ensure Claude Desktop has necessary permissions to access required directories.
For enterprise environments, verify that desktop extensions are enabled through your organization's policies.
Developer FAQ
How do I check if my MCP servers are properly connected in Claude Desktop?
Click the "+" button at the bottom of the chat box in Claude Desktop, then select "Connectors" to see your connected MCP servers and their tools. Alternatively, open Developer settings (under Desktop app) to see the connection status and logs for each MCP server.
How do I convert my existing MCP server to a desktop extension?
Add a manifest.json file to your MCP server directory with the required metadata.
Package it using the mcpb pack command.
See the MCPB documentation for detailed instructions.
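The two steps can be sketched as follows for a Node.js server. The extension name, author, entry point, and helper functions are hypothetical, and the mcpb CLI is assumed to be installed and on your PATH.

```python
import json
import shutil
import subprocess
from pathlib import Path


def write_manifest(server_dir: Path) -> Path:
    """Step 1 (hypothetical helper): add manifest.json to the server directory."""
    manifest = {
        "manifest_version": "0.4",
        "name": "my-extension",  # hypothetical
        "version": "1.0.0",
        "description": "Example local MCP server",
        "author": {"name": "Your Name"},
        "server": {
            "type": "node",
            "entry_point": "server/index.js",  # hypothetical path
            "mcp_config": {
                "command": "node",
                # ${__dirname} is replaced with the extension's directory.
                "args": ["${__dirname}/server/index.js"],
            },
        },
    }
    path = server_dir / "manifest.json"
    path.write_text(json.dumps(manifest, indent=2) + "\n", encoding="utf-8")
    return path


def pack(server_dir: Path) -> None:
    """Step 2 (hypothetical helper): run mcpb pack inside the server directory."""
    executable = shutil.which("mcpb")
    if executable is None:
        raise FileNotFoundError("mcpb was not found on PATH")
    # check=True raises CalledProcessError if packaging fails.
    subprocess.run([executable, "pack"], cwd=server_dir, check=True)
```

Call write_manifest and then pack with the same directory to produce the package.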
What programming languages are supported for desktop extensions?
Desktop extensions support Node.js, Python, and binary MCP servers. Claude Desktop includes a built-in Node.js environment, so you don't need to install Node.js separately.
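To illustrate how the Node.js and Python server types might differ in manifest.json, this sketch builds a server section for each. The function and file paths are hypothetical.

```python
import json


def server_section(server_type: str, entry_point: str) -> dict:
    """Hypothetical helper: build the manifest's server section."""
    # ${__dirname} is the absolute path to the unpacked bundle directory.
    bundled_path = "${__dirname}/" + entry_point

    if server_type in ("node", "python"):
        # Interpreted servers pass the entry point to an interpreter.
        mcp_config = {"command": server_type, "args": [bundled_path]}
    else:
        raise ValueError(f"server type not covered by this sketch: {server_type}")

    return {"type": server_type, "entry_point": entry_point, "mcp_config": mcp_config}


# Hypothetical entry points, one per type shown here.
for kind, entry in [
    ("node", "server/index.js"),
    ("python", "server/main.py"),
]:
    print(json.dumps(server_section(kind, entry), indent=2))
```

Only Node.js is described as built in, so a Python server may depend on an interpreter being available on the user's machine.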
How do I handle sensitive configuration like API keys?
Mark configuration fields as "sensitive": true in your manifest.json. Claude Desktop will automatically encrypt these values using the operating system's secure storage (Keychain on macOS, Credential Manager on Windows, and your distro’s keychain manager on Linux).
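A minimal sketch of a sensitive field and of how a server might receive it is shown here. Only "sensitive": true comes from the answer above. The user_config and env sections and the ${user_config.api_key} substitution syntax are assumptions to confirm in the MCPB documentation, and the api_key field, API_KEY variable, and read_api_key function are hypothetical.

```python
import json
import os
from collections.abc import Mapping

# Partial manifest. Assumption: user_config declares user-entered fields, and
# ${user_config.<key>} is replaced with the entered value at launch.
manifest_fragment = {
    "user_config": {
        "api_key": {  # hypothetical field name
            "type": "string",
            "title": "API key",
            "description": "Key used to call the external service",
            "sensitive": True,  # serialized as "sensitive": true
            "required": True,
        }
    },
    "server": {"mcp_config": {"env": {"API_KEY": "${user_config.api_key}"}}},
}


def read_api_key(env: Mapping[str, str] = os.environ) -> str:
    """Server side (hypothetical): read the key from the environment."""
    key = env.get("API_KEY", "")
    if not key:
        raise RuntimeError("API_KEY is not configured")
    return key


print(json.dumps(manifest_fragment, indent=2))
```

With this approach the manifest holds only a placeholder, so the key itself is never written into the .mcpb file you distribute.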
Can I distribute my custom desktop extension privately?
Yes, you can share .mcpb files directly with specific users or teams. For broader distribution, you can submit extensions to the official directory.
How do I debug issues with my desktop extension?
Enable debug logging in Claude Desktop settings, check the extension logs in the Extensions settings panel, and refer to the MCP debugging guide for protocol-specific troubleshooting.
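If the logs are long, a short script can pull out the lines most likely to matter. This is a sketch, assuming the logs are plain-text files whose names match mcp*.log; the keywords and function name are hypothetical, and the log directory depends on your operating system.

```python
from pathlib import Path


def find_log_errors(
    log_dir: Path,
    pattern: str = "mcp*.log",  # Assumption: log file naming convention.
    keywords: tuple[str, ...] = ("error", "failed"),  # Illustrative keywords.
) -> list[tuple[str, int, str]]:
    """Hypothetical helper: return (file name, line number, text) for each match."""
    hits = []
    for log_file in sorted(log_dir.glob(pattern)):
        # errors="replace" keeps undecodable bytes from stopping the scan.
        with log_file.open(encoding="utf-8", errors="replace") as handle:
            for number, line in enumerate(handle, start=1):
                if any(word in line.lower() for word in keywords):
                    hits.append((log_file.name, number, line.rstrip()))
    return hits
```

On macOS, for example, you might call find_log_errors(Path.home() / "Library" / "Logs" / "Claude"), assuming that is where your installation writes its logs.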
What happens when my extension needs updates?
Extensions from the official directory update automatically by default. For privately distributed extensions, users will need to install updated .mcpb files manually.
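For manual updates, it can help to confirm that a new file is actually newer before installing it. This sketch compares two .mcpb files, assuming each is a ZIP archive whose root manifest.json has a purely numeric version such as "1.2.0". The function names are hypothetical.

```python
import json
import zipfile
from pathlib import Path


def bundle_version(bundle: Path) -> tuple[int, ...]:
    """Hypothetical helper: read the version from a bundle's manifest."""
    # Assumption: ZIP archive with manifest.json at the root and a "version" field.
    with zipfile.ZipFile(bundle) as archive:
        manifest = json.loads(archive.read("manifest.json"))
    # Assumption: dotted integers only; suffixes like "-beta" raise ValueError.
    return tuple(int(part) for part in manifest["version"].split("."))


def is_newer(candidate: Path, current: Path) -> bool:
    """Return True if the candidate bundle has a higher version than current."""
    return bundle_version(candidate) > bundle_version(current)
```

Comparing integer tuples rather than strings ensures that 1.10.0 sorts after 1.9.0.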
Interested in learning more about MCP?
For more in-depth information on building your own MCP clients and servers, we recommend reviewing the following resources:
MCP Quickstart Guide - A step-by-step tutorial perfect for getting started with basic MCP integration.
Model Context Protocol GitHub - Contains the complete technical documentation, code examples, and implementation guides.
Guide to debugging MCP integrations - Troubleshooting tips and solutions for common implementation challenges.
If you need further help, see our guide on How to Get Support for additional options.
