What is the Max plan?

This article is about paid Max plans for individual consumers. If you're part of an organization looking to use Claude with your team, refer to Team and Enterprise plans.

The Max plan is designed for people who collaborate with Claude frequently and need more usage across a variety of tasks. Max subscribers get higher usage limits than the Pro plan offers, plus priority access to our newest features and models.

Key benefits

  • More usage capacity: Get five times the Pro plan's usage on both the five-hour limit and the weekly limit.

  • Fewer interruptions: Stay in flow with higher usage limits that allow for deeper, more extensive work with Claude.

  • Priority access: Be among the first to experience new models, features, and products.

  • Access to Claude Code: Use Claude Code for your terminal-based coding workflows with one unified subscription.

  • Longer, multi-step tasks: Hand Claude work like reports, spreadsheets, and presentations, and it keeps going in the background. Learn more in "Claude Cowork and chat are one Claude."

  • Monthly API credits: Claude Max, Ultra, and Team plans include monthly credits for the Claude API. Learn more about monthly API credits for Max, Ultra, and Team plans.

Need more usage? Learn more about the Ultra plan.


How much does the Max plan cost?

Pricing

The Max plan is available for $100 per month.

Note: This price is for web subscriptions only. Mobile pricing may vary depending on your app platform.

Prices and plans are subject to change at Anthropic's discretion.

Billing information

  • The Max plan is currently available as a monthly subscription only.

  • When you upgrade from Max to Ultra, your account is charged on a prorated basis for the remainder of your billing cycle. If you've claimed monthly API credits, you receive prorated credits right away, then the higher amount each billing cycle after that.

  • When you move from an annual Pro plan to a Max plan and the remaining balance on your annual Pro plan is greater than your Max plan price, you receive an account credit for the remaining balance. This credit is applied to future subscription costs.

    • To receive your credit, you must purchase your Max plan with the same billing address as your previous subscription.

    • If your billing address has changed, cancel your Pro subscription and wait for its end date before signing up for a Max subscription with the new billing address.

    • If you subscribed through Google Play, you're charged the full price of your new plan when you upgrade. The unused value of your previous plan is converted into extra days on your new plan, so your renewal date will land a few days more than a full month after you upgrade.
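
If you'd like a rough estimate before changing plans, the billing rules above can be sketched as simple arithmetic. This is an illustration, not our actual billing logic. A mid-cycle upgrade is charged as one full billing cycle of the new plan, less the prorated value remaining in your old plan, and the annual Pro credit is whatever is left after the Max price is covered. The function names are hypothetical, and every amount other than the $100 Max price is a placeholder.

```python
from decimal import Decimal, ROUND_HALF_UP

CENT = Decimal("0.01")
MAX_MONTHLY = Decimal("100")  # Max plan web price per month


def prorated_upgrade_charge(new_price, remaining_value):
    """Estimate a mid-cycle upgrade charge (hypothetical helper)."""
    # One full cycle of the new plan, less the value remaining in the old plan.
    charge = new_price - remaining_value
    return charge.quantize(CENT, rounding=ROUND_HALF_UP)


def annual_pro_credit(remaining_balance, max_price=MAX_MONTHLY):
    """Estimate the credit when moving from annual Pro (hypothetical helper)."""
    # The credit is the balance left after covering the Max price.
    return max(remaining_balance - max_price, Decimal("0"))


# Placeholder amounts, for illustration only.
print(prorated_upgrade_charge(MAX_MONTHLY, Decimal("12.00")))  # 88.00
print(annual_pro_credit(Decimal("130.00")))  # 30.00
```

Treat the results as estimates only; your actual charge or credit may differ.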

How can I get a free or discounted Max plan?

We don't offer standard discounted pricing for individual plans (Pro, Max, and Ultra), but anyone in a supported location can use the free version of Claude by going to claude.ai and signing up with an email address.

We occasionally run limited-time promotions, but we don't have standing discounts available upon request, and our Support team cannot issue one-off discounts or coupons. Promotions are typically announced through our official channels. To hear about future offers, follow our official social media accounts or sign up for our newsletter.

Eligible nonprofit organizations can get discounted pricing on Team and Enterprise plans. Learn more about Claude for Nonprofits.


Does the Max plan have any usage limits?

Yes. The Max plan includes five times the Pro plan's usage on both the five-hour limit and the weekly limit. If you need more usage, learn more about the Ultra plan.

Max plans have a five-hour limit, a weekly usage limit that applies across all models, and a separate weekly limit for Fable. The weekly limit resets each week at a fixed time assigned to your account. Your reset day and time stay the same regardless of when you start using Claude or when your subscription begins, and you receive your full weekly allowance each cycle. You can see your next reset time in Settings > Usage.
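
To illustrate how a fixed weekly reset behaves, here is a minimal sketch that finds the next reset from an assigned weekday and time. The function name is hypothetical, the Thursday 09:00 slot is a placeholder, and working in UTC is an assumption made to keep the example simple.

```python
from datetime import datetime, time, timedelta, timezone


def next_weekly_reset(now, reset_weekday, reset_time):
    """Return the first reset after `now` (hypothetical helper).

    reset_weekday follows datetime.weekday(): Monday is 0, Sunday is 6.
    """
    # Days until the assigned weekday (0 if it's today).
    days_ahead = (reset_weekday - now.weekday()) % 7
    reset_date = now.date() + timedelta(days=days_ahead)
    candidate = datetime.combine(reset_date, reset_time, tzinfo=now.tzinfo)
    # If this week's reset has already happened, use next week's.
    if candidate <= now:
        candidate += timedelta(days=7)
    return candidate


# Placeholder slot: Thursdays at 09:00, assumed to be in UTC.
THURSDAY, NINE_AM = 3, time(9, 0)

monday = datetime(2024, 1, 1, 12, 0, tzinfo=timezone.utc)
print(next_weekly_reset(monday, THURSDAY, NINE_AM))  # 2024-01-04 09:00:00+00:00

after_reset = datetime(2024, 1, 4, 10, 0, tzinfo=timezone.utc)
print(next_weekly_reset(after_reset, THURSDAY, NINE_AM))  # 2024-01-11 09:00:00+00:00
```

The function needs only the current time and the assigned slot. Neither your first message of the week nor your subscription start date is an input, which is why neither one moves the reset.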

Additional usage limits may apply to manage capacity and ensure fair access for all users. For example, at our discretion we may apply weekly and monthly caps or limit usage of specific models and features. We don't guarantee uninterrupted service.

For more information about usage and length limits, refer to "Understanding usage and length limits." For guidance on using your Max or Ultra capacity efficiently, see "Usage limit best practices."

Note: If you have a limit reset, you can use it to restore your five-hour session limit or weekly usage limits to full. Learn more about limit resets.
