How do I sign up for the Max plan?

This article applies to individual consumers signing up for paid Max plans. If you're part of an organization looking to use Claude with your team, refer to Team and Enterprise plans.

Instructions for new users

  1. Visit claude.ai.

  2. Create a new account.

  3. During the onboarding process, select the Max plan option.

  4. Choose your preferred usage tier (5x or 20x).

  5. Enter your payment information.

  6. Confirm your subscription.

Instructions for existing free users

  1. Log in to your Claude account.

  2. Select "Upgrade to Max."

  3. Choose your preferred usage tier (5x or 20x).

  4. Enter your payment information.

  5. Confirm your subscription.

Instructions for existing Pro users

  1. Log in to your Claude account.

  2. Select "Upgrade to Max."

  3. Choose your preferred usage tier (5x or 20x).

  4. Confirm your upgrade.

Your Pro plan is upgraded to Max immediately. Your billing cycle restarts on the day you upgrade: you're charged for a full billing cycle of Max, minus a prorated credit for the unused time left on your Pro plan. Your usage also starts fresh on the Max limits right away, so if you've reached your Pro limit, you can keep using Claude without waiting for your session to reset.

If you're moving from an annual Pro plan to a Max plan and the remaining balance on your annual Pro plan is greater than the Max plan price, you'll receive an account credit for the remaining balance. This credit is applied to future subscription costs.
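
To get a rough sense of what a Pro to Max upgrade might cost, here is a minimal sketch of the arithmetic described above. It uses the Max price of $100 per month for web subscriptions. The credit amounts and the estimate_upgrade function are hypothetical. The sketch takes the prorated credit for unused Pro time as an input, and the account credit is whatever is left after the first Max charge is covered.

```python
from decimal import Decimal

ZERO = Decimal("0.00")


def estimate_upgrade(unused, max_price):
    """Hypothetical helper: return (charge_today, account_credit)."""
    # A full Max cycle minus the prorated credit, never below zero.
    charge_today = max(max_price - unused, ZERO)
    # The value beyond the Max price becomes account credit.
    account_credit = max(unused - max_price, ZERO)
    return charge_today, account_credit


# Hypothetical monthly Pro plan with a prorated credit of 10.00.
charge, credit = estimate_upgrade(Decimal("10.00"), Decimal("100.00"))
print(charge, credit)  # prints: 90.00 0.00

# Hypothetical annual Pro plan with a remaining balance of 300.00.
charge, credit = estimate_upgrade(Decimal("300.00"), Decimal("100.00"))
print(charge, credit)  # prints: 0.00 200.00
```

With these sample amounts, the monthly case reduces the charge on upgrade day, while the annual case covers that charge entirely and leaves a credit for later renewals.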

Note: If you subscribed through Google Play, upgrades work differently. You're charged the full price of your new plan when you upgrade, and the unused value of your previous plan is converted into extra days on your new plan. As a result, your renewal date will fall a few days more than a full month after the upgrade. You keep the value of your remaining time, but you won't see a discounted charge.

How does subscription renewal work for Max plans?

By default, your Max subscription renews automatically at the end of each billing period, so your access to Max features is uninterrupted. You can cancel your paid plan at any time if you choose not to continue.
