# Use research on Claude

Research is available on paid Claude plans (Pro, Max, Team, or Enterprise) when you use Claude on the web, Claude Desktop, or Claude Mobile.

Research changes how Claude finds and analyzes information. Claude operates agentically, running multiple searches that build on each other and deciding what to investigate next. It automatically explores different angles of your question and works through open questions systematically.

With research, Claude delivers thorough answers in minutes, complete with easy-to-check citations so you can verify its findings.
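
To picture how searches can build on each other, here is a minimal sketch of the general pattern: keep a queue of open questions, search one, record the finding with its source, and queue any new questions it raises. This is an illustration only, not how Claude's research feature is implemented. The names `MOCK_INDEX`, `research`, and `max_searches`, the sample data, and the first-in, first-out ordering are all hypothetical, and a fixed lookup table stands in for both the search and the decision about what to investigate next.

```python
from collections import deque

# Hypothetical stand-in for a search backend (made-up sample data).
# Each query maps to (source, finding, follow-up questions).
MOCK_INDEX = {
    "plan a team offsite": (
        "doc-a", "Pick a venue and dates first.",
        ["compare venues", "find open dates"],
    ),
    "compare venues": (
        "doc-b", "Venue size depends on headcount.", ["confirm headcount"],
    ),
    "find open dates": (
        "doc-c", "Dates depend on who is attending.", ["confirm headcount"],
    ),
    "confirm headcount": ("doc-d", "The attendee list is final.", []),
}


def research(question, max_searches=10):
    """Hypothetical loop: return (finding, source) pairs for a question."""
    open_questions = deque([question])
    queued = {question}  # Prevents searching the same question twice.
    findings = []
    searches = 0

    # Assumption: stop when nothing is left open or the budget runs out.
    while open_questions and searches < max_searches:
        query = open_questions.popleft()
        searches += 1
        result = MOCK_INDEX.get(query)
        if result is None:
            continue  # No result for this query; move to the next one.

        source, finding, follow_ups = result
        findings.append((finding, source))  # Keep the source as a citation.

        # Later searches build on this one through its follow-up questions.
        for follow_up in follow_ups:
            if follow_up not in queued:
                queued.add(follow_up)
                open_questions.append(follow_up)

    return findings


for finding, source in research("plan a team offsite"):
    print(f"{finding} [{source}]")
```

In this sketch, two different angles raise the same follow-up question ("confirm headcount"), but it is searched only once, and every finding stays paired with the source it came from.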

**Important:** You must have **[web search](https://support.claude.com/en/articles/10684626)** turned on for research to work.

## How to enable or disable research

Click the “+” button at the bottom left of your chat interface, then select “Research.” A blue indicator will appear at the bottom of the chat window. To disable research, click the indicator.

## Use research

Once research is turned on, ask Claude a question. Claude will start researching across the web and your internal context (such as **[Gmail, Google Calendar, and Google Docs when connected](https://support.claude.com/en/articles/10166901-use-google-workspace-connectors)**).

For an example of using Claude's research feature to plan a team offsite, watch this video: **[Using Research](https://claude.com/resources/tutorials/using-research)**.

## Frequently asked questions

### I enabled research, but Claude doesn’t seem to be researching. What should I do?

Prompt Claude to use research explicitly by saying “Claude, please use the research tool to…”

### Research and my Google integrations are turned on, but Claude isn’t pulling from my internal documentation. What should I do?

Point Claude to the source directly with a prompt such as “Pull relevant context from [relevant internal knowledge source].”

For an overview of Claude's research capabilities with the Google Workspace integration, watch this video: **[Using research and Google Workspace](https://claude.com/resources/tutorials/using-research-and-google-workspace)**.

### Does research count against usage limits differently than normal conversations?

Research is subject to the same limits as standard Claude conversations. However, research sessions can use up your limits faster because Claude retrieves multiple sources and provides more comprehensive responses.