# When should I use web search, extended thinking, and research?

Claude offers three features to help you find information and solve problems: web search, extended thinking, and research. Knowing when to use each one helps you get the best results for your task. This guide explains the ideal use cases for each feature and how they can work together.

For details on each feature's availability and how to enable and use it, see the resources below:

- **[Web search](https://support.claude.com/en/articles/10684626)**

- **[Extended thinking](https://support.claude.com/en/articles/8664678-change-the-model-effort-and-thinking-settings#h_fe39272335)**

- **[Research](https://support.claude.com/en/articles/11088861)**

## Web search

Web search is best for straightforward, factual queries that can be answered with one or two tool calls. Examples include checking the weather, looking up a specific company, retrieving recent news headlines, or answering a time-sensitive question like "who won the Lakers game last night?"

It's also helpful when you want to steer Claude more directly: you tell it in general terms what to search for, and it handles running the searches and analyzing the results.

## Extended thinking

Extended thinking is best for complex reasoning tasks that don't require recent information from the web, such as solving math problems, debugging code, or analyzing philosophical concepts. It lets Claude explore multiple angles before reaching a conclusion. For example, you might ask Claude to "optimize this algorithm for better performance" or "analyze the bioethics of organ donation from multiple perspectives."

Use extended thinking on its own when you don't want to search the web or use integrations and just want Claude to think harder about your query before answering.

## Research

Research is best for comprehensive information gathering that requires five or more tool calls over 1-3 minutes. It creates in-depth reports by synthesizing information from multiple sources across the web and your integrations. For example, it can compare business competitors, update outdated internal documents with information from the web, or help you prioritize and act on items from your calendar and email.

## Use research and extended thinking together

Combining extended thinking with research lets Claude both plan its approach carefully and gather information comprehensively. This is useful when you're researching emerging technologies for a business proposal or analyzing multiple scientific papers for a research project. Research can synthesize information across multiple sources with citations, and it produces a longer final report.
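
If it helps to see the guidance in this article as one rule of thumb, here is a minimal sketch in Python. It is not how Claude works internally and does not call any Claude API. The names `Task`, `expected_tool_calls`, `needs_deep_reasoning`, and `suggest_features` are hypothetical. This article doesn't cover three or four tool calls, so the sketch suggests nothing for them.

```python
from dataclasses import dataclass


@dataclass(frozen=True)
class Task:
    """Hypothetical description of a request (not a Claude API type)."""

    expected_tool_calls: int  # 0 means no web or integration lookups
    needs_deep_reasoning: bool


def suggest_features(task: Task) -> list[str]:
    """Hypothetical helper that returns the features to consider turning on."""
    features = []
    if task.expected_tool_calls >= 5:
        # Five or more tool calls points to research.
        features.append("research")
    elif 1 <= task.expected_tool_calls <= 2:
        # One or two calls points to web search.
        features.append("web search")
    if task.needs_deep_reasoning and (
        task.expected_tool_calls == 0 or "research" in features
    ):
        # Extended thinking on its own, or combined with research.
        features.append("extended thinking")
    return features


# "Who won the Lakers game last night?"
print(suggest_features(Task(1, False)))  # ['web search']
# "Optimize this algorithm for better performance."
print(suggest_features(Task(0, True)))  # ['extended thinking']
# Researching emerging technologies for a business proposal.
print(suggest_features(Task(8, True)))  # ['research', 'extended thinking']
```

The sketch asks two separate questions: how much information needs to be gathered, and how much reasoning the answer needs. That separation is why research and extended thinking can be suggested together.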