Why is a coupon or promotion not available for my account?

Coupons and promotions are generally only available to users trying out a paid plan for the first time.

The error message "This promotion is not available for your account" means that you are ineligible for the promotion because you are currently a paid subscriber or have been one in the past.

Additionally, App Store subscribers (iOS or Android) cannot use promotions at this time. To switch from an App Store subscription to a direct subscription, you'll need to cancel your App Store subscription and resubscribe directly once your current subscription term ends.