# Get started with Claude for Education at your university (for Owners/Admins)

This guide helps Admins, Owners, and Primary Owners set up and manage Claude for Education at universities. Account users can find more information in our **[FAQs for students, faculty, and other users](https://support.claude.com/en/articles/11139144-faqs-on-using-claude-for-education-at-your-university)**.

**K-12 educator?** Claude for Teachers is built for you. **[Get started](https://claude.com/solutions/teachers)**.

---

## Get started

Before setting up your Claude for Education account, review these essential resources:

- **[Important considerations before enabling single sign-on (SSO) and JIT/SCIM provisioning](https://support.claude.com/en/articles/10276682)**

- **[Set up single sign-on (SSO)](https://support.claude.com/en/articles/13132885-set-up-single-sign-on-sso)**

- **[Set up JIT or SCIM provisioning](https://support.claude.com/en/articles/13133195)**

Note the following information from **[Important considerations before enabling single sign-on (SSO) and JIT/SCIM provisioning](https://support.claude.com/en/articles/10276682)**:

When enforcing SSO on your Education account, consider two categories of existing users who use their university email:

1. Users with existing Free/Pro/Team accounts who ARE added to your SSO application

   - These users keep access to their existing Free/Pro/Team accounts.

   - They can toggle between the Education account and their previous accounts by clicking the profile icon with their initials in the bottom-left corner.

2. Users with existing Free/Pro/Team accounts who are NOT added to your SSO application

   - If "Enforce SSO for Claude.ai" is NOT enabled: These users can still access their existing accounts using the "Continue with email" option.

   - If "Enforce SSO for Claude.ai" IS enabled: These users cannot access their existing Free/Pro/Team accounts.

     - These accounts are not deleted, but they become inaccessible because the user cannot log in via SSO.
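
The access rules above can be sketched as a small check you might run before enabling "Enforce SSO for Claude.ai", to see who would lose access to an existing account. This is a minimal sketch, not an Anthropic API: every name (`ExistingAccountAccess`, `existing_account_access`, `users_losing_access`) and every email address is hypothetical. It assumes you already have both lists of email addresses, that addresses can be matched case-insensitively, and that users in your SSO application keep access whether or not enforcement is enabled.

```python
from enum import Enum
from typing import Iterable, List


class ExistingAccountAccess(Enum):
    """Hypothetical labels for how a user reaches a Free/Pro/Team account."""

    TOGGLE_VIA_PROFILE = "toggle via the profile icon"
    CONTINUE_WITH_EMAIL = "use 'Continue with email'"
    INACCESSIBLE = "inaccessible (not deleted)"


def existing_account_access(in_sso_app: bool, enforce_sso: bool) -> ExistingAccountAccess:
    """Hypothetical helper that maps a user's situation to an access outcome."""
    if in_sso_app:
        # Category 1. Assumption: this holds regardless of the enforcement setting.
        return ExistingAccountAccess.TOGGLE_VIA_PROFILE
    if not enforce_sso:
        # Category 2, enforcement off: email login still works.
        return ExistingAccountAccess.CONTINUE_WITH_EMAIL
    # Category 2, enforcement on: the account remains but cannot be reached.
    return ExistingAccountAccess.INACCESSIBLE


def users_losing_access(
    existing_accounts: Iterable[str], sso_users: Iterable[str], enforce_sso: bool
) -> List[str]:
    """Hypothetical helper that lists emails whose existing account becomes inaccessible."""
    # Assumption: email addresses can be compared case-insensitively.
    assigned = {email.lower() for email in sso_users}
    return sorted(
        email
        for email in existing_accounts
        if existing_account_access(email.lower() in assigned, enforce_sso)
        is ExistingAccountAccess.INACCESSIBLE
    )


# Hypothetical sample data: only Ana has been added to the SSO application.
existing = ["ana@example.edu", "ben@example.edu"]
in_sso = ["Ana@example.edu"]
print(users_losing_access(existing, in_sso, enforce_sso=True))  # ['ben@example.edu']
```

Anyone the check returns is a candidate to add to your SSO application, or to notify, before you turn on enforcement.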

## Enable and use Education features

After getting started with your plan, choose which Education features you’d like to use and configure them in your account:

- **[Project visibility and sharing](https://support.claude.com/en/articles/9519189-project-visibility-and-sharing)**

- **[Use connectors to extend Claude's capabilities](https://support.claude.com/en/articles/11176164)**

- **[Enable and use web search](https://support.claude.com/en/articles/10684626)**

Familiarize yourself with audit logs, data retention controls, and other administrative features:

- **[How to access audit logs](https://support.claude.com/en/articles/9970975-how-to-access-audit-logs)**

- **[Purchase and manage seats on Enterprise plans](https://support.claude.com/en/articles/13393991)**

- **[Configure custom data retention controls](https://support.claude.com/en/articles/10440198)**

- **[Manage user feedback settings](https://support.claude.com/en/articles/10504844)**

- **[How can I disable public projects?](https://support.claude.com/en/articles/9927533-how-can-i-disable-public-projects)**

## Set up support paths

Anthropic Support assists Primary Owners and Owners directly. See **[How to get support](https://support.claude.com/en/articles/9015913-how-to-get-support)** for more information on your support options.

Individual users should follow one of two paths to receive support:

1. Self-serve with our **[Help Center](https://support.claude.com/en/)**.

2. Escalate questions through university support channels.

We recommend setting up a documented support channel for user escalations before going live at your university.

In addition, share the **[FAQs on using Claude for Education at your university](https://support.claude.com/en/articles/11139144-faqs-on-using-claude-for-education-at-your-university)** to help users get started successfully.

## Privacy and data retention

Visit our **[Privacy Center](https://privacy.claude.com/en/collections/10663361-commercial-customers)** for comprehensive information about your account's data retention and handling. The Privacy Center includes:

- FAQs on Anthropic's policies

- Terms of service details

- Privacy controls information