This guide helps you use Claude for Education through your university-sponsored account. Find resources and answers to frequently asked questions about getting started, optimizing usage, and troubleshooting issues.
What features are included in my university-sponsored education plan?
Your university-sponsored Claude for Education account includes:
Enhanced context window: Upload hundreds of pages of text for analyzing lengthy academic papers, research documents, and datasets.
Advanced models: Access to the newest, most advanced Claude models.
Projects feature: Create and organize multiple related conversations with shared knowledge bases.
Increased usage limits: More messages per day compared to individual plans.
Priority access: Get priority during high-traffic periods.
File uploads: Analyze various document types, including PDF, DOCX, CSV, TXT, and HTML.
Note: Your university may have customized certain features or applied specific policies. Check with your university's IT department for institution-specific guidelines.
What can I use Claude for as a student?
Claude can be a valuable assistant for numerous academic tasks:
Research assistance
Generate research questions based on your topic
Help analyze academic papers
Find gaps in your literature review
Suggest methodological approaches
Writing support
Outline papers and essays
Provide feedback on drafts
Help with citations and bibliographies
Suggest ways to improve clarity and structure
Study aid
Create practice questions on course material
Explain complex concepts in simpler terms
Generate study guides and flashcards
Provide step-by-step explanations for problem-solving
Productivity
Summarize notes
Create to-do lists and study schedules
Draft emails to professors or classmates
Generate presentation outlines
Creative work
Brainstorm ideas for projects
Help develop characters or storylines
Provide feedback on creative writing
Generate metaphors or analogies for concepts
Important: Follow your university's academic integrity policies when using Claude. While Claude can help you understand material and improve your work, it should not be used to complete assignments that you're expected to do independently.
How do I access Claude on different devices?
You can access Claude through multiple platforms to suit your needs:
Web browser
Visit claude.ai in any web browser.
Sign in with your university email.
Works on both desktop and mobile browsers.
Desktop application
Download Claude for Desktop for macOS or Windows.
For macOS: Requires macOS 11 (Big Sur) or higher.
For Windows: Requires Windows 10 or higher.
To install, visit the Claude downloads page and follow the installation instructions.
Launch from your Applications folder (Mac) or Start menu (Windows).
Mobile applications
iOS: Download from the App Store (requires iOS 17.0 or later).
Android: Download from the Google Play Store (requires Android 8.0 Oreo or later).
Sign in with the same university account you use on the web version.
See our Claude Mobile apps section for more information.
All platforms synchronize your conversations, allowing you to start on one device and continue on another. Mobile apps offer additional features like photo analysis and voice dictation.
How to use Claude
Review the following resources to get the most out of Claude:
Troubleshooting
I'm struggling to log in with SSO
Your single sign-on (SSO) configuration is managed by the Primary Owner or Owner on your account. Contact your university's dedicated support channel to troubleshoot SSO or login issues.
I'm seeing a warning message about remaining messages
Claude has a usage limit that varies based on message length, file attachments, and conversation length. You'll receive warning messages before reaching the limit. When you see the first warning, consider following these usage tips.
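I'm seeing an error message about the length limit
This appears when your prompt exceeds Claude's available context window (the amount of text Claude can work with at once, including earlier messages in the conversation). When this happens, either:
Shorten your prompt or attachments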
Start a new conversation
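If a long plain-text attachment is triggering the error, one way to shorten it is to split it into smaller files. The Python sketch below groups paragraphs into parts under a character budget. The function names and the 100,000-character budget are illustrative assumptions, not official limits or tools, so you may need to adjust the budget.

```python
from pathlib import Path

# Assumption: an illustrative budget, not an official Claude limit.
MAX_CHARS = 100_000


def split_text(text, max_chars=MAX_CHARS):
    """Hypothetical helper: group paragraphs into parts of at most max_chars."""
    parts, current = [], ""
    for paragraph in text.split("\n\n"):
        candidate = f"{current}\n\n{paragraph}" if current else paragraph
        if len(candidate) <= max_chars:
            current = candidate
            continue
        # The paragraph does not fit, so close the part in progress.
        if current:
            parts.append(current)
        # Cut any single paragraph that is longer than the budget.
        while len(paragraph) > max_chars:
            parts.append(paragraph[:max_chars])
            paragraph = paragraph[max_chars:]
        current = paragraph
    if current:
        parts.append(current)
    return parts


def write_parts(path, max_chars=MAX_CHARS):
    """Hypothetical helper: save each part next to the original file."""
    source = Path(path)
    parts = split_text(source.read_text(encoding="utf-8"), max_chars)
    for number, part in enumerate(parts, start=1):
        target = source.with_name(f"{source.stem}_part{number}{source.suffix}")
        target.write_text(part, encoding="utf-8")
    return len(parts)


# A tiny budget makes the split easy to see.
print(split_text("alpha\n\nbeta\n\ngamma", max_chars=12))
# prints ['alpha\n\nbeta', 'gamma']
```

For example, calling write_parts("notes.txt") on a file of your own would create notes_part1.txt, notes_part2.txt, and so on. Parts uploaded to the same conversation still add up, so consider uploading only the part you need or using a new conversation for each one.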
I already have a Claude account using my university email
When you log in, you can select between your previous account and the new university-sponsored account. You can't migrate data between accounts, but you can export data from your existing account and upload the conversation data (JSON format) to your new account.
Privacy
Review these resources and visit the Privacy Center for information about privacy, data retention, and data handling:
