Claude 4 Invite Sweepstakes Official Rules

Updated over 3 weeks ago

By entering the Claude 4 Invite Sweepstakes, you accept and agree to these Official Rules and the decisions of Anthropic, PBC (“Anthropic”), which shall be final in all matters.

  1. NO PURCHASE NECESSARY TO ENTER OR WIN.

  2. HOW TO ENTER. Beginning on May 22nd, 2025 at 9am ET through June 4th, 2025 at 9am ET, log into your Claude.ai account and navigate to https://claude.ai/invite to find your unique referral link. For each unique person who signs up for a first-time Claude.ai account using your unique referral link and sends at least one message to Claude, you will be entered into the sweepstakes pool. No more than 100 entries per user. Use of any robotic, automatic, programmed, or similar entry method or entering more than the number of times permitted will void all entries and result in disqualification. You may not enter more times than indicated by using multiple email addresses, identities, or devices in an attempt to circumvent the rules.

  3. ELIGIBILITY. To participate, you must (i) have a registered Claude.ai account, (ii) reside in the United States (excluding Florida, New York, and Rhode Island), Argentina, Austria, Barbados, Bermuda, France, Germany, Ireland, Japan, Latvia, New Zealand, Serbia, South Africa, South Korea, Switzerland, or the United Kingdom, and (iii) be at least 18 years of age. Employees of Anthropic, PBC and its affiliates and their immediate family members are not eligible. Void where prohibited.

  4. DRAWING. Anthropic will conduct a random drawing from among all eligible entries received to select 5 winners every day for 10 days starting on or about May 27th, 2025. Potential winners will be notified by email and must respond with the requested information within 72 hours of the date notice is sent. Failure to respond within the applicable time period will result in forfeiture of prize and Anthropic shall have the option to award the prize to an alternate winner. The return of any prize notification or prize as undeliverable may result in disqualification and an alternate winner may be selected.

  5. PRIZES. Four month subscription to Claude Max 5x Plan (approximate value: $400). Total prize value: approximately $40,000. Current subscribers will receive a pro-rata refund for remaining subscription time. Non-paying users will receive the subscription at no cost. Limit one prize per person. No substitution or transfer of prize permitted by winner.

  6. PRIVACY. Anthropic will use your email address and referral link information to administer the contest as set forth in our Privacy Policy.

  7. LIMITATION OF LIABILITY. By entering this sweepstakes, you waive all right to, and hold Anthropic harmless from, any claim, liability, loss, damage (including punitive, incidental, and consequential damages), or expense (including attorneys’ fees) arising out of or in connection with participation in this sweepstakes or the acceptance, use, or misuse of any prize. SOME JURISDICTIONS DO NOT ALLOW THE LIMITATIONS OR EXCLUSION OF LIABILITY FOR INCIDENTAL OR CONSEQUENTIAL DAMAGES, SO THE ABOVE MAY NOT APPLY TO YOU.

  8. CHOICE OF LAW. These Official Rules will be governed by, and construed and interpreted in accordance with, the laws of the State of California without giving effect to conflict of law principles. You and Anthropic agree that any disputes arising out of or relating to these Official Rules will be resolved exclusively in the state or federal courts located in San Francisco, California, and you and Anthropic submit to the personal and exclusive jurisdiction of those courts. By accessing our Services, you waive any claims that may arise under the laws of other jurisdictions.
