Use Claude Code with your Pro, Max, or Ultra plan

This article applies to individual consumers using Pro, Max, or Ultra plan subscriptions to access Claude Code. If you’re a member of a Team or Enterprise plan organization, see Use Claude Code with your Team or Enterprise plan.

What is Claude Code?

Claude Code is a coding tool that gives you access to Claude models directly in your terminal or a supported IDE, so you can delegate complex coding tasks while keeping transparency and control. With a Pro, Max, or Ultra plan, one subscription covers both Claude (on the web, desktop, and mobile apps) and Claude Code in your terminal.

Why use Claude and Claude Code?

Use two powerful AI products in one simple subscription.

  • Use Claude for writing, research, analysis, and more, at work and at home.

  • Use Claude Code for your terminal-based coding workflows.


How to connect Claude Code to your Pro, Max, or Ultra plan

  1. Ensure you have an active Pro, Max, or Ultra plan subscription

  2. Install Claude Code

  3. Authenticate with your Claude credentials

    • When prompted during setup or first use, log in with the same credentials you use for Claude.

    • This connects your Pro, Max, or Ultra plan subscription to Claude Code.

    • If you're already logged in to Claude Code with a Claude Console pay-as-you-go (PAYG) account, run /login from within Claude Code to switch to your subscription plan.
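If you're unsure which of these steps you're on, a quick terminal check can help. This is a minimal sketch, assuming a POSIX-compatible shell and that installation puts the claude command on your PATH. The function name next_setup_step and its messages are hypothetical.

```shell
# Hypothetical helper: suggests the next setup step.
# Assumption: an installed Claude Code is reachable as "claude" on PATH.
next_setup_step() {
  if command -v claude >/dev/null 2>&1; then
    echo "installed: run claude and log in with your Claude credentials"
  else
    echo "missing: install Claude Code first"
  fi
}

next_setup_step
```

The check only looks for the command. It can't confirm that your subscription is active or tell you which account is logged in.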

Having trouble using your Pro, Max, or Ultra plan to access Claude Code?

If you don't see the option to authenticate with your preferred account, follow these steps to update Claude Code:

  1. Log out of your active session completely using the /logout command.

  2. Run claude update.

  3. Restart your terminal completely for the change to take effect.

  4. Run claude and select the correct account to use Claude Code.
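The second step can be sketched as one shell function, run after you log out with the /logout command inside a session. The function name refresh_claude_code is hypothetical.

```shell
# Hypothetical helper: updates, then reminds you of the manual steps.
# Step 1 stays manual: run /logout inside your active session first.
refresh_claude_code() {
  claude update  # step 2
  # Steps 3 and 4 stay manual, so only print a reminder.
  echo "Restart your terminal, then run claude and select the correct account."
}
```

After pasting the function into your shell, run refresh_claude_code. It runs the update and then prints the reminder.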

Important: If an ANTHROPIC_API_KEY environment variable is set on your system, Claude Code authenticates with that API key instead of your Claude subscription (Pro, Max, Ultra, Team, or Enterprise plans). You're then charged for API usage rather than drawing on your subscription's included usage. For more information, see Managing API key environment variables in Claude Code.
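To see whether this affects you, you can check for the variable before launching. This is a minimal sketch, assuming a Unix-like shell with printenv available. The function names auth_source and claude_on_subscription are hypothetical.

```shell
# Hypothetical helper: reports the likely credential without printing the key.
# printenv sees only exported variables, which are the ones claude inherits.
auth_source() {
  if printenv ANTHROPIC_API_KEY >/dev/null; then
    echo "api-key"
  else
    echo "subscription"
  fi
}

# Hypothetical helper: runs claude in a subshell with the key removed,
# leaving the variable intact for other programs in your current shell.
claude_on_subscription() {
  (
    unset ANTHROPIC_API_KEY
    claude "$@"
  )
}

auth_source
```

Removing the variable only inside a subshell is useful if other tools still need the key. If the key is exported from a shell profile, it returns in every new terminal until you remove it there.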

Use Claude Code in your IDE

Your Pro, Max, or Ultra plan also covers Claude Code in supported IDEs, including VS Code, Cursor and other VS Code forks, and JetBrains IDEs like IntelliJ and PyCharm. Log in with the same Claude credentials you use in the terminal. IDE usage counts toward the same usage limits shared across Claude and Claude Code.

To install and set up the extension for your IDE, see Platforms and integrations in our Claude Code Docs.


What happens when you hit usage limits

Pro and Max plans have a five-hour session limit and a weekly limit. Ultra plans have a weekly limit, and verified Ultra accounts don't have a five-hour session limit. Max and Ultra plans also have a separate weekly limit for Fable.

These limits are shared across Claude and Claude Code, so activity in either tool counts against the same limits. To help you monitor your usage, you’ll see warning messages as you approach any limit.
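These rules can be sketched as a lookup plus one subtraction. This is an illustration only, not how usage is actually metered. The function names, plan labels, limit labels, and numbers are all hypothetical.

```shell
# Hypothetical helper: lists the limits described for each plan.
limits_for_plan() {
  case "$1" in
    pro)            echo "five-hour weekly" ;;
    max)            echo "five-hour weekly fable-weekly" ;;
    ultra-verified) echo "weekly fable-weekly" ;;
    *)              echo "unknown plan: $1" >&2; return 1 ;;
  esac
}

# Hypothetical helper: both tools draw from one limit.
# Arguments: limit, Claude usage, Claude Code usage (assumed arbitrary units).
remaining_usage() {
  left=$(( $1 - $2 - $3 ))
  if [ "$left" -lt 0 ]; then left=0; fi  # never report a negative remainder
  echo "$left"
}

limits_for_plan max        # prints: five-hour weekly fable-weekly
remaining_usage 100 30 45  # prints: 25
```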

If you reach your five-hour session limit while Claude Code is partway through a response, it may keep working briefly so it can finish the step in progress instead of stopping mid-step. While this happens, you’ll see “Usage limit reached · wrapping up” in Claude Code. This wrap-up allowance is small and capped, and the usage counts toward your weekly limit. It applies only to a response that’s already in progress, not to a new message you send after reaching your limit.

On the Pro plan, the wrap-up allowance applies up to once per weekly usage period. On the Max plan, it can apply each time you reach a five-hour session limit, within your weekly limit. Verified Ultra accounts don't have a five-hour limit, so the allowance doesn't apply. If your Ultra account has a temporary limit, the allowance works the same way as on the Max plan until the limit is removed.

The wrap-up allowance is rolling out gradually, so it may not be available on your account yet. Learn more about the Claude Code wrap-up allowance.
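The eligibility rules for the wrap-up allowance can be sketched as a short decision function. This is a simplified model, assuming the feature has reached your account. The function name, plan labels, and arguments are hypothetical.

```shell
# Hypothetical helper: prints "yes" if the wrap-up allowance could apply.
# Arguments: plan, response in progress (yes/no),
#            times used this weekly period, weekly limit has room (yes/no).
wrap_up_may_apply() {
  plan=$1
  in_progress=$2
  times_used=$3
  weekly_room=$4

  # New messages never qualify.
  if [ "$in_progress" != "yes" ]; then
    echo "no"
    return 0
  fi

  case "$plan" in
    pro)  # up to once per weekly usage period
      if [ "$times_used" -lt 1 ]; then echo "yes"; else echo "no"; fi ;;
    max|ultra-temporary-limit)  # each time the session limit is reached, within the weekly limit
      if [ "$weekly_room" = "yes" ]; then echo "yes"; else echo "no"; fi ;;
    *)  # verified Ultra accounts and any unrecognized label
      echo "no" ;;
  esac
}

wrap_up_may_apply pro yes 1 yes  # prints: no
wrap_up_may_apply max yes 1 yes  # prints: yes
```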

When you reach your usage limits, your options depend on your plan:

Pro plan users

  • Consider upgrading to the Max plan if you consistently hit limits and need more capacity for larger repositories.

  • Enable usage credits to keep using Claude with your Pro plan after you reach your five-hour session limit or your weekly limit.

  • Switch to a Claude Console account and purchase API usage credits for intensive coding sprints.

  • Wait until your usage limits reset.

Max plan users

  • Consider upgrading to the Ultra plan if you consistently hit limits.

  • Enable usage credits to keep using Claude with your Max plan after you reach your five-hour session limit, your general weekly limit, or your separate weekly limit for Fable.

  • Switch to a Claude Console account and purchase API usage credits for intensive coding sprints.

  • Monthly API credits included with the Max plan can’t be used in Claude Code or the Claude apps, including for usage credits. Learn more about monthly API credits for Max, Ultra, and Team plans.

  • Wait until your usage limits reset.

Ultra plan users

  • Enable usage credits to keep using Claude with your Ultra plan after you reach your general weekly limit or your separate weekly limit for Fable.

  • Switch to a Claude Console account and purchase API usage credits for intensive coding sprints.

  • Monthly API credits included with the Ultra plan can’t be used in Claude Code or the Claude apps, including for usage credits. Learn more about monthly API credits for Max, Ultra, and Team plans.

  • Wait until your usage limits reset.

For more details on efficient usage, refer to our Usage limit best practices.


Claude Code billing

Understanding two distinct systems

Claude Code and the Claude Console are separate systems:

  • Claude Code: Offers the option to continue with API credits when you reach your plan's limits.

  • Claude Console / Claude API: Contains the optional auto-reload settings for managing your API credits.

Choosing to use API credits

If you choose to use API credits through Claude Code:

  • Usage is billed at standard API rates, separately from Pro, Max, or Ultra plan pricing.

  • If auto-reload is enabled in your Console account, credits are added automatically when your balance runs low.
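The effect of auto-reload on your balance can be sketched with simple arithmetic. "Runs low" means falling below a threshold you set, and the balance is then brought back up to a target amount you set. The function name and all amounts are hypothetical.

```shell
# Hypothetical helper: prints the API credit balance after a charge, in cents.
# Arguments: balance, charge, auto-reload (on/off), threshold, target balance.
# The balance is brought back up to the target when it drops below the threshold.
balance_after_usage() {
  balance=$(( $1 - $2 ))
  if [ "$3" = "on" ] && [ "$balance" -lt "$4" ]; then
    balance=$5  # automatic credit purchase
  fi
  echo "$balance"
}

balance_after_usage 2000 1600 off 500 2500  # prints: 400
balance_after_usage 2000 1600 on 500 2500   # prints: 2500
```

In this model, the same usage triggers a purchase only when auto-reload is on.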

Staying within your plan

To keep usage strictly within your Pro, Max, or Ultra plan allocation:

  • Decline the API credit option when it's presented.

  • Wait for your usage period to reset before continuing to use Claude Code.

  • Monitor your remaining allocation using the /status command.

Opting out of API credits for Claude Code

To stop the API credit option from appearing at all:

  • Run claude auth logout in your terminal.

  • Run claude auth login and authenticate using only your Pro, Max, or Ultra plan credentials.

  • Avoid adding any Claude Console credentials during the login process.

After this, Claude Code uses your plan instead of API credits, and you won't be prompted to use API credits when you reach your limits. If you have usage credits turned on, Claude Code can still use them. To use only your plan allocation, turn off usage credits in Settings > Usage.
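The opt-out steps can be chained so that login starts after logout. This is a minimal sketch using the two commands listed above. The function name relogin_with_plan is hypothetical.

```shell
# Hypothetical helper: logs out, then starts a fresh login.
relogin_with_plan() {
  claude auth logout
  echo "Use only your Pro, Max, or Ultra plan credentials when prompted."
  claude auth login
}
```

After pasting the function into your shell, run relogin_with_plan. It doesn't change the usage credits setting.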

Managing auto-reload settings

Auto-reload is managed in your Claude Console account, not through Claude Code:

  • Review your Console Billing settings to check whether auto-reload is on.

  • Turn it off in the Console if you want to avoid automatic credit purchases.

  • Auto-reload applies only when you've chosen to use API credits.

Summary

  • You control billing decisions in Claude Code.

  • Auto-reload is an independent Claude Console feature.

  • To stay within your Pro, Max, or Ultra plan budget, decline API credit options when offered and turn off usage credits in Settings > Usage.
