Use Claude Code with your Pro, Max, or Ultra plan

This article applies to individual consumers using Pro, Max, or Ultra plan subscriptions to access Claude Code. If you’re a member of a Team or Enterprise plan organization, see Use Claude Code with your Team or Enterprise plan.

What is Claude Code?

Claude Code is a coding tool that gives you access to Claude models directly in your terminal or supported IDE, so you can delegate complex coding tasks while maintaining transparency and control. With a Pro, Max, or Ultra plan, one subscription covers both Claude (on the web, desktop, and mobile apps) and Claude Code (in your terminal).

Why use Claude and Claude Code?

Use two powerful AI products in one simple subscription.

  • Use Claude for writing, research, analysis, and more, both at work and at home.

  • Use Claude Code for your terminal-based coding workflows.


How to connect Claude Code to your Pro, Max, or Ultra plan

  1. Ensure you have an active Pro, Max, or Ultra plan subscription

  2. Install Claude Code

  3. Authenticate with your Claude credentials

    • When prompted during setup or first use, log in with the same credentials you use for Claude.

    • This will connect your Pro, Max, or Ultra plan subscription to Claude Code.

    • If you're already logged in to Claude Code with a pay-as-you-go (PAYG) Claude Console account, run /login from within Claude Code to switch to your subscription plan.
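
The hand-off from step 2 to step 3 can be sketched as a small shell function. This is a minimal sketch, assuming a POSIX shell and that installation puts the claude command on your PATH. The name start_claude_code is a hypothetical helper, not part of Claude Code.

```shell
# start_claude_code is a hypothetical helper, not a Claude Code command.
start_claude_code() {
  # Step 2 check. Assumption: installing Claude Code puts "claude" on PATH.
  if ! command -v claude >/dev/null 2>&1; then
    echo "claude not found on PATH: install Claude Code first" >&2
    return 1
  fi
  # Step 3: start Claude Code so you can log in when prompted.
  claude
}
```

Paste the function into your shell and run start_claude_code. The /login command isn't part of the function because you type it inside the Claude Code session, not at the shell prompt.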

Having trouble using your Pro, Max, or Ultra plan to access Claude Code?

If you don't see the option to authenticate with your preferred account, follow these steps to update Claude Code:

  1. Log out of your active session completely using the /logout command.

  2. Run claude update.

  3. Restart your terminal completely for the change to take effect.

  4. Run claude and select the correct account to use Claude Code.
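
Of these four steps, the update is the one a script can run for you. Here is a minimal sketch, assuming you've already run /logout. The name update_claude_code is a hypothetical helper.

```shell
# update_claude_code is a hypothetical helper, not a Claude Code command.
# Assumption: step 1 (/logout inside Claude Code) is already done.
update_claude_code() {
  # Step 2.
  claude update
  # Steps 3 and 4 stay manual, so only print a reminder.
  echo "Restart your terminal, then run: claude"
}
```

The function stops at a reminder because step 3 asks for a complete terminal restart, which a function running inside that terminal can't do for you.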

Important: If the ANTHROPIC_API_KEY environment variable is set on your system, Claude Code authenticates with that API key instead of your Claude subscription (Pro, Max, Ultra, Team, or Enterprise plan). You're then charged for API usage rather than drawing on your subscription's included usage. For more information, see Managing API key environment variables in Claude Code.
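
You can check for this variable before you start a session. The sketch below reports which credential the rule above would select and shows one way to start Claude Code without the key. It looks at ANTHROPIC_API_KEY only. The names auth_source and claude_on_plan are hypothetical helpers.

```shell
# auth_source is a hypothetical helper. It never prints the key itself.
auth_source() {
  if [ -n "${ANTHROPIC_API_KEY+x}" ]; then
    echo "api-key"
  else
    echo "subscription"
  fi
}

# claude_on_plan is a hypothetical helper. The parentheses open a subshell,
# so the variable is removed for this run only and stays set in your shell.
claude_on_plan() {
  (
    unset ANTHROPIC_API_KEY
    claude "$@"
  )
}

# Prints "api-key" or "subscription", depending on your environment.
auth_source
```

Using a subshell leaves the key available to other tools that rely on it. To remove it permanently, delete it from wherever it's defined, such as your shell profile.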

Use Claude Code in your IDE

Your Pro, Max, or Ultra plan also covers Claude Code in supported IDEs, including VS Code, Cursor and other VS Code forks, and JetBrains IDEs like IntelliJ and PyCharm. Log in with the same Claude credentials you use in the terminal. IDE usage counts toward the same usage limits shared across Claude and Claude Code.

To install and set up the extension for your IDE, see Platforms and integrations in our Claude Code Docs.


What happens when you hit usage limits

Pro and Max plans have a five-hour session limit and a weekly limit. Ultra plans have a weekly limit, and verified Ultra accounts don't have a five-hour session limit.

Max and Ultra plans also have a separate weekly limit for Fable. These limits are shared across Claude and Claude Code, meaning all activity in both tools counts against the same limits. To help you monitor your usage, you’ll see warning messages as you approach any limit.
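
These rules can be sketched as a lookup plus one subtraction. This is an illustration, not how limits are tracked: the function names, plan labels, limit labels, and usage numbers are all hypothetical, and only verified Ultra accounts are covered.

```shell
# plan_limits is a hypothetical helper; the labels are made up for this sketch.
plan_limits() {
  case "$1" in
    pro)            echo "five-hour weekly" ;;
    max)            echo "five-hour weekly fable-weekly" ;;
    ultra-verified) echo "weekly fable-weekly" ;;
    *)              echo "unknown plan: $1" >&2; return 1 ;;
  esac
}

# remaining is a hypothetical helper. Both tools draw on one shared limit.
# Arguments: limit, usage in Claude, usage in Claude Code (made-up units).
remaining() {
  echo $(( $1 - $2 - $3 ))
}

plan_limits max       # prints: five-hour weekly fable-weekly
remaining 100 30 45   # prints: 25
```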

If you reach your five-hour session limit while Claude Code is partway through a response, it may keep working briefly so it can finish the step in progress instead of stopping mid-step. While this happens, you’ll see “Usage limit reached · wrapping up” in Claude Code. This wrap-up allowance is small and capped, and the usage counts toward your weekly limit. It applies only to a response that’s already in progress, not to a new message you send after reaching your limit.

On the Pro plan, the wrap-up allowance applies at most once per weekly usage period. On the Max plan, it can apply each time you reach a five-hour session limit, as long as you're within your weekly limit. Verified Ultra accounts don't have a five-hour limit, so the wrap-up allowance doesn't apply. If your Ultra account has a temporary limit, the wrap-up allowance works the same way as on the Max plan until the limit is removed.

The wrap-up allowance is rolling out gradually, so it may not be available on your account yet. Learn more about the Claude Code wrap-up allowance.
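
The eligibility rules can be read as a short decision function. This is a sketch of the conditions stated above, assuming you've just reached a five-hour limit and the allowance has rolled out to your account. The name wrap_up_status, its arguments, and the plan labels are hypothetical.

```shell
# wrap_up_status is a hypothetical helper; plan labels are made up.
# Assumption: a five-hour limit was just reached and the feature is available.
# Arguments: plan, response in progress (yes/no),
#            within weekly limit (yes/no), wrap-ups used this weekly period.
wrap_up_status() {
  plan=$1; in_progress=$2; within_weekly=$3; used=$4

  # A new message sent after the limit never qualifies.
  if [ "$in_progress" != "yes" ]; then
    echo "no"
    return
  fi

  case "$plan" in
    pro)
      # At most once per weekly usage period.
      if [ "$used" -lt 1 ]; then echo "possible"; else echo "no"; fi ;;
    max | ultra-temporary)
      # Each five-hour limit, within the weekly limit.
      if [ "$within_weekly" = "yes" ]; then echo "possible"; else echo "no"; fi ;;
    *)
      # Verified Ultra (no five-hour limit) and any other label.
      echo "no" ;;
  esac
}

wrap_up_status pro yes yes 1   # prints: no
wrap_up_status max yes yes 3   # prints: possible
```

The function prints "possible" rather than "yes" because Claude Code may keep working in these cases, which isn't a guarantee.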

When you reach your usage limits, you can select from a few options based on your needs:

Pro plan users

  • Consider upgrading to the Max plan if you consistently hit limits and need more capacity for larger repositories.

  • Enable usage credits to keep using Claude with your Pro plan after you reach your five-hour session limit or your weekly limit.

  • Switch to a Claude Console account and purchase API usage credits for intensive coding sprints.

  • Wait until your usage limits reset.

Max plan users

  • Consider upgrading to the Ultra plan if you consistently hit limits.

  • Enable usage credits to keep using Claude with your Max plan after you reach your five-hour session limit, your general weekly limit, or your separate weekly limit for Fable.

  • Switch to a Claude Console account and purchase API usage credits for intensive coding sprints.

  • Note that the monthly API credits included with the Max plan can’t be used in Claude Code or the Claude apps, including as usage credits. Learn more about monthly API credits for Max, Ultra, and Team plans.

  • Wait until your usage limits reset.

Ultra plan users

  • Enable usage credits to keep using Claude with your Ultra plan after you reach your general weekly limit or your separate weekly limit for Fable.

  • Switch to a Claude Console account and purchase API usage credits for intensive coding sprints.

  • Note that the monthly API credits included with the Ultra plan can’t be used in Claude Code or the Claude apps, including as usage credits. Learn more about monthly API credits for Max, Ultra, and Team plans.

  • Wait until your usage limits reset.

For more details on efficient usage, refer to our Usage limit best practices.


Claude Code billing

Understanding two distinct systems

Claude Code and the Claude Console are separate systems with different roles in billing:

  • Claude Code: Presents the option to continue with API credits when you reach your plan's limits.

  • Claude Console / Claude API: Contains the optional auto-reload settings for managing your API credits.

Choosing to use API credits

If you want to use API credits through Claude Code:

  • Usage will be billed at standard API rates (distinct from Pro/Max/Ultra plan pricing).

  • If auto-reload is enabled in your Console account, additional credits will be automatically added when your balance runs low.
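
Unlike plan pricing, API billing grows with how much you use. Here is a minimal sketch, assuming separate per-million-token rates for input and output and ignoring any other pricing components. The name estimate_cost is a hypothetical helper, and the rates and token counts are placeholders, not real prices.

```shell
# estimate_cost is a hypothetical helper.
# Assumption: cost = tokens x rate, with rates quoted per million tokens.
# Arguments: input tokens, output tokens, input rate, output rate.
estimate_cost() {
  awk -v itok="$1" -v otok="$2" -v irate="$3" -v orate="$4" \
    'BEGIN { printf "%.2f\n", (itok * irate + otok * orate) / 1000000 }'
}

# Placeholder rates of 2 (input) and 10 (output); these are not real prices.
estimate_cost 200000 50000 2 10   # prints: 0.90
```

Substitute the current published API rates for the model you use before relying on an estimate.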

Staying within your plan

To keep your usage strictly within your Pro, Max, or Ultra plan allocation:

  • Decline the API credit option when presented.

  • Wait for your usage period to reset before continuing to use Claude Code.

  • Monitor your remaining allocation using the /status command.

Opting out of API credits for Claude Code

If you prefer to prevent the API credit option from appearing entirely:

  • Run claude logout in your terminal.

  • Run claude login and authenticate using only your Pro, Max, or Ultra plan credentials.

  • Avoid adding any Claude Console credentials during the login process.

As long as ANTHROPIC_API_KEY isn't set on your system, Claude Code then uses only your plan allocation, and you won't be prompted to use API credits when you reach your limits.
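
These steps can be sketched as one function that first checks for ANTHROPIC_API_KEY, since that variable overrides subscription authentication. It uses claude logout and claude login as written in this article. The name plan_only_login is a hypothetical helper.

```shell
# plan_only_login is a hypothetical helper, not a Claude Code command.
plan_only_login() {
  # A set API key takes priority over the subscription, so stop early.
  if [ -n "${ANTHROPIC_API_KEY+x}" ]; then
    echo "ANTHROPIC_API_KEY is set; unset it first" >&2
    return 1
  fi
  claude logout
  claude login
}
```

When the login prompt appears, choose your Pro, Max, or Ultra plan credentials.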

Managing auto-reload settings

You manage auto-reload in your Claude Console account, not in Claude Code:

  • Review your Console Billing settings to check auto-reload status.

  • Adjust these settings in the Console if you prefer to avoid automatic credit purchases.

  • Remember, auto-reload only applies when you've chosen to use API credits.
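
Two conditions have to hold before credits are purchased automatically: you've chosen to use API credits, and auto-reload is enabled in the Console. The sketch below models that, with a reload bringing the balance back up to a target you set once the balance drops below a threshold you set. The name balance_after and all amounts are hypothetical, and your Console settings determine the real behavior.

```shell
# Hypothetical settings, in cents; these are not Console defaults.
THRESHOLD_CENTS=500
TARGET_CENTS=2000

# balance_after is a hypothetical helper.
# Arguments: chose API credits (yes/no), auto-reload enabled (yes/no),
#            current balance, cost of the usage.
balance_after() {
  chose=$1; reload=$2; balance=$3; cost=$4

  # Declining API credits leaves the balance untouched, so nothing reloads.
  if [ "$chose" != "yes" ]; then
    echo "$balance"
    return
  fi

  balance=$((balance - cost))
  # Below the threshold, a reload brings the balance back up to the target.
  if [ "$reload" = "yes" ] && [ "$balance" -lt "$THRESHOLD_CENTS" ]; then
    balance=$TARGET_CENTS
  fi
  echo "$balance"
}

balance_after no yes 600 200    # prints: 600
balance_after yes no 600 200    # prints: 400
balance_after yes yes 600 200   # prints: 2000
```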

Summary

  • You control billing decisions: Claude Code presents API credits as an option you can accept or decline.

  • Auto-reload is an independent Claude Console feature.

  • To stay within your Pro, Max, or Ultra plan budget, decline the API credit option when it's offered.
