About the Development Partner Program

The Development Partner Program is an optional, transparent way for organizations to help shape the future of Claude while maintaining control over their data.

By default, Anthropic doesn’t train its models on the data you generate when using our commercial products (e.g., Claude for Work and the Claude API). Learn more about our privacy commitments and how we handle your data in our Privacy Center.

We recognize that many organizations want to contribute to the advancement of AI technology. The Development Partner Program lets you choose whether we may use your Claude Code sessions to improve our services, including model training. This voluntary sharing helps us enhance Claude’s coding capabilities for all users, improve our models based on actual developer workflows, and advance the field of AI-assisted coding.

What is the Development Partner Program?

Through the Development Partner Program, eligible organizations can contribute to improving Claude by voluntarily sharing their Claude Code sessions with us.

Key Information

  • Under the Development Partner Program, only your Claude Code input and output tokens from the first-party Claude API are provided to us. When you use our commercial products, data sharing does not apply to Claude apps or to API calls unrelated to Claude Code.

  • Your data will be stored securely for up to two years, and data used for model training will not be associated with other customer information.

  • This setting applies to all members of your organization.

  • All members of your organization will be informed that you have enrolled in the program.

  • You can leave the program at any time, but previously provided data will be stored for up to two years.

Accounts on our zero data retention agreement are not eligible for the program.

Opting In to or Out of the Development Partner Program

For Accounts on Prepaid Billing

If you are an admin and are authorized by your organization to enter into agreements, follow these instructions.

To opt in to the Development Partner Program:

  1. From your Claude Console account, navigate to Settings > Privacy controls.

  2. Locate the Development Partner Program section.

  3. Click “Join.”

After clicking “Join,” you will be asked to agree to our Service Specific Terms for the Development Partner Program. You can disable participation at any time, but previously shared data will be retained for up to two years.

To opt out of the Development Partner Program:

  1. From your Claude Console account, navigate to Settings > Privacy controls.

  2. Locate the Development Partner Program section.

  3. Click “Leave.”

Note: Accounts on our zero data retention agreement are not eligible for the program and will not see the option to join the Development Partner Program in their settings.

For Organizations on Invoice Billing

Please contact your Anthropic account executive to find out whether you are eligible for the Development Partner Program. Organizations on invoice billing will not see the option to join the program in their settings.
