About the Development Partner Program

The Development Partner Program is an optional, transparent way for organizations to help shape the future of Claude while maintaining control over their data.

By default, we at Anthropic don’t train our models on the data you generate when you use our commercial products (e.g., Claude Enterprise or the Claude API). Learn more about our privacy commitments and how we handle your data in our Privacy Center.

We recognize that many organizations want to contribute to the advancement of AI technology. The Development Partner Program lets you choose whether we may use your Claude Code sessions to improve our services, including for model training. This voluntary sharing helps us enhance Claude's coding capabilities for all users, improve our models based on actual developer workflows, and advance the field of AI-assisted coding.

What is the Development Partner Program?

Through the Development Partner Program, eligible organizations can contribute to improving Claude by voluntarily sharing their Claude Code sessions with us.

Key information

  • Under the Development Partner Program, only your Claude Code input and output tokens from the first-party Claude API are shared with us. When you use our commercial products, data sharing does not apply to Claude apps or to API calls unrelated to Claude Code.

  • Your data will be stored securely for up to two years, and data used for model training will not be associated with other customer information.

  • Enrollment applies to all members of your organization.

  • All members of your organization will be informed that you have enrolled in the program.

  • You can leave the program at any time, but previously provided data will be stored for up to two years.

Accounts on our zero data retention agreement are not eligible for the program.

Opt in to or out of the Development Partner Program

For accounts on prepaid billing

The Claude Console doesn't currently offer an option to join the Development Partner Program. If your organization has already joined, you can leave by following the steps below.

If you are an admin authorized by your organization to enter into agreements, follow these steps to opt out of the Development Partner Program:

  1. From your Claude Console account, go to the Data privacy page. If a Data controls page opens instead, scroll down.

  2. Find "Join our Development Partner Program to help improve Claude."

  3. Click "Leave."

  4. Click "Leave Development Partner Program" to confirm.

You can leave the program at any time, but previously shared data will be retained for up to two years. After you leave, you can't rejoin from the Claude Console.

For organizations on invoice billing

Please contact your Anthropic account executive to find out whether your organization is eligible for the Development Partner Program.
