Point of Contact for Authorities and Regulators

Designated Point of Contact for Authorities and Regulators

Government authorities and regulators can contact Anthropic directly by emailing [email protected]. This address is reserved for government authorities and regulators seeking a point of contact, for official requests for information or documentation, and for government requests to remove content.

For other types of inquiries, please use the mechanisms described below.

Illegal Content Reporting

For user requests to remove content, please use the mechanisms described here.
