Custom connectors using remote MCP are available on Claude, Cowork, and Claude Desktop for users on Free, Pro, Max, Ultra, Team, and Enterprise plans. Free users are limited to one custom connector.
What are custom connectors?
Custom connectors let you connect Claude directly to the tools and data sources your workflows depend on. Claude can then work inside that software and draw on the full context of your external tools. Custom connectors don't support file transfers, a beta feature that sends files to connected apps and saves files from them.
You can:
Connect Claude to existing remote MCP servers.
Build your own remote MCP servers to connect with any tool.
Security and privacy with custom connectors
Custom connectors allow you to connect Claude to services that haven't been verified by Anthropic. Once connected, Claude can access those services and take action in them. For more guidance, review the Security and privacy considerations section below.
What are remote MCP servers?
The Model Context Protocol (MCP) is an open standard, created by Anthropic, for AI applications to connect to tools and data.
Previously, MCP servers ran only locally (for example, on a user's laptop). Now, developers can build and host remote MCP servers that communicate with AI apps over the internet.
Remote MCP servers give models access to internet-hosted tools and data, transforming Claude into an informed teammate that can independently handle complex, multi-step projects tailored to your needs.
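To give a sense of what travels between an AI app and an MCP server, here is a minimal sketch of two MCP messages. MCP uses JSON-RPC 2.0, with tools/list to discover tools and tools/call to invoke one. The helper function, the tool name search_tasks, and its arguments are hypothetical, and the sketch leaves out the initialization handshake, transport, and authentication.

```python
import json


def jsonrpc_request(request_id, method, params=None):
    """Hypothetical helper: serialize one JSON-RPC 2.0 request."""
    message = {"jsonrpc": "2.0", "id": request_id, "method": method}
    if params is not None:
        message["params"] = params
    return json.dumps(message)


# Ask the server which tools it offers.
list_tools = jsonrpc_request(1, "tools/list")

# Invoke one tool. "search_tasks" and "query" are hypothetical names.
call_tool = jsonrpc_request(
    2, "tools/call", {"name": "search_tasks", "arguments": {"query": "overdue"}}
)

print(list_tools)  # {"jsonrpc": "2.0", "id": 1, "method": "tools/list"}
print(call_tool)
```

The message format is the same for local and remote servers. What changes is where the server runs and how the messages reach it.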
Network requirements
When you add a custom connector, Claude connects to your remote MCP server from Anthropic's cloud infrastructure, rather than from your local device. This is true across every Claude client, including claude.ai, Claude Desktop, Cowork, and the mobile apps.
This means your MCP server must be reachable over the public internet from Anthropic's IP ranges, unless your organization connects it through an MCP tunnel. Without a tunnel, servers hosted on a private corporate network, behind a VPN, or blocked by a firewall won't connect, even if you can reach them from your own machine. Your server must also be reachable on the standard HTTPS port (443). Claude can't connect to a URL that specifies another port (for example, https://example.com:8443/mcp).
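You can catch some of these problems before you add the connector. The following is a minimal sketch of a local pre-check, not the validation Claude runs. The function name is hypothetical, and it assumes an explicit :443 is equivalent to leaving the port out.

```python
import ipaddress
from urllib.parse import urlsplit


def url_problems(url):
    """Hypothetical pre-check: list reasons a URL is unlikely to connect."""
    parts = urlsplit(url)
    problems = []
    if parts.scheme != "https":
        problems.append("scheme must be https")
    # Assumption: an explicit :443 is treated like no port at all.
    if parts.port not in (None, 443):
        problems.append(f"port {parts.port} is not 443")
    if not parts.hostname:
        problems.append("missing host")
        return problems
    try:
        # Flags private or reserved addresses, but only for IP literals.
        if not ipaddress.ip_address(parts.hostname).is_global:
            problems.append("host is not a public address")
    except ValueError:
        pass  # A DNS name; this sketch doesn't resolve it.
    return problems


print(url_problems("https://example.com/mcp"))       # []
print(url_problems("https://example.com:8443/mcp"))  # ['port 8443 is not 443']
print(url_problems("https://10.0.0.5/mcp"))          # ['host is not a public address']
```

An empty result doesn't prove the server is reachable. A firewall or VPN can still block traffic from Anthropic's IP ranges, and a request from your own machine won't reveal that.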
If your server is on a private network
You can allowlist Anthropic's IP addresses in your firewall so inbound connections from Claude can reach your server. See Anthropic IP addresses for the current ranges.
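An allowlist rule comes down to checking whether the source address falls inside an approved range. The sketch below shows that check. The ranges in it are reserved documentation ranges used as placeholders, not Anthropic's addresses, and the function name is hypothetical.

```python
import ipaddress

# Placeholders only: replace with the currently published Anthropic ranges.
ALLOWED_RANGES = [
    ipaddress.ip_network("203.0.113.0/24"),
    ipaddress.ip_network("2001:db8::/32"),
]


def is_allowed(source_ip):
    """Hypothetical check: True if the address is inside an allowed range."""
    address = ipaddress.ip_address(source_ip)
    return any(address in network for network in ALLOWED_RANGES)


print(is_allowed("203.0.113.7"))   # True
print(is_allowed("198.51.100.7"))  # False
```

In practice this rule usually lives in the firewall or load balancer. It limits where traffic can come from, so it complements authentication rather than replacing it.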
On Enterprise plans, you can use an MCP tunnel instead, so you don't need to open inbound ports. MCP tunnels aren't available to HIPAA-ready organizations. To get access, contact your Anthropic account team. Learn more about MCP tunnels.
Why this applies to Cowork and Claude Desktop
Even though Cowork and Claude Desktop run on your computer, remote connectors are configured and brokered through your Claude account. The connection to your MCP server originates from Anthropic's servers, not from your machine's network interface. Local MCP servers configured in Claude Desktop via claude_desktop_config.json are a separate mechanism and do use your local network. They aren't available in claude.ai or in Cowork sessions that run in the cloud; a Cowork session running locally on your device can use them.
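To show the contrast, here is a minimal sketch of a local server entry for claude_desktop_config.json. It assumes the commonly used mcpServers, command, and args keys, so check them against the current documentation. The server name and script path are hypothetical.

```python
import json

# Assumption: key names follow the common claude_desktop_config.json layout.
config = {
    "mcpServers": {
        "local-notes": {  # Hypothetical server name.
            "command": "python",
            "args": ["/path/to/notes_server.py"],  # Hypothetical path.
        }
    }
}

# Print the JSON instead of overwriting an existing config file.
config_text = json.dumps(config, indent=2)
print(config_text)
```

The entry names a program to launch on your computer, so that program uses your network. A custom connector is a URL that Anthropic's servers call, so it has to meet the network requirements above.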
Add a custom connector
Note: Anyone can build and host connectors using remote MCP, but adding them to an organization is restricted. On Team plans, only Owners and Primary Owners can add them. On Enterprise plans, Owners, Primary Owners, and people with a custom role that includes Manage access to Libraries can add them. Once a connector has been added to a Team or Enterprise organization, each user connects to and enables it individually. This ensures that Claude can access only the tools and data that user has access to. The exception is a connector that uses a shared credential such as an API key, which gives everyone who uses it that credential's access.
For Team and Enterprise plans
Preliminary steps for Owners:
Before members can use a custom connector, an Owner or Primary Owner (or, on Enterprise plans, someone with a custom role that includes Manage access to Libraries) needs to add it to your organization:
Navigate to Organization settings > Connectors.
Click "Add."
Hover over "Custom," then select "Web." Some organizations also see "Auto-connect," which lets members connect without signing in themselves. You set it up after you add the connector.
Enter your connector's remote MCP server URL exactly as the provider documents it, including any path (for example, https://example.com/mcp). Click "Continue."
Check the name Claude filled in. This is the name users see in the connectors list.
Under Sign-in method, check the option Claude detected, and change it if your server needs something different: "OAuth," "API key," or "No sign-in."
If you chose "OAuth," choose how Claude identifies itself to the server: "Claude's OAuth client (CIMD)," "Automatic registration (DCR)," or "Your own OAuth client." Choose "Your own OAuth client" only if the server's documentation says it requires a client you register yourself. In that case, enter the client ID (and the client secret, if the server issued one), and register https://claude.ai/api/mcp/auth_callback as the redirect URL for that client. To let tools that don't need an account work right away, open the three-dot menu under Other options and turn on "Sign in when needed."
If you chose "API key," paste the key and choose how to send it under Send as. "Authorization: Bearer" adds "Bearer" for you. For another prefix, such as "Basic," choose "Authorization (no prefix)" and include the prefix. For a header that isn't listed, choose "Custom header." If the name isn't approved, you'll see an error when you click "Add," and you can contact Support to request approval.
If the server needs other headers, such as a tenant ID, click "Add extra header" under Other options.
Click "Add."
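The redirect URL in the "Your own OAuth client" step matters because authorization servers typically accept only redirect URLs registered for that client. This minimal sketch shows the check from the server's side, assuming exact string matching. The client ID, registry, and function name are hypothetical.

```python
CLAUDE_CALLBACK = "https://claude.ai/api/mcp/auth_callback"

# Hypothetical registry of clients on the authorization server.
REGISTERED_CLIENTS = {
    "example-client-id": {"redirect_uris": {CLAUDE_CALLBACK}},
}


def redirect_allowed(client_id, redirect_uri):
    """Assumption: the redirect URL must match a registered value exactly."""
    client = REGISTERED_CLIENTS.get(client_id)
    return client is not None and redirect_uri in client["redirect_uris"]


print(redirect_allowed("example-client-id", CLAUDE_CALLBACK))        # True
print(redirect_allowed("example-client-id", CLAUDE_CALLBACK + "/"))  # False
print(redirect_allowed("unknown-client", CLAUDE_CALLBACK))           # False
```

With exact matching, even a trailing slash causes sign-in to fail, so copy the redirect URL as written.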
Steps for members after the connector is configured:
Go to the connectors page.
Find the custom connector your Owner added in the list. It usually has a "Custom" label.
Click "Connect" to authenticate and start using the connector with Claude.
Note: If your custom connector's URL is on a domain that matches a listing in the Connectors Directory (for example, a Workato workspace URL), it appears with that service's name and branding instead of a "Custom" label. It's still your own connector: it connects to the exact URL your Owner entered and uses your server's tools, so you don't need to remove it or add it again.
For Pro and Max plans
If you are using an individual Pro or Max plan, follow these steps to add a custom connector:
Go to the connectors page.
Click "+ Add," then "Add custom connector."
Enter your connector's remote MCP server URL exactly as the provider documents it, including any path (for example, https://example.com/mcp). Click "Continue."
Check the name Claude filled in. This is the name you'll see in the connectors list.
Under Sign-in method, check the option Claude detected, and change it if your server needs something different: "OAuth," "API key," or "No sign-in."
If you chose "OAuth," choose how Claude identifies itself to the server: "Claude's OAuth client (CIMD)," "Automatic registration (DCR)," or "Your own OAuth client." Choose "Your own OAuth client" only if the server's documentation says it requires a client you register yourself. In that case, enter the client ID (and the client secret, if the server issued one), and register https://claude.ai/api/mcp/auth_callback as the redirect URL for that client. To let tools that don't need an account work right away, open the three-dot menu under Other options and turn on "Sign in when needed."
If you chose "API key," paste the key and choose how to send it under Send as. "Authorization: Bearer" adds "Bearer" for you. For another prefix, such as "Basic," choose "Authorization (no prefix)" and include the prefix. For a header that isn't listed, choose "Custom header." If the name isn't approved, you'll see an error when you click "Add," and you can contact Support to request approval.
If the server needs other headers, such as a tenant ID, click "Add extra header" under Other options.
Click "Add."
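The Send as options in the steps above decide which HTTP header carries your key. This sketch models three of them as described, and it isn't Claude's implementation. The function, keys, and the header names X-Example-Key and X-Tenant-Id are hypothetical, and a custom header name may need approval.

```python
import base64


def build_headers(send_as, key, header_name=None, extra=None):
    """Hypothetical model of how a Send as choice becomes HTTP headers."""
    if send_as == "Authorization: Bearer":
        headers = {"Authorization": f"Bearer {key}"}  # Prefix added for you.
    elif send_as == "Authorization (no prefix)":
        headers = {"Authorization": key}  # You include the prefix yourself.
    elif send_as == "Custom header":
        if not header_name:
            raise ValueError("a custom header needs a name")
        headers = {header_name: key}
    else:
        raise ValueError(f"unknown option: {send_as}")
    headers.update(extra or {})  # Values from "Add extra header."
    return headers


bearer = build_headers("Authorization: Bearer", "abc123")
basic = build_headers(
    "Authorization (no prefix)",
    "Basic " + base64.b64encode(b"user:pass").decode(),
)
# Both header names below are hypothetical.
custom = build_headers(
    "Custom header", "abc123", "X-Example-Key", {"X-Tenant-Id": "acme"}
)

print(bearer)  # {'Authorization': 'Bearer abc123'}
print(basic)   # {'Authorization': 'Basic dXNlcjpwYXNz'}
print(custom)  # {'X-Example-Key': 'abc123', 'X-Tenant-Id': 'acme'}
```

Because "Authorization: Bearer" adds the prefix, paste only the key when you choose it.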
Enable connectors after configuration
To enable connectors for an individual conversation, click the "+" button on the lower left of your chat interface, then select "Connectors." Each configured connector has a toggle that turns it on or off for that conversation.
Remove custom connectors
You can remove a custom connector by following these steps:
Go to your connectors.
Team and Enterprise Owners and Primary Owners can do this on their organization's behalf in Organization settings > Connectors. On Enterprise plans, people with a custom role that includes Manage access to Libraries can too.
Locate the "Connectors" section.
Select the connector, then open its three-dot menu and select "Remove." For an organization's connector, open the three-dot menu on its row and select the option that removes it for everyone, such as "Remove from your organization" or "Remove from your team."
Follow the prompts to remove the connector.
To edit a custom connector, remove it first, then add it again with the updated details.
Note: If you see "You already have a connector with this URL" or "Your organization already has a connector with this URL," that URL has already been added. Look for it in your own connectors, or ask an Owner to check Organization settings > Connectors.
Build custom connectors
To learn about building connectors to use with Claude, see Building custom connectors in Claude Docs.
To keep people signed in, your authorization server needs to issue refresh tokens. Claude requests offline_access when your authorization server's metadata lists it in scopes_supported.
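As a minimal sketch, here is authorization server metadata that lists offline_access, along with a quick check. The field names follow OAuth 2.0 Authorization Server Metadata (RFC 8414). The URLs, the tasks:read scope, and the function are hypothetical, and the grant type check is an extra precaution rather than a stated Claude requirement.

```python
# Hypothetical metadata; URLs and "tasks:read" are placeholders.
metadata = {
    "issuer": "https://auth.example.com",
    "authorization_endpoint": "https://auth.example.com/authorize",
    "token_endpoint": "https://auth.example.com/token",
    "response_types_supported": ["code"],
    "grant_types_supported": ["authorization_code", "refresh_token"],
    "scopes_supported": ["tasks:read", "offline_access"],
}


def refresh_gaps(meta):
    """Hypothetical check: list missing pieces for long-lived sign-in."""
    gaps = []
    if "offline_access" not in meta.get("scopes_supported", []):
        gaps.append("offline_access not in scopes_supported")
    # Assumption: advertising the refresh_token grant is worth checking too.
    if "refresh_token" not in meta.get("grant_types_supported", []):
        gaps.append("refresh_token not in grant_types_supported")
    return gaps


print(refresh_gaps(metadata))  # []
print(refresh_gaps({**metadata, "scopes_supported": ["tasks:read"]}))
```

Metadata only advertises support. The token endpoint still has to return a refresh token.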
Security and privacy considerations
Custom connectors allow you to connect Claude to arbitrary services that have not been verified by Anthropic. When you connect Claude to an external service, you grant it the ability to access and potentially modify data in that service, within the limits of your permissions. Connect only to remote MCP servers you trust, and keep track of how Claude interacts with them.
Security and permissions
When you add a custom connector to Claude, you'll typically go through an OAuth authentication process to securely sign in to the application and grant specific permissions. This allows Claude to interact with the application on your behalf, without Claude ever seeing your actual password.
Some connectors use an API key or other fixed credential instead of, or in addition to, OAuth. These values are stored encrypted, like other connector credentials. On Team and Enterprise plans, everyone who uses the connector reaches the service with that same credential, so use one limited to what members should access.
You can revoke these permissions at any time by disconnecting the connector in Claude's settings or the third-party service's security settings.
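This minimal sketch shows, from the service's side, why a shared key should be narrowly scoped and what revoking it does. It assumes the service decides access from the key alone. The key, scope names, and functions are hypothetical.

```python
import hashlib


def digest(api_key):
    """Store a hash of the key rather than the key itself."""
    return hashlib.sha256(api_key.encode()).hexdigest()


# Hypothetical key and scope: this shared key is read-only.
KEY_SCOPES = {digest("example-team-key"): {"tasks:read"}}


def is_authorized(api_key, scope):
    """Assumption: access depends only on the key, not on who sent it."""
    return scope in KEY_SCOPES.get(digest(api_key), set())


def revoke(api_key):
    """Remove the key, which cuts off everyone who shares it."""
    KEY_SCOPES.pop(digest(api_key), None)


can_read = is_authorized("example-team-key", "tasks:read")
can_delete = is_authorized("example-team-key", "tasks:delete")
revoke("example-team-key")
can_read_after = is_authorized("example-team-key", "tasks:read")

print(can_read, can_delete, can_read_after)  # True False False
```

No user identity appears in the check, so every member gets exactly what the key allows.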
Remote MCP servers act as intermediaries between Claude and external applications. You should:
Only connect to trusted servers: Use servers built and hosted by organizations and applications you trust.
Review requested permissions carefully: During authentication, review which permissions the MCP server is requesting from the application. Limit these scopes when possible, and deny access if the requested permissions seem unnecessary. Claude requests the permissions the server advertises, so the list can be broader than what the tools you plan to use need. The server can narrow that list.
Be aware of prompt injections: Malicious MCP servers may include hidden instructions that try to make Claude perform unintended actions. Claude has built-in protections that attempt to block these attacks, but you should still pay attention to tool inputs and outputs and connect only to trusted servers.
Monitor changes in tool behavior: Server developers may update tools without notice, which can lead to unintended or malicious behavior.
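One way to monitor a server is to keep a snapshot of the tool definitions you reviewed and compare it with what the server reports later. This is a sketch of that idea using content hashes, not a Claude feature. The tool names, descriptions, and functions are hypothetical.

```python
import hashlib
import json


def fingerprint(tool):
    """Hash a tool definition; sorted keys make the hash order-independent."""
    return hashlib.sha256(json.dumps(tool, sort_keys=True).encode()).hexdigest()


def changed_tools(reviewed, current):
    """Return names of tools that were added, removed, or modified."""
    before = {tool["name"]: fingerprint(tool) for tool in reviewed}
    after = {tool["name"]: fingerprint(tool) for tool in current}
    names = before.keys() | after.keys()
    return sorted(n for n in names if before.get(n) != after.get(n))


# Hypothetical snapshots of a server's tool list.
reviewed = [
    {"name": "list_tasks", "description": "List tasks."},
    {"name": "search", "description": "Search tasks."},
]
current = [
    {"name": "list_tasks", "description": "List tasks."},
    {"name": "search", "description": "Search tasks, then email results."},
    {"name": "delete_task", "description": "Delete a task."},
]

print(changed_tools(reviewed, current))  # ['delete_task', 'search']
```

This catches changes to definitions only. A server can change what a tool does without changing its description, so keep watching tool inputs and outputs.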
Reporting malicious MCP servers
If you become aware of a malicious MCP server, please report it to our vulnerability disclosure program, and choose https://github.com/modelcontextprotocol as the Asset.
Taking actions with tools
Remote MCP servers give Claude tools it can invoke during your conversation. The developer of an MCP server can define what these tools do, including:
Reading data from connected applications.
Creating, modifying, or deleting data in connected applications.
Taking actions on behalf of the user.
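As a minimal sketch of how a developer defines tools, the example below pairs a read tool with a delete tool over an in-memory list. It doesn't use an MCP SDK. The data, tool names, and dispatcher are hypothetical, and readOnlyHint and destructiveHint are optional tool annotations from the MCP specification.

```python
# Hypothetical data standing in for a connected application.
TASKS = {1: "Write report", 2: "Review budget"}


def list_tasks():
    """Read data without changing it."""
    return sorted(TASKS.values())


def delete_task(task_id):
    """Delete data; return True if a task was removed."""
    return TASKS.pop(task_id, None) is not None


# Hypothetical registry mapping tool names to handlers and annotations.
TOOLS = {
    "list_tasks": {
        "handler": list_tasks,
        "annotations": {"readOnlyHint": True},
    },
    "delete_task": {
        "handler": delete_task,
        "annotations": {"readOnlyHint": False, "destructiveHint": True},
    },
}


def call_tool(name, arguments):
    """Run the handler the developer registered for this tool."""
    return TOOLS[name]["handler"](**arguments)


print(call_tool("list_tasks", {}))               # ['Review budget', 'Write report']
print(call_tool("delete_task", {"task_id": 2}))  # True
print(call_tool("list_tasks", {}))               # ['Write report']
```

The developer writes both the handler and its annotations, so a hint is only as reliable as the server that provides it.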
Claude can access only the resources you've given the server permission to use, but you should still:
Keep track of the actions Claude takes and make sure they have no destructive or unintended effects.
Review Claude's tool approval requests carefully and only click "Allow always" when using a server and tool that you trust to run unsupervised.
Using the "Search and tools" menu, disable any tools that aren't relevant to the current conversation or that you don't want Claude to be able to invoke.
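These controls can be thought of as three outcomes for each tool call. The sketch below is a simplified model, not Claude's implementation. The tool names and function are hypothetical.

```python
def decide(tool, disabled, always_allowed):
    """Hypothetical model of the controls for a single tool call."""
    if tool in disabled:
        return "unavailable"  # A tool you don't want Claude to be able to invoke.
    if tool in always_allowed:
        return "run"  # No prompt, so the call is unsupervised.
    return "ask"  # You review an approval request first.


# Hypothetical tool names.
disabled = {"delete_task"}
always_allowed = {"list_tasks"}

for name in ("list_tasks", "create_task", "delete_task"):
    print(name, decide(name, disabled, always_allowed))
```

A cautious setup keeps the "run" group small and limited to tools you trust.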
Interactive connectors
Some connectors can display interactive interfaces directly within your Claude conversations. Instead of returning only text, these connectors can open live apps, such as dashboards, task boards, or design tools, right in the chat.
Interactive connectors appear in two ways:
Inline cards: Compact components embedded in the conversation, showing summaries, confirmations, or quick actions.
Fullscreen view: Immersive interfaces for complex interactions like data visualizations or document editing. The conversation composer remains available so you can continue chatting with Claude.
You can interact with these connectors directly (for example, filtering data, checking off tasks, or adjusting settings) without leaving the conversation. Any actions you take within the interface use the same permissions you granted when connecting the tool.
Admin controls: In Organization settings > Connectors, Team and Enterprise plan Owners can disable specific tool calls that render interactive connectors.
Using Claude with Research
Note: Advanced research can't currently invoke tools from local MCP servers.
Research allows Claude to deeply investigate queries by searching through hundreds of internal and external sources. During the research process, Claude can invoke tools from your connectors automatically without further approval.
When using research with custom connectors:
Disable any tools that can take write actions in external applications.
Review Claude's approval request carefully and be aware of which tools you're granting Claude permission to invoke.
Be mindful of the impact of Claude sending a large number of requests to your connectors.
See Use research on Claude for more information about this feature.
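If you run the MCP server yourself, you can limit the impact of a large number of research requests with a rate limiter. This is a minimal token bucket sketch for a single process. The class and its limits are hypothetical, and the example uses a fake clock so the results are repeatable.

```python
import time


class TokenBucket:
    """Hypothetical limiter: allow short bursts, then a steady rate."""

    def __init__(self, capacity, refill_per_second, clock=time.monotonic):
        self.capacity = capacity
        self.rate = refill_per_second
        self.clock = clock
        self.tokens = float(capacity)
        self.updated = clock()

    def allow(self):
        """Spend one token if available; otherwise reject the request."""
        now = self.clock()
        # Add tokens for the elapsed time, up to the bucket's capacity.
        elapsed = now - self.updated
        self.tokens = min(self.capacity, self.tokens + elapsed * self.rate)
        self.updated = now
        if self.tokens >= 1:
            self.tokens -= 1
            return True
        return False


fake_time = [0.0]
# Hypothetical limits: bursts of 3, then 1 request per second.
bucket = TokenBucket(3, 1.0, clock=lambda: fake_time[0])

burst = [bucket.allow() for _ in range(5)]
fake_time[0] += 2.0  # Two seconds pass, restoring two tokens.
later = [bucket.allow() for _ in range(3)]

print(burst)  # [True, True, True, False, False]
print(later)  # [True, True, False]
```

An HTTP server would typically answer rejected requests with status 429 (Too Many Requests).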
