Use connectors to extend Claude's capabilities

This guide explains how to enable, use, and manage connectors in Claude.

Web connectors are available for all users on Claude, Cowork, Claude Desktop, and Claude Mobile (iOS and Android). Desktop extensions are available to all users on Claude Desktop.

Note: Plaid is part of Personal Finance and has its own requirements and limits. Learn more about how to use Personal Finance in Claude.

What are connectors?

Connectors let Claude access your apps and services, retrieve your data, and take actions within connected services. Claude inherits each person's permissions from the connected service. If someone can't access a specific file, channel, or record in the source system, the connector can't reach it from Claude either. Custom connectors that use a shared credential reach whatever that credential can access.
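
As a rough illustration of this inheritance rule, the sketch below models which identity a connector acts as. It isn't how Claude implements connectors: the access table, the user and file names, and can_reach are all hypothetical.

```python
# Hypothetical access lists in the source system: identity -> resources it can open.
SOURCE_ACCESS = {
    "alice": {"roadmap", "budget"},
    "bob": {"roadmap"},
    "shared-key": {"roadmap", "budget", "payroll"},
}


def can_reach(user, resource, shared_credential=None):
    """Return True if a connector used by `user` could reach `resource`."""
    # A shared credential replaces the person's own identity in the lookup.
    identity = shared_credential if shared_credential is not None else user
    return resource in SOURCE_ACCESS.get(identity, set())


print(can_reach("bob", "budget"))                 # False: Bob can't open it himself
print(can_reach("bob", "payroll", "shared-key"))  # True: the shared key can
```

The second call shows why it's worth scoping a shared credential narrowly: in this model, everyone using the connector reaches whatever that credential reaches.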

For example, you can connect Claude to Linear to create issues, to Slack to send messages, or to Google Drive to search your files. Connectors work across Claude, Claude Desktop, Claude Code, and the API (via the MCP Connector). Setup details for individual pre-built connectors are in Claude Docs: Connectors.

You can find available connectors in the Connectors Directory, where each connector has a page detailing its use cases, read/write capabilities, and availability. You can also add custom connectors or connect to any service that supports MCP.

How Claude suggests connected apps

Once you've connected an app, Claude can bring it into a conversation on its own when it fits your request, so you don't have to name it every time. For details on how that works, including what happens when more than one app could help, see How Claude suggests connected apps.

Browse available connectors

You can browse the Connectors Directory on Claude, Claude Desktop, and Claude for iOS and Android. Open it from either of two places:

From a chat

  1. Click the “+” button in the lower-left corner of your chat, or type “/” to open the menu.

  2. Hover over “Connectors.”

  3. Select “Manage connectors.”

  4. Click the “+” button next to Connectors.

  5. In the Connectors modal that opens, browse available connectors by category or scroll through the complete list.

From settings

  1. Click the “+” button next to Connectors.

  2. Browse available connectors by category or scroll through the complete list.


Connect a service to Claude

You can connect Claude to a new service on Claude, Claude Desktop, and Claude for iOS and Android. Installing connectors on mobile is currently in beta, so Claude Desktop and web remain the primary path for custom connectors.

To connect a service from the directory:

  1. Click on the connector you want to add.

  2. Review the connector's description and capabilities.

  3. Click “Connect” or “Install” to begin the setup process.

  4. Follow the authentication prompts to grant Claude access to your account.

  5. Configure any specific settings or permissions as needed.

If you see “No account needed,” you can create an account with the service as you connect it. Learn more about using your Claude account to sign in to other apps.

Important: When you connect a service, you grant Claude permission to access, and potentially modify, data in that service within the limits of your account permissions. Only connect services you trust and need for your workflows.


Connect a service on Team and Enterprise plans

Before members of Team and Enterprise plans can use a connector that isn't already enabled, an Owner or Primary Owner needs to enable it for the organization.

Many new organizations start with some connectors already enabled, including Slack, Gmail, Google Calendar, and Google Drive. HIPAA-ready and K-12 education organizations don't start with these connectors. In November 2026, Anthropic added connectors to some existing Team organizations. To see which connectors your organization has, or to remove one, navigate to Organization settings > Connectors.

Enabling a connector makes it available to your team, but it doesn't automatically grant anyone access. Unless your organization uses auto-connect or the connector uses a shared credential, each person still needs to authenticate individually before they can use it.

Note: With auto-connect, you authorize a connector once for your entire organization, and your team inherits access automatically on first login. Auto-connect is available for Team and Enterprise plans on Claude. Learn about authorizing MCP connectors for your entire organization.

To enable a connector for your organization:

  1. In Organization settings > Connectors, click “Browse connectors” at the bottom of the page.

  2. Select the connector from the list and click “Add to your team.”

  3. Individual users can then authenticate with the connector to start using it with Claude.

Once the connector is enabled for the organization, individual users connect and authenticate by following the steps in Connect a service to Claude.
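
Access on these plans can be read as two separate checks: one for the organization and one for the person. The following is a minimal sketch of that reading, not Claude's actual logic; the function and its parameters are hypothetical.

```python
def can_use_connector(enabled_for_org, user_authenticated,
                      auto_connect=False, shared_credential=False):
    """Hypothetical model of connector access on Team and Enterprise plans."""
    # Check 1: the connector must be enabled for the organization.
    if not enabled_for_org:
        return False
    # Check 2: the person signs in, unless auto-connect or a shared
    # credential removes the need for individual authentication.
    return user_authenticated or auto_connect or shared_credential


print(can_use_connector(True, False))                     # False: enabled, not signed in
print(can_use_connector(True, False, auto_connect=True))  # True
```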

Note: On Enterprise plans, Owners and Primary Owners can prevent services on their verified domains from being connected to Claude accounts outside the organization. Learn more about restricting verified-domain connectors to your enterprise.

Let users request connectors

Users who can’t add connectors themselves can ask an Owner to add one by selecting “Request” on the connector’s page in the Connectors Directory.

On Team plans, connector requests are on by default. On Enterprise plans, they’re off by default, and nothing changes until an Owner turns them on:

  1. Turn on “Let members request connectors.”

Only Owners and Primary Owners can change this setting. Other admins can see it but can’t change it.

Requests appear in Organization settings, on the Requests tab of Notifications. If there's a bell icon at the top of the page, select it, then select Requests. If your organization has a Home page, requests appear on its Requests tab instead. For each request, an Owner or Primary Owner can:

  • Approve it, which adds the connector for your organization

  • Decline it

  • Decline it and block the connector, so no one else can request it until an Owner adds it

A member usually can’t request a connector your organization has already added. They see a message saying it’s been added and that they can connect it themselves. If such a request does reach you, decline it: approving fails with "That connector is already installed."
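
The request outcomes described in this section can be sketched as a small state model. The class, its methods, and the connector names are hypothetical; only the error text comes from this article.

```python
from dataclasses import dataclass, field


@dataclass
class ConnectorRequests:
    """Hypothetical model of one organization's connector requests."""
    requests_on: bool  # on by default for Team, off by default for Enterprise
    installed: set = field(default_factory=set)
    blocked: set = field(default_factory=set)

    def can_request(self, name):
        # Members usually can't request added connectors, and can't request blocked ones.
        return (self.requests_on
                and name not in self.installed
                and name not in self.blocked)

    def approve(self, name):
        # Approving a connector that's already added fails.
        if name in self.installed:
            raise ValueError("That connector is already installed.")
        self.installed.add(name)

    def decline(self, name, block=False):
        # Blocking stops future requests until an owner adds the connector.
        if block:
            self.blocked.add(name)


org = ConnectorRequests(requests_on=True)
org.approve("tracker")
org.decline("chat-app", block=True)
print(org.can_request("tracker"), org.can_request("chat-app"))  # False False
```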

Restrict actions within connected services

Owners on Team and Enterprise plans can limit which actions Claude can take in a connected service across your organization. For example, you can allow a connector to read data from a service while preventing it from writing any changes back. Restrictions apply to everyone in the organization who uses the connector, and individual users can't override them.

Common use cases:

  • Allow Claude to search and summarize email, but prevent it from sending messages.

  • Allow Claude to read files in Google Drive, but prevent it from creating or editing documents.

  • Allow Claude to view Linear issues, but prevent it from creating new ones or changing status.

To configure action restrictions:

  1. Select the connector, then open its Tools tab. If you don't see any tools to set, connect the service to your own account first.

  2. Review the permissions, which are grouped by type (for example, read-only tools and write/delete tools).

  3. For each permission category or individual permission, select “Always allow,” “Always ask” (previously “Needs approval”), or “Blocked.”

Note: Action restrictions work alongside source-system permissions. Even when you allow a write action in Claude, a person still needs the underlying permission in the source system to make that change. Action settings in Claude can only narrow the access the source system permits; they never grant more.

Note: On Enterprise plans, a member's custom role can also limit connector permissions. Claude applies the stricter of the role's permission and the setting you choose here, so “Always allow” doesn't override a role set to “Always ask.” Role limits apply only to members whose role is set to “Custom,” so an Owner or Admin testing with their own account may not see what those members see. Learn more about connector permissions in custom roles.
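
The sketch below shows one way to combine the source-system check, the organization setting, and the custom role limit. It assumes the settings rank from least to most strict as Always allow, Always ask, Blocked, and it treats a missing source-system permission as Blocked. The names are hypothetical and aren't part of any Claude API.

```python
from enum import IntEnum


class Setting(IntEnum):
    # Assumed ordering: a higher value is stricter.
    ALWAYS_ALLOW = 0
    ALWAYS_ASK = 1
    BLOCKED = 2


def effective_setting(source_permits, org_setting, role, role_limit=None):
    """Hypothetical: the outcome a member sees for one connector tool."""
    # No setting in Claude can grant what the source system denies.
    if not source_permits:
        return Setting.BLOCKED
    # Role limits apply only to members whose role is "Custom".
    if role == "Custom" and role_limit is not None:
        return max(org_setting, role_limit)  # the stricter of the two
    return org_setting


# Same organization setting, different results for a Custom member and an Owner.
print(effective_setting(True, Setting.ALWAYS_ALLOW, "Custom", Setting.ALWAYS_ASK).name)  # ALWAYS_ASK
print(effective_setting(True, Setting.ALWAYS_ALLOW, "Owner").name)  # ALWAYS_ALLOW
```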

Turn on file transfers

On Team and Enterprise plans, file transfers with connectors (beta) are off until an Owner or Primary Owner turns them on:

  1. Under File transfers, turn on “File uploads to connectors,” “File downloads from connectors,” or both.


Use connected services

After you connect a service on Claude or Claude Desktop, it's also available the next time you log in to your account on Claude for iOS or Android.

To use a connected service in a conversation:

  1. Click the “+” button in the lower-left corner of the chat interface (you can also type “/” to open this menu).

  2. Hover over “Connectors” to open the menu.

  3. Toggle on the services you want Claude to use in that conversation.

  4. Send your request. Claude uses these services when they're relevant.

For example, after connecting Linear, you can ask Claude to “Create a new issue for the login bug,” and Claude will create the issue in your Linear workspace.

Some connectors are interactive and can render live interfaces, such as dashboards, task boards, and design tools, directly in your conversation. To find them, look for the Interactive badge in the Connectors Directory.


Choose how connectors load in your conversation

If you add many connectors, you can control how they load with the Tool access setting. Click the “+” button in the lower-left corner of your chat, or type “/” to open the menu. Hover over “Connectors,” then “Tool access,” and choose a mode. Auto (the default) works well for most users. If you have 10 or more active connectors, consider switching to On demand to leave more room for your conversation.

Learn more about tool access modes: Manage Claude's tool access.


Manage your connectors

To manage your connected services:

  1. View all your connected services in the Connectors section.

  2. Select a service to review its permissions or disconnect it. “Disconnect” is on the connector’s page or in its three-dot menu.

Disconnecting a service doesn't delete your account with it.

To have Claude ask before each use of a specific connector tool in chat and Cowork, see Have Claude always ask before using a connector tool.


Custom connectors

Custom connectors using remote MCP are available on Claude, Cowork, and Claude Desktop for users on Free, Pro, Max, Ultra, Team, and Enterprise plans. Free users are limited to one custom connector.

To add a custom connector:

  1. Click “Add.”

  2. Hover over “Custom,” then select “Web.”

  3. Enter a name for the connector. This is the name users see in the connectors list.

  4. Add your connector's remote MCP server URL. Click “Continue.”

  5. Review the authentication settings Claude detected, and change them if your server needs something different. Click “Continue.”

  6. Under Authentication, choose how people connect to the server: “Sign in now,” “Sign in when needed,” or “No sign in.”

  7. Under OAuth client, choose how Claude identifies itself to the server’s authorization server: “Use Claude’s published identity (Recommended),” “Register automatically,” or “Use your own OAuth client.” Note: You won’t see the OAuth client setting if you selected “No sign in” under Authentication.

  8. If your MCP server authenticates with an API key, bearer token, or other fixed credential instead of OAuth, add it under Request headers. Claude sends these headers on every request. Learn how to authenticate with request headers.

  9. Click “Add,” then follow the same connection process as directory connectors.
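
If you use Request headers, your server has to check the credential on each request. Here's a minimal sketch of that server-side check, assuming you configured an Authorization header with a bearer token. The function name and token value are hypothetical, and your server framework may already provide this.

```python
import hmac


def is_authorized(headers, expected_token):
    """Hypothetical check for 'Authorization: Bearer <token>'."""
    # HTTP header names are case-insensitive, so normalize before lookup.
    normalized = {name.lower(): value for name, value in headers.items()}
    scheme, _, token = normalized.get("authorization", "").partition(" ")
    if scheme.lower() != "bearer" or not token:
        return False
    # compare_digest is designed to resist timing attacks on the comparison.
    return hmac.compare_digest(token.encode(), expected_token.encode())


# Placeholder secret; load the real value from a secret store, not source code.
EXPECTED = "example-token"
print(is_authorized({"Authorization": "Bearer example-token"}, EXPECTED))  # True
print(is_authorized({}, EXPECTED))                                         # False
```

Because the token is a fixed value, a check like this identifies the connector rather than the individual person using it.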

Custom connectors connect to your MCP server from Anthropic's cloud, not from your local device. Your server must be reachable over the public internet, unless your organization connects it through an MCP tunnel. If it's behind a firewall or on a private network, see Get started with custom connectors using remote MCP for network requirements and private network options.
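
As a quick first check, you can see whether your server URL resolves to a public address. This sketch uses only the Python standard library; the helper name and example URL are hypothetical. A public address is necessary without a tunnel, but it doesn't prove that a firewall will let the traffic through.

```python
import ipaddress
import socket
from urllib.parse import urlparse


def resolves_publicly(url):
    """Hypothetical helper: True if every resolved address is globally routable."""
    parts = urlparse(url)
    port = parts.port or (443 if parts.scheme == "https" else 80)
    results = socket.getaddrinfo(parts.hostname, port, proto=socket.IPPROTO_TCP)
    # The fifth item of each result is the socket address; its first item is the IP.
    addresses = {result[4][0] for result in results}
    return all(ipaddress.ip_address(addr).is_global for addr in addresses)


print(resolves_publicly("https://10.0.0.5/mcp"))  # False: private network range
```

If you can, run the check from outside your corporate network, since internal DNS may return different addresses than public DNS.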

Important: Custom connectors let you connect Claude to services that Anthropic hasn't verified. Only connect to servers from trusted organizations, and review authentication permissions carefully.


Security and privacy

All data transfers are encrypted. With connectors, you can sync to Claude only the content you have permission to view in the original source.

Connected services process data under their own terms and on their own infrastructure, which may be located outside the United States. Settings that control where Claude's inference runs, like the US-only inference setting on Enterprise plans, don't change where third-party services operate.

When you connect a service from the directory, review the access it requests during the connection process. Disconnect services you no longer use.

For Team and Enterprise plans:

  • Access permissions are enforced at the user level. Users need to authenticate with the third-party service when first using the connector, even after an Owner or Primary Owner enables it, unless the connector uses a shared credential.

  • If your organization turns off “Share chats that use connectors,” users can’t share chats that use connectors or synced content. This includes every chat in a project that has synced content.
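
The sharing rule can be sketched as follows. This models only the connector sharing setting and ignores any other sharing controls; the function and its parameters are hypothetical.

```python
def can_share_chat(sharing_setting_on, uses_connectors=False,
                   uses_synced_content=False, project_has_synced_content=False):
    """Hypothetical model of the connector sharing setting."""
    if sharing_setting_on:
        return True
    # Synced content in the project counts even if this chat never used it.
    return not (uses_connectors or uses_synced_content or project_has_synced_content)


print(can_share_chat(False, project_has_synced_content=True))  # False
print(can_share_chat(False))                                   # True
```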


Troubleshoot connection issues

If you're having trouble connecting to a service, try these steps:

  1. Check that you have a stable internet connection.

  2. Verify you have an active account with the service.

  3. Review any permissions or account type requirements for the service.

  4. If a connector is connected but one of its tools fails, you won’t get a reference ID. Send Support the connector name, the tool name, and the time it failed.

  5. If authentication fails, close other Claude tabs, then disconnect the connector and connect it again in a private window. If it still fails, remove Claude’s access in the service’s own settings and connect again. The service’s admin may also need to turn on access. If you contact Support, include the newest ofid_ reference from the error, the connector name, and the time and time zone.

  6. For connector-specific requirements and known issues (Slack, GitHub, Google Drive, Gmail, Google Calendar, Microsoft 365), see the connector's page in Claude Docs: Connectors.
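
If you've copied down several authentication errors, a short script can pick out the newest ofid_ reference and gather the details Support asks for. The helper and the sample messages are hypothetical.

```python
import re
from datetime import datetime, timezone

# Matches the ofid_ prefix and the text after it, up to the next whitespace.
REFERENCE = re.compile(r"ofid_\S+")


def support_note(connector, errors):
    """Build a note from (timezone-aware datetime, error message) pairs."""
    found = [(when, match.group())
             for when, message in errors
             for match in REFERENCE.finditer(message)]
    if not found:
        raise ValueError("No ofid_ reference found in these errors.")
    when, reference = max(found, key=lambda item: item[0])  # newest error
    # isoformat() includes the UTC offset for timezone-aware datetimes.
    return f"Connector: {connector}\nReference: {reference}\nTime: {when.isoformat()}"


# Hypothetical messages, not real Claude error text.
errors = [
    (datetime(2025, 1, 15, 9, 0, tzinfo=timezone.utc), "Failed: ofid_example1"),
    (datetime(2025, 1, 15, 9, 30, tzinfo=timezone.utc), "Failed: ofid_example2"),
]
print(support_note("Linear", errors))
```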

See a message that says, "This corporate identity belongs to an Enterprise that manages access through their own Claude account"?

The account you're trying to connect uses an email address on a domain that an Enterprise organization has verified, and that organization allows connections only from its own Claude accounts. To use this connection, sign in to your organization's Claude account and connect the service there. If you don't have a Claude account in that organization, contact your admin for access.

Custom connector not connecting or timing out?

Custom connectors (remote MCP servers) are reached from Anthropic's cloud infrastructure, not from your local machine. This is true even if you're using Cowork or Claude Desktop, which run locally on your computer. If your MCP server is behind a corporate firewall, on a private network, or not reachable over the public internet, the connection will fail unless it uses an MCP tunnel.

To resolve this, you can allowlist Anthropic's IP ranges in your firewall. On Enterprise plans, you can use an MCP tunnel instead. Learn more about MCP tunnels. For detailed guidance, see the network requirements section in Get started with custom connectors using remote MCP.
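
An allowlist rule admits a request when its source address falls inside one of the listed ranges. The sketch below shows that matching, which can help when you compare firewall logs against your rules. The ranges here are reserved documentation ranges (RFC 5737) used as placeholders, not Anthropic's IP ranges, and the function name is hypothetical.

```python
import ipaddress

# PLACEHOLDERS ONLY: replace with the ranges Anthropic publishes.
ALLOWED_RANGES = [
    ipaddress.ip_network("192.0.2.0/24"),
    ipaddress.ip_network("198.51.100.0/24"),
]


def is_allowlisted(source_ip):
    """Return True if source_ip falls inside any allowed range."""
    address = ipaddress.ip_address(source_ip)
    return any(address in network for network in ALLOWED_RANGES)


print(is_allowlisted("192.0.2.17"))   # True
print(is_allowlisted("203.0.113.9"))  # False
```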
