Claude 4 Invite Contest

The Claude 4 Invite Contest is a chance to win four months of the Max plan for Claude by inviting friends and family to try Claude 4, our newest and most powerful AI model.

What are the rewards?

Selected participants who successfully refer new users are entered into a drawing to win:

  • Four months of the Max plan for Claude apps (valued at $400).

  • For current Max plan users: You’ll receive a $100-off coupon applied each month for four months.

    • Max 5x users: The coupon covers your plan, so you will receive four months of the Max plan completely free.

    • Max 20x users: You will still be responsible for the remaining $100/month if you want to stay on the 20x usage level.

  • For iOS users: You'll need to cancel your App Store subscription first so we can apply the credits for your free months.

Claude 4 Overview

Claude 4 represents our most capable AI model yet, designed to help you do your best work and solve complex problems with unprecedented intelligence. With Claude 4, you can:

  • Access advanced reasoning capabilities.

  • Handle more complex tasks and conversations.

  • Enjoy improved performance across all use cases.

  • Experience our newest features and capabilities.

With the Max plan, you get the complete experience of Claude. The Max plan gives you two powerful AI products in one subscription (Claude app and Claude Code), our highest individual usage limits, and priority access to the most advanced features.

See Introducing the Max Plan to learn more about this paid plan.

How does the contest work?

  1. Get your unique referral link: Find it in the in-app banner in the bottom-left corner on desktop or mobile.

  2. Share your link with friends and family.

  3. Earn entries: Entries accumulate for the entire 10-day duration of the contest, up to a maximum of 100 entries per user. You receive one entry for each new user who does both of the following:

    • Signs up for Claude using your link.

    • Sends at least one message to Claude.

  4. Win rewards: The more successful referrals you have, the better your chances of winning four months of Max plan access.

We’ll select 10 winners daily for 10 days.
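
The entry rules in the steps above can be sketched in a few lines of Python. This is a minimal illustration, not how entries are actually tallied: the function name, the record fields (user_id, is_new_user, messages_sent), and the sample sign-ups are all hypothetical. It assumes every record is someone who used your referral link during the contest.

```python
MAX_ENTRIES = 100  # entry cap stated in the contest rules


def count_entries(signups):
    """Count contest entries from sign-ups made through one referral link.

    Hypothetical helper; the field names below are assumptions.
    """
    # A set keeps each user once, so a repeated sign-up adds no extra entry.
    qualifying = {
        s["user_id"]
        for s in signups
        if s["is_new_user"] and s["messages_sent"] >= 1
    }
    return min(len(qualifying), MAX_ENTRIES)


# Hypothetical sample data.
signups = [
    {"user_id": "a", "is_new_user": True, "messages_sent": 3},   # counts
    {"user_id": "b", "is_new_user": True, "messages_sent": 0},   # no message sent
    {"user_id": "c", "is_new_user": False, "messages_sent": 5},  # existing user
    {"user_id": "d", "is_new_user": True, "messages_sent": 1},   # counts
    {"user_id": "a", "is_new_user": True, "messages_sent": 3},   # duplicate
]
print(count_entries(signups))  # prints 2
```

In this sample, only two of the five sign-ups earn an entry, because the others are a duplicate, an existing user, and a user who never sent a message.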

Official Rules

For complete details about the contest, including eligibility requirements and rules of play, please review the Claude 4 Invite Sweepstakes Official Rules.

Frequently Asked Questions

Who can participate in this contest?

Existing Claude users who are at least 18 years of age and located in one of the following countries or regions can participate:

  • United States (excluding Florida, New York, and Rhode Island)

  • Argentina

  • Austria

  • Barbados

  • Bermuda

  • France

  • Germany

  • Ireland

  • Japan

  • Latvia

  • New Zealand

  • Serbia

  • South Africa

  • South Korea

  • Switzerland

  • United Kingdom

How do I receive the free four months of the Max plan for Claude?

Ten winners are randomly selected each day from May 27 to June 4. You get one entry per new sign-up. To count, each sign-up must be a unique new user who sends at least one message.

Which plans are eligible? Can I participate if I’m part of a Team or Enterprise plan? What if I use the API Console?

The invite contest is only available to Free, Pro, and Max plan users. Team, Enterprise, and API users are not eligible to participate. Users must be at least 18 years old to participate.

If I share my referral link on social media, will I get a new entry for every person who uses my invite link?

You can share your referral link on social media. You will get a new entry for every unique new user who signs up with your link and sends at least one message.

When will winners be notified?

Winners will be notified via email after the contest period ends. You'll receive instructions on how to claim your reward. Winners must respond with the requested information within 72 hours.

What if I'm already a Max plan subscriber?

If you're selected as a winner and are already subscribed to the Max plan, we’ll apply a $100-off coupon for four months, starting the month after your current month. If you’re subscribed to the Max 20x plan, the same $100-off coupon applies, so you’ll still pay $100/month during those four months.
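
The coupon arithmetic can be checked with a short Python sketch. The monthly prices are assumptions inferred from this article (a $100 coupon makes Max 5x free and leaves $100/month on Max 20x), the names are hypothetical, and taxes are ignored.

```python
COUPON = 100  # dollars off per month
MONTHS = 4    # length of the reward

# Assumed monthly prices, inferred from the amounts described above.
PRICES = {"Max 5x": 100, "Max 20x": 200}


def monthly_cost(plan):
    """Hypothetical helper: amount still owed each month after the coupon."""
    return max(PRICES[plan] - COUPON, 0)


def total_savings(plan):
    """Hypothetical helper: total discount over the reward period."""
    return (PRICES[plan] - monthly_cost(plan)) * MONTHS


for plan in PRICES:
    print(f"{plan}: pay ${monthly_cost(plan)}/month, save ${total_savings(plan)}")
# Max 5x: pay $0/month, save $400
# Max 20x: pay $100/month, save $400
```

Under these assumptions, both plans receive the same $400 total discount; only the remaining monthly charge differs.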

If I win, what will happen to my subscription at the end of the four months?

After the four months end, you will return to the subscription or plan you had before winning.
