# Retrieval augmented generation (RAG) for projects

RAG for projects is available on paid plans (Pro, Max, Ultra, Team, and Enterprise).

Projects can now hold much more content before reaching their limits, giving Claude more context to help you. As you add files and information to a project, Claude automatically switches to a faster mode (powered by RAG) that keeps response times quick without reducing response quality.

## What is RAG for projects?

RAG, or retrieval augmented generation, is a technique that lets your projects store and access significantly more knowledge than before. When your project knowledge approaches the context window limit, Claude automatically enables RAG mode, expanding your project's capacity by up to 10x while maintaining response quality.

Previously, a project's knowledge capacity was limited by the **[context window](https://support.claude.com/en/articles/8606394-how-large-is-the-context-window-on-paid-claude-plans)**. Once you reached that limit, you couldn't add more content. With RAG, you can keep adding knowledge beyond the limit while retaining full functionality.

## How RAG works

When RAG is enabled for your project, Claude uses a **project knowledge search tool** to retrieve relevant information from your uploaded documents. Instead of loading all project content into the context window at once, Claude searches your project knowledge and retrieves only the information most relevant to your question.

This approach provides:

- **Enhanced capacity**: Store up to 10x more content in your projects.

- **Maintained quality**: Response accuracy remains consistent with in-context processing.

- **Faster responses**: Optimized retrieval keeps response times quick.

- **Seamless transition**: RAG activates automatically when needed, with no setup required.
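
The retrieve-then-answer idea can be sketched in a few lines. This is a minimal illustration, not Claude's actual implementation: it assumes simple keyword-count scoring in place of whatever retrieval method the real tool uses, and the function names, chunk size, `top_k` value, and sample documents are all hypothetical.

```python
import re
from collections import Counter


def tokenize(text):
    """Lowercase the text and split it into alphanumeric words."""
    return re.findall(r"[a-z0-9]+", text.lower())


def chunk(text, size=50):
    """Split text into passages of at most `size` words (size is an assumption)."""
    words = text.split()
    return [" ".join(words[i:i + size]) for i in range(0, len(words), size)]


def search_project_knowledge(query, documents, top_k=2):
    """Hypothetical search tool: return the best-matching (filename, passage) pairs."""
    query_terms = set(tokenize(query))
    scored = []
    for name, text in documents.items():
        for passage in chunk(text):
            counts = Counter(tokenize(passage))
            # Assumed scoring: how often the query's words occur in the passage.
            score = sum(counts[term] for term in query_terms)
            if score > 0:
                scored.append((score, name, passage))
    scored.sort(key=lambda item: item[0], reverse=True)
    return [(name, passage) for _, name, passage in scored[:top_k]]


# Hypothetical project knowledge.
documents = {
    "refund-policy.txt": "Refunds are issued within 30 days of purchase.",
    "shipping-guide.txt": "Orders ship within two business days.",
    "team-handbook.txt": "Meetings start at ten each Monday.",
}

results = search_project_knowledge("When are refunds issued?", documents)

# Only the retrieved passages go into the context, not every document.
context = "\n".join(f"[{name}] {passage}" for name, passage in results)
print(context)  # [refund-policy.txt] Refunds are issued within 30 days of purchase.
```

In this sketch, the amount of text placed in the context depends on `top_k` and the chunk size rather than on the total size of the project.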

## When RAG activates

RAG activates automatically when your project knowledge approaches or exceeds the context window limit. You'll see a visual indicator showing that your project is RAG-enabled.

If your project knowledge later drops below the context window limit, Claude can automatically switch back to in-context processing.

## Using projects with RAG

Working with a RAG-enabled project is much like working with any other project. You can:

- Upload documents, images, and other files as usual

- Ask questions about your project knowledge

- Reference specific documents or information

- Add and remove content at any time

The main difference is that you'll see Claude use the **project knowledge search tool** when it needs to find relevant information in your uploaded content.

## Best practices for RAG projects

To get the most out of your RAG-enabled projects:

### Upload comprehensive content

Add all relevant documents and files to your project upfront. The more context Claude has access to, the better it can assist you.

### Use clear, descriptive filenames

Well-named files help Claude understand what each file contains and retrieve the right information.

### Organize related content together

Group related documents in the same project so Claude can draw connections between different sources.

### Reference specific documents

When asking questions, you can reference specific documents by name to help Claude focus its search.

---

## Frequently asked questions

### Will having RAG enabled on my project affect response quality?

No. RAG keeps response quality consistent with in-context processing while enabling larger project capacity.

### Do I need to do anything to enable RAG?

No. RAG activates automatically when needed, with no setup or configuration required.

### Can I control when RAG is used?

No. RAG activation is handled automatically based on the size of your project knowledge. When possible, projects use in-context processing for optimal performance.

### Will my existing projects work with RAG?

Yes. All existing projects automatically use RAG when their project knowledge approaches or exceeds the context window limit.

### Does RAG work with all Claude tools?

Yes. RAG works with all Claude features, including web search, extended thinking, and Research.