Enterprise plan billing has two parts: a fixed seat fee and separate usage charges. The seat fee covers platform access. Usage is billed on top of that, based on what your team actually consumes. Enterprise plans are billed in USD, whether you're on a self-serve or sales-assisted plan. If your Team plan is billed in another currency, contact our Sales team to upgrade.
How billing works depends on whether your organization is on a self-serve or sales-assisted Enterprise plan, and on whether you're using the current single Enterprise seat or a legacy seat type. The sections below are organized by plan type, so make sure you're reading the one that matches your setup. If you're unsure which plan type you're on, check with the person who set up your Enterprise account or contact your Anthropic account manager. Prices and plans are subject to change at Anthropic's discretion.
Important: The main sections of this article describe the current Enterprise seat billing model, which applies to all new Enterprise plans.
If your organization was provisioned before the transition to the single Enterprise seat and you see Chat and Chat + Claude Code seat types in Organization settings > Organization and access, skip to the Chat and Chat + Claude Code seats section.
If your organization is on a seat-based plan with Standard and Premium seats, skip to the seat-based plans section.
Chat and Chat + Claude Code seats, as well as Standard and Premium seats, are no longer available for new contracts. Both legacy plan types transition to the single Enterprise seat at their next renewal.
Seat fees
All usage-based Enterprise plans (self-serve and sales-assisted) use the same seat pricing: seats are priced per user per month and billed annually.
The seat fee gives each person access to Claude on web, desktop, and mobile, plus Claude Code and Cowork, but doesn't include any usage. Every token your team consumes is billed separately at standard API rates.
You're charged for the number of seats on your plan at the start of your annual billing cycle. If you add seats during your term, you're charged the prorated amount immediately for the remainder of the year.
Example: Your annual plan starts January 1 with 50 seats, and you're charged upfront for all 50 seats for the full year. On April 1, you add 10 seats. You're charged immediately for those 10 seats for the nine remaining months (April through December).
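To put numbers on this example, here is a minimal sketch of the seat arithmetic. The $10.00 seat price is a placeholder rather than a real rate, and the function names are hypothetical.

```python
from decimal import Decimal

# Hypothetical placeholder: not an actual Enterprise seat price.
SEAT_PRICE_PER_MONTH = Decimal("10.00")


def annual_seat_charge(seats: int) -> Decimal:
    """Upfront charge at the start of the annual billing cycle."""
    return seats * SEAT_PRICE_PER_MONTH * 12


def prorated_seat_charge(added_seats: int, months_remaining: int) -> Decimal:
    """Immediate charge for seats added mid-term, for the remaining months."""
    return added_seats * SEAT_PRICE_PER_MONTH * months_remaining


print(annual_seat_charge(50))       # prints 6000.00
print(prorated_seat_charge(10, 9))  # April through December: prints 900.00
```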
Note: Seats cannot be removed mid-term on self-serve Enterprise plans. For step-by-step instructions on purchasing, adding, and managing seats, see Purchase and manage seats on Enterprise plans.
Usage billing and payment methods
On usage-based Enterprise plans, usage is charged separately from your seat fee and is based on actual token consumption at standard API rates. For current per-model pricing, see our API pricing page.
Important: If your organization has the US-only inference setting turned on, usage is billed at 1.1x standard API rates for Claude Opus 4.6, Claude Sonnet 4.6, and later models. This applies to both self-serve and sales-assisted plans. Learn more about enabling US-only inference for your organization.
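As a rough way to estimate the effect of this setting, the sketch below prices token usage and applies the 1.1x multiplier only when the setting is on and the model is one it covers. The function name and the per-million-token rates are hypothetical, and the sketch covers only base input and output tokens, while cache writes and cache hits have their own rates; check the API pricing page for real rates.

```python
from decimal import Decimal

US_ONLY_MULTIPLIER = Decimal("1.1")
ONE_MILLION = Decimal(1_000_000)


def usage_cost(
    input_tokens: int,
    output_tokens: int,
    input_rate: Decimal,   # USD per million input tokens
    output_rate: Decimal,  # USD per million output tokens
    us_only: bool = False,
    model_covered: bool = False,  # Opus 4.6, Sonnet 4.6, or later
) -> Decimal:
    """Estimate the cost of base input and output tokens."""
    base = (input_tokens * input_rate + output_tokens * output_rate) / ONE_MILLION
    if us_only and model_covered:
        return base * US_ONLY_MULTIPLIER
    return base


# Placeholder rates, not real prices.
standard = usage_cost(2_000_000, 500_000, Decimal("1"), Decimal("4"))
us_only = usage_cost(2_000_000, 500_000, Decimal("1"), Decimal("4"), True, True)
print(f"{standard:.2f} {us_only:.2f}")  # prints 4.00 4.40
```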
How and when you're billed for usage depends on your plan type:
Self-serve Enterprise
Usage billing
Usage is purchased upfront in credits. Your credits draw down as your team uses Claude and Claude Code. When your credits run out, usage stops until an Owner, Primary Owner, or custom role with the Billing permission set to "Can manage" purchases more.
After setup, Owners, Primary Owners, and custom roles with the Billing permission set to "Can manage" can purchase additional credits at any time from Organization settings > Usage.
All credits are shared across your organization, so every team member draws from the same pool.
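One way to picture the credit lifecycle (purchase, draw down, stop, purchase again) is the simplified model below. The CreditPool class is hypothetical.

```python
from dataclasses import dataclass


@dataclass
class CreditPool:
    """Hypothetical model of an organization's prepaid credit balance."""

    balance_cents: int = 0

    def purchase(self, cents: int) -> None:
        """Add credits to the shared balance."""
        self.balance_cents += cents

    def try_use(self, cost_cents: int) -> bool:
        """Draw down credits; return False once the balance is exhausted."""
        if self.balance_cents <= 0:
            return False
        self.balance_cents -= cost_cents
        return True


pool = CreditPool()
pool.purchase(10_000)        # $100.00 bought upfront
print(pool.try_use(10_000))  # True: the balance is now zero
print(pool.try_use(100))     # False: usage stops
pool.purchase(5_000)         # more credits are purchased
print(pool.try_use(100))     # True: usage resumes
```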
Note: If you purchased your Enterprise plan through AWS Marketplace, billing works like sales-assisted plans, except that you pay through AWS. You're billed monthly in arrears based on your organization's consumption rather than purchasing credits upfront.
Payment methods
Self-serve Enterprise organizations can pay by credit card, debit card, or ACH bank transfer. Owners, Primary Owners, and custom roles with the Billing permission set to "Can manage" can switch between payment methods at any time in Organization settings > Billing.
For details on ACH, including activation timing and auto-reload, see What is the Enterprise plan?
Sales-assisted Enterprise
Usage billing
Usage is billed monthly in arrears based on your organization's actual consumption during each billing period, and you'll receive a monthly invoice for that period's usage. If a usage invoice in Organization settings > Billing has "View detail" next to it, click it to see usage by product and model. You can also download it as a PDF or CSV. Contact your account manager with questions about your usage invoices.
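Conceptually, billing in arrears adds up a period's usage after the fact. The sketch below groups usage by product and model for one billing period. The records, amounts, period dates, and function name are made up for illustration and do not reflect the layout of the invoice CSV.

```python
from collections import defaultdict
from datetime import date

# Hypothetical records: (date, product, model, cost in cents).
records = [
    (date(2026, 3, 4), "Claude Code", "Claude Opus 4.6", 12_000),
    (date(2026, 3, 18), "Cowork", "Claude Sonnet 4.6", 3_500),
    (date(2026, 3, 27), "Claude Code", "Claude Opus 4.6", 8_000),
    (date(2026, 4, 2), "Cowork", "Claude Sonnet 4.6", 900),
]


def monthly_breakdown(rows, start: date, end: date) -> dict:
    """Sum cost per (product, model) for the period from start to end."""
    totals = defaultdict(int)
    for day, product, model, cents in rows:
        if start <= day <= end:
            totals[(product, model)] += cents
    return dict(totals)


march = monthly_breakdown(records, date(2026, 3, 1), date(2026, 3, 31))
print(sum(march.values()))  # prints 23500; the April record falls outside this period
```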
Payment methods
On sales-assisted Enterprise plans, invoices aren’t charged automatically to a saved card. Each invoice, including your seat invoice and each monthly usage invoice, is emailed to your organization’s billing contact with a secure payment link. The payment terms are shown on the invoice.
You can pay by bank transfer (ACH or wire) or by credit card. Invoices of $50,000 or more can only be paid by bank transfer. The credit card option won’t appear on the payment page for invoices at or above this amount.
To have future invoices charged automatically to a card, contact your Anthropic account manager, who will arrange it with our billing team. With automatic payment, your card is charged on the invoice date instead of at the end of your payment term. You can’t set this up in Organization settings > Billing because those payment method settings only apply to self-serve Enterprise plans.
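The payment rules above can be sketched as two small checks: which methods appear for a given invoice amount, and when payment happens. The function names are hypothetical and the 30-day term is only an example; your actual terms are shown on the invoice.

```python
from datetime import date, timedelta

CARD_CUTOFF_USD = 50_000  # invoices at or above this amount are bank transfer only


def payment_options(amount_usd: float) -> list:
    """List the payment methods offered for an invoice of this size."""
    options = ["ACH", "wire"]
    if amount_usd < CARD_CUTOFF_USD:
        options.append("credit card")
    return options


def payment_date(invoice_date: date, term_days: int, autopay: bool) -> date:
    """Invoice date with automatic payment, otherwise the end of the payment term."""
    if autopay:
        return invoice_date
    return invoice_date + timedelta(days=term_days)


print(payment_options(50_000))  # prints ['ACH', 'wire']
# Hypothetical 30-day payment term.
print(payment_date(date(2026, 3, 1), 30, autopay=False))  # prints 2026-03-31
print(payment_date(date(2026, 3, 1), 30, autopay=True))   # prints 2026-03-01
```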
PO number and invoice recipients
You can change the purchase order (PO) number and invoice recipients in Organization settings > Billing. You need to be an Owner or Primary Owner, or have a custom role with the Billing permission set to "Can manage". Changes apply to invoices issued afterward.
If these details are read-only for you, ask an owner or your Anthropic account manager to change them. Plans billed through AWS Marketplace don't have these settings.
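The eligibility rule for these settings can be summarized in a minimal sketch. The function and the "custom" role label are hypothetical, and the sketch assumes role and billing channel are the only factors.

```python
from typing import Optional


def can_edit_invoice_details(
    role: str,
    billing_permission: Optional[str] = None,
    aws_marketplace: bool = False,
) -> bool:
    """Hypothetical check for editing the PO number and invoice recipients."""
    if aws_marketplace:
        return False  # these settings don't exist for AWS Marketplace plans
    if role in {"Owner", "Primary Owner"}:
        return True
    # "custom" is an assumed label for any custom role.
    return role == "custom" and billing_permission == "Can manage"


print(can_edit_invoice_details("custom", "Can manage"))         # True
print(can_edit_invoice_details("Owner", aws_marketplace=True))  # False
```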
How usage works across your team
Enterprise seats don't come with an individual token allowance. All usage across your organization is billed together at API rates, regardless of who consumed it.
What this looks like in practice depends on your plan type:
Self-serve Enterprise
Everyone's usage draws from the same credit balance. One person's heavy usage depletes credits faster for everyone, so monitoring and spend limits matter here. When the balance hits zero, usage stops for the whole organization until an Owner, Primary Owner, or custom role with the Billing permission set to "Can manage" purchases more.
Sales-assisted Enterprise
There's no balance to deplete. Everyone's usage is metered and added to the same monthly invoice. One person's heavy usage doesn't block anyone else; it just increases the invoice total. If you want a ceiling, set spend limits.
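To compare the two plan types side by side, this sketch runs the same requests through each model. The users, dollar amounts, and simulate function are hypothetical, and it assumes no spend limits are set.

```python
from typing import Optional


def simulate(events, prepaid_balance: Optional[int] = None):
    """Return (total used, blocked users). None means billed in arrears, no balance."""
    used, blocked = 0, []
    for user, cost in events:
        if prepaid_balance is not None and used >= prepaid_balance:
            blocked.append(user)  # shared credits are gone
        else:
            used += cost
    return used, blocked


# Hypothetical requests in dollars; "ana" is the heavy user.
events = [("ana", 90), ("ben", 10), ("cy", 5)]
print(simulate(events, prepaid_balance=100))  # self-serve: prints (100, ['cy'])
print(simulate(events))                       # sales-assisted: prints (105, [])
```

In the self-serve run, one person's heavy usage leaves a teammate blocked. In the sales-assisted run, nobody is blocked and the invoice is larger.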
Spend limits
Owners, Primary Owners, and custom roles with the Billing permission set to "Can manage" can set spend limits to manage your organization's consumption. This applies to both self-serve and sales-assisted plans.
To configure spend limits, navigate to Organization settings > Usage.
You can set limits at two levels:
Organization level: Maximum spend for all usage across your organization.
Individual level: Maximum spend for a specific user.
These limits work hierarchically: a user can't exceed their individual limit or the organization limit, so whichever is lower applies.
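One way to read this hierarchy is as remaining headroom: a user can keep spending only up to the smaller of what's left under each limit. This is a minimal sketch under that reading, with a hypothetical function name and dollar amounts.

```python
def headroom(user_limit: int, user_spent: int, org_limit: int, org_spent: int) -> int:
    """How much more this user could spend, assuming both limits apply at once."""
    user_left = user_limit - user_spent
    org_left = org_limit - org_spent  # org_spent covers all users combined
    return max(0, min(user_left, org_left))


# Hypothetical: the user has $400 left, but the organization has only $200 left.
print(headroom(500, 100, 10_000, 9_800))  # prints 200
```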
On self-serve plans, spend limits work alongside your credit balance. If a user hits their individual limit or the organization limit, their usage will stop even if credits remain. Owners can adjust limits at any time.
On sales-assisted plans, spend limits cap usage. If a limit is reached, usage stops until the next billing period begins or an owner raises the limit.
Owners can set limits to "unlimited," but consumption is still billed. You can't disable billing for usage because usage-based pricing is a core part of the Enterprise plan.
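Putting limits and credits together, the sketch below reports why a user's usage might stop on each plan type. The function, the plan labels, the order of the checks, and the use of None for "unlimited" are all assumptions for illustration.

```python
from typing import Optional


def block_reason(
    plan: str,  # hypothetical labels: "self-serve" or "sales-assisted"
    user_spent: int,
    org_spent: int,
    user_limit: Optional[int] = None,  # None stands for "unlimited"
    org_limit: Optional[int] = None,
    credits_left: int = 0,
) -> Optional[str]:
    """Return why usage is stopped, or None if it can continue."""
    if user_limit is not None and user_spent >= user_limit:
        return "individual limit"
    if org_limit is not None and org_spent >= org_limit:
        return "organization limit"
    # Only self-serve plans have a credit balance that can run out.
    if plan == "self-serve" and credits_left <= 0:
        return "out of credits"
    return None


# A limit stops usage even though credits remain.
print(block_reason("self-serve", 200, 900, user_limit=200, credits_left=500))
# prints individual limit

# Unlimited on a sales-assisted plan: not blocked, but still billed.
print(block_reason("sales-assisted", 5_000, 20_000))  # prints None
```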
Monitoring usage and spend
You can track your organization's usage and spending in a few places:
Organization settings > Usage
View month-to-date spending for each member, current spend limit status, and credit balance (self-serve plans).
At the top of this page, the Blocked by a spend limit section shows how often members reach their spend limits. This section is built for usage-based Enterprise plans. Organizations without usage-based seats see only how many members are blocked or near their limit right now.
The section starts with three metrics:
Blocked right now: the number of users currently locked out because they've reached a spend limit. Click this to see who they are.
Near their limit: the number of users approaching their spend limit.
Member-days lost this month: total days of blocked usage across your organization this month, compared to the same day last month.
Below these metrics, a chart shows this month's time at limit per active seat, both for all members and for your power users (top 10% by spend). It's plotted against prior months, with a forecast of where this month is headed. The chart also calls out which group or limit type accounts for the most time at limit, so you can quickly see where limits are working as intended and where your most engaged users may need more headroom.
You can adjust limits from the same page, including raising a seat type's default or increasing the limits of the members who reached it.
Note: If a user’s extra-usage spend limit is set to $0, extra usage is turned off for them entirely. They can appear in the "Blocked right now" count, but their time isn't counted as time lost to a spend limit. The member-days figure and the chart include only members whose limit is above $0 and who reached their limit.
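This note explains why the blocked count and the member-days figure can seem out of step. A minimal sketch of the difference follows, assuming a hypothetical Member record, made-up data, and whole-day counting.

```python
from dataclasses import dataclass


@dataclass
class Member:
    """Hypothetical record; not an actual export format."""

    name: str
    limit_usd: int
    blocked_now: bool
    days_blocked: int  # assumes whole days this month


members = [
    Member("ana", 50, True, 3),
    Member("ben", 0, True, 12),   # $0 limit: extra usage is turned off
    Member("cy", 200, False, 2),  # blocked earlier, unblocked now
]

# Members with a $0 limit can still show up as blocked.
blocked_right_now = sum(m.blocked_now for m in members)

# Member-days only include members whose limit is above $0.
member_days_lost = sum(m.days_blocked for m in members if m.limit_usd > 0)

print(blocked_right_now, member_days_lost)  # prints 2 5
```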
Monthly invoices
See your organization's usage for the billing period (sales-assisted plans).
Spend limit notifications
Get alerts when users or your organization approach configured spending thresholds.
What happens when usage stops
If usage stops on your Enterprise plan, here's how Owners, Primary Owners, and custom roles with the Billing permission set to "Can manage" can resume:
Self-serve plans: If credits run out, purchase additional credits. If a spend limit is reached, raise the limit. You can do both from Organization settings > Usage.
Sales-assisted plans: If a spend limit is reached, you can raise the limit, or usage will resume at the start of the next billing period. Contact your account manager with questions.
AWS Marketplace plans: If your organization is new, you may not be able to raise or remove the organization spend limit yet. You can still lower it. To request a higher limit, contact support: select your name, then "Help," then "Get help."
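The options above can be sketched as a simple lookup, which may help when writing an internal runbook. The function, labels, and limit_locked flag are hypothetical.

```python
def resume_options(plan: str, reason: str, limit_locked: bool = False) -> list:
    """Hypothetical lookup. reason is "credits" or "limit"."""
    if plan == "self-serve":
        return ["purchase credits"] if reason == "credits" else ["raise the limit"]
    if plan == "aws-marketplace" and limit_locked:
        # New organizations may not be able to raise the organization limit yet.
        return ["contact support for a higher limit"]
    options = ["raise the limit"]
    if plan == "sales-assisted":
        options.append("wait for the next billing period")
    return options


print(resume_options("self-serve", "credits"))  # prints ['purchase credits']
print(resume_options("aws-marketplace", "limit", limit_locked=True))
```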
Chat and Chat + Claude Code seats
Important: Chat and Chat + Claude Code are legacy seat types that are no longer available for new Enterprise contracts. This section only applies to organizations that were provisioned with these seat types before the transition to the single Enterprise seat. If you recently signed a new Enterprise contract, your plan uses the single Enterprise seat and the main sections of this article apply to you.
Some existing usage-based Enterprise organizations currently have two seat types with different pricing. If you see Chat and Chat + Claude Code seats in Organization settings > Organization and access, this section applies to you.
Seat fees are billed annually. Usage billing works as described in the Usage billing and payment methods section above: separately from seat fees, at API rates, and in arrears on sales-assisted plans.
Transition to the single Enterprise seat
At your next contract renewal, your plan will automatically transition to the single Enterprise seat model. When that happens, all users will move to the Enterprise seat, regardless of their current seat type. This seat includes Claude Code, Cowork, Chat, and more.
If you have questions about your upcoming renewal, reach out to your Anthropic contact or our Sales team.
Seat-based plans
Important: Standard and Premium are legacy seat types that are no longer available for new Enterprise contracts. This section only applies to organizations that were provisioned with these seat types before the transition to usage-based billing. If you recently signed a new Enterprise contract, the main sections of this article apply to you.
Some Enterprise organizations are on older seat-based plans with Standard and Premium seats. Unlike the usage-based billing described above, these plans charge a flat monthly fee per seat that includes a usage allowance.
If you see "Standard" and "Premium" seats in Organization settings > Organization and access, this section applies to you.
On seat-based plans, usage credits let team members keep working after they reach their seat's included limits. For details on how usage credits work and how they're billed on your plan, see Manage usage credits for Team and seat-based Enterprise plans.
Transitioning to usage-based Enterprise
At your next contract renewal, your plan will transition to the usage-based single Enterprise seat model described in this article. If you'd like to migrate before your renewal, reach out to your Anthropic contact or our Sales team.
Important: Before you move to the single Enterprise seat, review your organization, group, and individual spend limits in Organization settings > Usage. After the move, these limits count all usage, not just usage credits, so a low limit can quickly block your users. To learn more, see the Claude Enterprise seat type migration guide.
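To see why an existing limit can become too low, the sketch below flags users who are under their limit today but would reach it once all usage counts. The names and amounts are hypothetical, and it assumes you can estimate what each user's included usage would cost at API rates.

```python
# Hypothetical monthly figures in USD:
# (user, spend limit, usage credit spend, estimated API-rate cost of included usage)
users = [
    ("ana", 50, 20, 180),
    ("ben", 300, 0, 120),
]


def at_risk_after_move(rows) -> list:
    """Users under their limit now who would reach it once all usage counts."""
    flagged = []
    for name, limit, credit_spend, included_cost in rows:
        counted_before = credit_spend                 # only usage credits count
        counted_after = credit_spend + included_cost  # all usage counts
        if counted_before < limit <= counted_after:
            flagged.append(name)
    return flagged


print(at_risk_after_move(users))  # prints ['ana']
```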
