Designated Point of Contact for Users in the EU

Users in the EU can open a support inquiry from this page via the chat tool, which serves as our single point of contact for EU users under the Digital Services Act (DSA).

Follow these instructions to get support.

European Union Monthly Active Recipients

In accordance with our obligations under Article 24(2) of the DSA, Anthropic publishes information on the average ‘monthly active recipients’ of our online services in the European Union, calculated over a six-month period.

Anthropic has calculated its average monthly active recipients in the EU for the six-month period ending 31 October 2025 and has concluded that this figure falls well below the 45 million threshold set out in Article 33(1) of the DSA.

Anthropic will continue to monitor the number of average monthly active recipients of its services in the EU and will publish updated information at least every six months.
