The Connectors Directory FAQ has moved to the Claude developer docs.

View the FAQ → · Partnership FAQ →

Related Articles

Use connectors to extend Claude's capabilities
Build custom connectors via remote MCP servers
When to use desktop and web connectors
Anthropic Software Directory Policy
Browse skills, connectors, and plugins in one directory