# How do usage and length limits work?

When working with Claude, you may encounter two types of limits: **usage limits** and **length limits**. Understanding how they differ can help you use Claude more effectively. For more information on your plan’s usage, refer to the following resources:

- **[Free Claude](https://support.claude.com/en/articles/8114491-getting-started-with-claude#h_57262af5ae)**

- **[Pro plan](https://support.claude.com/en/articles/8325606-what-is-the-pro-plan#h_62ccc00135)**

- **[Max plan](https://support.claude.com/en/articles/11049741-what-is-the-max-plan#h_cfd2904008)**

- **[Ultra plan](https://support.claude.com/en/articles/17154008)**

- **[Team plan](https://support.claude.com/en/articles/9266767-what-is-the-team-plan#h_b59203dff2)**

- **[Enterprise plan](https://support.claude.com/en/articles/9797531-what-is-the-enterprise-plan#h_8294bce903)**

## What are usage limits?

Usage limits control how much you can interact with Claude over a specific time period. Think of them as a "conversation budget" that determines how many messages you can send to Claude, or how long you can work with Claude Code, before you need to wait for your limit to reset. Paid plans have two types of usage limits: a five-hour session limit and weekly limits.

Several factors affect your usage, including the length and complexity of your conversations, the features you use, the Claude model you're chatting with, and the effort level you've selected. Usage allowances vary by subscription plan (Pro, Max, Ultra, Team, etc.), and paid plans offer higher limits.

Note that your usage across all Claude product surfaces (claude.ai, Claude Code, Claude Desktop) counts toward the same usage limit.
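As a rough illustration of a shared limit, the sketch below draws activity from every surface out of one pool. The allowance of 100, the per-activity costs, and the `remaining` helper are hypothetical; they don't reflect how usage is actually measured.

```python
# Hypothetical allowance in made-up units, not a real plan value.
ALLOWANCE = 100


def remaining(activity, allowance=ALLOWANCE):
    """Return what is left after summing costs from all surfaces (hypothetical helper)."""
    used = sum(cost for _surface, cost in activity)
    return max(allowance - used, 0)


# Hypothetical costs: the surface name doesn't matter, only the total does.
activity = [("claude.ai", 20), ("Claude Code", 50), ("Claude Desktop", 10)]
print(remaining(activity))  # 20
```

In this model, heavy use on one surface leaves less available on the others.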

Learn more about **[changing model, effort, and thinking settings](https://support.claude.com/en/articles/8664678)**.

### How does the five-hour limit work?

The five-hour limit controls how much you can use Claude within a five-hour period. The period starts when you send your first message, and your limit resets in full five hours later. If you reach the limit before then, you can use Claude again once it resets.
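The timing rule can be sketched as follows. This is a minimal model that assumes a new period begins with the first message you send after the previous reset; the `session_starts` helper and the sample times are hypothetical.

```python
from datetime import datetime, timedelta

SESSION_LENGTH = timedelta(hours=5)


def session_starts(message_times):
    """Return the start time of each five-hour period (hypothetical helper)."""
    starts = []
    for sent in sorted(message_times):
        # Assumption: a message sent at or after the reset opens a new period.
        if not starts or sent >= starts[-1] + SESSION_LENGTH:
            starts.append(sent)
    return starts


# Hypothetical messages sent at 09:00, 13:30, and 16:00.
day = datetime(2025, 1, 6)
messages = [
    day.replace(hour=9),
    day.replace(hour=13, minute=30),
    day.replace(hour=16),
]

for start in session_starts(messages):
    reset = start + SESSION_LENGTH
    print(f"starts {start:%H:%M}, resets {reset:%H:%M}")
# starts 09:00, resets 14:00
# starts 16:00, resets 21:00
```

Under this assumption, the 13:30 message falls inside the first period, while the 16:00 message starts a new one.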

You can see how much you've used and the time remaining under **Current session** in **[Settings > Usage](https://claude.ai/settings/usage)**.

Verified Ultra accounts don't have a five-hour limit. Learn more about **[verified Ultra accounts](https://support.claude.com/en/articles/17728952-what-is-the-ultra-plan#h_ff4fcea367)**.

### How do weekly limits work?

Weekly limits apply across all models, and some plans also have a separate weekly limit for Fable. Weekly limits reset at a fixed time each week that is assigned to your account. Your reset day and time stay the same regardless of when you start using Claude or when your subscription begins, and you receive your full weekly allowance each cycle. You can see your next reset time in **[Settings > Usage](https://claude.ai/settings/usage)**.
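To show how a fixed weekly reset differs from the five-hour limit, here is a minimal sketch that finds the next reset from an assigned day and hour. The Thursday 17:00 UTC slot and the `next_weekly_reset` helper are hypothetical; your actual reset time is the one shown in your settings.

```python
from datetime import datetime, timedelta, timezone


def next_weekly_reset(now, weekday, hour):
    """Return the next reset after `now` (hypothetical helper; Monday is 0)."""
    candidate = now.replace(hour=hour, minute=0, second=0, microsecond=0)
    candidate += timedelta(days=(weekday - now.weekday()) % 7)
    # If this week's slot has already passed, move to next week's.
    if candidate <= now:
        candidate += timedelta(days=7)
    return candidate


# Hypothetical assigned slot: Thursday (3) at 17:00 UTC.
monday = datetime(2025, 1, 6, 9, 0, tzinfo=timezone.utc)
thursday_evening = datetime(2025, 1, 9, 18, 0, tzinfo=timezone.utc)

print(f"{next_weekly_reset(monday, 3, 17):%Y-%m-%d %H:%M}")  # 2025-01-09 17:00
print(f"{next_weekly_reset(thursday_evening, 3, 17):%Y-%m-%d %H:%M}")  # 2025-01-16 17:00
```

The result depends only on the current time and the assigned slot, not on when you sent your first message.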

### Can usage limits change?

Yes. We may adjust usage limits at our discretion to manage capacity and ensure fair access for all users. For example, we may apply weekly and monthly caps, or limit usage of specific models and features. We don't guarantee uninterrupted service.

## How can I get unlimited usage?

How you can increase your usage depends on your plan:

- If you're on a Pro, Max, Ultra, Team, or seat-based Enterprise plan, see these articles for details about purchasing usage credits:

  - **[Manage usage credits for paid Claude plans](https://support.claude.com/en/articles/12429409-)**

  - **[Manage usage credits for Team and seat-based Enterprise plans](https://support.claude.com/en/articles/12005970-)**

- If your organization has a usage-based Enterprise plan, your usage is based on consumption. See this article for additional information: **[How am I billed for my Enterprise plan?](https://support.claude.com/en/articles/11526368-how-am-i-billed-for-my-enterprise-plan)**

For strategies to maximize your message allotment, see **[Usage limit best practices](https://support.claude.com/en/articles/9797557-usage-limit-best-practices)**.

## What are length limits?

Length limits relate to Claude's context window, which is the amount of information Claude can work with in a single chat. Think of the context window as Claude's working memory: it determines how much content Claude can process and remember at once.

**Note:** The context window size depends on which model you're using. On paid plans, the newest models support a context window of up to 1M tokens, while others support 500K or 200K tokens. A portion of the context window is always reserved for Claude's response, so the longest possible conversation is slightly shorter than the full window. For the current per-model breakdown, refer to **[How large is the context window on paid Claude plans?](https://support.claude.com/en/articles/8606394-how-large-is-the-context-window-on-paid-claude-plans)**

## Automatic context management

If you have code execution enabled, Claude automatically manages long conversations. When your conversation approaches the context window limit, Claude summarizes earlier messages to free up space so the conversation can continue. This lets you have longer, more natural conversations with fewer interruptions.

Your full chat history is preserved, so Claude can reference it even after summarization. During long conversations, you may occasionally see that Claude is "organizing its thoughts." This indicates that automatic context management is working.
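The general idea can be sketched as a working context that gets compacted while the full history is kept. This is not Claude's implementation: word counts stand in for tokens, `summarize` is a placeholder rather than a real summarizer, and all names and numbers are sample values.

```python
def count_tokens(messages):
    """Approximate tokens by counting words (for illustration)."""
    return sum(len(message.split()) for message in messages)


def summarize(messages):
    """Placeholder: a real system would condense the content itself."""
    return f"[{len(messages)} entries summarized]"


class Conversation:
    """Hypothetical model of a chat with a limited working context."""

    def __init__(self, compact_at, keep_recent=2):
        self.compact_at = compact_at
        self.keep_recent = keep_recent
        self.history = []  # Full record, never trimmed.
        self.context = []  # Working context, compacted near the limit.

    def add(self, message):
        self.history.append(message)
        self.context.append(message)
        near_limit = count_tokens(self.context) > self.compact_at
        if near_limit and len(self.context) > self.keep_recent:
            older = self.context[:-self.keep_recent]
            recent = self.context[-self.keep_recent:]
            self.context = [summarize(older)] + recent


chat = Conversation(compact_at=16)
for n in range(1, 5):
    chat.add(f"message {n} has five words")

print(len(chat.history))  # 4
print(chat.context[0])  # [2 entries summarized]
```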

Longer conversations that trigger automatic context management consume more of your usage limit. Try starting a new conversation if you're approaching your usage limit in a longer chat.
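One simplified way to see why a long chat can cost more is to assume that every turn processes the whole conversation so far. That assumption, the 500 tokens per turn, and the `tokens_processed` helper are hypothetical, and the sketch ignores summarization and any other factors that affect real usage.

```python
def tokens_processed(turns, tokens_per_turn):
    """Total tokens handled if turn k processes all k turns so far (assumption)."""
    return sum(k * tokens_per_turn for k in range(1, turns + 1))


# Hypothetical workload: 20 turns that each add 500 tokens.
one_long_chat = tokens_processed(20, 500)
two_short_chats = 2 * tokens_processed(10, 500)

print(f"{one_long_chat:,}")  # 105,000
print(f"{two_short_chats:,}")  # 55,000
```

Under this assumption, the total grows roughly with the square of the number of turns, so splitting the same work across two chats processes about half as many tokens.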

**Note:** **[Code execution must be enabled](https://support.claude.com/en/articles/12111783-create-and-edit-files-with-claude#h_1c99382190)** for automatic context management to work. In rare edge cases (such as a very large first message), you may still reach the context limit.

## How can I increase the size of Claude’s context window?

You can't increase the fixed context window size for your model and plan, but these strategies help you make the most of both your available context and your usage limits:

- **Use projects effectively:** Projects use retrieval-augmented generation (RAG), which lets Claude work with larger amounts of information more efficiently by loading only relevant content into the context window.

- **Shorten project instructions:** Keep your project instructions concise and focused on essential information. Claude performs best when you use project instructions for general context around your project, key guidelines, and Claude's role. Reserve task-specific instructions for the chat itself.

- **Remove unused project files:** Regularly clean up files you're no longer actively using in your projects.

- **Turn thinking off:** On models that offer a thinking toggle, turn it off when you don’t need Claude’s enhanced reasoning. On models where thinking is always on, such as Claude Opus 5.5 and Sonnet 5.5, choose a lower effort level instead.

- **Lower the effort level:** Choose a lower effort level for routine tasks that don't need Claude's most thorough responses. Higher effort uses more tokens.

- **Turn off tools you don't need:** Turn off apps you've connected when a conversation doesn't need them, and ask Claude not to search the web when you don't need current information.

**Note:** Tools and connectors are token-intensive, so managing them frees up space in your context window and helps your usage limits go further.
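The retrieval idea behind projects can be sketched as follows. This example uses simple keyword overlap as a stand-in for whatever ranking method projects actually use, and the sample content and function names are hypothetical.

```python
import re


def words(text):
    """Return the set of lowercase words in `text`."""
    return set(re.findall(r"[a-z0-9]+", text.lower()))


def retrieve(question, chunks, top_k=1):
    """Rank chunks by words shared with the question (stand-in for real retrieval)."""
    query = words(question)
    ranked = sorted(chunks, key=lambda chunk: len(query & words(chunk)), reverse=True)
    return ranked[:top_k]


# Hypothetical project content, split into small chunks.
chunks = [
    "Refunds are issued within 14 days of purchase.",
    "The office is closed on public holidays.",
    "Invoices are emailed on the first business day of each month.",
]

question = "When are invoices emailed?"
selected = retrieve(question, chunks)

# Only the selected chunk and the question would occupy the context window.
prompt = "\n".join(selected + [question])
print(selected[0])  # Invoices are emailed on the first business day of each month.
```

The unrelated chunks remain in the project but take up no context space for this question.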

## Key differences

The main distinction is that usage limits control *how much* you can use Claude across all your conversations, while length limits control *how long* any single conversation can become. Usage limits are about quantity over time, while length limits are about the depth and complexity of individual conversations.

If you hit your session limit or weekly limit, you can wait for it to reset or upgrade your plan. If you upgrade, your new plan’s limits apply right away. With usage credits enabled, your work continues on usage credits instead of stopping. If you hit a length limit, you can start a new conversation or use **[features like projects](https://support.claude.com/en/articles/9517075-what-are-projects)** to work with larger amounts of information more efficiently.
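These options can be summarized as a short decision sketch. The `options` helper and the labels `"session"`, `"weekly"`, and `"length"` are hypothetical names used only for illustration.

```python
def options(limit, credits_enabled=False):
    """List what you can do after hitting a limit (hypothetical helper and labels)."""
    if limit in ("session", "weekly"):
        if credits_enabled:
            # Work continues on usage credits instead of stopping.
            return ["continue on usage credits"]
        return ["wait for the reset", "upgrade your plan"]
    if limit == "length":
        return ["start a new conversation", "use a project"]
    raise ValueError(f"unknown limit type: {limit}")


print(options("weekly"))  # ['wait for the reset', 'upgrade your plan']
print(options("length"))  # ['start a new conversation', 'use a project']
```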