When to use desktop and web connectors

Claude can connect to your tools in two ways: through the web (remote connectors) or through the Claude Desktop app (desktop extensions). Most connectors are remote. Remote connectors are the default choice and work everywhere you use Claude.

Use a remote connector when

  • The tool is a cloud service you sign into (Slack, Notion, Linear, GitHub, your company's SaaS)

  • You want the connector available everywhere (web, mobile, Cowork, Desktop, and Claude Code)

  • You're connecting something from the Connectors Directory

Remote connectors work across all Claude surfaces: connect one once and it's available on each of them without extra setup.

Use a desktop extension when

  • The tool runs on your computer (local files, a database on localhost, a desktop application)

  • The tool needs OS-level access (filesystem, clipboard, local processes)

  • There's no cloud version to connect to

Desktop extensions run locally and are available only in Claude Desktop and Claude Code, not on web or mobile.
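
The two checklists above can be read as a single decision rule. Here's a minimal sketch of that rule, not anything Claude itself runs. The Tool class, its field names, and choose_connection are hypothetical, and the sketch assumes that any one desktop-extension condition is enough to override the remote default.

```python
from dataclasses import dataclass

# Surfaces as listed in this article.
ALL_SURFACES = ("web", "mobile", "Cowork", "Desktop", "Claude Code")
EXTENSION_SURFACES = ("Desktop", "Claude Code")


@dataclass
class Tool:
    """Hypothetical description of a tool you want to connect."""
    name: str
    runs_locally: bool = False       # local files, localhost database, desktop app
    needs_os_access: bool = False    # filesystem, clipboard, local processes
    has_cloud_version: bool = True   # a hosted service you can sign into


def choose_connection(tool: Tool) -> tuple[str, tuple[str, ...]]:
    """Hypothetical helper: return (connection type, surfaces where it works)."""
    # Assumption: any single local condition is enough to pick an extension.
    if tool.runs_locally or tool.needs_os_access or not tool.has_cloud_version:
        return "desktop extension", EXTENSION_SURFACES
    # Otherwise fall back to the default choice.
    return "remote connector", ALL_SURFACES


print(choose_connection(Tool("Notion")))
print(choose_connection(Tool("localhost database", runs_locally=True)))
```

If a tool has both a desktop app and a cloud service, describe the part you actually want Claude to reach.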

Plugins work with both

A plugin can bundle remote Model Context Protocol (MCP) servers, local MCP servers, or both. A plugin that references a remote MCP server is available everywhere once you add it. A plugin that references a local MCP server works in Cowork and Claude Code, but not in chat.

Quick guide

Your tool is…                         | Use                              | Available on
--------------------------------------|----------------------------------|---------------------
A cloud/SaaS product                  | Remote connector                 | All surfaces
In the Connectors Directory           | Remote connector                 | All surfaces
Running on your machine               | Desktop extension                | Desktop, Claude Code
A local file or folder                | Desktop extension                | Desktop, Claude Code
Something you built with a public URL | Remote connector (add as custom) | All surfaces
Something you built that runs locally | Desktop extension                | Desktop, Claude Code
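
For something you built yourself, the choice comes down to whether its address is public. The sketch below is one rough way to check, assuming a simple heuristic: localhost names, .local names, and non-global IP addresses count as local, and any other hostname counts as public. The function names and example URLs are hypothetical, and the check doesn't test whether the server is actually reachable.

```python
import ipaddress
from urllib.parse import urlparse


def looks_public(url: str) -> bool:
    """Hypothetical heuristic: does this URL appear to be publicly addressable?"""
    host = urlparse(url).hostname
    if not host:
        raise ValueError(f"no hostname in {url!r}")
    # Names that conventionally point at this machine or the local network.
    if host == "localhost" or host.endswith((".localhost", ".local")):
        return False
    try:
        # Loopback and private-range IP literals are not global.
        return ipaddress.ip_address(host).is_global
    except ValueError:
        # Assumption: any other DNS name is public (no lookup is performed).
        return True


def recommend(url: str) -> str:
    """Hypothetical helper: map the heuristic onto the two self-built cases."""
    if looks_public(url):
        return "Remote connector (add as custom)"
    return "Desktop extension"


print(recommend("https://mcp.example.com/mcp"))  # Remote connector (add as custom)
print(recommend("http://localhost:8000/mcp"))    # Desktop extension
```

An internal hostname that only resolves on a company network or VPN would fool this check, so treat a "public" result as a starting point.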

Get started

  • Browse and add remote connectors: Go to the connectors page or the Connectors Directory

  • Install a desktop extension: Open Claude Desktop → Settings → Desktop app → "Manage" next to Extensions (or Settings → Extensions in the older Settings layout)

  • Building your own? See the connector building docs for remote connectors or the MCPB guide for local ones.
