# Set up the Claude LTI in Canvas by Instructure

This article explains how to enable the Claude LTI integration in Canvas LMS. These steps are intended for Claude for Education administrators and Learning Management System (LMS) administrators.

## Creating Claude LTI Developer Key in Canvas

1. In Canvas, sign in as an administrator and navigate to **Admin -> Developer Keys**.

2. Click "+ Developer Key" then "+ LTI Key."

3. Enter the following:

  1. **Key Name:** Claude LTI

  2. **Description:** Enter a short description for the Canva LTI 1.3 app

  3. **Redirect URIs:** <https://claude.ai/lti/launch>

  4. **Title:** Claude LTI

  5. **Target Link URI:** <https://claude.ai/lti/launch>

  6. **OpenID Connect Initiation Url:** <https://claude.ai/api/lti/login>

  7. **JWK method:** <https://claude.ai/api/lti/keys>

4. Under **Additional Settings**, set **Privacy Level** to **Public**.

5. Under **Placements**, we recommend removing the default placements and adding "Course Navigation" and "Assignment Edit."

6. Click "Save."

7. Toggle the new key's state to **On**.

## Installing Claude LTI as an App

1. In Canvas, go to **Admin -> Settings -> Apps**.

2. Click "View App Configurations" then select "+ App."

3. For **Configuration Type**, select "By Client ID."

4. Enter the Client ID that Canvas generated when you saved your developer key (Step 6 under Creating Claude LTI Developer Key in Canvas). You can find it in **Admin -> Developer Keys**.

5. Click "Install" and refresh the course page.

![](https://downloads.intercomcdn.com/i/o/lupk8zyo/1611422430/c8e0875feac1f2c7cb033be74fc9/AD_4nXfLU_bui3EXcCjQ0qm70HD97neqjGayKeDer_t76utlci8gZSUjYRhw6ZSOlDdqSEcwXBzd_shAh7pQEJ-8OoE0O21DM5coOgxmO_WD5hlwiuwtS2iYXcTavhIRyQT5zKFWvfn3NA?expires=1795530600&amp;signature=6b31bcb2a5114dae3bdec689d74cb75c6268495f9c733f81f95a608de5211d9e&amp;req=dSYmF818n4VcWfMW1HO4zTEDa%2B4bmPOHEv2ojHLMylaFg13FWihvoUWsf3Bs%0APp8qyDKN6kArtw1PCCo%3D%0A)

## Turning on the Claude LTI Integration in Claude for Education Organization Settings

1. In Claude for Education, sign in as an administrator.

2. Navigate to **[Organization settings > Connectors](https://claude.ai/admin-settings/connectors)**.

3. Find **Canvas** and click "Enable."

4. In the settings modal that appears, enter the information required to enable the integration:

   1. **Canvas Domain**

   2. **Client ID** (found in Canvas under **Admin -> Developer Keys**)

   3. **Deployment ID** (found in Canvas under **Admin -> Settings -> Apps -> View App Configurations -> Claude LTI settings button -> Deployment ID**)

5. Click "Save Changes." The integration should now show as enabled.

## Questions

If you have questions about your Claude for Education account or the Claude LTI, contact your university’s administrator(s).