Who owns and manages the data of my Claude for Education account?

This article provides important information about the Claude for Education account you hold through your university’s Claude for Education partnership. It includes the details about data access and control that were shared with you when your account was set up.

This article is about Claude for Education (a commercial product). For more information about our other commercial products, such as Claude for Work and the Anthropic API, see here. For our consumer products, such as Claude Free, Pro, and Max (including when accounts on those plans use Claude Code), see here.

Default Settings and Account Management

Your university’s designated Primary Owner manages your Claude for Education account and all associated data.

On Claude for Education, the following capabilities are disabled by default:

  • Primary Owner Data Exports

  • Audit Log

  • Thumbs Feedback

These settings reflect Anthropic’s default approach to Claude for Education, but we understand that universities may have legitimate needs to access data. In these situations, the Primary Owner must contact Anthropic support to request that access be enabled.

The Primary Owner can request access to your user data through data exports, which may contain your conversations with Claude, uploaded files, and usage patterns. Primary Owners can also remove your access to the Claude for Education account if necessary.

Your organization determines which Claude services and features you can access in your Claude for Education account, and it may choose to limit certain functionality.

Governing Agreements

The use of your Claude for Education plan account is governed by the agreement between Anthropic and your university. Please contact your Claude for Education administrator for details of this agreement.

Anthropic’s Privacy Policy describes how we collect, use, and share personal information when we act as a data controller in providing the Claude services to your university. However, please note that the Anthropic Consumer Terms of Service and Privacy Policy do not apply to use of the Claude for Education plan where Anthropic acts as the data processor.

Organizational Policies

Your organization may have its own internal policies regarding usage of Claude for Education. Please refer to your university’s policies for guidance.

Questions

If you have any questions about your Claude for Education plan account, we encourage you to contact your university’s administrator(s).
