Use Claude’s chat search and memory to build on previous context

You can prompt Claude to search through your previous conversations to find and reference relevant information in new chats. Claude can also remember context from your chats and carry it into new conversations and Cowork tasks. This article explains how chat search and memory work, what Claude does and doesn't remember, how to review and edit what's saved, and how to turn these features on or off.


Search past chats with Claude

Searching past chats is available on paid plans (Pro, Max, Ultra, Team, and Enterprise) on the web, Claude Desktop, and the Claude Mobile apps.

You can prompt Claude to search your previous conversations for relevant information and reference specific details across sessions. Ask Claude to find what you discussed before, and it pulls that context into the current chat. These searches use Retrieval-Augmented Generation (RAG) and appear as tool calls in your conversations.
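
If RAG is new to you, here is a minimal sketch of the general idea: retrieve the most relevant past text, then hand it to the model alongside your question. It is not how Claude is built. The names Chat, search_past_chats, and build_prompt are hypothetical, and simple word overlap is swapped in for whatever ranking Claude actually uses.

```python
import re
from dataclasses import dataclass


@dataclass
class Chat:  # Hypothetical record, not a real Claude type
    title: str
    text: str


def words(text: str) -> set[str]:
    """Return the set of lowercase words in text."""
    return set(re.findall(r"[a-z0-9]+", text.lower()))


def search_past_chats(query: str, chats: list[Chat], limit: int = 2) -> list[Chat]:
    """Retrieval step (hypothetical): rank chats by words shared with the query."""
    query_words = words(query)
    # Assumption: word overlap stands in for the real ranking method
    scored = [(len(query_words & words(f"{c.title} {c.text}")), c) for c in chats]
    matches = [pair for pair in scored if pair[0] > 0]
    matches.sort(key=lambda pair: pair[0], reverse=True)
    return [chat for _, chat in matches[:limit]]


def build_prompt(question: str, chats: list[Chat]) -> str:
    """Augmentation step (hypothetical): place retrieved chats before the question."""
    retrieved = search_past_chats(question, chats)
    context = "\n".join(f"[{c.title}] {c.text}" for c in retrieved)
    return f"Past chats:\n{context}\n\nQuestion: {question}"


history = [
    Chat("Budget review", "Marketing budget capped for spring."),
    Chat("Trip ideas", "Hiking routes near Lisbon."),
]
prompt = build_prompt("What did we decide about the marketing budget?", history)
print(prompt)
```

Only the budget chat shares words with the question, so only that chat is added as context.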

What Claude can search

You can prompt Claude to search conversations within these boundaries:

  • All chats outside of projects.

  • Individual project conversations (searches are limited to within each specific project).

Claude is designed not to search chats in which it has used your linked accounts in Personal Finance.

Search and reference past chats

Once past chat search rolls out to your account, it's enabled by default. To use it, ask Claude about your previous conversations in your own words, for example:

  • "What did we discuss about [topic]?"

  • "Can you find our conversation about [subject]?"

  • "Let's continue where we left off with [project]."

When Claude searches your previous chats, the search appears in your current chat as a tool call.

Can I prevent Claude from searching my past chats?

Yes, navigate to Settings > Your Claude (or Settings > Memory in the older Settings layout) and switch the toggle next to Search and reference chats off.

Note: This setting also controls whether Claude Duet, a research preview for Pro, Max, and Ultra plans, can search your past chats. Learn more about getting started with Claude Duet.

Can I exclude a specific past chat from searches?

Incognito chats are available to all Claude users (Free, Pro, Max, Ultra, Team, and Enterprise plans). See Use incognito chats for more information.

When starting a new chat with Claude outside of a project, you'll see a ghost icon in the upper right corner of your screen.

Click the ghost icon to open an incognito chat, a temporary conversation that isn’t saved to your chat history. Claude won’t pull information from incognito chats when searching previous conversations.

Important: If you’re using an Enterprise or Team plan account, incognito chats are included in standard data exports and follow your organization's data retention policies. You can't search past chats if your organization uses customer-managed encryption keys on an Enterprise plan because conversation content is encrypted.
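
The search boundaries and exclusions above can be summarized as a filter. This is a minimal sketch, assuming that a chat outside a project searches only other chats outside projects. PastChat, searchable_chats, and their fields are hypothetical names, not part of any Claude API.

```python
from dataclasses import dataclass
from typing import Optional


@dataclass
class PastChat:  # Hypothetical record for illustration
    title: str
    project: Optional[str] = None  # None means the chat is outside any project
    incognito: bool = False
    used_linked_accounts: bool = False  # Personal Finance linked accounts


def searchable_chats(
    chats: list[PastChat],
    current_project: Optional[str],
    search_enabled: bool = True,
    customer_managed_keys: bool = False,
) -> list[PastChat]:
    """Return the chats a search could draw on (hypothetical helper)."""
    # Search is unavailable if the toggle is off or content uses customer-managed keys
    if not search_enabled or customer_managed_keys:
        return []
    return [
        chat
        for chat in chats
        # Assumption: search stays within the same project, or outside all projects
        if chat.project == current_project
        and not chat.incognito
        and not chat.used_linked_accounts
    ]


past = [
    PastChat("Resume tips"),
    PastChat("Private question", incognito=True),
    PastChat("Spending review", used_linked_accounts=True),
    PastChat("Launch plan", project="Website"),
]
print([c.title for c in searchable_chats(past, None)])       # ['Resume tips']
print([c.title for c in searchable_chats(past, "Website")])  # ['Launch plan']
```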


What is Claude's memory?

Claude can generate memory based on your chats. With memory, Claude doesn't start each chat from scratch: it builds an understanding of you and your work over time.

Memory is on by default for Free, Pro, Max, and Ultra plans on the web, Claude Desktop, and Claude Mobile (update to the latest version of the app).

On Team and Enterprise plans, owners control whether memory is available. In most organizations created on or after October 31, 2026 (Pacific Time), memory starts on for each member unless they've turned it off before with the same account. In older organizations, it's off for each member until they turn it on. For the exceptions, see Controls for Team and Enterprise plan owners.

Memory is shared between Chat and Claude Cowork when Cowork runs in the cloud; Cowork sessions that run locally on your computer don't use memory.

How does Claude’s memory work?

In addition to searching past chats, enabling Claude's memory feature adds several capabilities.

How Claude stores memory

Claude saves memory as a set of individual topics while you chat, rather than summarizing conversations after they end. If you mention that a deadline moved, Claude already knows the new date in your next conversation. Claude saves memories automatically, and you can also tell it to "remember this" to save something directly.
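
One way to picture topic-based memory is as a set of notes keyed by topic and updated mid-conversation. The sketch below is only an analogy: TopicMemory and its methods are hypothetical.

```python
class TopicMemory:  # Hypothetical class, not Claude's real storage
    def __init__(self) -> None:
        self.topics: dict[str, str] = {}

    def save(self, topic: str, note: str) -> None:
        """Write during the chat, with no end-of-conversation summary step."""
        self.topics[topic] = note

    def context_for_new_chat(self) -> list[str]:
        """Return the saved topics a new conversation would start with."""
        return [f"{topic}: {note}" for topic, note in sorted(self.topics.items())]


memory = TopicMemory()
memory.save("launch deadline", "moved to March 17")  # The deadline moved
print(memory.context_for_new_chat())  # ['launch deadline: moved to March 17']
```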

How Claude reviews your memory

From time to time, Claude reviews your memory in the background on Pro, Max, and Ultra plans. It links related notes, merges duplicates, and moves outdated lines under a History heading in the same note. It doesn't add new facts.
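
As a rough illustration of what such a review does to a single note, here is a minimal sketch. Duplicate and outdated lines are passed in already identified, and it leaves out linking related notes. The review_note function is hypothetical.

```python
def review_note(
    lines: list[str], duplicates: set[str], outdated: set[str]
) -> tuple[list[str], list[str]]:
    """Return (tidied note, removed lines). Hypothetical helper; adds no new facts."""
    current: list[str] = []
    history: list[str] = []
    removed: list[str] = []
    for line in lines:
        if line in duplicates:
            removed.append(line)
            continue
        # Outdated lines stay in the same note, under a History heading
        (history if line in outdated else current).append(line)
    note = current + (["History"] + history if history else [])
    return note, removed


note, removed = review_note(
    ["Works in Berlin", "Works in Paris", "works in paris"],
    duplicates={"works in paris"},
    outdated={"Works in Berlin"},
)
print(note)     # ['Works in Paris', 'History', 'Works in Berlin']
print(removed)  # ['works in paris']
```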

Lines it removes are kept for up to 30 days, during which they may be restored, and are then deleted. To ask for a restore, contact our support team within 14 days.

You can review and edit your memory any time in Settings. Pausing or resetting memory stops these background reviews, and any removed lines still being kept are usually deleted within a week.

As with other deleted data, copies can remain in our systems for up to 30 more days, or longer where the law or our safety policies require.
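
To see how these windows add up, here is a small date calculation. It assumes the 14-day and first 30-day windows both start on the day a line is removed, and it ignores the legal and safety exceptions. The removal_timeline function is hypothetical.

```python
from datetime import date, timedelta

RESTORE_REQUEST_DAYS = 14  # Window to contact support
KEPT_DAYS = 30             # Removed lines are kept for up to this long
RESIDUAL_DAYS = 30         # Copies can remain for up to this much longer


def removal_timeline(removed_on: date) -> dict[str, date]:
    """Return the latest dates for each stage (hypothetical helper)."""
    # Assumption: the restore and keep windows count from the removal date
    deleted_by = removed_on + timedelta(days=KEPT_DAYS)
    return {
        "request_restore_by": removed_on + timedelta(days=RESTORE_REQUEST_DAYS),
        "deleted_by": deleted_by,
        "copies_gone_by": deleted_by + timedelta(days=RESIDUAL_DAYS),
    }


timeline = removal_timeline(date(2025, 3, 1))
for stage, day in timeline.items():
    print(stage, day)
```

Under these assumptions, a line removed on March 1 would need a restore request by March 15, would be deleted by March 31, and could have copies remaining until April 30.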

Project memory

Each project has its own memory. While working in a project, Claude uses the project's memory alongside your memory from chats outside of projects, but not memory from other projects. New memory is saved to the project, and if you have memory turned on, Claude can reference it in chats outside of projects too. To keep a project's memory fully separate, turn off "Use account memory" under Memory on the project's page.
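
These sharing rules can be sketched as a lookup of which memory a chat can read. This is a minimal sketch, assuming memory is on and that turning off "Use account memory" blocks sharing in both directions. The readable_memory function and its parameters are hypothetical.

```python
from typing import Optional


def readable_memory(
    current_project: Optional[str],
    account_memory: list[str],
    project_memory: dict[str, list[str]],
    separate_projects: set[str],  # Projects with "Use account memory" turned off
) -> list[str]:
    """Return the notes a chat could draw on (hypothetical helper)."""
    if current_project is not None:
        # Inside a project: its own notes, never another project's notes
        notes = list(project_memory.get(current_project, []))
        if current_project not in separate_projects:
            notes += account_memory
        return notes
    # Outside projects: account notes plus notes from projects that aren't separate
    notes = list(account_memory)
    for name, project_notes in project_memory.items():
        # Assumption: a separate project shares nothing outward either
        if name not in separate_projects:
            notes += project_notes
    return notes


account = ["Prefers short answers"]
projects = {"Website": ["Launch in May"], "Hiring": ["Two open roles"]}
print(readable_memory("Website", account, projects, {"Hiring"}))
print(readable_memory(None, account, projects, {"Hiring"}))
```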

One memory across chat and Claude Cowork

What Claude remembers from your chats is available when you hand it a task in Cowork in the cloud, and what comes up in a Cowork task carries back to chat. For example, ask Cowork to draft an update for your manager, and it already knows who that is and how they like updates written.

Claude Duet, a research preview for Pro, Max, and Ultra plans, also uses and adds to your memory, so what Claude knows about you is there from your first message.

To run a single chat or Cowork task without memory, open a new chat, click the "+" menu, and turn off "Memory." Claude won't use or add to your memory in that chat or task, and your other chats and tasks aren't affected. The setting is locked when the chat or task starts and can't be changed later.

Note: Memory across Cowork and chat only works when Cowork runs in the cloud. It isn't available in Cowork sessions that run locally on your computer. Learn more about Cowork in the cloud.

Turn memory on or off for your account

Note: Members of Team and Enterprise plans can turn memory on or off for themselves unless it's turned off for their organization. On Enterprise plans, members whose role is set to Custom also need memory in one of their custom roles. For more information, see Controls for Team and Enterprise plan owners.

You can toggle Claude's memory on by navigating to Settings > Your Claude (or Settings > Memory in the older Settings layout) and turning on Generate memory from chats.

If you want to disable Claude’s memory, click the toggle and you'll see two options:

  • Pause memory: Claude keeps its existing memory, including sensitive topics if that setting is on, but won't use it or make new memories. Conversations you have while memory is paused won't be added to memory if you turn it back on. If you unpause memory, both your memory and sensitive topics memory will be on.

  • Reset memory: Permanently deletes all memories, including project memories. Once you select this option and click "Reset memory," the action can't be undone. If you turn memory back on, Claude starts from scratch without its previous memory.
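
The difference between pausing and resetting can be sketched as a small state model. AccountMemory and its methods are hypothetical, and the sketch leaves out sensitive topics and project memory for brevity.

```python
class AccountMemory:  # Hypothetical model, not a real Claude API
    def __init__(self) -> None:
        self.entries: list[str] = []
        self.active = True

    def remember(self, note: str) -> None:
        if self.active:  # Notes offered while inactive are dropped, not queued
            self.entries.append(note)

    def recall(self) -> list[str]:
        return list(self.entries) if self.active else []

    def pause(self) -> None:
        self.active = False  # Entries are kept

    def reset(self) -> None:
        self.entries.clear()  # Entries are permanently deleted
        self.active = False

    def turn_on(self) -> None:
        self.active = True


account_memory = AccountMemory()
account_memory.remember("Uses Python")
account_memory.pause()
account_memory.remember("Said while paused")
account_memory.turn_on()
after_pause = account_memory.recall()
account_memory.reset()
account_memory.turn_on()
after_reset = account_memory.recall()
print(after_pause, after_reset)  # ['Uses Python'] []
```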

Turn off memory for a single chat

Turning off memory for a single chat is available on the web, Claude Desktop, and the latest version of Claude Mobile.

You can leave memory on for your account and still turn it off for one chat. Claude won't use what it remembers about you in that chat, and nothing from the chat is saved to memory. Unlike an incognito chat, the chat stays in your chat history and Claude can still find it when searching past chats from your other conversations.

You need to turn memory off before you send the first message. Once the chat starts, the setting is locked, so you'll need to start a new chat to use a different setting.

On the web and Claude Desktop

  1. Start a new chat.

  2. Click "+" in the message box.

  3. Click "Memory" to turn it off for this chat.

  4. Send your first message.

After you send your first message, a crossed-out memory icon appears next to the chat title. Chats with memory on don't show an icon.

On Claude Mobile

  1. Start a new chat.

  2. Tap "+" next to the message box.

  3. Turn off the "Memory" switch and close the sheet. If you don't see the switch, tap “More” first.

  4. Send your first message.

After you send your first message, the switch stays visible in the "+" menu (under “More” in some versions) but locked, so you can check a chat's settings at any time.

This works the same way in projects. A chat started with memory off in a project doesn't use your memory or the project's memory. If you want to start the chat in voice mode, turn memory off first, then tap the voice button.

Note: This option only turns memory off. If memory is already off for your account or your organization, or your plan doesn't include it, you won't see "Memory" in the "+" menu. It doesn't appear in incognito chats either.
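
The per-chat behavior described above, where the option can only turn memory off and locks after the first message, might be modeled like this. It's a minimal sketch: ChatSession and its methods are hypothetical, and memory_available is an assumed single flag covering your account, organization, and plan.

```python
class ChatSession:  # Hypothetical model of one chat
    def __init__(self, memory_available: bool, incognito: bool = False) -> None:
        # Assumption: one flag covers account, organization, and plan settings
        self.shows_memory_option = memory_available and not incognito
        self.memory_on = self.shows_memory_option
        self.started = False

    def turn_memory_off(self) -> None:
        if not self.shows_memory_option:
            raise RuntimeError("Memory option isn't shown for this chat")
        if self.started:
            raise RuntimeError("Setting is locked; start a new chat")
        self.memory_on = False

    def send_first_message(self) -> None:
        self.started = True  # Locks the memory setting


chat = ChatSession(memory_available=True)
chat.turn_memory_off()
chat.send_first_message()
print(chat.memory_on)  # False
```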

What Claude remembers

Claude remembers the everyday context that helps it work with you, such as:

  • Your role, projects, and professional context

  • The people and places in your work and life

  • Communication preferences and working style

  • Technical preferences and coding style

  • Project details and ongoing work

We apply safeguards to memory and run evaluations on it to help keep users safe.

Sensitive topics in memory

By default, Claude doesn't store personal or sensitive topics, such as your health, race, ethnicity, religious beliefs, politics, gender identity, and similar areas.

If these are topics you'd rather not keep re-explaining, you can choose to include them. Turn on Include sensitive topics in memory in Settings > Your Claude (or Settings > Memory in the older Settings layout). You can also turn it on from the one-time notice Claude shows in chat the first time it declines to save a memory because it referenced a sensitive topic.

Once the setting is on:

  • Claude saves sensitive topics going forward. Anything from before you turned it on isn't saved retroactively.

  • Each time Claude saves something on one of these topics, a notice appears above the message box so you can review it or update your settings.

    • If you’re using Claude for iOS or Android, this notice only appears on the latest version of the mobile app. On an older version of the app, you won't see this notice, and Claude won't save the sensitive topic to its memory.

If you decline the notice, or turn the setting off later, Claude removes any sensitive items already saved to memory.

Important: Some information is never saved to memory, even if you ask. This includes government ID numbers, criminal history, financial account numbers, and immigration status. Claude will let you know when it can't save something for this reason.
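
Taken together, these rules act like an ordered check. The sketch below assumes the topic's category is already known and lists only the examples named in this article, which aren't exhaustive. The save_decision function and its return values are hypothetical.

```python
# Assumption: only the examples named in this article; the real lists are broader
NEVER_SAVED = {
    "government ID numbers",
    "criminal history",
    "financial account numbers",
    "immigration status",
}
SENSITIVE = {
    "health", "race", "ethnicity", "religious beliefs", "politics", "gender identity",
}


def save_decision(
    category: str, sensitive_on: bool, outdated_mobile_app: bool = False
) -> str:
    """Return what happens to a memory in this category (hypothetical helper)."""
    if category in NEVER_SAVED:
        return "not saved"  # Applies even if you ask or have opted in
    if category in SENSITIVE:
        if not sensitive_on or outdated_mobile_app:
            return "not saved"
        return "saved with notice"
    return "saved"


print(save_decision("health", sensitive_on=True))            # saved with notice
print(save_decision("criminal history", sensitive_on=True))  # not saved
```

The never-saved check comes first because turning on sensitive topics doesn't override it.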

What Claude doesn't remember

Incognito chats

Incognito chats are available to all Claude users (Free, Pro, Max, Ultra, Team, and Enterprise plans).

When you start a chat with Claude outside of a project, you'll see a ghost icon in the upper right corner of your screen. Click it to start an incognito chat. Incognito chats aren’t saved to Claude’s memory or your chat history. Close the incognito chat when you’re ready for Claude to start remembering your conversations again.

Chats with memory turned off

If you turn off memory in the “+” menu when you start a new chat, Claude doesn't use memory in that chat, doesn’t search your past chats from it, and doesn’t save anything from it to memory. Unlike an incognito chat, the chat stays in your chat history.

Chats that used your linked accounts

Once Claude has used your linked accounts in Personal Finance in a chat, it's designed not to save anything from that chat to memory or search that chat later. Learn more in Use Personal Finance in Claude.
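
To compare these chat types side by side, here is a minimal sketch based on the descriptions in this article. ChatTraits and CHAT_TYPES are hypothetical names.

```python
from typing import NamedTuple


class ChatTraits(NamedTuple):  # Hypothetical summary record
    can_add_to_memory: bool
    searchable_later: bool


CHAT_TYPES = {
    "regular": ChatTraits(True, True),
    "incognito": ChatTraits(False, False),
    "memory off": ChatTraits(False, True),
    "used linked accounts": ChatTraits(False, False),
}

# Chat types that never add to memory but can still be found by a later search
findable = [
    name
    for name, traits in CHAT_TYPES.items()
    if traits.searchable_later and not traits.can_add_to_memory
]
print(findable)  # ['memory off']
```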


Data retention and privacy

  • Claude updates memory as you chat.

  • When a conversation is deleted, including under a retention period, memory entries generated from it aren’t removed, but you can delete individual memories while memory is on.

  • Your saved memory is included in data exports.

  • Enterprise data retention policies apply to chat search and incognito chats.

Important: If your organization has set a custom data retention period that covers chats, it also applies to your memory, except project memory, while the new unified Claude experience is on for your organization. A memory entry that hasn’t been updated for longer than that period is deleted, and parts of an entry can be removed while the rest stays. This includes entries saved before the period was set, and it still applies while your memory is paused. Project memory is deleted when the project is deleted. As with chat, we may retain content flagged by our trust and safety systems or as required by law.
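
The custom retention rule above can be sketched as an age check on each entry's last update. This minimal sketch assumes whole entries expire at once (it doesn't model partial removal) and skips the trust and safety and legal exceptions. Entry and expired_entries are hypothetical names.

```python
from dataclasses import dataclass
from datetime import date
from typing import Optional


@dataclass
class Entry:  # Hypothetical memory entry
    text: str
    last_updated: date
    is_project_memory: bool = False


def expired_entries(
    entries: list[Entry],
    today: date,
    retention_days: Optional[int],  # None means no custom period covering chats
    unified_experience_on: bool,
) -> list[Entry]:
    """Return entries the retention period would delete (hypothetical helper)."""
    if retention_days is None or not unified_experience_on:
        return []
    return [
        entry
        for entry in entries
        if not entry.is_project_memory  # Project memory is excluded
        # Assumption: the whole entry expires based on its last update
        and (today - entry.last_updated).days > retention_days
    ]


saved = [
    Entry("Old note", date(2025, 1, 1)),
    Entry("Recent note", date(2025, 5, 20)),
    Entry("Old project note", date(2025, 1, 1), is_project_memory=True),
]
expired = expired_entries(saved, date(2025, 6, 1), 90, True)
print([entry.text for entry in expired])  # ['Old note']
```

There's no check for paused memory because the period still applies while memory is paused.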


User controls and visibility

You have several mechanisms for managing and overseeing Claude's memory.

View and manage your memory

See exactly what Claude remembers about you in Settings > Your Claude by selecting "Manage" next to Your memory (or in Settings > Memory in the older Settings layout). Everything Claude remembers is listed under Topics. Select any topic to read it, then use the edit icon to change it or select "Delete" to remove it. Fix something in one topic and the change applies to every conversation from then on.

You can also update memory directly from a chat. Tell Claude what you'd like it to remember, change, or forget, and the update applies to your next conversation.

Past chat citations

When Claude references previous conversations through search, you'll see citations linking back to the original chats, along with the option to delete specific conversations.

Toggle search past chats and memory on/off

You maintain control over Claude’s ability to search past chats and use memory. You can turn these features on and off again when needed in Settings > Your Claude (or Settings > Memory in the older Settings layout), or turn memory off for a single chat or task from the "+" menu before you send the first message.

Importing your memory from other AI tools

You can transfer your memory between Claude and other AI services by importing memories from other AI assistants or exporting your Claude memory for backup or migration. This feature is experimental and still in active development. For best practices, see Importing and exporting your memory from Claude.


Controls for Team and Enterprise plan owners

Memory and sensitive topics are two separate controls for your organization. Owners control whether memory is available.

In organizations created on or after October 31, 2026 (Pacific Time), memory starts on for each member unless they've turned it off before with the same account, and they can turn it off at any time. In older organizations, it's off for each member until they turn it on. If your organization was upgraded from another plan, what counts is when it was first created, not the date of the upgrade.

In HIPAA-enabled organizations, organizations on Claude's government platforms, and Claude for Teachers organizations, memory doesn't start on. Each member can check their own setting in Settings > Your Claude (see Turn memory on or off for your account).
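
The default for a member can be sketched as a short check. This assumes memory is available for the organization and that the creation date is already expressed in Pacific Time. The memory_starts_on function and the organization type labels are hypothetical.

```python
from datetime import date

CUTOFF = date(2026, 10, 31)
EXCEPTIONS = {"hipaa", "government", "teachers"}  # Hypothetical labels


def memory_starts_on(
    first_created: date,  # Assumption: original creation date, in Pacific Time
    org_type: str,
    turned_off_before: bool,
) -> bool:
    """Return True if memory starts on for a member (hypothetical helper)."""
    if org_type in EXCEPTIONS or turned_off_before:
        return False
    # The upgrade date is deliberately not an input
    return first_created >= CUTOFF


print(memory_starts_on(date(2026, 10, 31), "standard", False))  # True
print(memory_starts_on(date(2026, 10, 30), "standard", False))  # False
```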

Organization-level memory controls

Owners and Primary Owners can turn memory on or off for the organization in Organization settings > Capabilities. This organization-wide setting is on by default. While it's on, individual users manage their own memory settings. Owners can't turn memory on for individual users.

Enabling memory doesn't enable sensitive topics, and even if you allow sensitive topics for your organization, nothing in those categories is saved until each user opts in themselves. Once a user has opted in, they control their own sensitive memories: they can view and delete individual entries, or turn sensitive topics off to stop saving new ones. Owners can't view or edit a user’s individual memories.

When an owner turns memory off for the organization, Claude stops using and saving memory for all users, and users can’t turn it back on for themselves. This doesn’t apply to Claude products that have their own memory, like Claude Tag and Claude Science. Some projects also keep using their own project memory.

Important: Turning off memory at the organization level doesn’t delete existing memory entries. Claude can use them again if an owner turns memory back on. While memory is off, users can’t view or delete their entries in Settings.

If your organization has a custom data retention period that covers chats, it still applies while memory is off (see Data handling and compliance below).

The new memory experience isn’t available to organizations with HIPAA or public-sector agreements. Organizations with a custom data retention period that covers chats get it only when the new unified Claude experience is on.
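
The organization and member controls above layer on top of each other. Here is a minimal sketch of how they combine, leaving out custom roles, products with their own memory, and project memory. The effective_settings function and its parameters are hypothetical.

```python
def effective_settings(
    org_memory: bool,
    member_memory: bool,
    org_allows_sensitive: bool,
    member_sensitive: bool,
) -> dict[str, bool]:
    """Combine owner and member settings (hypothetical helper)."""
    # An owner can block memory for everyone but can't turn it on for a member
    memory = org_memory and member_memory
    # Assumption: sensitive topics need memory, org permission, and member opt-in
    sensitive = memory and org_allows_sensitive and member_sensitive
    return {"memory": memory, "sensitive": sensitive}


print(effective_settings(True, True, True, False))
# {'memory': True, 'sensitive': False}
```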

Data handling and compliance

  • Memory entries are stored with encryption at rest. When a conversation is deleted, including under a retention period, memory entries generated from it aren’t removed, but members can delete individual memories while memory is on.

  • If your organization has a custom data retention period that covers chats, it also applies to current members’ memory, except project memory, while the new unified Claude experience is on for your organization. Project memory is deleted when the project is deleted, including under a data retention period that covers projects. For what custom data retention doesn’t cover, see “Data retention and deletion” in Set up and manage the new unified Claude experience.

  • Incognito chats don't contribute to memory and aren't visible in members' chat histories, but they remain available to owners through data export and are subject to your data retention policies (retained for at least 30 days for safety purposes).

Audit logging and data exports

  • Audit logging (Enterprise plans only): The system logs when owners turn org-level memory controls on or off. Standard conversation access logging applies to memory entries. Individual member memory edits aren't logged.

  • Data exports: Memory entries are included in standard conversation history exports. Turning memory off doesn't remove memory from data exports. Incognito chats are included in organizational data exports.


Information for legacy memory users

Important: We've introduced an improved experience for memory from chats. If you see Settings > Memory, or a Generate memory from chats setting in Settings > Your Claude in the updated Settings layout, you're using the new memory experience and the sections above apply to you. The sections below only apply to people who have the legacy memory experience and see Memory in Settings > Capabilities, or a Generate memory from chats setting in the updated Settings layout.

Search past chats with Claude

Searching past chats is available on paid plans (Pro, Max, Ultra, Team, and Enterprise) on the web, Claude Desktop, and the Claude Mobile apps.

You can prompt Claude to search your previous conversations for relevant information and reference specific details across sessions. Ask Claude to find what you discussed before, and it pulls that context into the current chat. These searches use Retrieval-Augmented Generation (RAG) and appear as tool calls in your conversations.

What Claude can search

You can prompt Claude to search conversations within these boundaries:

  • All chats outside of projects.

  • Individual project conversations (searches are limited to within each specific project).

Search and reference past chats

Once past chat search rolls out to your account, it's enabled by default. To use it, ask Claude about your previous conversations in your own words, for example:

  • "What did we discuss about [topic]?"

  • "Can you find our conversation about [subject]?"

  • "Let's continue where we left off with [project]."

When Claude searches your previous chats, the search appears in your current chat as a tool call.

Can I prevent Claude from searching my past chats?

Yes, navigate to Settings > Your Claude (or Settings > Capabilities in the older Settings layout) and find the Memory section. Switch the toggle next to “Search and reference chats” off.

Can I exclude a specific past chat from searches?

Incognito chats are available to all Claude users (Free, Pro, Max, Ultra, Team, and Enterprise plans). See Use incognito chats for more information.

When starting a new chat with Claude outside of a project, you'll see a ghost icon in the upper right corner of your screen.

Click the ghost icon to open an incognito chat, a temporary conversation that isn’t saved to your chat history. Claude won’t pull information from incognito chats when searching previous conversations.

Important: If you’re using an Enterprise or Team plan account, incognito chats are included in standard data exports and follow your organization's data retention policies. You can’t search past chats if your organization uses customer-managed encryption keys on an Enterprise plan because conversation content is encrypted.


What is Claude's memory?

A small number of Team and Enterprise organizations still use the legacy memory from chats experience. Memory applies to chats on the web, Claude Desktop, and Claude Mobile, and is not currently available for Cowork.

Claude can generate memory based on your chat history. With memory, Claude doesn't start each chat from scratch: it builds an understanding of you and your work over time.

How does Claude’s memory work?

In addition to searching past chats, enabling Claude’s memory feature adds several capabilities.

Memory summary

Claude will automatically summarize your conversations and create a synthesis of key insights across your chat history (not including chats in projects). This synthesis is updated every 24 hours and provides context for every new standalone conversation.

Project memory and summary

Each project has its own separate memory space and dedicated project summary, so the context within each of your projects is focused, relevant, and separate from other projects or non-project chats.
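
The legacy model described above can be pictured as separate buckets of chats that are summarized on a schedule. This minimal sketch only groups chats and checks the 24-hour interval; the summarization step itself is left out. The group_for_summary and refresh_due functions are hypothetical.

```python
from collections import defaultdict
from datetime import datetime, timedelta
from typing import Optional


def group_for_summary(
    chats: list[tuple[Optional[str], str]],  # (project or None, chat title)
) -> dict[Optional[str], list[str]]:
    """Keep each project's chats apart from standalone chats (hypothetical helper)."""
    groups: dict[Optional[str], list[str]] = defaultdict(list)
    for project, title in chats:
        groups[project].append(title)  # The None key feeds the main synthesis
    return dict(groups)


def refresh_due(last_run: datetime, now: datetime) -> bool:
    """Assumption: a refresh is due once 24 hours have passed since the last one."""
    return now - last_run >= timedelta(hours=24)


groups = group_for_summary([(None, "Resume tips"), ("Website", "Launch plan")])
print(groups)  # {None: ['Resume tips'], 'Website': ['Launch plan']}
```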

Enable Claude’s memory

Note: Members of Enterprise plans can only enable this feature individually when an Owner has enabled it for their organization. See Controls for Team and Enterprise plan owners for more information.

You can toggle Claude's memory on by navigating to Settings > Your Claude (or Settings > Capabilities in the older Settings layout).

If you want to disable Claude’s memory, click the toggle to see two options:

  • Pause memory: Claude keeps its existing memory but won’t use it or make new memories. Conversations you have while memory is paused won't be summarized into memory if you turn the feature back on.

  • Reset memory: Permanently deletes all memories, including project memories. Once you select this option and click “Reset memory,” the action can't be undone. If you turn memory back on, Claude starts from scratch without its previous memory.

Note: Turning memory off also hides your monthly recap. Learn more about the monthly recap.

What does Claude remember?

Claude focuses on work-related context that helps improve collaboration. You will see this information reflected in your memory or project summary:

  • Your role, projects, and professional context

  • Communication preferences and working style

  • Technical preferences and coding style

  • Project details and ongoing work

What Claude doesn't remember

Incognito chats

Incognito chats are available to all Claude users (Free, Pro, Max, Ultra, Team, and Enterprise plans).

When you start a chat with Claude outside of a project, you'll see a ghost icon in the upper right corner of your screen. Click it to start an incognito chat. Incognito chats aren’t saved to Claude’s memory or your chat history. Close the incognito chat when you’re ready for Claude to start remembering your conversations again.


Data retention and privacy

All memory will be retained in accordance with existing chat data retention policies.

  • Deleted conversations are removed from memory synthesis.

  • Claude’s memory is updated within 24 hours when conversations are created, modified, or deleted.

  • All memory data is included in data exports.

  • Enterprise data retention policies apply to chat search and incognito chats.


User controls and visibility

You have several mechanisms for managing and overseeing Claude's memory.

View and manage your memory summary

See exactly what Claude remembers about you by navigating to Settings > Your Claude and selecting "Manage" next to Your memory (or, in the older Settings layout, navigating to Settings > Capabilities and clicking "View and manage memory"). The Manage memory modal displays everything Claude remembers about you. You can ask Claude to edit the existing summary or tell it what you want it to remember. To add custom instructions to Claude’s memory, click the pencil icon in the lower left corner of the summary.

You can also update your memory summary directly from your chats. Tell Claude what you'd like it to remember, and it updates the summary without you leaving the conversation. These edits apply to your next conversation right away, so you don’t need to wait for the daily synthesis to run.

Past chat citations

When Claude references previous conversations through search, you'll see citations linking back to the original chats, along with the option to delete specific conversations.

Toggle search past chats and memory on/off

You maintain control over Claude’s ability to search past chats and use memory. You can turn these features off and on again when needed in Settings > Your Claude (or Settings > Capabilities in the older Settings layout).

Importing your memory from other AI tools

You can transfer your memory between Claude and other AI services by importing memories from other AI assistants or exporting your Claude memory for backup or migration. This feature is experimental and still in active development. For best practices, see Importing and exporting your memory from Claude.


Controls for Team and Enterprise plan owners

Team and Enterprise plan Owners and Primary Owners have specific controls for managing memory features across their organizations.

Organization-level memory controls

The organization-wide Generate memory from chat history toggle is enabled by default. When enabled, individual users can manage their own memory settings. Owners can disable the memory summary feature for their entire organization in Organization settings > Capabilities. When an owner disables it, Claude stops using and generating memory for all users, and individual users cannot turn it back on for themselves. This does not apply to Claude products that have their own memory, like Claude Tag and Claude Science.

Important: Disabling Claude’s memory at the organization level does not delete existing memory synthesis data. Claude can use it again if an owner re-enables memory.

Data handling and compliance

  • Chat summaries are stored alongside conversation data and follow your organization's existing data retention policies. When a conversation is deleted, its summary is also deleted.

  • Memory synthesis is stored with encryption at rest and is tied to underlying conversations. As conversations are deleted, or expire under a custom data retention period on Enterprise plans, the synthesis updates accordingly.

  • Incognito chats don't contribute to memory and aren't visible in users' chat histories, but they remain available to owners through data export features and are subject to your existing data retention policies (retained for at least 30 days for safety purposes).

Audit logging and data exports

  • Audit logging (Enterprise plans only): The system logs when org-level memory toggles are enabled or disabled by owners. Standard conversation access logging applies to memory synthesis. Individual user memory edits are not logged.

  • Data exports: Memory synthesis and chat summaries are included in standard conversation history exports. Turning memory off doesn't remove memory from data exports. Incognito chats are included in organizational data exports. All exported chat summaries remain tied to their source conversations.

Important: All memory will be retained and exportable by admins in accordance with your organization's data retention policies.
