Why am I being asked to verify my payment method?
