How to update Claude for iOS

If you aren’t seeing the latest features in Claude for iOS, you may need to update the app manually by following these instructions from Apple:

  1. Open the App Store.

  2. Tap the "My Account" button or your photo at the top of the screen.

  3. Scroll down to see pending updates.

  4. Tap "Update" next to Claude for iOS to install the newest version.

Note: If you use Claude for Intune (the managed version of Claude for iOS for Enterprise plans) and your organization installed it through Intune, your IT team controls when it updates. See Set up Claude for Intune for details.
