How to update Claude for Android

If you aren’t seeing the latest features on Claude for Android, you may need to update your mobile app manually by following these instructions from Google:

  1. Open the Google Play Store app.

  2. At the top right, tap the profile icon.

  3. Tap “Manage apps & device.”

  4. Under “Updates available,” tap “See details.”

  5. Tap “Update” next to Claude for Android.
