Use Claude Code with your Team or Enterprise plan

Updated over 3 weeks ago

What is Claude Code?

Claude Code is a command-line tool that gives you access to Claude models directly in your terminal, so you can delegate complex coding tasks while maintaining transparency and control.

Claude Code is included with every Team plan seat. Premium seats offer more usage for team members with heavier workloads. On new and self-serve Enterprise plans, Claude Code is included with the single Enterprise seat type. On older Enterprise plans, Claude Code is available on Chat + Claude Code seats (usage-based billing) and Premium seats (seat-based billing).

With a Team or Enterprise plan, one subscription gives you access to Claude on the web, desktop, and mobile apps, plus Claude Code in your terminal.

Why use Claude and Claude Code?

Combine two powerful AI products in one unified subscription:

  • Use Claude for writing, research, analysis, and collaboration across teams.

  • Use Claude Code for terminal-based coding workflows and development tasks.


Connect Claude Code to your Team or Enterprise plan

Step 1: Confirm Claude Code access (Enterprise plans only)

If your organization is on a new or self-serve Enterprise plan, Claude Code is already included with every Enterprise seat and no additional purchase is needed. Proceed to Step 2.

Note: If your organization has a HIPAA-ready Enterprise plan, Claude Code is included in your seat but is not covered under the HIPAA-ready offering. See HIPAA-ready Enterprise plans for details.

If your organization is on an older Enterprise plan with Chat and Chat + Claude Code seats, or Standard and Premium seats, make sure your seat type includes Claude Code. Owners can purchase or reassign Chat + Claude Code or Premium seats in Organization settings > Organization. See Purchasing and managing seats on Enterprise plans for details.
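
The seat rules in this step can be summarized as a small lookup. This is a minimal sketch, not an official tool: the function name and the plan and seat labels are hypothetical, and it assumes that Chat and Standard seats on older plans do not include Claude Code.

```shell
# Hypothetical helper: the function name and labels are illustrative only.
# Usage: enterprise_seat_has_claude_code PLAN SEAT
enterprise_seat_has_claude_code() {
  case "$1:$2" in
    # New and self-serve plans: the single Enterprise seat includes Claude Code.
    new:enterprise | self-serve:enterprise) echo "yes" ;;
    # Older plans: these two seat types include Claude Code.
    older:chat-plus-code | older:premium) echo "yes" ;;
    # Assumption: these older seat types do not include Claude Code.
    older:chat | older:standard) echo "no" ;;
    # Any other combination is reported as an error.
    *) echo "unknown plan or seat: $1 $2" >&2; return 1 ;;
  esac
}

enterprise_seat_has_claude_code self-serve enterprise  # prints yes
enterprise_seat_has_claude_code older chat             # prints no
```

A result of "no" means an Owner would need to purchase or reassign a seat for you.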

Step 2: Download and install Claude Code

Note: If you already have Claude Code installed on your computer, proceed to Step 3.

Once you've confirmed you have access, follow the installation instructions for your environment in our Claude Code Docs.
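
If you're not sure whether Claude Code is already installed, one way to check is to look for the claude command in your shell. This is a minimal sketch, assuming a POSIX shell and that an existing installation puts claude on your PATH. The function name next_setup_step is hypothetical.

```shell
# Hypothetical helper: reports which setup step comes next.
# Assumption: an installed copy of Claude Code is reachable as "claude" on PATH.
next_setup_step() {
  # command -v succeeds only if the shell can resolve the name.
  if command -v claude >/dev/null 2>&1; then
    echo "Step 3: authenticate"
  else
    echo "Step 2: install Claude Code"
  fi
}

next_setup_step
```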

Step 3: Authenticate with the Team or Enterprise account

  1. Type claude in your terminal window to start a Claude Code session.

  2. When prompted during setup or first use, select a login method.

    1. If you're already logged in to Claude Code via a different account, run /login to select a different login method.

  3. Select “Claude account with subscription” to be routed to an OAuth prompt.

  4. Select your Team or Enterprise plan and click “Authorize.”

  5. Your premium seat subscription will be linked to Claude Code.
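
Only the first of these steps happens at the shell prompt; /login and the login choices happen after the session starts. The sketch here makes that split explicit by printing a reminder and then launching claude. The wrapper name start_claude_login is hypothetical, and it assumes claude is on your PATH.

```shell
# Hypothetical wrapper: prints the interactive steps, then starts a session.
# Assumption: "claude" is installed and reachable on PATH.
start_claude_login() {
  # You perform these actions interactively after the session starts.
  printf '%s\n' \
    'If logged in with another account, type /login inside the session.' \
    'Select "Claude account with subscription".' \
    'Select your Team or Enterprise plan and click "Authorize".'
  # Start the Claude Code session.
  claude
}
```

After defining the function in your shell, run start_claude_login and follow the prompts.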

Having trouble using your Team or Enterprise account to access Claude Code?

If you don't see the option to authenticate with your preferred account, follow these steps to update Claude Code:

  1. Log out of your active session completely using the /logout command.

  2. Run claude update.

  3. Restart your terminal completely for the change to take effect.

  4. Run claude and select the account you want to use with Claude Code.
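
The update portion of these steps can be sketched as a short shell function, to be run after you have used /logout inside Claude Code and returned to the shell prompt. The name update_claude_code is hypothetical.

```shell
# Hypothetical helper: run it after /logout, from the shell prompt.
update_claude_code() {
  claude update
  # The restart is manual: close and reopen the terminal yourself.
  echo "Restart your terminal, then run claude."
}
```

The function stops at a reminder instead of relaunching claude, because the terminal needs a full restart first.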


What happens when you hit usage limits

If your organization is on a usage-based Enterprise plan (including self-serve Enterprise), there are no per-seat usage limits. You are billed for what you consume, at API rates. See How am I billed for my Enterprise plan? for details on how usage billing works.

If your organization is on a Team plan or a seat-based Enterprise plan, you can enable extra usage so team members can keep working with Claude and Claude Code after reaching their included usage limits. See Extra usage for Team and seat-based Enterprise plans for more information.
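
The two cases in this section can be sketched as a simple decision. The function name, plan labels, and on/off flag are hypothetical, and the sketch assumes that included limits apply as-is when extra usage is not enabled.

```shell
# Hypothetical helper: the name, labels, and flag are illustrative only.
# Usage: usage_limit_behavior PLAN [EXTRA_USAGE]   (EXTRA_USAGE is on or off)
usage_limit_behavior() {
  case "$1" in
    usage-based-enterprise | self-serve-enterprise)
      # No per-seat limits, so the extra usage flag is ignored.
      echo "no per-seat limit, billed at API rates" ;;
    team | seat-based-enterprise)
      # The flag defaults to off when it is not provided.
      if [ "${2:-off}" = "on" ]; then
        echo "continue with extra usage"
      else
        # Assumption: without extra usage, the included limit applies.
        echo "included limit applies"
      fi ;;
    *)
      echo "unknown plan: $1" >&2
      return 1 ;;
  esac
}

usage_limit_behavior team on                # prints continue with extra usage
usage_limit_behavior seat-based-enterprise  # prints included limit applies
```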
