Use Claude with iOS apps

Claude can now connect with your iOS device's system apps so you can take action directly from your conversations. When you chat with Claude, it can draft messages, emails, or calendar events, find locations, manage reminders, and analyze your health and fitness data, all through the apps on your device.

This feature is supported on all Claude plans, with the exceptions listed under Limitations. It works with iOS system apps and services (Messages, Mail, Calendar, Maps, Reminders, and Location Services), as well as compatible third-party apps. Health features are currently in beta, require a Pro, Max, or Ultra plan, and are available in the US only.

What can Claude do with iOS apps?

Claude can help you:

  • Draft and send messages through the Messages app or a third-party messaging app such as WhatsApp, Slack, or Messenger.

  • Compose emails that open, with the subject and content pre-filled, in the Mail app or another email app such as Gmail or Outlook.

  • Access your location to provide contextual suggestions for nearby places and services.

  • Display locations on maps and help you navigate to restaurants, stores, and other destinations.

  • Read and manage your calendar to check availability, create events, and schedule meetings.

  • Create and manage reminders to help you stay organized with tasks and lists.

  • Read and analyze your health data to help you understand fitness patterns, track progress toward goals, and visualize trends with native charts (Pro, Max, and Ultra plans only).

Limitations

  • Location: Members of Team or Enterprise plans can’t access the location tool at this time.

  • Calendar: Whether Claude can edit an event depends on whether you own it.

  • Reminders: Claude can create and edit items within existing lists, but it cannot create or edit the lists themselves.

  • Contacts: Claude does not have direct access to your contacts.

  • Health: Available in beta on Pro, Max, and Ultra plans only. Currently limited to users in the US. Claude can read health data but cannot write or modify entries in Apple Health.
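
The plan and region limits above can be summarized as a small rule check. This is a rough sketch, not code from the Claude app: the function name feature_available and the lowercase feature and plan labels are assumptions made for illustration.

```python
# Hypothetical labels that mirror the limitations listed in this article.
HEALTH_PLANS = {"pro", "max", "ultra"}
NO_LOCATION_PLANS = {"team", "enterprise"}


def feature_available(feature: str, plan: str, country: str) -> bool:
    """Hypothetical helper: can this plan use this feature in this country?"""
    plan = plan.lower()
    if feature == "health":
        # Health needs both an eligible plan and a US location.
        return plan in HEALTH_PLANS and country == "US"
    if feature == "location":
        # Team and Enterprise members can't use the location tool.
        return plan not in NO_LOCATION_PLANS
    if feature == "contacts":
        # Claude has no direct access to contacts on any plan.
        return False
    # Messages, email, calendar, and reminders have no plan restriction here.
    return True


print(feature_available("health", "Max", "US"))     # True
print(feature_available("location", "Team", "US"))  # False
```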


How Claude helps you take action

When Claude determines that using one of these features would be helpful, it will automatically suggest it. You'll see a card or prompt within your conversation that lets you review and take action with Claude’s help.

Send texts and emails with Messages and Mail

  1. Ask Claude to help draft a message or email (for example: "Help me write a text to my team about tomorrow's meeting").

  2. Claude will prepare the message and show you a preview.

  3. Tap the message card to open your Messages app or Mail app.

    1. Third-party apps (WhatsApp, Messenger, Signal) are also supported.

  4. Review the pre-filled content and make any changes if needed.

  5. Send the message as you normally would.

Example: "Draft an email to my manager explaining that I'll be late to the morning meeting due to a doctor's appointment."
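
One common way to hand a mail app a pre-filled draft is a standard mailto link. The sketch below shows that general technique only; it is an assumption for illustration and may not be how the Claude app passes drafts along. The helper name build_mailto is hypothetical.

```python
from urllib.parse import quote, urlencode


def build_mailto(subject: str, body: str, to: str = "") -> str:
    """Hypothetical helper: build a mailto link with a pre-filled draft."""
    # mailto bodies use CRLF line breaks, so normalize newlines first.
    body = body.replace("\r\n", "\n").replace("\n", "\r\n")
    # quote (rather than quote_plus) encodes spaces as %20 instead of "+".
    query = urlencode({"subject": subject, "body": body}, quote_via=quote)
    return f"mailto:{quote(to, safe='@')}?{query}"


print(build_mailto("Running late", "See you at 10."))
# mailto:?subject=Running%20late&body=See%20you%20at%2010.
```

A link like this only opens a draft. The recipient can be left blank for you to fill in, and nothing is sent until you send it yourself.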

Use location for contextual suggestions

  1. Ask Claude for location-based recommendations (for example: "What's nearby for dinner?").

  2. Claude will request access to your location if not already granted.

  3. Based on your location, Claude provides relevant suggestions.

  4. You can view locations on a map and get navigation directions.

Example: "Find good restaurants near me that are open now."
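
A request like this comes down to filtering places by distance and opening status. The following minimal sketch uses the haversine formula for straight-line distance. The Place type, the open_nearby helper, the 2 km default radius, and the sample places are all assumptions, not details of how Claude ranks results.

```python
from dataclasses import dataclass
from math import asin, cos, radians, sin, sqrt

EARTH_RADIUS_KM = 6371.0  # Mean Earth radius


@dataclass
class Place:  # Hypothetical record for a candidate place
    name: str
    lat: float
    lon: float
    is_open: bool


def haversine_km(lat1: float, lon1: float, lat2: float, lon2: float) -> float:
    """Great-circle distance between two points, in kilometers."""
    p1, p2 = radians(lat1), radians(lat2)
    d_lat, d_lon = p2 - p1, radians(lon2 - lon1)
    a = sin(d_lat / 2) ** 2 + cos(p1) * cos(p2) * sin(d_lon / 2) ** 2
    return 2 * EARTH_RADIUS_KM * asin(sqrt(a))


def open_nearby(lat: float, lon: float, places: list, max_km: float = 2.0) -> list:
    """Hypothetical helper: names of open places within max_km, closest first."""
    scored = [(haversine_km(lat, lon, p.lat, p.lon), p.name)
              for p in places if p.is_open]
    return [name for dist, name in sorted(scored) if dist <= max_km]


# Made-up sample places.
places = [
    Place("Noodle Bar", 40.005, -75.0, True),
    Place("Corner Cafe", 40.001, -75.0, True),
    Place("Closed Diner", 40.002, -75.0, False),
    Place("Far Bistro", 40.100, -75.0, True),
]
print(open_nearby(40.0, -75.0, places))  # ['Corner Cafe', 'Noodle Bar']
```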

Display locations with Maps

  1. When Claude suggests locations, it can display them on an interactive map.

  2. Tap on any location to see more details.

  3. Select a location to open it in Apple Maps for navigation.

  4. Get turn-by-turn directions directly from the map.

Example: "Show me coffee shops within walking distance on a map."
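
Apps can open directions in Apple Maps with a map link, where daddr sets the destination and dirflg sets the travel mode. The sketch below builds such a link. The helper name directions_link is hypothetical.

```python
from urllib.parse import urlencode

# Apple map link travel modes: d = car, w = on foot, r = public transit.
MODES = {"drive": "d", "walk": "w", "transit": "r"}


def directions_link(lat: float, lon: float, mode: str = "walk") -> str:
    """Hypothetical helper: link to directions for the given coordinates."""
    params = {"daddr": f"{lat},{lon}", "dirflg": MODES[mode]}
    # Keep the comma between latitude and longitude unescaped.
    return "https://maps.apple.com/?" + urlencode(params, safe=",")


print(directions_link(37.7749, -122.4194))
# https://maps.apple.com/?daddr=37.7749,-122.4194&dirflg=w
```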

Manage your calendar

  1. Ask Claude to check your schedule or create events.

  2. Claude will request calendar access if not already granted.

  3. For checking availability: Claude reads your calendar and identifies free slots.

  4. For creating events: Claude prepares event details and adds them to your calendar.

  5. You can edit or delete events as needed.

Examples:

  • "When am I free this week for a 30-minute meeting?"

  • "Schedule a dentist appointment for next Friday at 10 AM."

  • "Add a weekly team standup every Monday at 9 AM."
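
Finding a free slot amounts to looking for gaps between busy periods. Here is a minimal sketch of one way to do that for a single day: sort the events, then sweep through them. The free_slots helper, the 9 AM to 5 PM window, and the sample events are assumptions, not Claude's actual logic.

```python
from datetime import datetime, timedelta


def free_slots(busy, day_start, day_end, length):
    """Hypothetical helper: gaps of at least `length` between busy periods."""
    slots = []
    cursor = day_start  # Earliest time not yet known to be busy
    for start, end in sorted(busy):
        if start >= day_end:
            break  # Remaining events fall outside the window
        if start - cursor >= length:
            slots.append((cursor, start))
        # max() handles overlapping or nested events.
        cursor = max(cursor, end)
    if day_end - cursor >= length:
        slots.append((cursor, day_end))
    return slots


def at(hour, minute=0):
    """Shorthand for a time on an arbitrary sample day."""
    return datetime(2024, 1, 8, hour, minute)


# Made-up events, including an overlap and a gap too short to use.
busy = [(at(9), at(10)), (at(9, 30), at(11)), (at(11, 15), at(16))]
for start, end in free_slots(busy, at(9), at(17), timedelta(minutes=30)):
    print(f"{start:%H:%M} to {end:%H:%M}")  # 16:00 to 17:00
```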

Create and manage reminders

  1. Ask Claude to create reminders or add items to lists.

  2. Claude will request Reminders access if not already granted.

  3. Claude can add items to existing lists or create new reminders.

  4. Set due dates, priorities, and notes for reminders.

  5. Manage recurring reminders for regular tasks.

Examples:

  • "Add milk and eggs to my grocery list."

  • "Remind me to call the dentist tomorrow at 2 PM."

  • "Create a packing list for my trip next week."
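
Because Claude works only with items inside existing lists, adding a reminder can be pictured as the rough sketch below. The Reminder type, both helpers, and the fixed-interval model of recurrence are assumptions for illustration, not the Reminders API.

```python
from dataclasses import dataclass
from datetime import datetime, timedelta
from typing import Dict, List, Optional


@dataclass
class Reminder:  # Hypothetical, simplified reminder item
    title: str
    due: Optional[datetime] = None
    repeat_every: Optional[timedelta] = None  # Assumed fixed-interval repeat


def add_reminder(lists: Dict[str, List[Reminder]], name: str, item: Reminder) -> bool:
    """Add to an existing list; never create a new list."""
    if name not in lists:
        return False
    lists[name].append(item)
    return True


def next_due(item: Reminder) -> Optional[datetime]:
    """Due date of the next occurrence, or None if the item doesn't repeat."""
    if item.due is None or item.repeat_every is None:
        return None
    return item.due + item.repeat_every


lists = {"Groceries": []}
print(add_reminder(lists, "Groceries", Reminder("Milk")))  # True
print(add_reminder(lists, "Errands", Reminder("Stamps")))  # False
```

In this model, a request that names a list you don't have fails, so create the list in the Reminders app first.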

Note: When Claude uses tools to take these actions, the tool use is saved in your conversation history, just like any other tool use.


Access and analyze your health data

Note: Health features are available in beta on Pro, Max, and Ultra plans only and are currently limited to users in the US.

Claude can read your health and fitness data from Apple Health to help you understand patterns, track progress, and make informed decisions about your wellbeing. When you ask Claude about your health data, it can display insights using native iOS charts.

Important: Claude is not a medical device and cannot provide medical guidance. Always consult a licensed professional.

What health data can Claude access?

With your permission, Claude can read the following types of data from Apple Health:

  • Activity metrics: Steps, distance, flights climbed, active calories, exercise minutes, and move and stand hours.

  • Workouts: Type (running, cycling, strength, yoga, etc.), duration, distance, heart rate data, and calories burned.

  • Vitals: Heart rate, resting heart rate, heart rate variability (HRV), blood pressure, respiratory rate, and blood oxygen.

  • Body measurements: Weight, height, body mass index, and body fat percentage.

  • Sleep: Total sleep time, sleep stages, time in bed, and sleep efficiency.

  • Nutrition: Calories consumed, macronutrients, water intake, and micronutrients (if tracked).
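
Some of these values are ratios of other measurements. This short sketch shows the commonly used definitions of body mass index and sleep efficiency. The function names and sample numbers are assumptions, and the figures you see in your apps may be calculated or rounded differently.

```python
def bmi(weight_kg: float, height_m: float) -> float:
    """Body mass index: weight in kilograms divided by height in meters squared."""
    return weight_kg / height_m ** 2


def sleep_efficiency(asleep_min: float, in_bed_min: float) -> float:
    """Percentage of time in bed that was spent asleep."""
    if in_bed_min <= 0:
        raise ValueError("time in bed must be positive")
    return 100 * asleep_min / in_bed_min


# Made-up sample values.
print(round(bmi(70, 1.75), 1))     # 22.9
print(sleep_efficiency(420, 480))  # 87.5 (7 hours asleep, 8 hours in bed)
```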

Note: By default, Claude doesn't save health information to memory. If you turn on Include sensitive topics in memory, Claude may remember health-related context from your conversations. Learn more about sensitive topics in memory.

How to use health features

  1. Ask Claude a question about your health or fitness data (for example: "How have my runs been trending this month?" or "Show me my sleep patterns over the past two weeks").

  2. Claude will request access to your health data if not already granted.

  3. Review the permission prompt and select your preferred option.

  4. Claude analyzes your data and provides insights, often with visual charts to help you understand trends.

Example prompts

  • "Help me create a training plan for my upcoming half-marathon based on my recent running data."

  • "Why have I been feeling tired lately? Can you look at my sleep and activity data?"

  • "Show me how my resting heart rate has changed over the past three months."

  • "Compare my workout consistency this month versus last month."

  • "What patterns do you see in my step count throughout the week?"
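
A question about weekly step patterns can be approached by grouping daily totals by weekday and averaging each group. The sketch below shows that idea under simple assumptions; the steps_by_weekday helper and the sample counts are hypothetical, and Claude's analysis may differ.

```python
from collections import defaultdict
from datetime import date
from statistics import mean

WEEKDAYS = ["Mon", "Tue", "Wed", "Thu", "Fri", "Sat", "Sun"]


def steps_by_weekday(daily_steps: dict) -> dict:
    """Hypothetical helper: average step count for each weekday with data."""
    groups = defaultdict(list)
    for day, steps in daily_steps.items():
        groups[day.weekday()].append(steps)  # Monday is 0, Sunday is 6
    return {WEEKDAYS[i]: mean(groups[i]) for i in sorted(groups)}


# Made-up data: two Mondays and two Saturdays.
sample = {
    date(2024, 1, 1): 6000,
    date(2024, 1, 8): 8000,
    date(2024, 1, 6): 12000,
    date(2024, 1, 13): 14000,
}
print(steps_by_weekday(sample))  # {'Mon': 7000, 'Sat': 13000}
```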

Understanding health visualizations

Claude displays health insights using native iOS charts that appear directly in your conversation. These include:

  • Bar charts for comparing activity across days or weeks.

  • Line charts for tracking trends over time (pace, heart rate, weight).

  • Progress indicators for goals and milestones.

Tap on chart elements to see more details about specific data points.
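
The sketch below computes a trailing moving average for a trend line and a capped fraction for a progress indicator. Both helpers are hypothetical.

```python
def moving_average(values: list, window: int) -> list:
    """Hypothetical helper: trailing average over up to `window` points."""
    result = []
    for i in range(len(values)):
        # Early points use a shorter window until enough data exists.
        chunk = values[max(0, i - window + 1): i + 1]
        result.append(sum(chunk) / len(chunk))
    return result


def progress(current: float, goal: float) -> float:
    """Hypothetical helper: share of a goal reached, capped at 1.0."""
    return min(current / goal, 1.0)


# Made-up heart rate readings and step goal.
print(moving_average([60, 62, 64, 66], 2))  # [60.0, 61.0, 63.0, 65.0]
print(progress(7500, 10000))                # 0.75
```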

Usage guidelines for optimal results

To get the best results, be specific about what you want, include relevant details like dates, times, and locations in your requests, and review content before sending or saving. Claude understands natural language, so you can make requests conversationally.


What data can Claude access?

Claude only accesses the data necessary for each specific request:

  • Location: Your current location, only when it is relevant to your request.

  • Calendar: Event details, to check availability and create or modify events.

  • Messages/Email: Claude does not read existing messages or emails; it only creates new content.

  • Reminders: Existing lists and items, to add or manage tasks.

  • Health: Activity, workout, vital sign, body measurement, sleep, and nutrition data, only when you ask a question that requires this information and have granted permission.

Claude connects to your iOS apps through your device's built-in sharing and permission systems, the same secure methods any iPhone app uses.

Do I need to grant permission to Claude for iOS?

Permission requirements vary by feature:

  • Messages and Email: No permissions required (uses your device’s built-in sharing system).

  • Calendar Events: Permission required for reading calendar; writing can use system UI without permission.

  • Location and Maps: Permission required when Claude needs to access your location.

  • Reminders: Prompted when Claude needs to access reminder lists.

  • Health: Permission required. Claude will request access to specific health data categories when needed.

For features requiring permissions (like location or calendar access), Claude will request permission contextually with clear explanations of why the access is needed. You’ll be prompted to approve the action with three options: Allow once, Always allow, or Don't allow.

You can manage these permissions at any time in Settings > Claude on your device. There you'll see all available permissions, such as Location, Calendar, and Reminders, and can tap each one to adjust its access level. Switch between "While Using App" and "Ask next time" to change Claude's access, or choose "Never" to remove the permission.

Health permissions work differently from other app permissions. When Claude requests health access, you'll see the standard iOS Health permissions screen where you can choose exactly which data types to share. You can modify these permissions at any time by going to Settings > Health > Data Access & Devices > Claude.

Claude requests a permission only when a specific feature needs it, and you can always decline and keep using other capabilities.


Troubleshooting

Claude isn't offering to use my apps

  • Make sure you're using the latest version of the Claude iOS app. For instructions, see How to update Claude for iOS.

  • Try being more specific in your request (refer to the examples listed above).

  • Restart Claude for iOS and try again.

Permission prompts don't appear

  • Check that the app Claude needs to access is installed and set up on your phone.

  • Verify iOS system permissions by navigating to Settings > Privacy & Security.

  • Ensure Claude for iOS has the necessary permissions enabled.

Features aren't working as expected

  • Your iOS apps may format content slightly differently from how it appears in Claude.

  • You can always edit the content in the destination app before sending or saving.

  • Some features may vary based on your iOS version.

Calendar events aren't opening correctly

  • Verify you have a calendar app installed.

  • Check that your preferred calendar app is set as the default for calendar events.

  • Make sure the calendar app you’re trying to use is up to date.

Health data isn't appearing or seems incomplete

  • Verify that you have a Pro, Max, or Ultra plan and are located in the US.

  • Check that you've granted Claude access to the relevant health data types in Settings > Health > Data Access & Devices > Claude.

  • Ensure your health data is being recorded. Some data types require an Apple Watch or compatible device.

  • If you recently started tracking a metric, there may not be enough historical data for trend analysis.

  • Try asking about a specific data type to confirm which categories Claude can access.
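
To see why a short history limits trend analysis, consider a simple least-squares slope that declines to answer with too few readings. This is a sketch only: the trend_per_day helper and the seven-reading minimum are assumptions, not thresholds Claude is known to use.

```python
from typing import List, Optional, Tuple

MIN_POINTS = 7  # Assumed minimum number of readings


def trend_per_day(points: List[Tuple[int, float]]) -> Optional[float]:
    """Hypothetical helper: least-squares slope of (day, value) readings."""
    if len(points) < MIN_POINTS:
        return None  # Too little history for a meaningful trend
    mean_x = sum(x for x, _ in points) / len(points)
    mean_y = sum(y for _, y in points) / len(points)
    spread = sum((x - mean_x) ** 2 for x, _ in points)
    if spread == 0:
        return None  # All readings fall on the same day
    return sum((x - mean_x) * (y - mean_y) for x, y in points) / spread


# Made-up readings that drop by one unit per day.
week = [(day, 66 - day) for day in range(7)]
print(trend_per_day(week))      # -1.0
print(trend_per_day(week[:3]))  # None
```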

Need more help? If you're experiencing issues with these features, try restarting Claude for iOS or updating to the latest version from the App Store.
