# Use Claude with Android apps

Claude can now connect with your Android device's system apps to help you take action directly from your conversations. When you chat with Claude, it can draft messages, emails, and calendar events, set alarms and timers, find locations, and more, all through your everyday apps and without copying and pasting.

This feature is supported on all Claude plans and works with your device's native and third-party apps, including messaging, email, calendar, alarms, timers, location services, maps, and Health Connect (in beta on Pro, Max, and Ultra plans only).

## What can Claude do with Android apps?

Claude can help you:

- **Draft and send messages** through your default messaging app or third-party apps (e.g. WhatsApp, Slack, Messenger).

- **Compose emails** that open directly in your Android device's email app with content pre-filled.

- **Access your location** to provide contextual suggestions for nearby places and services.

- **Display locations on maps** and help you navigate to restaurants, stores, and other destinations.

- **Read and manage your calendar** to check availability, create events, and schedule meetings.

- **Set alarms** directly through your Clock app.

- **Set timers** directly for cooking, workouts, or any activity.

- **Read and analyze your health data** through Health Connect to help you understand fitness patterns, track progress toward goals, and visualize trends with native charts.

### Limitations

- **Location:** Members of Team or Enterprise plans can’t access the location tool at this time.

- **Calendar:** Whether an event can be edited depends on whether you own it.

- **Reminders:** These are available only on Claude for iOS, so Claude can’t create or manage reminders on Android.

- **Contacts:** Claude does not have direct access to your contacts.

- **Health:** Available on Pro, Max, and Ultra plans only. Requires Android 14 or later and Health Connect. Currently limited to users in the US. Claude can read health data but cannot write or modify entries in Health Connect.

---

## How Claude helps you take action

When Claude determines that one of these features would be useful, it will automatically offer to use it. You'll see a card or prompt in your conversation that lets you review the action and complete it.

### Send texts and emails with Messages and Mail

1. Ask Claude to help draft a message or email (for example: "Draft an email to my supervisor about the project update").

2. Claude will prepare the content and show you a preview.

3. Tap the message card to open your messaging or email app.

4. Review the pre-filled content and make any changes if needed.

5. Send the message as you normally would.

**Example:** "Draft a message to my study group about canceling tonight's session."
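
If you're curious how a draft can open pre-filled without being sent, one common mechanism is a standard `mailto:` link. The minimal sketch below shows that mechanism for illustration only; Claude for Android uses Android's sharing system for messages and email, and the `build_mailto` helper and the address are hypothetical.

```python
from urllib.parse import quote, urlencode


# Hypothetical helper; illustrates mailto: links, not Claude's implementation.
def build_mailto(recipient: str, subject: str, body: str) -> str:
    """Return a mailto: link that describes a pre-filled draft."""
    # mailto: bodies use CRLF line breaks, so normalize newlines first.
    body = body.replace("\r\n", "\n").replace("\n", "\r\n")
    # quote_via=quote encodes spaces as %20 instead of "+".
    query = urlencode({"subject": subject, "body": body}, quote_via=quote)
    return f"mailto:{quote(recipient, safe='@')}?{query}"


# Hypothetical recipient and content.
link = build_mailto("supervisor@example.com", "Project update", "Hi,\nDone.")
print(link)
```

A link like this only carries the draft's content, so sending remains your decision inside the email app.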

### Use location for contextual suggestions

1. Ask Claude for location-based recommendations (for example: "What restaurants are near me?").

2. Claude will request access to your location if not already granted.

3. Based on your location, Claude provides relevant suggestions.

4. You can view locations on a map and get navigation directions.

**Example:** "Find nearby parks for jogging."

### Display locations with Maps

1. When Claude suggests locations, they can be displayed on an interactive map.

2. Tap on any location to see more details.

3. Select a location to open it in Google Maps for navigation.

4. Get turn-by-turn directions directly from the map.

**Example:** "Show me hardware stores within five miles on a map."
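
Finding places "within five miles" comes down to measuring the distance to each place. This sketch uses straight-line (haversine) distance and Android's `geo:` links; the store names, coordinates, and function names are hypothetical.

```python
from math import asin, cos, radians, sin, sqrt
from urllib.parse import quote

EARTH_RADIUS_MILES = 3958.8  # Mean radius of the Earth.


def miles_between(a: tuple, b: tuple) -> float:
    """Haversine (straight-line) distance between two (lat, lon) points."""
    lat1, lon1, lat2, lon2 = map(radians, (*a, *b))
    h = (sin((lat2 - lat1) / 2) ** 2
         + cos(lat1) * cos(lat2) * sin((lon2 - lon1) / 2) ** 2)
    return 2 * EARTH_RADIUS_MILES * asin(sqrt(h))


def geo_link(name: str, point: tuple) -> str:
    """Build a geo: link that shows a labeled pin in a maps app."""
    lat, lon = point
    return f"geo:0,0?q={lat},{lon}({quote(name)})"


# Hypothetical current location and stores.
here = (40.0, -105.0)
stores = {"Store A": (40.03, -105.0), "Store B": (40.1, -105.0)}

# Keep only the stores within five miles of the current location.
nearby = {name: p for name, p in stores.items() if miles_between(here, p) <= 5}
links = [geo_link(name, p) for name, p in nearby.items()]
print(links)
```

Straight-line distance is usually shorter than the route you'd travel, so turn-by-turn directions may show a longer trip.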

### Manage your calendar

1. Ask Claude to check your schedule or create events.

2. Claude will request calendar access if not already granted.

3. For checking availability: Claude reads your calendar and identifies free slots.

4. For creating events: Claude prepares event details and adds them to your calendar.

5. You can edit or delete events as needed.

**Examples:**

- "What meetings do I have tomorrow?"

- "Schedule a team lunch for next Thursday at noon."

- "Create a recurring workout session every Tuesday and Thursday at 6 AM."
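
Checking availability amounts to finding the gaps between existing events. Here is a minimal sketch of that idea, assuming events are simple start and end times in one time zone; the `free_slots` function, working hours, and meetings are hypothetical rather than Claude's actual method.

```python
from datetime import datetime, timedelta


# Hypothetical helper for illustration only.
def free_slots(busy, day_start, day_end, min_length):
    """Return (start, end) gaps of at least min_length between busy events."""
    slots = []
    cursor = day_start  # Earliest time not yet known to be busy.
    for start, end in sorted(busy):
        gap_end = min(start, day_end)
        if gap_end - cursor >= min_length:
            slots.append((cursor, gap_end))
        # max() handles overlapping events and events nested inside others.
        cursor = max(cursor, end)
    if day_end - cursor >= min_length:
        slots.append((cursor, day_end))
    return slots


def at(hour, minute=0):
    """Shorthand for a time on a hypothetical day."""
    return datetime(2024, 1, 4, hour, minute)


# Hypothetical meetings; the first two overlap.
meetings = [(at(9), at(10, 30)), (at(10), at(11)), (at(13), at(14))]
open_slots = free_slots(meetings, at(9), at(17), timedelta(minutes=30))
for start, end in open_slots:
    print(f"{start:%H:%M} to {end:%H:%M}")
```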

### Set alarms and timers using Clock apps

1. Ask Claude to set an alarm or timer.

2. Claude will automatically create the alarm or start the timer.

3. Your device's Clock app will handle the alarm or timer.

4. You'll receive notifications as usual when the alarm goes off or the timer ends.

**Examples:**

- "Set an alarm for 7 AM tomorrow."

- "Start a 20-minute timer for my workout."
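
Android apps can ask the Clock app to set an alarm or timer by sending it an intent. The sketch below models those requests as plain dictionaries, using the action and extra names from Android's `AlarmClock` class. The function names and dictionary layout are hypothetical.

```python
# Hypothetical helpers; real intents are built with the Android SDK.
def alarm_request(hour_12: int, minutes: int, am_pm: str) -> dict:
    """Describe a set-alarm request; Android expects a 24-hour value (0-23)."""
    hour_24 = hour_12 % 12 + (12 if am_pm.upper() == "PM" else 0)
    return {
        "action": "android.intent.action.SET_ALARM",
        "extras": {
            "android.intent.extra.alarm.HOUR": hour_24,
            "android.intent.extra.alarm.MINUTES": minutes,
        },
    }


def timer_request(minutes: int, label: str) -> dict:
    """Describe a set-timer request; the length is given in seconds."""
    return {
        "action": "android.intent.action.SET_TIMER",
        "extras": {
            "android.intent.extra.alarm.LENGTH": minutes * 60,
            "android.intent.extra.alarm.MESSAGE": label,
        },
    }


alarm = alarm_request(7, 0, "AM")     # "Set an alarm for 7 AM"
timer = timer_request(20, "Workout")  # "Start a 20-minute timer"
print(alarm)
print(timer)
```

Because 7 AM and 7 PM map to different hours (7 and 19), it helps to say which one you mean.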

---

## Access and analyze your health data

**Note:** Health features are available in beta on Pro, Max, and Ultra plans only, require Android 14 or later, and are limited to users in the US.

Claude can read your health and fitness data from Health Connect to help you understand patterns, track progress, and make informed decisions about your wellbeing. When you ask about your health data, Claude can display insights as native Android charts.

**Important:** Claude is not a medical device and cannot provide medical guidance. Always consult a licensed professional.

### What is Health Connect?

Health Connect is Android's centralized platform for health and fitness data. It aggregates information from various fitness apps and wearables (like Fitbit, Samsung Health, and Google Fit) into a single, secure location. Claude accesses your health data through Health Connect, which means it can see data from any app you've connected to Health Connect.

If you haven't set up Health Connect yet, you can find it in your device settings or download it from the Google Play Store.

### What health data can Claude access?

With your permission, Claude can read the following types of data from Health Connect:

- **Activity metrics:** Steps, distance, floors climbed, active calories, and exercise duration

- **Workouts:** Type (running, cycling, strength training, etc.), duration, distance, heart rate data, and calories burned

- **Vitals:** Heart rate, resting heart rate, heart rate variability (HRV), blood pressure, respiratory rate, and blood oxygen

- **Body measurements:** Weight, height, body mass index, and body fat percentage

- **Sleep:** Total sleep time, sleep stages, and time in bed

- **Nutrition:** Calories consumed, macronutrients, hydration, and micronutrients (if tracked)

**Note:** By default, Claude doesn't save health information to memory. If you turn on **Include sensitive topics in memory**, Claude may remember health-related context from your conversations. Learn more about **[sensitive topics in memory](https://support.claude.com/en/articles/11817273-use-claude-s-chat-search-and-memory-to-build-on-previous-context#h_6fe1d0e66f)**.

### How to use health features

1. Ask Claude a question about your health or fitness data (for example: "How active have I been this week?" or "Show me my sleep trends").

2. Claude will request access to your health data through Health Connect if not already granted.

3. Review the permission prompt and select the data types you want to share.

4. Claude analyzes your data and provides insights, often with visual charts to help you understand trends.

### Example prompts

- "Help me understand my workout patterns over the past month."

- "I've been sleeping poorly—can you analyze my sleep data and look for patterns?"

- "Show me how my daily step count compares week over week."

- "What's my average resting heart rate, and how has it changed recently?"

- "Create a summary of my fitness activity for the past 30 days."
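
To illustrate what a week-over-week step comparison involves, here is a minimal sketch. It assumes one step total per day and weeks that start on Monday; the function names and step counts are made up for illustration and don't represent Claude's actual analysis.

```python
from collections import defaultdict
from datetime import date, timedelta


# Hypothetical helpers for illustration only.
def weekly_average_steps(daily_steps: dict) -> dict:
    """Average daily steps per week, keyed by each week's Monday."""
    weeks = defaultdict(list)
    for day, steps in daily_steps.items():
        monday = day - timedelta(days=day.weekday())  # Monday is weekday 0.
        weeks[monday].append(steps)
    return {m: sum(v) / len(v) for m, v in sorted(weeks.items())}


def percent_changes(averages: dict) -> list:
    """Percent change between successive weeks that have data."""
    values = list(averages.values())
    return [
        (cur - prev) / prev * 100 if prev else None  # None avoids dividing by zero.
        for prev, cur in zip(values, values[1:])
    ]


# Made-up step totals across two partial weeks.
sample = {
    date(2024, 1, 1): 6000, date(2024, 1, 2): 8000, date(2024, 1, 3): 10000,
    date(2024, 1, 8): 9000, date(2024, 1, 9): 11000,
}
averages = weekly_average_steps(sample)
changes = percent_changes(averages)
print(changes)  # [25.0]
```

Comparing daily averages instead of weekly totals keeps a week with missing days from looking less active than it was.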

### Understanding health visualizations

Claude displays health insights using native Android charts that appear directly in your conversation. These visualizations include:

- **Bar charts** for comparing activity across days or weeks

- **Line charts** for tracking trends over time (pace, heart rate, weight)

- **Progress indicators** for goals and milestones

Tap on chart elements to see more details about specific data points.

## Usage guidelines for optimal results

Be specific about what type of action you want Claude to take and include all relevant details like recipients, dates, times, and durations in your request. For alarms, specify AM/PM and any recurring days you need. For timers, mention what the timer is for to help with labeling. Always review content in the destination app before sending or saving.

---

## What data can Claude access?

Claude only accesses the data necessary for each specific request:

- **Location:** Current location only when relevant to your request.

- **Calendar:** Event details to check availability and create/modify events.

- **Messages/Email:** Claude only creates new content. It does not read existing messages or emails.

- **Alarms and timers:** Created directly without accessing personal data.

- **Health:** Activity, workout, vitals, body measurement, sleep, and nutrition data from Health Connect, only when you have granted permission and ask a question that requires this information.

Claude connects to your Android apps through your device's standard sharing and intent systems, the same secure methods other Android apps use.
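
The sketch below is a simplified model of how sharing works: an app describes what it wants to share, and Android offers the installed apps that accept that kind of content. The action and extra names are standard Android values, while the app names and the `matching_apps` helper are hypothetical, and real matching considers more than the action and content type.

```python
from fnmatch import fnmatch

# A share request: it carries the new text and nothing else.
share_request = {
    "action": "android.intent.action.SEND",
    "type": "text/plain",
    "extras": {"android.intent.extra.TEXT": "Tonight's session is canceled."},
}

# Hypothetical apps and the (action, content type) pairs they accept.
installed_apps = {
    "Chat app": [("android.intent.action.SEND", "text/*")],
    "Photo editor": [("android.intent.action.SEND", "image/*")],
    "Clock app": [("android.intent.action.SET_ALARM", "*")],
}


# Hypothetical helper; simplified compared with Android's real matching rules.
def matching_apps(request: dict, apps: dict) -> list:
    """List the apps that accept the request's action and content type."""
    return [
        name
        for name, accepted in apps.items()
        if any(action == request["action"] and fnmatch(request["type"], pattern)
               for action, pattern in accepted)
    ]


print(matching_apps(share_request, installed_apps))  # ['Chat app']
```

In this model, content flows from the sender to the app you pick, so the sender never needs to read your existing messages.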

## Do I need to grant permissions to Claude for Android?

Permission requirements vary by feature:

- **Messages and Email:** No permissions required (uses Android's sharing system).

- **Calendar Events:** Permission required to read your calendar and view events. No permission is required to draft events or add them to your calendar through the system UI.

- **Location and Maps:** Permission required when Claude needs to access your location.

- **Alarms and Timers:** Uses your device's standard alarm and timer functions.

- **Health Connect:** Permission required. Claude will request access to specific health data categories when needed.
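
Drafting an event can work without calendar permission because Android lets an app hand the event details to your calendar app, which then does the saving. This sketch models such a request as a dictionary, using names from Android's `CalendarContract`. The `event_request` helper, date, duration, and UTC time zone are hypothetical.

```python
from datetime import datetime, timedelta, timezone


# Hypothetical helper; real intents are built with the Android SDK.
def event_request(title, start, duration, rrule=None):
    """Describe an insert-event request for the calendar app to open."""
    extras = {
        "title": title,
        # Start and end times are given in milliseconds since the epoch.
        "beginTime": int(start.timestamp() * 1000),
        "endTime": int((start + duration).timestamp() * 1000),
    }
    if rrule:
        extras["rrule"] = rrule  # iCalendar recurrence rule.
    return {
        "action": "android.intent.action.INSERT",
        "data": "content://com.android.calendar/events",
        "extras": extras,
    }


# Hypothetical one-hour workout every Tuesday and Thursday at 6 AM (UTC).
workout = event_request(
    "Workout",
    datetime(2024, 1, 2, 6, 0, tzinfo=timezone.utc),
    timedelta(hours=1),
    rrule="FREQ=WEEKLY;BYDAY=TU,TH",
)
print(workout)
```

Checking availability is different: it means reading events that already exist, which is why it needs your permission.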

For features requiring permissions (like location or calendar access), Claude will request permission contextually with clear explanations of why the access is needed. You’ll be prompted to approve the action with three options: Allow once, Always allow, or Don't allow.

![](https://downloads.intercomcdn.com/i/o/lupk8zyo/1707351614/ccb910e4b87b1e96ad9a11bbd835/b57b2130-d8d6-4499-89f6-6c12de236fd4?expires=1795533300&amp;signature=9c167e57759ddf6dd374f8bbe996d4fc5cfd8fbd34c5c862659f33e2c4b952ca&amp;req=dScnEcp7nIdeXfMW1HO4zQe5G1qK2Cb3S5x65TIld%2FCI3VAJL6xiwPYBFM4C%0A8FDR8Kciy7%2FdtehM88w%3D%0A)

You can manage these permissions at any time by going to Settings > Apps > Claude > Permissions on your device. Tap any permission listed under **Allowed** or **Not allowed** to make changes. You can switch between “Allow only while using the app” and “Ask every time” to change Claude’s access, or remove a permission by choosing “Don’t allow.” Claude only requests permissions that a specific feature needs, and you can always decline and keep using its other capabilities.

Health Connect permissions are managed separately from other app permissions. When Claude requests health access, you'll see the Health Connect permissions screen where you can choose exactly which data types to share. You can modify these permissions at any time by going to Settings > Apps > Health Connect > App permissions > Claude.

---

## Troubleshooting

### Claude isn't offering to use my apps

- Make sure you're using the latest version of Claude for Android. For instructions, see **[How to update Claude for Android](https://support.claude.com/en/articles/11825394-how-to-update-claude-for-android)**.

- Try being more specific about wanting to send a message, create an event, or set a timer (see examples above).

- Restart Claude for Android and try again.

### Permission prompts don't appear

- Check that the app Claude needs to access is installed and set up on your phone.

- Navigate to Settings > Apps > Claude to verify that Claude for Android has the required permissions.

- Ensure your Android OS is up to date.

### Sharing options don't appear for messages or emails

- Check that you have messaging and email apps installed and set up.

- Try clearing the Claude for Android cache in your device settings:

  - Navigate to your app settings and select "Claude" from the list.

  - Select "Storage & cache."

  - Tap "Clear cache."

### Calendar events aren't opening correctly

- Verify you have a calendar app installed.

- Check that your preferred calendar app is set as the default for calendar events.

- Make sure the calendar app you’re trying to use is up to date.

### Alarms or timers aren't being created

- Ensure your device's Clock app is enabled and up to date.

- Check that "Do Not Disturb" settings aren't preventing alarms.

### Content appears different than expected

- Your Android apps may format content slightly differently than Claude does.

- You can always edit the content in the destination app before sending or saving.

- Some features may vary depending on your specific Android version and device manufacturer.

### Health data isn't appearing or seems incomplete

- Verify that you have a Pro, Max, or Ultra plan and are located in the US.

- Ensure you're running Android 14 or later.

- Check that Health Connect is installed and that your fitness apps are connected to it.

- Verify that you've granted Claude access to the relevant health data types in Settings > Apps > Health Connect > App permissions > Claude.

- If you recently started using Health Connect, there may not be enough historical data for trend analysis.

- Some data types require a compatible wearable device (like a Fitbit or Samsung Galaxy Watch).

- Health Connect isn’t supported when using work profiles on Android devices.

**Need more help?** If you're experiencing issues with these features, try restarting Claude for Android or **[updating the app to the latest version from the Google Play Store](https://support.claude.com/en/articles/11825394-how-to-update-claude-for-android)**.