# Automated security reviews in Claude Code

Claude Code now includes automated security review features to help you identify and fix vulnerabilities in your code. This guide explains how to use the `/security-review` command and GitHub Actions to improve your code security.

**Note:** While automated security reviews help identify many common vulnerabilities, they should complement, not replace, your existing security practices and manual code reviews.

## Overview

Automated security reviews in Claude Code help developers catch vulnerabilities before they reach production. These features check for common security issues including SQL injection risks, cross-site scripting (XSS) vulnerabilities, authentication flaws, insecure data handling, and dependency vulnerabilities.

You can use security reviews in two ways: through the `/security-review` command for on-demand checks in a Claude Code session, or through GitHub Actions for automatic review of pull requests.

## Availability

These features are available to all Claude Code users, including:

- Users on individual paid plans (Pro, Max, or Ultra).

- Individual users or enterprises with pay-as-you-go API Console accounts.

## Use the /security-review command

The `/security-review` command lets you run security analysis directly from Claude Code before committing code.

### Run a security review

To check your code for vulnerabilities:

1. Open a Claude Code session in your project, either from the “Code” tab of Claude Desktop or by running `claude` in a terminal from your project directory.

2. Run `/security-review`.

3. Wait while Claude analyzes your codebase and identifies potential security concerns.

4. Review the detailed explanations provided for each issue found.
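
To try these steps on something with a known flaw, you could add a small, deliberately insecure file to a scratch branch. The sketch below builds a SQL query from user input, which is a classic SQL injection risk. The file name, table, functions, and data are all hypothetical, and the exact findings Claude reports may vary.

```python
# practice_vuln.py (hypothetical name). Deliberately insecure: do not ship.
import sqlite3


def make_db() -> sqlite3.Connection:
    """Create an in-memory database with two made-up users."""
    conn = sqlite3.connect(":memory:")
    conn.execute("CREATE TABLE users (name TEXT, email TEXT)")
    conn.executemany(
        "INSERT INTO users VALUES (?, ?)",
        [("alice", "alice@example.com"), ("bob", "bob@example.com")],
    )
    return conn


def find_emails(conn: sqlite3.Connection, name: str) -> list:
    # Vulnerable: the input becomes part of the SQL text itself.
    query = f"SELECT email FROM users WHERE name = '{name}' ORDER BY email"
    return [row[0] for row in conn.execute(query)]


conn = make_db()
print(find_emails(conn, "alice"))        # ['alice@example.com']
# This input rewrites the WHERE clause so that it matches every row.
print(find_emails(conn, "' OR '1'='1"))  # ['alice@example.com', 'bob@example.com']
```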

### Implement fixes

After Claude identifies vulnerabilities, you can ask it to implement fixes directly. This keeps security reviews integrated into your development workflow, allowing you to address issues when they're easiest to resolve.
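
For example, if a review flags a SQL query built with string formatting, a typical fix is a parameterized query. The sketch below shows what that kind of fix can look like with Python's `sqlite3` module. The table, function name, and data are hypothetical, and the change Claude proposes for your code may differ.

```python
import sqlite3

# Hypothetical schema and data, for illustration only.
conn = sqlite3.connect(":memory:")
conn.execute("CREATE TABLE users (name TEXT, email TEXT)")
conn.execute("INSERT INTO users VALUES (?, ?)", ("alice", "alice@example.com"))


def find_emails_safe(db: sqlite3.Connection, name: str) -> list:
    # The ? placeholder binds the input as a value, so it is never parsed as SQL.
    rows = db.execute("SELECT email FROM users WHERE name = ?", (name,))
    return [row[0] for row in rows]


print(find_emails_safe(conn, "alice"))        # ['alice@example.com']
print(find_emails_safe(conn, "' OR '1'='1"))  # []
```

The injection attempt is compared as a literal name, so it matches no rows.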

### Customize the command

You can customize the `/security-review` command for your specific needs. See the [security review documentation](https://github.com/anthropics/claude-code-security-review/tree/main?tab=readme-ov-file#security-review-slash-command) for configuration options.
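
As a minimal sketch, assuming you keep a project-level copy of the command prompt at `.claude/commands/security-review.md`, you could append your team's own rules to that file. The path is an assumption to confirm against the documentation, and the helper name, section heading, and example rule are hypothetical.

```python
import tempfile
from pathlib import Path

# Assumption: the project keeps an editable copy of the command at this path.
COMMAND_PATH = Path(".claude") / "commands" / "security-review.md"


def add_project_rules(project_dir: Path, rules: list) -> Path:
    """Hypothetical helper: append a bulleted rules section to the command file."""
    command_file = project_dir / COMMAND_PATH
    existing = command_file.read_text(encoding="utf-8").rstrip("\n")
    bullets = "".join(f"- {rule}\n" for rule in rules)
    command_file.write_text(
        f"{existing}\n\n## Project-specific rules\n\n{bullets}", encoding="utf-8"
    )
    return command_file


# Demo in a throwaway directory, using placeholder text instead of the real prompt.
with tempfile.TemporaryDirectory() as tmp:
    target = Path(tmp) / COMMAND_PATH
    target.parent.mkdir(parents=True)
    target.write_text("Placeholder command prompt.\n", encoding="utf-8")
    add_project_rules(Path(tmp), ["Flag any endpoint that skips the auth check."])
    print(target.read_text(encoding="utf-8"))
```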

## Set up GitHub Actions for automated PR reviews

After you install and configure the GitHub action, it automatically reviews each pull request for security vulnerabilities when the pull request is opened.

### Installation

To set up automated security reviews for your repository:

1. Navigate to your repository's GitHub Actions settings.

2. Follow the [step-by-step installation guide](https://github.com/anthropics/claude-code-security-review) in our documentation.

3. Configure the action according to your team's security requirements.
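
GitHub Actions workflows are YAML files stored in `.github/workflows/`. The sketch below writes one such file to show roughly what the setup involves. The workflow follows the quick start in the installation guide, and the helper function is only an illustration.

```python
import tempfile
from pathlib import Path

WORKFLOW = """\
name: Security Review

on:
  pull_request:

permissions:
  contents: read
  pull-requests: write  # lets the job comment on the PR

jobs:
  security:
    runs-on: ubuntu-latest
    steps:
      - uses: actions/checkout@v4
        with:
          ref: ${{ github.event.pull_request.head.sha || github.sha }}
          fetch-depth: 2
      - uses: anthropics/claude-code-security-review@main
        with:
          comment-pr: true
          claude-api-key: ${{ secrets.CLAUDE_API_KEY }}
"""


def write_workflow(repo_dir: Path) -> Path:
    """Hypothetical helper: create the workflow file inside a repository."""
    path = repo_dir / ".github" / "workflows" / "security.yml"
    path.parent.mkdir(parents=True, exist_ok=True)
    path.write_text(WORKFLOW, encoding="utf-8")
    return path


# Demo in a throwaway directory; pass your repository root for real use.
with tempfile.TemporaryDirectory() as tmp:
    print(write_workflow(Path(tmp)).name)  # security.yml
```

Storing the API key as a repository secret keeps it out of the workflow file and your version history.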

### How it works

Once configured, the GitHub action:

- Triggers automatically when new pull requests are opened.

- Reviews code changes for security vulnerabilities.

- Applies customizable filtering rules to reduce false positives.

- Posts inline comments on the PR with identified concerns and recommended fixes.

This creates a consistent security review process across your entire team, ensuring code is checked for vulnerabilities before merging.
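
The filtering and commenting stages can be pictured with the conceptual sketch below. It is not the action's implementation: the `Finding` fields, the path-based filtering rule, and the comment format are hypothetical, and the findings are made up.

```python
from dataclasses import dataclass
from fnmatch import fnmatchcase


@dataclass
class Finding:
    """Hypothetical shape of one reported concern."""
    path: str
    line: int
    concern: str
    fix: str


def filter_findings(findings: list, ignored_globs: list) -> list:
    """Drop findings whose file path matches any ignored pattern."""
    return [
        f for f in findings
        if not any(fnmatchcase(f.path, glob) for glob in ignored_globs)
    ]


def to_comment(f: Finding) -> str:
    """Format one finding as the text of an inline comment."""
    return f"{f.path}:{f.line}: {f.concern} Suggested fix: {f.fix}"


findings = [
    Finding("app/db.py", 12, "Query built from user input.", "Use parameters."),
    Finding("tests/test_db.py", 5, "Hardcoded password.", "Load from a fixture."),
]
for finding in filter_findings(findings, ["tests/*"]):
    print(to_comment(finding))
# app/db.py:12: Query built from user input. Suggested fix: Use parameters.
```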

### Customization options

You can customize the GitHub action to match your team's security policies, including setting specific rules for your codebase and adjusting sensitivity levels for different vulnerability types.
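
One way to think about sensitivity levels is as a minimum severity per vulnerability type. The sketch below models that idea to help you plan a policy. The severity scale, category names, and thresholds are hypothetical and do not reflect the action's configuration format.

```python
# Hypothetical severity scale, ordered from least to most serious.
SEVERITY = {"low": 1, "medium": 2, "high": 3}

# Hypothetical team policy: a lower threshold means a more sensitive check.
MIN_SEVERITY = {"sql_injection": "low", "dependency": "high"}
DEFAULT_MIN = "medium"  # applies to any category not listed above


def should_report(category: str, severity: str) -> bool:
    """Return True when a finding meets the threshold for its category."""
    threshold = MIN_SEVERITY.get(category, DEFAULT_MIN)
    return SEVERITY[severity] >= SEVERITY[threshold]


print(should_report("sql_injection", "low"))  # True
print(should_report("dependency", "medium"))  # False
print(should_report("xss", "medium"))         # True
```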

## What security issues can be detected?

Both the `/security-review` command and the GitHub action check for common vulnerability patterns:

- **SQL injection risks**: Identifies potential database query vulnerabilities.

- **Cross-site scripting (XSS)**: Detects client-side script injection vulnerabilities.

- **Authentication and authorization flaws**: Finds issues with access control.

- **Insecure data handling**: Identifies problems with data validation and sanitization.

- **Dependency vulnerabilities**: Checks for known issues in third-party packages.
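
To make four of these categories concrete, the sketch below shows one common safeguard for each; code that lacks such a safeguard is the kind of pattern a review may flag. All function names, data, limits, and the `examplelib` advisory are hypothetical.

```python
import html


# XSS: escape user input before placing it in HTML.
def render_comment(text: str) -> str:
    return f"<p>{html.escape(text)}</p>"


# Authorization: confirm the requester owns the record before returning it.
DOCUMENTS = {1: {"owner": "alice", "body": "draft"}}  # hypothetical data


def read_document(user: str, doc_id: int) -> str:
    doc = DOCUMENTS[doc_id]
    if doc["owner"] != user:
        raise PermissionError("not allowed")
    return doc["body"]


# Data handling: validate type and range instead of trusting raw input.
def parse_quantity(raw: str) -> int:
    value = int(raw)  # raises ValueError for non-integer input
    if not 1 <= value <= 100:  # hypothetical business limit
        raise ValueError("quantity out of range")
    return value


# Dependencies: compare a pinned version with the first fixed version.
FIXED_IN = {"examplelib": (2, 1, 4)}  # hypothetical package and advisory


def is_vulnerable(name: str, version: str) -> bool:
    # Assumes purely numeric versions such as "2.1.3".
    installed = tuple(int(part) for part in version.split("."))
    return name in FIXED_IN and installed < FIXED_IN[name]


print(render_comment("<script>"))            # <p>&lt;script&gt;</p>
print(is_vulnerable("examplelib", "2.1.3"))  # True
```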

## Get started

To start using automated security reviews:

- **For the `/security-review` command**: Update Claude Code to the latest version, then run `/security-review` in a Claude Code session in your project directory.

  - Claude Code automatically keeps itself up to date to ensure you have the latest features and security fixes, but you can also run `claude update` to update manually.

- **For the GitHub action**: Visit our [documentation](https://github.com/anthropics/claude-code-security-review) for installation and configuration instructions.

## Best practices

For optimal results, we recommend running `/security-review` before committing significant changes and configuring the GitHub action for all repositories containing production code. Consider adjusting the filtering rules based on your team's specific security requirements and codebase characteristics.
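
To make the pre-commit habit easier to keep, you could add a reminder that appears when a staged change is large. This is a minimal sketch, assuming "significant" means 50 or more changed lines; the threshold and helper names are hypothetical. It reads the tab-separated output of `git diff --cached --numstat`.

```python
import subprocess

THRESHOLD = 50  # assumption: tune this to your team's idea of "significant"


def staged_numstat() -> str:
    """Return per-file added and deleted line counts for staged changes."""
    result = subprocess.run(
        ["git", "diff", "--cached", "--numstat"],
        capture_output=True, text=True, check=True,
    )
    return result.stdout


def changed_lines(numstat: str) -> int:
    """Sum added and deleted lines, skipping binary files (shown as '-')."""
    total = 0
    for row in numstat.splitlines():
        added, deleted, _path = row.split("\t", 2)
        if added != "-":
            total += int(added) + int(deleted)
    return total


def reminder(numstat: str) -> str:
    """Return a reminder message, or an empty string for small changes."""
    if changed_lines(numstat) >= THRESHOLD:
        return "Large change staged: consider running /security-review first."
    return ""


# Demo with made-up numstat output.
sample = "40\t15\tapp/db.py\n-\t-\tlogo.png\n"
print(changed_lines(sample))  # 55
print(reminder(sample))
```

In a real repository, you could call `print(reminder(staged_numstat()))` from a Git `pre-commit` hook. The reminder only prints a message, so it does not block the commit.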