# Claude Code model configuration

This guide shows you three ways to change which Claude model Claude Code uses: the `/model` command for an instant change, the `--model` flag for a single session, and the `ANTHROPIC_MODEL` environment variable to set your preferred model as the default.

## Easiest method: Use the /model command

The simplest way to change models is to run the `/model` command inside Claude Code. It works in both Claude Desktop and the terminal.

1. Start a Claude Code session: open the “Code” tab in Claude Desktop, or run `claude` in your terminal.

2. Type `/model` and choose your desired model from the interactive menu.

3. Your model change takes effect immediately.

**Note:** You can check your current model anytime by running `/status` in Claude Code.

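## Supported models

Each entry lists the model name, followed by the model ID you use with `--model` or `ANTHROPIC_MODEL`.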

- Fable 5.2, `claude-fable-5-2`

- Haiku 5.5, `claude-haiku-5-5`

- Sonnet 5.5, `claude-sonnet-5-5`

- Opus 5.5, `claude-opus-5-5`

- Fable 5.1, `claude-fable-5-1`

- Opus 5, `claude-opus-5`

- Sonnet 5, `claude-sonnet-5`

- Fable 5, `claude-fable-5`

- Opus 4.8, `claude-opus-4-8`

- Opus 4.7, `claude-opus-4-7`

- Sonnet 4.6, `claude-sonnet-4-6`

- Opus 4.6, `claude-opus-4-6`

- Opus 4.5, `claude-opus-4-5-20251101`

- Haiku 4.5, `claude-haiku-4-5-20251001`

- Sonnet 4.5, `claude-sonnet-4-5-20250929`

## Change the model for the current session only

Use the `--model` flag when starting Claude Code. This flag and the environment variable described in the next section apply to terminal sessions.

1. Start a fresh terminal session.

2. Enter one of the following commands, depending on the model you’d like to use for that session:

   - **For Fable 5.2**: `claude --model claude-fable-5-2`

   - **For Haiku 5.5**: `claude --model claude-haiku-5-5`

   - **For Sonnet 5.5**: `claude --model claude-sonnet-5-5`

   - **For Opus 5.5**: `claude --model claude-opus-5-5`

   - **For Fable 5.1**: `claude --model claude-fable-5-1`

   - **For Opus 5**: `claude --model claude-opus-5`

   - **For Sonnet 5**: `claude --model claude-sonnet-5`

   - **For Fable 5**: `claude --model claude-fable-5`

   - **For Opus 4.8**: `claude --model claude-opus-4-8`

   - **For Opus 4.7**: `claude --model claude-opus-4-7`

   - **For Sonnet 4.6**: `claude --model claude-sonnet-4-6`

   - **For Opus 4.6**: `claude --model claude-opus-4-6`

   - **For Opus 4.5**: `claude --model claude-opus-4-5-20251101`

   - **For Haiku 4.5**: `claude --model claude-haiku-4-5-20251001`

   - **For Sonnet 4.5**: `claude --model claude-sonnet-4-5-20250929`
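
If you switch models often, a small wrapper can save you from typing the full IDs. The following is a minimal sketch for zsh or bash. The function names `model_id` and `claude_with` and the short labels (such as `haiku-4.5`) are hypothetical and not part of Claude Code; only the model IDs and the `--model` flag come from this guide.

```shell
# Hypothetical helper: map a made-up short label to a model ID from this guide.
model_id() {
  case "$1" in
    opus-5.5)   echo "claude-opus-5-5" ;;
    sonnet-5.5) echo "claude-sonnet-5-5" ;;
    haiku-4.5)  echo "claude-haiku-4-5-20251001" ;;
    *)          echo "unknown label: $1" >&2; return 1 ;;
  esac
}

# Hypothetical wrapper: start Claude Code with the chosen model and
# forward any remaining arguments to `claude` unchanged.
claude_with() {
  local id
  id="$(model_id "$1")" || return 1
  shift
  claude --model "$id" "$@"
}

model_id haiku-4.5  # prints claude-haiku-4-5-20251001
```

With these functions loaded, `claude_with haiku-4.5` runs `claude --model claude-haiku-4-5-20251001`. An unknown label prints an error instead of starting a session.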

## Change the default model for all future sessions

**Step 1)** Check your shell type by running: `echo $SHELL`

- `/bin/zsh` → You're using zsh (macOS default)

- `/bin/bash` → You're using bash (Linux default)
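
This check can also be scripted. The sketch below maps the value of `$SHELL` to the config file this guide uses for that shell. The function name `rc_file_for_shell` is hypothetical, and the mapping assumes your terminal reads `~/.zshrc` or `~/.bashrc` at startup (a bash login shell, for example, reads `~/.bash_profile` instead when it exists).

```shell
# Hypothetical helper: print the config file for a given shell path.
# Assumption: the terminal reads ~/.zshrc (zsh) or ~/.bashrc (bash) at startup.
rc_file_for_shell() {
  # ${1##*/} keeps only the program name, so /bin/bash and /usr/bin/bash both match.
  case "${1##*/}" in
    zsh)  echo "$HOME/.zshrc" ;;
    bash) echo "$HOME/.bashrc" ;;
    *)    echo "unsupported shell: $1" >&2; return 1 ;;
  esac
}

rc_file_for_shell "${SHELL:-}" || echo "Check your shell's documentation for its startup file."
```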

**Step 2)** Add the model setting to your shell config file by running the one command that matches your shell and model:

### For zsh users (macOS)

- Fable 5.2: `echo 'export ANTHROPIC_MODEL="claude-fable-5-2"' >> ~/.zshrc`

- Haiku 5.5: `echo 'export ANTHROPIC_MODEL="claude-haiku-5-5"' >> ~/.zshrc`

- Sonnet 5.5: `echo 'export ANTHROPIC_MODEL="claude-sonnet-5-5"' >> ~/.zshrc`

- Opus 5.5: `echo 'export ANTHROPIC_MODEL="claude-opus-5-5"' >> ~/.zshrc`

- Fable 5.1: `echo 'export ANTHROPIC_MODEL="claude-fable-5-1"' >> ~/.zshrc`

- Opus 5: `echo 'export ANTHROPIC_MODEL="claude-opus-5"' >> ~/.zshrc`

- Sonnet 5: `echo 'export ANTHROPIC_MODEL="claude-sonnet-5"' >> ~/.zshrc`

- Fable 5: `echo 'export ANTHROPIC_MODEL="claude-fable-5"' >> ~/.zshrc`

- Opus 4.8: `echo 'export ANTHROPIC_MODEL="claude-opus-4-8"' >> ~/.zshrc`

- Opus 4.7: `echo 'export ANTHROPIC_MODEL="claude-opus-4-7"' >> ~/.zshrc`

- Sonnet 4.6: `echo 'export ANTHROPIC_MODEL="claude-sonnet-4-6"' >> ~/.zshrc`

- Opus 4.6: `echo 'export ANTHROPIC_MODEL="claude-opus-4-6"' >> ~/.zshrc`

- Opus 4.5: `echo 'export ANTHROPIC_MODEL="claude-opus-4-5-20251101"' >> ~/.zshrc`

- Haiku 4.5: `echo 'export ANTHROPIC_MODEL="claude-haiku-4-5-20251001"' >> ~/.zshrc`

- Sonnet 4.5: `echo 'export ANTHROPIC_MODEL="claude-sonnet-4-5-20250929"' >> ~/.zshrc`

### For bash users (Linux)

- Fable 5.2: `echo 'export ANTHROPIC_MODEL="claude-fable-5-2"' >> ~/.bashrc`

- Haiku 5.5: `echo 'export ANTHROPIC_MODEL="claude-haiku-5-5"' >> ~/.bashrc`

- Sonnet 5.5: `echo 'export ANTHROPIC_MODEL="claude-sonnet-5-5"' >> ~/.bashrc`

- Opus 5.5: `echo 'export ANTHROPIC_MODEL="claude-opus-5-5"' >> ~/.bashrc`

- Fable 5.1: `echo 'export ANTHROPIC_MODEL="claude-fable-5-1"' >> ~/.bashrc`

- Opus 5: `echo 'export ANTHROPIC_MODEL="claude-opus-5"' >> ~/.bashrc`

- Sonnet 5: `echo 'export ANTHROPIC_MODEL="claude-sonnet-5"' >> ~/.bashrc`

- Fable 5: `echo 'export ANTHROPIC_MODEL="claude-fable-5"' >> ~/.bashrc`

- Opus 4.8: `echo 'export ANTHROPIC_MODEL="claude-opus-4-8"' >> ~/.bashrc`

- Opus 4.7: `echo 'export ANTHROPIC_MODEL="claude-opus-4-7"' >> ~/.bashrc`

- Sonnet 4.6: `echo 'export ANTHROPIC_MODEL="claude-sonnet-4-6"' >> ~/.bashrc`

- Opus 4.6: `echo 'export ANTHROPIC_MODEL="claude-opus-4-6"' >> ~/.bashrc`

- Opus 4.5: `echo 'export ANTHROPIC_MODEL="claude-opus-4-5-20251101"' >> ~/.bashrc`

- Haiku 4.5: `echo 'export ANTHROPIC_MODEL="claude-haiku-4-5-20251001"' >> ~/.bashrc`

- Sonnet 4.5: `echo 'export ANTHROPIC_MODEL="claude-sonnet-4-5-20250929"' >> ~/.bashrc`
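
Each command above appends a new line with `>>`, so changing your default several times leaves several `export` lines in the file (the last one wins). One way to keep a single line is sketched below. The function name `set_default_model` is hypothetical, and it assumes any earlier setting was written as a line starting with `export ANTHROPIC_MODEL=`, as in the commands above.

```shell
# Hypothetical helper: replace any existing ANTHROPIC_MODEL export in a config file.
# Assumption: earlier settings are lines that start with "export ANTHROPIC_MODEL=".
set_default_model() {
  local rc_file="$1"
  local model="$2"
  local tmp
  tmp="$(mktemp)" || return 1
  touch "$rc_file"
  # Copy every line except the old export into the temporary file.
  awk '!/^export ANTHROPIC_MODEL=/' "$rc_file" > "$tmp" || return 1
  printf 'export ANTHROPIC_MODEL="%s"\n' "$model" >> "$tmp"
  # Write back with cat so the config file keeps its permissions.
  cat "$tmp" > "$rc_file"
  rm -f "$tmp"
}

# Try it on a scratch file first.
demo_rc="$(mktemp)"
set_default_model "$demo_rc" "claude-opus-5-5"
set_default_model "$demo_rc" "claude-sonnet-5-5"
cat "$demo_rc"  # prints export ANTHROPIC_MODEL="claude-sonnet-5-5"
rm -f "$demo_rc"
```

To use it on your real config, pass `~/.zshrc` or `~/.bashrc` as the first argument, ideally after making a backup copy.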

**Step 3)** Apply the changes:

- For zsh: `source ~/.zshrc`

- For bash: `source ~/.bashrc`
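
To confirm the setting was loaded, you can check that the variable is visible to programs started from your shell. This is a minimal sketch; the function name `show_default_model` is hypothetical. It only inspects the environment, so `/status` inside Claude Code is still the way to see which model a session is actually using.

```shell
# Hypothetical helper: printenv runs as a child process, so it only sees
# ANTHROPIC_MODEL if the variable was exported, just as `claude` would.
show_default_model() {
  printenv ANTHROPIC_MODEL || echo "ANTHROPIC_MODEL is not exported"
}

show_default_model
```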

**Step 4)** Close your terminal completely, then reopen it.

**Step 5)** Start Claude Code in the fresh terminal session by running `claude`.

Your chosen model is now the default for all future Claude Code sessions you start from the terminal.