Seat management allows Team plan owners to control their organization's seat allocation, assign users to different seat types, and manage billing. For pricing and billing details, see How is my Team plan bill calculated?
Permissions note: Only Owners and Primary Owners can purchase seats and access Organization settings > Billing. Admins and above can reassign seat types for members in Organization settings > Members.
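These permission rules can be sketched as two checks against an ordered list of roles. This is a minimal illustration, not a product API: the Role enum, the MEMBER role name, the ordering, and both function names are hypothetical.

```python
from enum import IntEnum


class Role(IntEnum):
    # Assumption: roles are ordered by increasing privilege.
    MEMBER = 1  # hypothetical name for any role below Admin
    ADMIN = 2
    OWNER = 3
    PRIMARY_OWNER = 4


def can_purchase_seats(role: Role) -> bool:
    """Hypothetical check: only Owners and Primary Owners can buy seats."""
    return role >= Role.OWNER


def can_reassign_seat_types(role: Role) -> bool:
    """Hypothetical check: Admins and above can change a member's seat type."""
    return role >= Role.ADMIN
```

Under this ordering, an Admin can reassign seat types but cannot purchase seats.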
For information on adding and removing members from your organization, see Manage members on Team and Enterprise plans.
Understanding seat types
Team plans offer two seat types:
| Seat type | What's included |
| --- | --- |
| Standard | Base features, usage limits, and Claude Code access |
| Premium | Everything in Standard, plus higher usage limits |
Organizations can mix and match seat types based on team needs. Assign Premium seats to power users who need more capacity, while keeping other team members on Standard seats.
Your plan has a total seat allocation (e.g., 30 Standard seats and 10 Premium seats). Within that allocation, you can assign and reassign users to different seat types as needed.
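One way to picture the allocation is as a fixed total per seat type, with assignments drawing it down. The sketch below uses the 30 Standard and 10 Premium example; the function name and member names are hypothetical.

```python
from collections import Counter


def unassigned_seats(allocation: dict, assignments: dict) -> dict:
    """Hypothetical helper: seats of each type not yet assigned to a member."""
    used = Counter(assignments.values())  # members currently on each seat type
    return {tier: total - used[tier] for tier, total in allocation.items()}


allocation = {"Standard": 30, "Premium": 10}
# Hypothetical members mapped to their seat types.
assignments = {"user_1": "Standard", "user_2": "Premium", "user_3": "Standard"}

print(unassigned_seats(allocation, assignments))  # {'Standard': 28, 'Premium': 9}
```

Reassigning a member changes only the assignments; the allocation totals stay the same until you add or reduce seats.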
Purchase new seats
Important: If you want to upgrade an existing member from Standard to Premium and already have Premium seats available, you don't need to purchase a new seat. Use the seat tier reassignment in Organization settings > Members instead. See Upgrade a Standard seat to Premium below.
Follow these steps to add seats to your plan's total allocation:
1. Log in with your Owner or Primary Owner account.
2. Navigate to Organization settings > Organization and access.
3. Click "Manage" under "Total seats."
4. In the "Seat breakdown" modal, click "Add or change seats."
5. Click the "+" next to the seat type you want to add (Standard or Premium).
6. Click "Next" to review your purchase details and confirm the billing impact.
7. Check the confirmation box before continuing.
8. Click "Confirm & purchase" to complete the transaction.
Note: You can also purchase seats while adding a new member. The seat type selector only shows seat types your plan already owns. If all seats of the selected type are assigned, you'll be prompted to purchase another one.
Reduce your seat allocation
You can reduce the total number of seats on your Team plan:
1. Log in with your Owner or Primary Owner account.
2. Navigate to Organization settings > Organization and access.
3. If needed, remove members or reassign them to free up the seats you want to eliminate.
4. Click "Manage" under "Total seats."
5. In the "Seat breakdown" modal, click "Add or change seats."
6. Click the "-" next to the seat type you want to reduce.
7. Click "Next" to review the changes.
8. Check the confirmation box and click "Confirm & purchase" to complete the change.
Reducing your organization's seat count takes effect at your next renewal (on the annual renewal date for annual plans). There is no prorated refund at the time you submit this change.
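The timing rule can be sketched as a simple date comparison. The function name, seat counts, and dates are hypothetical, and the sketch assumes the reduced count applies starting on the renewal date itself.

```python
from datetime import date


def seat_count_on(day: date, current: int, reduced: int, renewal: date) -> int:
    """Hypothetical helper: plan seat count on a given day after a reduction is submitted."""
    # Assumption: the reduced count applies from the renewal date onward.
    return reduced if day >= renewal else current


renewal = date(2030, 1, 1)  # hypothetical renewal date

print(seat_count_on(date(2029, 12, 15), 40, 35, renewal))  # 40
print(seat_count_on(date(2030, 1, 1), 40, 35, renewal))  # 35
```

The plan keeps its original seat count until renewal, which matches the absence of a prorated refund at submission.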
Assign and reassign seat types
You can move users between Standard and Premium seats within your existing allocation.
To reassign a user's seat type:
1. Go to Organization settings > Members.
2. Find the member you want to reassign.
3. Click the dropdown under Tier.
4. Select "Standard" or "Premium."
Members moved from Premium to Standard get lower usage limits; members moved from Standard to Premium get higher ones.
To move several members from Premium to Standard, do not use the per-member Tier dropdown. Instead, go to Organization settings > Organization and access, click "Manage" under "Total seats," then click "Add or change seats" and set the Premium and Standard totals in one submission. You can set the Premium total below the number of members currently assigned to Premium seats; those members are moved to Standard seats automatically at renewal. The Standard total cannot be lower than your current number of billable members.
Only one scheduled seat change can be pending at a time. Submitting a new one, adding seats, or accepting a new invite replaces the pending change.
Moving a member from Premium to Standard takes effect at your next renewal (on the annual renewal date for annual plans). There is no prorated refund at the time you submit this change.
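The scheduling rules in this section can be sketched as a plan with a single pending slot. All class, field, and method names are hypothetical, the numbers are made up, and the sketch reads the Standard minimum literally as "Standard total is at least the number of billable members."

```python
from dataclasses import dataclass
from typing import Optional


@dataclass(frozen=True)
class SeatChange:
    """Hypothetical record of the totals submitted in one change."""
    standard: int
    premium: int


@dataclass
class Plan:
    """Hypothetical model of a plan with at most one scheduled change."""
    billable_members: int
    premium_assigned: int
    pending: Optional[SeatChange] = None

    def schedule(self, change: SeatChange) -> None:
        # Assumption: literal reading of the Standard minimum rule.
        if change.standard < self.billable_members:
            raise ValueError("Standard total is below current billable members")
        self.pending = change  # overwrites any earlier pending change

    def members_moved_at_renewal(self) -> int:
        """Premium members who would no longer fit and move to Standard."""
        if self.pending is None:
            return 0
        return max(0, self.premium_assigned - self.pending.premium)


plan = Plan(billable_members=12, premium_assigned=5)
plan.schedule(SeatChange(standard=12, premium=3))
plan.schedule(SeatChange(standard=12, premium=2))  # replaces the first change

print(plan.members_moved_at_renewal())  # 3
```

Because each submission overwrites the previous one, changes do not accumulate, which is one reason to set both totals in a single submission.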
Upgrade a Standard seat to Premium
Upgrading a member from Standard to Premium is a reassignment, not a new purchase. You don't need to buy an additional seat unless your Premium allocation is already full.
Note: The Tier dropdown only shows seat types your plan already owns. If your plan has zero Premium seats, Premium won't appear as an option yet. First add at least one Premium seat by following the steps in Purchase new seats above. Once your plan includes a Premium seat, you can select "Premium" from the dropdown.
1. Go to Organization settings > Members.
2. Find the member assigned to a Standard seat you want to upgrade.
3. Click the dropdown under Tier.
4. Select "Premium."
If your plan includes Premium seats but they're all assigned, you'll be prompted to purchase an additional one at this point. The upgrade is prorated based on your billing cycle, and you'll be charged the price difference immediately.
What if I don't have an available seat?
If your plan includes Premium seats but they're all assigned, reassigning another user to Premium will prompt you to purchase an additional Premium seat. If your plan has no Premium seats at all, see Purchase new seats above to add one first.
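The possible outcomes of an upgrade can be summarized as a short decision sketch. The function name and the returned labels are hypothetical and do not reflect text shown in the product.

```python
def upgrade_outcome(premium_total: int, premium_assigned: int) -> str:
    """Hypothetical summary of what happens when upgrading a member to Premium."""
    if premium_total == 0:
        # Premium is not listed in the Tier dropdown yet.
        return "add a Premium seat first"
    if premium_assigned >= premium_total:
        # Every Premium seat is taken, so a purchase prompt appears.
        return "purchase an additional Premium seat"
    # A Premium seat is free, so no new seat is needed.
    return "reassign"


print(upgrade_outcome(0, 0))  # add a Premium seat first
print(upgrade_outcome(5, 5))  # purchase an additional Premium seat
print(upgrade_outcome(5, 4))  # reassign
```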
Swap users between seat types
Selecting "No seat assigned" temporarily removes a user from their seat without removing them from your organization. This is useful when you need to swap people between seat types within your existing allocation.
Example: You have five Premium seats, all assigned. You want to move User A (currently on Premium) to Standard and User B (currently on Standard) to Premium without purchasing an additional seat.
1. Go to Organization settings > Members.
2. Find User A and change their seat tier to "No seat assigned." This frees up one Premium seat.
3. Find User B and change their seat tier to "Premium." They now occupy the available Premium seat.
4. Find User A and change their seat tier to "Standard."
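The swap above can be sketched in code to show why the order matters. The assign function is hypothetical, None stands in for "No seat assigned," and the single Standard seat and Users C through F are assumptions added to complete the example.

```python
from typing import Optional


def assign(assignments: dict, allocation: dict, user: str, tier: Optional[str]) -> None:
    """Hypothetical helper: move a user to a tier only if a seat is free."""
    if tier is not None:  # None represents "No seat assigned"
        used = sum(1 for u, t in assignments.items() if t == tier and u != user)
        if used >= allocation[tier]:
            raise ValueError(f"No {tier} seat available")
    assignments[user] = tier


# Assumption: one Standard seat, held by User B; Users C-F fill the other Premium seats.
allocation = {"Premium": 5, "Standard": 1}
assignments = {"A": "Premium", "B": "Standard"}
assignments.update({user: "Premium" for user in "CDEF"})

assign(assignments, allocation, "A", None)  # frees one Premium seat
assign(assignments, allocation, "B", "Premium")  # takes it and frees the Standard seat
assign(assignments, allocation, "A", "Standard")  # takes the freed Standard seat

print(assignments["A"], assignments["B"])  # Standard Premium
```

In this setup, moving User B to Premium first would prompt you to purchase an additional Premium seat because all five Premium seats are taken. The unassigned state acts like the temporary variable in a two-value swap.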
Note: Members with no seat assigned remain part of your organization but can't use Claude until you reassign them a seat. They do not count toward your organization's seat limit. Pending invitations do count. If "Add member" is unavailable even though seats show as available, revoke pending invitations that won't be accepted, or purchase additional seats.
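The counting rule in this note can be sketched as simple arithmetic. The function name and numbers are hypothetical, None stands in for "No seat assigned," and the sketch treats all seat types as one pool.

```python
def seats_open_for_new_members(total: int, member_tiers: list, pending_invites: int) -> int:
    """Hypothetical helper: seats left once pending invitations are counted."""
    # Members with no seat assigned (None) do not count toward the limit.
    seated = sum(1 for tier in member_tiers if tier is not None)
    # Assumption: each pending invitation reserves one seat from a single pool.
    return total - seated - pending_invites


tiers = ["Standard"] * 8 + [None]  # eight seated members, one unassigned

print(seats_open_for_new_members(10, tiers, pending_invites=0))  # 2
print(seats_open_for_new_members(10, tiers, pending_invites=2))  # 0
```

In the second call, two seats have no member on them, yet both are held by pending invitations, so no new member can be added.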
Seat assignment with JIT or SCIM provisioning
Users provisioned via just-in-time (JIT) provisioning or System for Cross-domain Identity Management (SCIM) are automatically assigned to the highest available seat type when they're added. Admins and above can manually reassign seat types afterward in Organization settings > Members.
You can also enable group mappings with JIT or SCIM to provision users directly to a specific seat type.
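A minimal sketch of this selection logic follows. The function, group names, and mapping format are hypothetical. It covers only a user in a single group on a plan that has a free seat.

```python
from typing import Optional

TIER_PRIORITY = ("Premium", "Standard")  # highest tier first


def provision_tier(free: dict, group: Optional[str] = None, mappings: Optional[dict] = None) -> str:
    """Hypothetical helper: pick a seat type for a newly provisioned user."""
    mappings = mappings or {}
    # A group mapping provisions the user directly to a specific seat type.
    if group in mappings:
        return mappings[group]
    # Otherwise, use the highest-available seat type.
    return next(tier for tier in TIER_PRIORITY if free.get(tier, 0) > 0)


free = {"Premium": 2, "Standard": 10}

print(provision_tier(free))  # Premium
print(provision_tier(free, "support", {"support": "Standard"}))  # Standard
```

Without group mappings, free Premium seats are consumed first, so mappings can help reserve them for the users who need higher limits.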
Understanding billing
New seats are prorated based on your billing cycle and charged immediately.
Seat type upgrades (Standard → Premium) are prorated and charged immediately for the price difference.
Removing members does not trigger an immediate credit or refund. The seat becomes available to assign to another member. To reduce your bill, you'll need to reduce your plan's total seat allocation.
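To show how the two immediate charges differ, here is a minimal sketch. The prices, the remaining share of the billing cycle, and the function name are placeholders, and this is not the exact billing formula.

```python
from decimal import Decimal


def prorate(amount: Decimal, remaining_share: Decimal) -> Decimal:
    """Hypothetical helper: charge for the remaining share of the billing cycle."""
    return amount * remaining_share


# Placeholder per-cycle prices and remaining share of the cycle.
standard_price = Decimal("20.00")
premium_price = Decimal("50.00")
remaining_share = Decimal("0.5")

# A new seat is prorated on its full price.
new_seat_charge = prorate(standard_price, remaining_share)
# An upgrade is prorated on the price difference only.
upgrade_charge = prorate(premium_price - standard_price, remaining_share)

print(f"{new_seat_charge:.2f} {upgrade_charge:.2f}")  # 10.00 15.00
```

Removing a member has no matching calculation, since the seat stays in the allocation and no immediate credit is issued.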
For detailed billing calculations and examples, see How is my Team plan bill calculated?
