Manage usage credits for Team and seat-based Enterprise plans

This article explains how Team and seat-based Enterprise plan Owners and Primary Owners can purchase usage credits, allowing members to continue using Claude, Claude Cowork, and Claude Code after reaching usage limits for their assigned seat.

What are usage credits?

Usage credits allow Team and seat-based Enterprise plan members on Standard and Premium seats to continue working with Claude, Cowork, and Claude Code after reaching their included usage limits. Instead of being blocked upon hitting limits, members can keep working without interruption.

Important: Usage credits don't apply to current usage-based Enterprise plans. Those plans have no included usage allowance to run out of, so all usage is billed at API rates from the first token. For details on how usage and spend limits work on usage-based plans, see How am I billed for my Enterprise plan?
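
To show when usage credits come into play, here is a minimal sketch of these rules as a decision function. The names `Plan` and `billing_source` and the returned labels are hypothetical, not part of any Anthropic API, and spend limits are ignored for simplicity.

```python
from enum import Enum


class Plan(Enum):
    """Hypothetical labels for the plan types named in this article."""

    TEAM = "team"
    SEAT_BASED_ENTERPRISE = "seat_based_enterprise"
    USAGE_BASED_ENTERPRISE = "usage_based_enterprise"


def billing_source(plan: Plan, seat_limit_reached: bool, credits_enabled: bool) -> str:
    """Return what covers the next request (hypothetical helper, ignores spend limits)."""
    # Usage-based Enterprise has no allowance: everything is billed at API rates.
    if plan is Plan.USAGE_BASED_ENTERPRISE:
        return "api_rates"
    # The seat's included allowance is used first.
    if not seat_limit_reached:
        return "included"
    # Past the seat limit, work continues only if usage credits are enabled.
    return "usage_credits" if credits_enabled else "blocked"


print(billing_source(Plan.TEAM, seat_limit_reached=True, credits_enabled=True))  # usage_credits
```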


How usage credits work

After an organization Owner or Primary Owner configures your account for usage credits, you'll start using them as soon as you reach your seat's usage limit. Usage beyond that limit is billed at standard API rates.

For Team plans: Owners pre-purchase usage credits and control how they are spent with spend limits.

For seat-based Enterprise plans: Usage credits are billed at the end of each month based on your actual usage during the billing period.
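
The difference between the two plans is mainly when you pay: Team plans draw down a prepaid balance, while seat-based Enterprise plans accrue charges that are billed later. A minimal sketch of that difference, assuming hypothetical account classes and made-up amounts in cents:

```python
from dataclasses import dataclass


@dataclass
class TeamAccount:
    """Hypothetical prepaid account: credits are purchased up front."""

    balance_cents: int

    def record_usage(self, cost_cents: int) -> None:
        # Each charge reduces the pre-purchased balance.
        self.balance_cents -= cost_cents


@dataclass
class SeatBasedEnterpriseAccount:
    """Hypothetical postpaid account: charges accrue until the month ends."""

    accrued_cents: int = 0

    def record_usage(self, cost_cents: int) -> None:
        # Each charge is added to the running total for the billing period.
        self.accrued_cents += cost_cents

    def close_month(self) -> int:
        # Bill the accrued total and start the next period at zero.
        invoice, self.accrued_cents = self.accrued_cents, 0
        return invoice


team = TeamAccount(balance_cents=10_000)
enterprise = SeatBasedEnterpriseAccount()
for cost in (1_250, 300):  # made-up charges
    team.record_usage(cost)
    enterprise.record_usage(cost)

print(team.balance_cents)        # 8450
print(enterprise.close_month())  # 1550
```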


Enable usage credits

For Team owners

  1. Log in to your Team organization as an Owner or Primary Owner.

  2. Go to Organization settings > Usage and click "Enable" in Usage credits to turn them on for your organization.

  3. Pay for usage credits when prompted.

  4. To enable auto-reload, choose "Reload when balance reaches" and enter the amount to reload.

  5. Set a monthly spend limit to apply organization-wide.

  6. Enable usage credits for specific users or the entire organization.
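
The auto-reload option in step 4 can be pictured as a simple threshold rule. This is a sketch that assumes a reload triggers when the balance is at or below a threshold and adds a fixed amount; the function name, its parameters, and the amounts are hypothetical.

```python
def apply_auto_reload(balance_cents: int, threshold_cents: int, reload_cents: int) -> int:
    """Return the balance after an auto-reload check (hypothetical helper)."""
    # Assumption: reaching the threshold exactly also triggers a reload.
    if balance_cents <= threshold_cents:
        return balance_cents + reload_cents
    # Above the threshold, nothing is purchased.
    return balance_cents


# Made-up settings: reload $50.00 when the balance reaches $10.00.
print(apply_auto_reload(2_500, 1_000, 5_000))  # 2500
print(apply_auto_reload(900, 1_000, 5_000))    # 5900
```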

For seat-based Enterprise owners

  1. Log in to your seat-based Enterprise organization as an Owner or Primary Owner.

  2. Go to Organization settings > Usage and click "Enable" in Usage credits to turn them on for your organization.

  3. When prompted, set monthly spend limits for the organization as a whole, by seat tier, or for individual members.

How can members switch to usage credits once they're enabled?

Once an organization owner has enabled usage credits:

  1. Continue using Claude or Claude Code normally.

  2. When you reach your usage limit and choose to continue working, your usage credit consumption will be tracked and billed according to your plan type.


Organization-wide spend limits

Owners and Primary Owners of Team and seat-based Enterprise plans can set organization-wide spend limits to ensure predictable costs while providing flexibility for critical work.

Note: If you're on an Enterprise plan, you can also set spend limits at the group level. See Manage groups and group spend limits on Enterprise plans.

Spend limits

After enabling usage credits in Organization settings > Usage, Owners can set a monthly spend limit for the entire organization. This limit caps total usage credit spend across the organization, regardless of individual or seat limits.

The Usage and spend limits section shows the current limit, or Unlimited if none is set. Click "Adjust limit" to open a modal where you can either enter an amount and click "Set spend limit," or click "Set to unlimited" to remove the organization-wide monthly spend limit.

Changes to your organization’s overall spend limit go into effect immediately.
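
The organization-wide limit is compared against the combined spend of all members. A minimal sketch, assuming a hypothetical `Organization` class, made-up members and amounts, and `None` standing in for Unlimited:

```python
from dataclasses import dataclass, field
from typing import Dict, Optional


@dataclass
class Organization:
    """Hypothetical model of the organization-wide monthly spend limit."""

    monthly_limit_cents: Optional[int] = None  # None means Unlimited
    spend_by_member: Dict[str, int] = field(default_factory=dict)

    def can_spend(self) -> bool:
        if self.monthly_limit_cents is None:
            return True
        # The limit applies to the sum across all members.
        return sum(self.spend_by_member.values()) < self.monthly_limit_cents


org = Organization(spend_by_member={"member_a": 6_000, "member_b": 3_000})
print(org.can_spend())  # True

# The new limit is read on the very next check, so it applies immediately.
org.monthly_limit_cents = 8_000
print(org.can_spend())  # False
```

In this sketch, lowering the limit below what has already been spent stops further usage credit spend right away.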

Seat spend limits for seat-based Enterprise plans

On seat-based Enterprise plans only, Owners and Primary Owners can set spend limits that apply to all users within a specific seat tier.

Select the "By group" tab to see Standard seats and Premium seats groups. Click the "..." icon next to the current limit, then "Edit limit." This opens a modal where you can either select "Set dollar amount" and input an amount, or click "Unlimited" to remove the limit for that seat type. Click "Set limit" to save your changes.


User-level spend limits

Owners and Primary Owners can also set individual monthly spend limits for each member by finding Spend limits by user and clicking the "..." button next to the user, then "Edit limit."

Enter the amount and click "Set limit." Alternatively, selecting "Set to unlimited" will remove that member's monthly spend limit (they will still be subject to any organization or seat-level spend limits).
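
To illustrate why an unlimited member can still be stopped, here is a sketch that checks all three levels together. The organization limit is the hard ceiling, an individual limit overrides the seat-tier limit when one is set, and the seat-tier limit is compared against each member's own spend; `blocking_level`, its parameters, and the amounts are hypothetical.

```python
from typing import Optional


def blocking_level(
    org_spend: int,
    member_spend: int,
    org_limit: Optional[int],
    seat_limit: Optional[int],
    user_limit: Optional[int],
) -> Optional[str]:
    """Return the first limit that has been reached, or None (hypothetical helper)."""
    checks = (
        ("organization", org_spend, org_limit),
        # The seat-tier limit is applied per member, unless an individual limit overrides it.
        ("seat", member_spend, seat_limit if user_limit is None else None),
        ("user", member_spend, user_limit),
    )
    for level, spend, limit in checks:
        # A limit of None means unlimited at that level, so it is skipped.
        if limit is not None and spend >= limit:
            return level
    return None


# The member has no individual limit, but the seat-tier limit still applies.
print(blocking_level(40_000, 5_200, 100_000, 5_000, None))  # seat
```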

User-level limits give owners fine-grained control over usage credits, since each member's limit can reflect their role or individual needs. Once a user reaches their spend limit, their usage credits are automatically paused until the end of the month. They will need to wait for their usage limits to reset before using Claude again.

The Spend limits by user section also has an MTD Spend (month-to-date) column, so you can track members' usage patterns and optimize seat assignments.
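
A month-to-date figure is a per-member sum of charges since the start of the month. A minimal sketch, assuming calendar months; the `mtd_spend` function, the record layout, and the sample charges are hypothetical.

```python
from collections import defaultdict
from datetime import date
from typing import Dict, Iterable, Tuple


def mtd_spend(charges: Iterable[Tuple[str, date, int]], today: date) -> Dict[str, int]:
    """Sum each member's charges from the first of the month through today."""
    # Assumption: the month is a calendar month.
    month_start = today.replace(day=1)
    totals: Dict[str, int] = defaultdict(int)
    for member, day, cents in charges:
        if month_start <= day <= today:
            totals[member] += cents
    return dict(totals)


# Made-up charges as (member, date, cents).
sample = [
    ("member_a", date(2025, 2, 27), 900),  # previous month, excluded
    ("member_a", date(2025, 3, 3), 400),
    ("member_b", date(2025, 3, 5), 250),
    ("member_a", date(2025, 3, 9), 100),
]
print(mtd_spend(sample, date(2025, 3, 10)))  # {'member_a': 500, 'member_b': 250}
```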


Usage credit pricing

Usage credits are billed at standard API rates; see our pricing page for details.
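
For a rough sense of the arithmetic, here is a sketch that estimates cost from token counts. It assumes only separate per-million-token rates for input and output; the function name is hypothetical and the rates are Claude Sonnet 5.6's base input and output prices, so substitute the current rates for your model from the pricing page.

```python
from decimal import Decimal


def estimate_cost(
    input_tokens: int,
    output_tokens: int,
    input_rate: Decimal,
    output_rate: Decimal,
) -> Decimal:
    """Estimate cost in dollars (hypothetical helper; rates are per million tokens)."""
    # Decimal avoids binary floating-point rounding errors in currency math.
    return (input_tokens * input_rate + output_tokens * output_rate) / 1_000_000


# Claude Sonnet 5.6 base rates: $2 input and $10 output per million tokens.
cost = estimate_cost(200_000, 50_000, Decimal("2"), Decimal("10"))
print(f"${cost:.2f}")  # $0.90
```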

Prices and plans are subject to change at Anthropic's discretion.


Request usage credits for seat-based Enterprise plans

Members of seat-based Enterprise plans will see a "Request usage credits" link upon hitting their included usage limit.

Click the link to ask organization Admins to either switch you to a Premium seat (if you're currently assigned to a Standard seat) or enable usage credits for your user account. The link then changes to Request sent to admin, confirming that your request was submitted.

Admins and Owners can review these requests in Organization settings > Usage. Clicking "Review requests" opens a modal that lists each requester, their current seat, and the time they asked for more usage. Click "Increase limit" next to each request you want to approve. Admins and above also receive a daily email listing all of your organization's outstanding requests.
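
The request flow can be modeled as a small queue. This is a sketch; `UsageRequest`, `outstanding`, the option labels, and the sample members are hypothetical.

```python
from dataclasses import dataclass
from datetime import datetime
from typing import List


@dataclass
class UsageRequest:
    """Hypothetical record with the fields shown in the review modal."""

    member: str
    seat: str  # "standard" or "premium"
    requested_at: datetime
    approved: bool = False

    def options(self) -> List[str]:
        # Only Standard seats can be moved up to Premium.
        if self.seat == "standard":
            return ["switch_to_premium", "enable_usage_credits"]
        return ["enable_usage_credits"]


def outstanding(requests: List[UsageRequest]) -> List[str]:
    """List members whose requests have not been approved yet."""
    return [request.member for request in requests if not request.approved]


queue = [
    UsageRequest("member_a", "standard", datetime(2025, 3, 3, 9, 0)),
    UsageRequest("member_b", "premium", datetime(2025, 3, 3, 11, 30)),
]
queue[0].approved = True  # stands in for clicking "Increase limit"
print(outstanding(queue))  # ['member_b']
```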

Disable usage credit requests

To prevent users from submitting requests for usage credits, an organization owner can follow these steps:

  1. Scroll to the bottom of the page and find Usage credit requests.

  2. Toggle it off.


Frequently asked questions

What happens when I reach my spend limit?

If your account is configured for usage credits and you exceed your set spend limit, you won't be able to use Claude, Cowork, or Claude Code again until the next billing period, or until your limits are adjusted.

Why was I able to exceed my spend limit?

It's possible to slightly exceed your spend limit. Our system checks whether you're within your limit before each request or message is sent, but it calculates your token consumption only after the request is processed. A single request can therefore push you past your limit. Once this happens, any subsequent requests will be blocked.
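
A short simulation shows how checking before a request and charging after it leads to a small overage. This is a minimal sketch, assuming requests are handled one at a time; `process_requests` and the amounts are hypothetical.

```python
from typing import List, Tuple


def process_requests(costs_cents: List[int], limit_cents: int) -> Tuple[int, List[str]]:
    """Simulate check-then-charge for sequential requests (hypothetical helper)."""
    spend = 0
    results: List[str] = []
    for cost in costs_cents:
        # The check sees only past spend; this request's cost isn't known yet.
        if spend >= limit_cents:
            results.append("blocked")
            continue
        # The cost is added after the request is processed.
        spend += cost
        results.append("allowed")
    return spend, results


# Made-up costs against a $10.00 limit.
print(process_requests([600, 300, 250, 100], 1_000))
# (1150, ['allowed', 'allowed', 'allowed', 'blocked'])
```

The third request starts at $9.00, so it passes the check and ends at $11.50. In this sequential sketch, the overage is always smaller than the cost of the last allowed request.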

Can usage credits be disabled completely?

Yes. Owners and Primary Owners can disable usage credits entirely. Members who reach their usage limits will then need to wait for those limits to reset before they can continue working.
