Get started with Claude in Chrome

Claude in Chrome is a browser extension that allows Claude to read, click, and navigate websites alongside you. You can launch Claude in Chrome tasks from the side panel in your Chrome browser, or through Claude Cowork or Claude Code.

Availability

Claude in Chrome is available on paid plans (Pro, Max, Ultra, Team, and Enterprise) in the Chrome side panel, Claude Cowork, and Claude Code. The side panel runs as a Claude Cowork session (on Pro plans, as the rollout reaches you). On Enterprise plans, an owner must first enable Claude in Chrome and Cowork in the cloud; until then, the side panel uses the classic experience.

Important: Claude in Chrome allows Claude to interact directly with websites on your behalf. It includes our safety classifiers but still carries risk. Please review Use Claude in Chrome safely before you start.


Where you can use Claude in Chrome

Claude Code integration

Claude Code and the Chrome extension work together for a build-test-verify workflow:

  • Build with Claude Code in your terminal, then deploy to a URL Claude can reach.

  • Test and verify in the browser with the Chrome extension.

  • Debug issues using console logs. Claude can read errors, network requests, and DOM state directly.

This integration is especially useful for design verification (comparing Figma mocks to built output), live debugging, and automated testing.
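
To try the build-test-verify loop on something small, you can serve a page with a known fault. This is a minimal sketch, assuming a local address that you open in Chrome is a URL Claude can reach. The page, the /api/items path, and the names route, DemoHandler, and start_server are hypothetical and exist only for this example.

```python
import threading
from http.server import BaseHTTPRequestHandler, ThreadingHTTPServer

# Hypothetical test page. Its request to /api/items fails, which produces
# a failed network request, a console error, and a change in DOM state.
PAGE = b"""<!doctype html>
<title>Debug demo</title>
<h1 id="status">Loading</h1>
<script>
  fetch("/api/items").then((response) => {
    if (!response.ok) {
      console.error("Request failed with status", response.status);
      document.getElementById("status").textContent = "Failed";
    }
  });
</script>
"""


def route(path):
    """Return (status, content type, body); only "/" exists."""
    if path == "/":
        return 200, "text/html; charset=utf-8", PAGE
    return 404, "text/plain; charset=utf-8", b"Not found"


class DemoHandler(BaseHTTPRequestHandler):
    def do_GET(self):
        status, content_type, body = route(self.path)
        self.send_response(status)
        self.send_header("Content-Type", content_type)
        self.send_header("Content-Length", str(len(body)))
        self.end_headers()
        self.wfile.write(body)


def start_server(port=8000):
    """Serve on localhost in a background thread and return the server."""
    # Assumption: a localhost URL open in Chrome is reachable by Claude.
    server = ThreadingHTTPServer(("127.0.0.1", port), DemoHandler)
    threading.Thread(target=server.serve_forever, daemon=True).start()
    return server
```

Call start_server() from an interactive Python session, open http://127.0.0.1:8000/ in Chrome, and ask Claude why the heading reads "Failed."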

Control browser actions from Claude Desktop (Chat, Claude Cowork, and Claude Code)

When you start a chat, task, or session in Claude Cowork that involves a website, Claude can open the site directly in Chrome and do the work by clicking, typing, and filling out forms the way a person would. You don't need to switch windows while Claude works in the browser.

Note: Claude Cowork also has a browser built into the Claude Desktop app, with nothing to install. It's rolling out gradually this week. If you already use Claude in Chrome, it stays your preferred browser for Cowork; otherwise Cowork uses the built-in browser by default. Choose either one in Settings > Cowork > Preferred browser. Learn more in Use the built-in browser in Claude Cowork.

Follow these steps to connect Claude in Chrome to your desktop app:

  1. Click your initials in the lower left corner, then select "Settings."

  2. Find Claude in Chrome in the list and click "Configure."

  3. Toggle the connector on, then download and install the extension if you haven't already.

Completing these steps adds Claude in Chrome to the "Connectors" drop-down in your chats with Claude. The connector is disabled by default, so you'll need to enable it manually for each conversation.

Chat with Claude in the browser side panel

Open the Claude side panel to work with Claude right next to the page you're on. Claude sees what's on the page and can act on it by reading, clicking, typing, navigating, and filling forms, so you can get help without leaving your browser window.

The side panel runs as a Claude Cowork session on Max, Ultra, and Team plans, on Pro plans as the rollout reaches you, and on Enterprise plans where your admin has enabled it. This means:

  • Your conversations are saved. Every side panel session appears in your history like any other Cowork session.

  • Sessions move with you. Start a session in the side panel and pick it up on the web, in Claude Desktop, or on Claude Mobile. Sessions live with your Claude account rather than with the machine you started on.

  • Your skills, plugins, and connectors work here. They behave the same way they do in Cowork on desktop. Save a skill in the side panel and run it from any surface.

The side panel is a good fit for in-the-moment browsing tasks:

  • Summarize or compare what's open across your tabs.

  • Pull details off a page into a note, doc, or form.

  • Walk through a task on a site step by step while you watch.

The side panel starts in "Automatically approve" mode: Claude works continuously, reviews each action for safety, and pauses to ask you when something needs your approval. If you switch to a different mode, the side panel keeps your choice for future sessions. Learn more in the Claude in Chrome permissions guide.

Note: On Enterprise plans, the Cowork side panel requires your admin to enable Cowork in the cloud and Claude in Chrome for your organization. If you see the classic side panel, contact your admin. Learn more in Claude in Chrome admin controls.

To open the side panel, click the Claude icon in your Chrome toolbar. It stays visible while you browse. If you haven't installed the extension yet, see Install Claude in Chrome below.

Note: The side panel reads the tab you're on with no extra setup. Tasks that need your local files, your computer, or Claude driving Chrome from another surface still need the Claude Desktop app open and connected, even though your session runs in the cloud.

Switch back to the classic side panel

If you'd rather use the previous side panel, you can switch back at any time:

  1. Open the side panel in Chrome.

  2. Click the three dots in the upper right corner.

  3. Select "Switch back to classic."

Note: Recorded workflows are available in the classic side panel only.
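
The rules for which side panel you get can be collected in one place. This is a rough sketch of the rules described in this article, not product code: the function and parameter names are hypothetical, and it assumes that Pro accounts the rollout hasn't reached yet see the classic side panel.

```python
def side_panel_mode(plan, *, pro_rollout_reached=False,
                    chrome_enabled=False, cloud_cowork_enabled=False,
                    switched_to_classic=False):
    """Hypothetical helper: return "cowork" or "classic" for a paid plan."""
    if plan in ("Max", "Ultra", "Team"):
        cowork_available = True
    elif plan == "Pro":
        # Assumption: Pro stays on classic until the rollout arrives.
        cowork_available = pro_rollout_reached
    elif plan == "Enterprise":
        # Both organization settings must be enabled.
        cowork_available = chrome_enabled and cloud_cowork_enabled
    else:
        raise ValueError(f"not a listed paid plan: {plan}")

    # You can switch back to classic at any time.
    if cowork_available and not switched_to_classic:
        return "cowork"
    return "classic"


def can_record_workflows(mode):
    """Recorded workflows are available in the classic side panel only."""
    return mode == "classic"


print(side_panel_mode("Enterprise", chrome_enabled=True))  # classic
```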

Model selection

Claude in Chrome works with all publicly available Claude models.


Install Claude in Chrome

  1. Open a Google Chrome browser window.

    1. Note: Claude in Chrome is not supported on other Chromium-based web browsers or mobile devices.

  2. Visit the Chrome Web Store to find Claude in Chrome.

  3. Click "Add to Chrome" to install the extension.

  4. Sign in with your Claude account credentials when prompted.

  5. Pin the extension by clicking the puzzle piece icon, then the thumbtack next to "Claude."

  6. Grant the necessary permissions to enable Claude to interact with your browser.

The Claude icon will appear in your Chrome toolbar. Click it to open Claude in a side panel that stays visible while you browse.


Permissions required to install Claude in Chrome

To install and use the extension, you need to grant Claude in Chrome the following permissions:

Permission                           Why Claude needs this
-----------------------------------  ---------------------
sidePanel                            This lets Claude appear as a panel on the side of your browser, so you can chat with Claude while browsing any website.
storage                              This lets Claude save your preferences so they're still there when you close and reopen your browser.
scripting                            This lets Claude read text on webpages so it can help you with tasks.
debugger                             This is what allows Claude to actually control your browser – clicking buttons, typing text, and taking screenshots – when you ask it to complete tasks for you.
tabGroups                            This lets Claude organize tabs it opens into a separate group with a different color, so you can easily tell which tabs Claude is using versus your personal browsing.
tabs                                 This lets Claude open, close, and switch between browser tabs when completing tasks for you.
alarms                               This lets Claude run scheduled tasks at specific times you choose – like checking something on a website at a set time every day.
notifications                        This lets Claude send you a notification on your computer when it finishes a task or needs you to take action.
system.display                       This lets Claude know the size of your screen so it can accurately click in the right places when automating tasks.
webNavigation                        This lets Claude intervene if it detects that you are on a high-risk website.
declarativeNetRequestWithHostAccess  This lets the extension identify itself to Anthropic's servers, helping us understand how the browser extension is being used and troubleshoot any issues.
offscreen                            This lets Claude play notification sounds in the background when your attention is needed.
nativeMessaging                      This will let the extension seamlessly integrate with other Anthropic products on your computer like Claude Desktop or Claude Code once we enable that capability.
downloads                            This lets Claude download files from websites and open them when you ask it to save or work with files as part of an automated workflow.
unlimitedStorage                     This lets Claude store more data locally (like complex instructions for a detailed workflow) beyond the normal limits that Chrome sets for extensions.

Refer to the Google Chrome Permissions documentation for more information.
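
Chrome extensions declare permissions like these in the "permissions" array of their manifest.json file. If you review extensions before approving them, a short script can compare a manifest with the permissions listed above. This is a minimal sketch: compare_permissions is a hypothetical helper, and the sample manifest is invented for illustration and is not the extension's actual manifest.

```python
import json

# The permissions listed in this article.
DOCUMENTED = {
    "sidePanel", "storage", "scripting", "debugger", "tabGroups", "tabs",
    "alarms", "notifications", "system.display", "webNavigation",
    "declarativeNetRequestWithHostAccess", "offscreen", "nativeMessaging",
    "downloads", "unlimitedStorage",
}


def compare_permissions(manifest_text):
    """Hypothetical helper: return (undocumented, missing) permission names."""
    declared = set(json.loads(manifest_text).get("permissions", []))
    return sorted(declared - DOCUMENTED), sorted(DOCUMENTED - declared)


# Invented sample, not the real manifest.
sample = '{"manifest_version": 3, "permissions": ["tabs", "storage", "history"]}'
undocumented, missing = compare_permissions(sample)
print(undocumented)  # ['history']
```

The sketch reads only "permissions"; a fuller review would also cover the manifest's "host_permissions" and "optional_permissions" keys.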

Core capabilities

Record a workflow (classic side panel)

In the classic side panel, you can teach Claude a workflow by recording the steps yourself so that Claude can repeat them. This is useful for browser tasks that follow the same pattern each time. Recording isn't available when the side panel runs as a Cowork session. To record a workflow:

  1. Click the record icon in the extension panel.

  2. Perform the steps you want Claude to learn.

  3. Stop recording when finished.

  4. Save the workflow as a shortcut for future use.

Console logs

Claude can read browser console output (including errors), network requests, and DOM state. This helps developers identify and debug issues without leaving the browser.
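
The sketch below picks out problems from events in the shape used by the Chrome DevTools Protocol. This article doesn't describe how the extension collects the data. The summarize_problems helper and the sample events are hypothetical.

```python
def summarize_problems(events):
    """Hypothetical helper: list console errors and failed HTTP responses."""
    problems = []
    for event in events:
        method, params = event["method"], event["params"]
        if method == "Runtime.consoleAPICalled" and params["type"] == "error":
            # Primitive arguments carry "value"; fall back to "description".
            parts = [str(arg.get("value", arg.get("description", "")))
                     for arg in params["args"]]
            problems.append("console error: " + " ".join(parts))
        elif method == "Network.responseReceived":
            response = params["response"]
            if response["status"] >= 400:
                problems.append(f"HTTP {response['status']}: {response['url']}")
    return problems


# Invented events, trimmed to the fields the helper reads.
sample_events = [
    {"method": "Network.responseReceived",
     "params": {"response": {"status": 404, "url": "https://example.com/api"}}},
    {"method": "Runtime.consoleAPICalled",
     "params": {"type": "log", "args": [{"value": "ready"}]}},
    {"method": "Runtime.consoleAPICalled",
     "params": {"type": "error", "args": [{"value": "status"}, {"value": 404}]}},
]

for problem in summarize_problems(sample_events):
    print(problem)
```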

Scheduled tasks

Set recurring browser tasks to run automatically on a daily, weekly, monthly, or annual schedule. To schedule one of your Claude in Chrome shortcuts, click the clock icon in the upper right corner of the extension panel.
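
The four frequencies can be sketched as date arithmetic from a first run. This is an illustration, not the extension's scheduler: the helper names are hypothetical, and moving a run to the last day of a shorter month is the helper's own behavior.

```python
import calendar
from datetime import datetime, timedelta


def add_months(start, months):
    """Shift a datetime by whole months, keeping the time of day."""
    year, month_index = divmod(start.year * 12 + start.month - 1 + months, 12)
    month = month_index + 1
    # This helper clamps to the last day when the month is shorter.
    day = min(start.day, calendar.monthrange(year, month)[1])
    return start.replace(year=year, month=month, day=day)


def nth_run(first, frequency, n):
    """Hypothetical helper: time of the nth repeat after the first run."""
    if frequency == "daily":
        return first + timedelta(days=n)
    if frequency == "weekly":
        return first + timedelta(weeks=n)
    if frequency == "monthly":
        return add_months(first, n)
    if frequency == "annually":
        return add_months(first, 12 * n)
    raise ValueError(f"unknown frequency: {frequency}")


first_run = datetime(2025, 1, 31, 9, 0)
print(nth_run(first_run, "monthly", 1))  # 2025-02-28 09:00:00
print(nth_run(first_run, "monthly", 2))  # 2025-03-31 09:00:00
```

Counting from the first run rather than the previous one keeps a task set for the 31st from drifting to the 28th after February.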

Multi-tab functionality

Claude can manage multiple browser tabs simultaneously. Drag tabs into Claude's designated tab group so Claude can view and interact with all of them at once, and you won't need to switch between tabs to compile information.

Enhanced site navigation

Claude has built-in knowledge of how to navigate popular platforms including Slack, Google Calendar, Gmail, Google Docs, and GitHub. Simple commands like "schedule a meeting" or "update the doc" work without detailed step-by-step instructions. We're continuously expanding Claude's site-specific capabilities.

Sign in with 1Password

When a task requires signing in, Claude can request the login from 1Password instead of stopping at the login page. You approve each request with biometrics, and 1Password fills the credential directly so Claude never sees your password or one-time code. 1Password for Claude is in beta on macOS. Learn more in Get started with 1Password for Claude.

Background workflows

Claude handles complex, multi-step workflows and keeps working when you switch tabs, as long as Chrome stays open. Enable notifications to get an alert when Claude needs permission or completes a task, so you can focus on other work in the meantime.

Visual context sharing

Share visual information directly with Claude by uploading images or capturing screenshots of specific screen regions. Pointing Claude to the exact button, field, or detail is much faster than describing a complex layout in words.

Image uploads

Give Claude an image and tell it where to upload it, such as an expense report, a form attachment, or a picture upload field.

Shortcuts

Save the prompts that work best for you as shortcuts so you can reuse them:

  1. After crafting a prompt that works well, save it as a shortcut.

  2. Access your saved shortcuts by typing "/" in the chat.

  3. Select your shortcut to instantly apply the same instructions.

  4. Edit or delete shortcuts through the extension settings.

You can also schedule shortcuts to automate recurring tasks.

Contextual suggestions

Get prompt suggestions and helpful tips based on the website you're visiting, so you always have a starting point with Claude.


For Team and Enterprise users

If you're using Claude in Chrome on a Team or Enterprise plan, your admin may have configured settings that affect your experience:

  • Extension availability: Your admin controls whether the extension is enabled for your organization.

  • Site access: Your admin can restrict which websites Claude is allowed to access using allowlists and blocklists.
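
The way an allowlist and a blocklist combine is sketched below: Claude never accesses a site on the blocklist, regardless of other settings, and an allowlist restricts Claude to approved sites. The helper name and domains are hypothetical.

```python
from urllib.parse import urlsplit


def is_allowed(url, allowlist, blocklist):
    """Hypothetical helper: decide whether a URL passes both lists."""
    host = urlsplit(url).hostname  # lowercased, without the port
    if not host:
        return False
    # A site on the blocklist is never accessed, regardless of other settings.
    if host in blocklist:
        return False
    # The allowlist restricts access to approved sites.
    return host in allowlist


allow, block = ["docs.example.com", "payroll.example.com"], ["payroll.example.com"]
print(is_allowed("https://docs.example.com/guide", allow, block))  # True
print(is_allowed("https://payroll.example.com/", allow, block))    # False
```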

If you're unable to install or use the extension, contact your organization's admin. For admin documentation, see Claude in Chrome admin controls.
