Get started with Claude in Chrome

Claude in Chrome is a browser extension that allows Claude to read, click, and navigate websites alongside you. You can launch Claude in Chrome tasks from the side panel in your Chrome browser, or through Claude Cowork or Claude Code.

Availability

Claude in Chrome is available on paid plans (Pro, Max, Ultra, Team, and Enterprise) in the Chrome side panel, Claude Cowork, and Claude Code. The side panel runs as a Claude Cowork session (on Pro plans, as the rollout reaches you). On Enterprise plans, an owner must first enable Claude in Chrome and Cowork in the cloud; until then, the side panel uses the classic experience.

Important: Claude in Chrome allows Claude to interact directly with websites on your behalf. It includes our safety classifiers, but using it still carries risk. Please review Use Claude in Chrome safely before use.


Where you can use Claude in Chrome

Claude Code integration

Claude Code and the Chrome extension work together for a build-test-verify workflow:

  • Build with Claude Code in your terminal, then deploy to a URL Claude can reach.

  • Test and verify in the browser with the Chrome extension.

  • Debug issues in the browser. Claude can read console errors, network requests, and DOM state directly.

This integration is especially useful for design verification (comparing Figma mocks to built output), live debugging, and automated testing.
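To try the build-test-verify loop on something small, you can serve a page with known bugs and ask Claude to find them. This is a minimal sketch: the page, paths, and port are hypothetical, and it assumes Claude can reach a localhost URL from the Chrome window on your machine.

```python
from http.server import BaseHTTPRequestHandler, ThreadingHTTPServer

# Hypothetical build output with two deliberate bugs: a request to a path
# that returns 404, and a lookup of a misspelled element ID ("sav").
PAGE = b"""<!doctype html>
<title>Demo build</title>
<button id="save">Save</button>
<script>
  fetch("/api/missing");
  document.getElementById("sav").addEventListener("click", () => {});
</script>"""


def route(path: str) -> tuple[int, bytes]:
    """Return the status code and body for a request path."""
    if path == "/":
        return 200, PAGE
    return 404, b"Not found"


class DemoHandler(BaseHTTPRequestHandler):
    def do_GET(self) -> None:
        status, body = route(self.path)
        self.send_response(status)
        self.send_header("Content-Type", "text/html; charset=utf-8")
        self.send_header("Content-Length", str(len(body)))
        self.end_headers()
        self.wfile.write(body)


def serve(port: int = 8000) -> None:
    """Serve the page on localhost until interrupted (port is an assumption)."""
    ThreadingHTTPServer(("127.0.0.1", port), DemoHandler).serve_forever()
```

Call serve(), open http://127.0.0.1:8000/ in Chrome, and ask Claude to check the console and network activity. The page produces one failed request and one script error.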

Control browser actions from Claude Desktop (Chat, Claude Cowork, and Claude Code)

When you start a chat, task, or session in Claude Cowork that touches a website, Claude can open the site directly in Chrome and do the work by clicking, typing, and filling out forms the way a person would. You don't need to switch windows while it works.

Note: Claude Cowork also has a browser built into the Claude Desktop app, with nothing to install. It's rolling out gradually this week. If you already use Claude in Chrome, it stays your preferred browser for Cowork; otherwise Cowork uses the built-in browser by default. Choose either one in Settings > Cowork > Preferred browser. Learn more in Use the built-in browser in Claude Cowork.
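The browser choice in this note comes down to a short rule. The sketch below only models that rule; the function name and the "chrome" and "built-in" labels are hypothetical, not actual setting values.

```python
from typing import Optional


def cowork_browser(preferred: Optional[str], already_uses_chrome: bool) -> str:
    """Hypothetical model of which browser Cowork uses."""
    if preferred is not None:
        # An explicit choice under Preferred browser takes priority.
        return preferred
    # With no explicit choice, existing Claude in Chrome users keep Chrome.
    return "chrome" if already_uses_chrome else "built-in"


print(cowork_browser(None, already_uses_chrome=True))  # chrome
```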

Follow these steps to connect Claude in Chrome to your desktop app:

  1. Click your initials in the lower left corner, then select “Settings.”

  2. Find Claude in Chrome in the list and click “Configure.”

  3. Toggle the connector on, then download and install the extension if you haven’t already.

Completing these steps adds Claude in Chrome to the “Connectors” drop-down in your chats with Claude. The connector is off by default, so you’ll need to enable it manually for each conversation.

Chat with Claude in the browser side panel

Open the Claude side panel to work with Claude right next to the page you're on. Claude sees what's on the page and can act on it by reading, clicking, typing, navigating, and filling forms, so you can get help without leaving your browser window.

On Max, Ultra, and Team plans, on Pro plans as the rollout reaches you, and on Enterprise plans where your admin has enabled it, the side panel runs as a Claude Cowork session, which means:

  • Your conversations are saved. Every side panel session appears in your history like any other Cowork session.

  • Sessions move with you. Start a session in the side panel and pick it up on the web, in Claude Desktop, or on Claude Mobile. Sessions live with your Claude account rather than with the machine you started on.

  • Your skills, plugins, and connectors work here. They behave the same way they do in Cowork on desktop. Save a skill in the side panel and run it from any surface.

The side panel is a good fit for in-the-moment browsing tasks:

  • Summarize or compare what's open across your tabs.

  • Pull details off a page into a note, doc, or form.

  • Walk through a task on a site step by step while you watch.

The side panel starts in "Automatically approve" mode: Claude works continuously, reviews each action for safety, and pauses to ask you when something needs your approval. If you switch to a different mode, the side panel keeps your choice for future sessions. Learn more in the Claude in Chrome permissions guide.

Note: On Enterprise plans, the Cowork side panel requires your admin to enable Cowork in the cloud and Claude in Chrome for your organization. If you see the classic side panel, contact your admin. Learn more in Claude in Chrome admin controls.
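The plan conditions in this section can be read as a single check. This sketch only restates them; the function and parameter names are hypothetical.

```python
def side_panel_is_cowork(
    plan: str,
    *,
    pro_rollout_reached: bool = False,
    chrome_enabled: bool = False,
    cloud_cowork_enabled: bool = False,
) -> bool:
    """Hypothetical check: does the side panel run as a Cowork session?"""
    if plan in {"Max", "Ultra", "Team"}:
        return True
    if plan == "Pro":
        return pro_rollout_reached
    if plan == "Enterprise":
        # The admin must enable both settings for the organization.
        return chrome_enabled and cloud_cowork_enabled
    raise ValueError(f"Not a supported paid plan: {plan}")


print(side_panel_is_cowork("Enterprise", chrome_enabled=True))  # False
```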

To open the side panel, click the Claude icon in your Chrome toolbar. It stays visible while you browse. If you haven't installed the extension yet, see Install Claude in Chrome below.

Note: The side panel reads the tab you're on with no extra setup. Tasks that need your local files, your computer, or Claude driving Chrome from another surface still need the Claude Desktop app open and connected, even though your session runs in the cloud.

Note: Recorded workflows are available in the classic side panel only.

Model selection

Claude in Chrome works with all publicly available Claude models.


Install Claude in Chrome

  1. Open a Google Chrome browser window.

    1. Note: Claude in Chrome is not supported on other Chromium-based web browsers or mobile devices.

  2. Visit the Chrome Web Store to find Claude in Chrome.

  3. Click "Add to Chrome" to install the extension.

  4. Sign in with your Claude account credentials when prompted.

  5. Pin the extension by clicking the puzzle piece icon, then the thumbtack next to "Claude."

  6. Grant the necessary permissions to enable Claude to interact with your browser.

The Claude icon will appear in your Chrome toolbar. Click it to open Claude in a side panel that stays visible while you browse.


Permissions required to install Claude in Chrome

You will need to grant Claude in Chrome the following permissions to install and use the extension:

Permission                          | Why Claude needs this
------------------------------------|----------------------
sidePanel                           | Lets Claude appear as a panel on the side of your browser, so you can chat with Claude while browsing any website.
storage                             | Lets Claude save your preferences so they're still there when you close and reopen your browser.
scripting                           | Lets Claude read text on webpages so it can help you with tasks.
debugger                            | Lets Claude control your browser (clicking buttons, typing text, and taking screenshots) when you ask it to complete tasks for you.
tabGroups                           | Lets Claude organize the tabs it opens into a separate group with a different color, so you can tell Claude's tabs apart from your personal browsing.
tabs                                | Lets Claude open, close, and switch between browser tabs when completing tasks for you.
alarms                              | Lets Claude run scheduled tasks at times you choose, like checking something on a website at a set time every day.
notifications                       | Lets Claude send a notification to your computer when it finishes a task or needs you to take action.
system.display                      | Lets Claude know the size of your screen so it can click in the right places when automating tasks.
webNavigation                       | Lets Claude intervene if it detects that you are on a high-risk website.
declarativeNetRequestWithHostAccess | Lets the extension identify itself to Anthropic's servers, which helps us understand how the extension is being used and troubleshoot issues.
offscreen                           | Lets Claude play notification sounds in the background when your attention is needed.
nativeMessaging                     | Will let the extension integrate with other Anthropic products on your computer, like Claude Desktop or Claude Code, once we enable that capability.
downloads                           | Lets Claude download files from websites and open them when you ask it to save or work with files as part of an automated workflow.
unlimitedStorage                    | Lets Claude store more data locally (like complex instructions for a detailed workflow) than Chrome's normal limits for extensions allow.

Refer to the Google Chrome Permissions documentation for more information.
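Chrome extensions declare names like these in the "permissions" array of their manifest.json file. If you're reviewing the extension, a sketch like this one could compare a manifest with the list above. The helper and the sample manifest are hypothetical and don't reflect the extension's actual manifest; host permissions, which are declared separately, aren't checked.

```python
import json

# Permission names listed in this article.
DOCUMENTED = {
    "sidePanel", "storage", "scripting", "debugger", "tabGroups", "tabs",
    "alarms", "notifications", "system.display", "webNavigation",
    "declarativeNetRequestWithHostAccess", "offscreen", "nativeMessaging",
    "downloads", "unlimitedStorage",
}


def compare_permissions(manifest_json: str) -> tuple[list[str], list[str]]:
    """Return (declared but not documented, documented but not declared)."""
    declared = set(json.loads(manifest_json).get("permissions", []))
    return sorted(declared - DOCUMENTED), sorted(DOCUMENTED - declared)


# Hypothetical manifest, for illustration only.
sample = '{"manifest_version": 3, "permissions": ["tabs", "storage", "history"]}'
extra, missing = compare_permissions(sample)
print(extra)  # ['history']
```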

Core capabilities

Record a workflow (classic side panel)

Recording a workflow is available only in the classic side panel, which some Enterprise organizations still have. If your side panel runs as a Cowork session, you can't switch back to the classic one. On Pro, Max, Ultra, and Team plans, you can record a skill in Claude for Mac instead.

In the classic side panel, you can teach Claude a workflow by recording the steps yourself so it can repeat them. This is useful for browser tasks that follow the same pattern each time. To record a workflow:

  1. Click the record icon in the extension panel.

  2. Perform the steps you want Claude to learn.

  3. Stop recording when finished.

  4. Save the workflow as a shortcut for future use.
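The four steps above follow a general record-and-replay pattern. This minimal sketch uses hypothetical types and replays steps literally, which is a simplification and not how Claude necessarily learns a workflow.

```python
from dataclasses import dataclass, field
from typing import Callable


@dataclass(frozen=True)
class Step:
    """Hypothetical recorded action."""
    action: str
    target: str


@dataclass
class Recorder:
    recording: bool = False
    steps: list[Step] = field(default_factory=list)
    shortcuts: dict[str, list[Step]] = field(default_factory=dict)

    def start(self) -> None:
        self.recording, self.steps = True, []

    def observe(self, step: Step) -> None:
        if self.recording:  # Ignore actions outside a recording.
            self.steps.append(step)

    def stop(self) -> None:
        self.recording = False

    def save(self, name: str) -> None:
        self.shortcuts[name] = list(self.steps)  # Store a copy.

    def replay(self, name: str, perform: Callable[[Step], None]) -> None:
        for step in self.shortcuts[name]:
            perform(step)


recorder = Recorder()
recorder.start()
recorder.observe(Step("click", "Reports"))
recorder.observe(Step("click", "Export"))
recorder.stop()
recorder.save("export-report")

replayed: list[Step] = []
recorder.replay("export-report", replayed.append)
```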

Console logs

Claude can read browser console output (including errors), network requests, and DOM state. This helps developers identify and debug issues without leaving the browser.
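Chrome exposes this kind of data through the Chrome DevTools Protocol. As a rough illustration, the sketch below pulls console errors and failed responses out of protocol-style events. The sample events are made up.

```python
def find_problems(events: list[dict]) -> list[str]:
    """Hypothetical helper: collect console errors and HTTP 4xx/5xx responses."""
    problems = []
    for event in events:
        params = event["params"]
        if event["method"] == "Runtime.consoleAPICalled":
            if params["type"] == "error":
                # Primitive arguments carry "value"; objects may only have "description".
                parts = [str(a.get("value", a.get("description", ""))) for a in params["args"]]
                problems.append("console: " + " ".join(parts))
        elif event["method"] == "Network.responseReceived":
            response = params["response"]
            if response["status"] >= 400:
                problems.append(f"network: {response['status']} {response['url']}")
    return problems


# Made-up events, trimmed to the fields used above.
events = [
    {"method": "Runtime.consoleAPICalled",
     "params": {"type": "log", "args": [{"value": "ready"}]}},
    {"method": "Runtime.consoleAPICalled",
     "params": {"type": "error", "args": [{"value": "save failed"}]}},
    {"method": "Network.responseReceived",
     "params": {"response": {"status": 404, "url": "https://example.com/api"}}},
]
print(find_problems(events))
```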

Scheduled tasks

To run a task on a schedule, use scheduled tasks in Claude. If the task needs Chrome, set it up in Claude Desktop and turn on "Require this computer." The task runs while your computer is awake and Claude Desktop is open.

On Team and Enterprise plans, shortcuts you already scheduled in the extension keep running, and the classic side panel can still schedule new ones.
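If a scheduled task that needs Chrome doesn't run, the conditions in this section work as a checklist. This sketch uses hypothetical names and covers only the conditions stated here.

```python
def chrome_task_blockers(
    require_this_computer: bool, computer_awake: bool, desktop_open: bool
) -> list[str]:
    """Hypothetical checklist: return the conditions that aren't met."""
    checks = [
        (require_this_computer, "turn on Require this computer"),
        (computer_awake, "keep the computer awake"),
        (desktop_open, "keep Claude Desktop open"),
    ]
    return [fix for ok, fix in checks if not ok]


print(chrome_task_blockers(True, False, True))  # ['keep the computer awake']
```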

Multi-tab functionality

Claude can manage multiple browser tabs at once. Drag tabs into Claude's tab group so it can view and interact with all of them, and you won't need to switch between tabs to compile information yourself.

Enhanced site navigation

Claude has built-in knowledge of how to navigate popular platforms including Slack, Google Calendar, Gmail, Google Docs, and GitHub. Simple commands like "schedule a meeting" or "update the doc" work without detailed step-by-step instructions. We're continuously expanding Claude's site-specific capabilities.

Sign in with 1Password

When a task requires signing in, Claude can request the login from 1Password instead of stopping at the login page. You approve each request with biometrics, and 1Password fills the credential directly so Claude never sees your password or one-time code. 1Password for Claude is in beta on macOS. Learn more in Get started with 1Password for Claude.

Sign in with the secure form

When a task requires signing in, Claude can show you a secure sign-in form in Claude Desktop, on the computer where Chrome is open. Check that the form names the site you expect, then enter your password or one-time code. The browser fills it in for you. Support for PINs and API keys is rolling out gradually. Claude can also look for a one-time code in your connected apps, such as email, and ask you to approve it.

The form and codes work in chats and Cowork tasks when Claude Desktop is open on macOS or Windows. They aren't available for some organizations, including those that have enabled HIPAA. Learn more about what Claude can see in Use Claude in Chrome safely.

The form isn't available on every site. If it doesn't appear, sign in on the site yourself, and don't type your password into the chat.
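Checking that the form names the site you expect means reading the full hostname, because lookalike addresses often contain the real name. This sketch shows one way to compare hostnames; the helper and example domains are hypothetical, and it isn't a check the form is known to perform.

```python
from urllib.parse import urlsplit


def matches_expected_site(url: str, expected_host: str) -> bool:
    """Hypothetical check: is the URL on the expected host or a subdomain of it?"""
    host = (urlsplit(url).hostname or "").lower()
    expected = expected_host.lower()
    # The leading dot rejects names such as "notexample.com".
    return host == expected or host.endswith("." + expected)


print(matches_expected_site("https://login.example.com/", "example.com"))      # True
print(matches_expected_site("https://example.com.evil.test/", "example.com"))  # False
```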

Background workflows

Claude handles complex, multi-step workflows and keeps working even when you switch tabs (as long as Chrome is open). Enable notifications to get an alert when Claude needs permission or completes a task, so you can focus on other work in the meantime.

Visual context sharing

Share visual information directly with Claude by uploading images or capturing screenshots of specific screen regions. Pointing Claude to the exact button, field, or detail is much faster than describing a complex layout in words.

Image uploads

Give Claude an image and tell it where to upload it, such as an expense report, a form attachment, or a picture upload field.

Skills and shortcuts

To reuse instructions, save them as a skill and type "/" in the side panel to run it.

Shortcuts are the older way to do this. They work only in the classic side panel, on Team and Enterprise plans:

  1. After crafting a prompt that works well, save it as a shortcut.

  2. Access your saved shortcuts by typing "/" in the chat.

  3. Select your shortcut to instantly apply the same instructions.

  4. Edit or delete shortcuts through the extension settings.

On Pro and Max plans, shortcuts no longer run. If you saved some, you can still see and copy them in the extension's settings.

Contextual suggestions

Get prompt suggestions and helpful tips based on the website you're visiting, so you always have a starting point with Claude.


For Team and Enterprise users

If you're using Claude in Chrome on a Team or Enterprise plan, your admin may have configured settings that affect your experience:

  • Extension availability: Your admin controls whether the extension is enabled for your organization.

  • Site access: Your admin can restrict which websites Claude is allowed to access using allowlists and blocklists.

If you're unable to install or use the extension, contact your organization's admin. For admin documentation, see Claude in Chrome admin controls.
