What happens to a user's data when they are removed from a Team or Enterprise organization?

This article explains what happens to projects, chats, and skills when a member is removed from your Team or Enterprise plan organization.

Delete individual accounts within an organization

If you are a non-Owner member of a Team or Enterprise plan, you will need to contact an organization Owner to have your account removed.

Removing a user from your organization doesn’t delete their account or data. If you’re an Owner or Primary Owner, you can ask Support to permanently delete a removed user’s account and data:

  1. If you need a copy of the user’s data, run an organization data export from the Primary Owner’s account first. The export still includes a removed user’s data. It lists the user’s artifacts as links, not copies. You may not be able to open private ones, and the links stop working once the account is deleted. Data exports don't include the new version of projects (beta) yet.

  2. If your organization provisions users through SCIM, remove the user in your identity provider (IdP). Otherwise, they may be provisioned again.

  3. Contact Support from your own email address. Include the user’s email address, and confirm in writing that their account and data should be deleted.

Important: Deletion is permanent and can’t be undone.
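Because deletion is permanent, the order of the steps above matters. Here is a minimal sketch of that order as a checklist you might keep for internal use. The DeletionRequest class, its fields, and the deletion_steps function are hypothetical names for illustration, not an Anthropic API, and the code doesn't export or delete anything.

```python
from dataclasses import dataclass


@dataclass
class DeletionRequest:
    """Hypothetical record of one deletion request (not an Anthropic API)."""
    requester_role: str  # e.g. "Owner" or "Primary Owner"
    need_copy: bool      # True if you want to keep a copy of the user's data
    uses_scim: bool      # True if users are provisioned through SCIM


def deletion_steps(request: DeletionRequest) -> list[str]:
    """Return the manual steps to follow, in order (hypothetical helper)."""
    # Only an Owner or Primary Owner can ask Support to delete the account.
    if request.requester_role not in {"Owner", "Primary Owner"}:
        raise PermissionError("Contact an organization Owner instead.")

    steps = []
    if request.need_copy:
        # Export comes first because deletion can't be undone.
        steps.append("Run a data export from the Primary Owner's account")
    if request.uses_scim:
        # Otherwise the IdP may provision the user again.
        steps.append("Remove the user in your IdP")
    steps.append("Contact Support and confirm the deletion in writing")
    return steps


for step in deletion_steps(DeletionRequest("Owner", need_copy=True, uses_scim=True)):
    print(step)
```

The first two steps depend on your situation, while contacting Support is always required and always comes last.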

Delete organization-level accounts

For help deleting your organization’s Team or Enterprise plan, contact our Support team. Organization-level account deletion requests must come from your account’s Primary Owner.

Will a user’s projects still be accessible after removing them?

Once a user is removed from your Team or Enterprise organization, whether remaining members can access their projects depends on each project’s visibility settings.

Private projects

If the project’s visibility was set to private, other members of the organization can’t access it once the team member has been removed. To hand off a private project, the team member needs to change its permissions before they are removed, either by letting everyone in the organization edit it or by inviting specific users and granting them "Can edit" permissions.

In the new version of projects (beta), projects stay with the removed user's account, and other members can't open them. If the account is re-added, its projects come back.

Shared projects

If a removed team member shared their project with the entire organization, it appears under the "Team" tab, where remaining members can view or edit it, depending on their permissions. If the removed team member shared the project with specific users only, it appears under the "Shared with me" tab for those users after the member is removed from the organization.
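The private and shared cases can be summarized as one decision rule. This is a minimal sketch, not how the product is implemented: the Project class, the visibility labels, and the tab_after_removal function are hypothetical. It leaves out the new version of projects (beta).

```python
from dataclasses import dataclass, field
from typing import Optional


@dataclass
class Project:
    """Hypothetical model of a project whose creator has been removed."""
    visibility: str  # hypothetical labels: "private", "organization", "specific"
    shared_with: set[str] = field(default_factory=set)  # used for "specific"


def tab_after_removal(project: Project, viewer: str) -> Optional[str]:
    """Return the tab where a remaining member finds the project, or None."""
    if project.visibility == "organization":
        return "Team"
    if project.visibility == "specific" and viewer in project.shared_with:
        return "Shared with me"
    # Private projects, and projects shared only with other people.
    return None


handoff = Project("specific", shared_with={"alex@example.com"})
print(tab_after_removal(handoff, "alex@example.com"))  # Shared with me
print(tab_after_removal(handoff, "sam@example.com"))   # None
```

The sketch only answers where a project shows up. Whether a member can view or edit it still depends on their permissions.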

Will a user’s chats still be accessible after removing them?

When a user is removed from your Team or Enterprise organization, remaining members can no longer access their chats. This includes chat snapshots that were shared with the organization. After the user who created the chat is removed, remaining members see this message when they open a shared chat URL: "Conversation not found. The requested conversation either doesn't exist or you don't have permission to access it."

The removed user’s data is still included in any data exports run by your organization’s Primary Owner. For Enterprise organizations, it also remains subject to any custom data retention settings you have configured. Custom data retention doesn’t cover the memory of members who have left your organization.

Data exports don't include the new version of projects (beta) yet.

Will a user's skills still be accessible after removing them?

Removing a user from your Team or Enterprise organization doesn't delete the skills they uploaded to their own account. Skills the user uploaded and never shared stay on their account and remain recoverable. If the user is later added back to the organization with the same email address, those skills will reappear under Customize > Skills, where they can download them.

What happens if a member is re-added to an organization?

If a team member is removed and later added back to the same organization with the same email address, their previous chats, projects, and skills are restored. The Primary Owner can also export the member’s project data and chats at any time (custom data retention settings may affect what is available, and data exports don’t include the new version of projects (beta) yet).
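One way to picture this is that removal ends membership but leaves the data in place, so re-adding the same email address brings it back. Here is a minimal sketch of that idea. The Organization class and its methods are hypothetical, not Anthropic’s implementation, and the sketch ignores data retention settings.

```python
class Organization:
    """Hypothetical model: membership and data are tracked separately."""

    def __init__(self) -> None:
        self.members: set[str] = set()
        self.data: dict[str, list[str]] = {}

    def add(self, email: str) -> None:
        self.members.add(email)
        # Keeps existing data for a returning email; starts empty otherwise.
        self.data.setdefault(email, [])

    def save(self, email: str, item: str) -> None:
        if email not in self.members:
            raise PermissionError("Not a member of this organization.")
        self.data[email].append(item)

    def remove(self, email: str) -> None:
        # Ends membership only; the data is not deleted.
        self.members.discard(email)

    def items_for(self, email: str) -> list[str]:
        # Items are restored when the same email address is added back.
        return list(self.data[email]) if email in self.members else []


org = Organization()
org.add("sam@example.com")
org.save("sam@example.com", "chat: roadmap")
org.remove("sam@example.com")
print(org.items_for("sam@example.com"))  # []
org.add("sam@example.com")
print(org.items_for("sam@example.com"))  # ['chat: roadmap']
```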

To learn more about Anthropic’s data retention periods, see here.
