Change your Team plan from monthly to annual billing

Updated over a month ago

Owners and Primary Owners of a Team plan billed monthly can switch to annual billing by following these steps:

  1. You’ll see a banner confirming your current monthly plan in your Billing settings; click the “Switch to Annual” button.

  2. Or from /upgrade, click the “Switch to Annual plan” button:

  3. The confirmation screen will display the total cost for your upgrade from monthly to annual billing:

  4. Click “Confirm subscription.”

  5. Your new annual Team plan will start immediately and you will be credited for any unused time on your previous monthly plan.
