Creating a new account after deletion

You may see the following message when you try to create an account: "The email you used is either associated with an existing account or an account that was active within the last 30 days." This message appears when you have a deleted account and have made multiple attempts to create a new account with the same email address.

If your previous account was disabled for Usage Policy violations, you won't be able to create a new account with the email address associated with that account, no matter how long you wait.
