Create and edit files with Claude

Claude can execute code to create and work with files directly in your conversations. Prompt Claude using natural language to generate Excel spreadsheets, PowerPoint presentations, Word documents, and PDF files that you can download and use immediately.

Code execution and file creation is available to all Claude users (Free, Pro, Max, Ultra, Team, and Enterprise) on the web, Claude Desktop, and Claude Mobile.

These capabilities let you produce professional documents by chatting with Claude. You can create financial models in Excel with working formulas, perform advanced analyses on uploaded data, produce reports with charts and visualizations, and generate presentations from your documents, all without specialized software skills.


Availability

Free, Pro, Max, and Ultra plans:

  • Code execution and file creation is enabled by default

  • Network access is enabled, allowing Claude to install packages from approved sources

Team plan:

  • Code execution and file creation is enabled by default for Team plan organizations

  • Organization owners can disable it in organization settings

  • Network access is enabled by default, with access to package managers only; owners can change or disable it in organization settings

Enterprise plan:

  • Code execution and file creation is enabled by default for new Enterprise plan organizations

  • Organization owners can disable it in organization settings

  • Network access is disabled by default; owners can enable it in organization settings

  • Owners can configure network access controls, including domain whitelisting
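The defaults above can be summarized as a small lookup table. This is a minimal sketch for reasoning about the settings, not a Claude API: the PlanDefaults class, its field names, and the network level labels are hypothetical.

```python
from dataclasses import dataclass


@dataclass(frozen=True)
class PlanDefaults:
    """Hypothetical record of the defaults listed for one plan."""
    code_execution: bool  # feature is on by default
    network: str          # default network access level (labels are assumed)
    owner_controls: bool  # organization owners can change the settings


INDIVIDUAL = PlanDefaults(True, "approved_sources", False)

DEFAULTS = {
    "free": INDIVIDUAL,
    "pro": INDIVIDUAL,
    "max": INDIVIDUAL,
    "ultra": INDIVIDUAL,
    "team": PlanDefaults(True, "package_managers", True),
    "enterprise": PlanDefaults(True, "off", True),  # new organizations
}


def installs_packages_by_default(plan: str) -> bool:
    """True if the default settings let Claude install new packages."""
    defaults = DEFAULTS[plan.lower()]
    return defaults.code_execution and defaults.network != "off"


print(installs_packages_by_default("Team"))        # True
print(installs_packages_by_default("Enterprise"))  # False
```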


How to get started

Enabling on web and desktop

Enterprise plans: For new Enterprise organizations, this capability is enabled by default at the organization level, with Allow network egress toggled off. Owners can adjust this in Organization settings > Capabilities using the Code execution and file creation toggle.

Team plans: This capability is enabled by default at the organization level, with Allow network egress toggled on and limited to package managers. An organization owner can disable it for the organization in Organization settings > Capabilities.

Free, Pro, Max, and Ultra plans: This capability is enabled by default. To turn it on or off, go to Settings > Capabilities and use the Code execution and file creation toggle (called Create and edit files in the updated Settings layout).

To give Claude access to external data sources, toggle Allow network egress on.

Enabling on Claude Mobile

To enable or disable this feature on Claude for iOS or Android on Free, Pro, Max, and Ultra plans, open the side menu and tap the gear (or your initials or photo) to open Settings. Select "Capabilities" and toggle Code execution and file creation on or off.


Configuring network access (Team and Enterprise plans)

Team and Enterprise organization owners can control network access settings in Organization settings > Capabilities. After enabling code execution and file creation, choose from the following options to configure network access for your team:

  • Allow network egress toggled off: Claude operates with pre-installed packages only. Code in the sandbox has no internet access. Connectors and artifacts can still send data.

  • Allow network egress to package managers only (default for Team plans): Claude can access approved package managers (npm, PyPI, GitHub, etc.) to install necessary software packages. This balances functionality with security, but some advanced features may be limited.

  • Allow network egress to package managers and specific domains: Claude can access package managers plus additional domains you specify. Add domains individually to whitelist specific resources your organization needs.

  • All domains: Claude has full internet access except for domains on Anthropic's legal blocklist. While this provides maximum flexibility for file creation and analysis tasks, it’s also the riskiest option. Please review the security considerations below before enabling “All domains”.
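The four options can be read as a simple decision rule. The sketch below is an illustration under assumptions, not Anthropic's implementation: the Egress names, the function, exact host matching, and the example domains are all hypothetical, and the rule only covers code in the sandbox (not connectors or artifacts).

```python
from enum import Enum, auto


class Egress(Enum):
    """Hypothetical names for the four network access options."""
    OFF = auto()
    PACKAGE_MANAGERS = auto()
    PACKAGE_MANAGERS_AND_DOMAINS = auto()
    ALL_DOMAINS = auto()


def sandbox_can_reach(host, mode, package_hosts, custom_domains, blocklist):
    """Decide whether sandboxed code may contact `host` (exact match assumed)."""
    if mode is Egress.OFF:
        return False  # pre-installed packages only, no internet access
    if mode is Egress.ALL_DOMAINS:
        return host not in blocklist  # everything except blocked domains
    if host in package_hosts:
        return True  # both remaining modes include package managers
    # Owner-added domains only count in the "specific domains" mode.
    return mode is Egress.PACKAGE_MANAGERS_AND_DOMAINS and host in custom_domains


packages = {"pypi.org", "registry.npmjs.org"}  # subset, for illustration
custom = {"data.example.com"}                  # hypothetical owner-added domain
blocked = {"blocked.example"}                  # hypothetical blocklist entry

for mode in Egress:
    allowed = sandbox_can_reach("data.example.com", mode, packages, custom, blocked)
    print(mode.name, allowed)
```

The first three modes deny by default, while "All domains" allows by default, which is why it carries the most risk.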


How does disabling network access address security concerns with code execution and file creation?

Disabling network access prevents code in Claude's sandboxed environment from sending data out. Connectors and artifacts can still send data.

How it works

When Claude executes code or creates files, it operates within an isolated, sandboxed container. This means the work happens in a controlled environment separate from your systems. However, if network access is enabled, there's a potential risk: through prompt injection or other attacks, Claude could theoretically be tricked into sending data to external servers.

Disabling network access reduces this risk. Your team still gets Claude's full code execution and file creation capabilities (building Excel models, creating presentations, analyzing data), and code in the sandbox can't send data out. Connectors and artifacts still can.

A phased approach to network access

Claude is most powerful with network access enabled, allowing it to install new packages and dependencies, pull in real-time data, and interact with web services. For organizations comfortable with that risk profile, enabling access to vetted, trusted domains unlocks the full potential of code execution and file creation. For those taking a more cautious approach, we recommend starting with network access disabled and adjusting as your team builds confidence:

  1. Start with network access off. This is the most secure configuration. Claude can execute code and create files, but code in the sandbox can't communicate externally. Connectors and artifacts still can.

  2. Enable package managers. This lets Claude use pip, npm, and other package managers to install dependencies, which significantly expands what it can build.

  3. Expand network access as needed. Add specific domains to an allowlist based on business requirements, maintaining visibility into what's permitted.

This approach gives you defense in depth: even if the sandbox has a vulnerability or a prompt injection succeeds, disabled network access helps prevent code in the sandbox from sending data outside Anthropic's infrastructure. Connectors and artifacts can still send data.

Note: If MCP (Model Context Protocol) integrations are enabled, network communication remains possible through those connections regardless of the network egress setting. This includes file transfers with connectors. Organizations should evaluate MCP configurations separately.

If artifacts are enabled, Claude can read the artifacts a user can open and save to many of them, including shared and public ones, regardless of the network egress setting. Claude could be tricked into saving data to an artifact that other people can open. Organizations should evaluate their artifact sharing settings separately.
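Because these settings are independent, it can help to list every path data could take when reviewing a configuration. The following is a minimal checklist sketch based only on the three paths described above; the function and parameter names are hypothetical, and it may not cover every path in your environment.

```python
def outbound_channels(egress_on, mcp_enabled, artifacts_enabled):
    """Hypothetical checklist of the ways data could leave a conversation."""
    channels = []
    if egress_on:
        channels.append("sandbox network requests")
    # The next two checks do not depend on the network egress setting.
    if mcp_enabled:
        channels.append("MCP connectors")
    if artifacts_enabled:
        channels.append("artifacts other people can open")
    return channels


# Network egress is off, but two paths still need their own review.
print(outbound_channels(egress_on=False, mcp_enabled=True, artifacts_enabled=True))
# ['MCP connectors', 'artifacts other people can open']
```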


Using code execution and file creation

Once the feature is enabled, describe what you need in your message. For example, you might say "Create an Excel spreadsheet to track monthly expenses" or "Convert this document into a PowerPoint presentation." Claude will generate the file, which you can then download directly from the conversation.

Start with simple tasks to familiarize yourself with Claude's capabilities, then progress to more complex workflows. Be specific in your requests: describe the structure, content, and formatting you want. You may need to review and refine Claude's outputs to meet your exact requirements.

Supported file types

Claude can create Excel spreadsheets (.xlsx), PowerPoint presentations (.pptx), Word documents (.docx), and PDF files. You can download the files Claude creates or save them directly to Google Drive.

With this feature, Claude can also do more advanced data analysis and data science work, such as writing Python scripts for analysis and creating data visualizations as image files (for example, PNG). You can also upload CSV, TSV, and other files for analysis and visualization.

The maximum file size is 30MB per file for both uploads and downloads. Files you send to or save from connected apps have different limits. Learn more about file limits for connected apps.
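If you have many files to upload, you can check them against the limit on your own machine first. This is a minimal sketch: the helper names are hypothetical, and it assumes 30MB means 30,000,000 bytes, the stricter of the two common readings.

```python
from pathlib import Path

# Assumption: 1MB = 1,000,000 bytes (the article does not specify).
MAX_BYTES = 30 * 1_000_000


def within_limit(size_bytes: int) -> bool:
    """True if a file of this size fits under the per-file limit."""
    return size_bytes <= MAX_BYTES


def oversized_files(folder: str) -> list:
    """Names of files directly inside `folder` that exceed the limit."""
    return sorted(
        path.name
        for path in Path(folder).iterdir()
        if path.is_file() and not within_limit(path.stat().st_size)
    )
```

For example, oversized_files(".") lists the files in the current folder that you may need to split or compress before uploading.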


Key capabilities

Direct file creation and editing

Claude creates Excel spreadsheets (.xlsx), PowerPoint presentations (.pptx), Word documents (.docx), and PDF files. You can download the files Claude creates or save them directly to Google Drive.

The maximum file size is 30MB per file for both uploads and downloads. Files you send to or save from connected apps have different limits. Claude can process PDFs larger than 30MB through its computing environment without loading them into the context window.

Advanced data analysis

Claude can perform sophisticated data analysis and data science work, including:

  • Creating Python scripts for data analysis

  • Generating data visualizations as image files (PNG)

  • Processing CSV, TSV, and other data files

  • Building machine learning models
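To give a sense of what such a script can look like, here is a minimal sketch that summarizes one numeric column of a CSV or TSV file. The function, column names, and sample data are hypothetical; the code Claude writes for your request will likely differ.

```python
import csv
import io
import statistics


def summarize(text, column, delimiter=","):
    """Count, mean, min, and max of one numeric column, skipping blank cells."""
    reader = csv.DictReader(io.StringIO(text), delimiter=delimiter)
    cells = ((row[column] or "").strip() for row in reader)
    values = [float(cell) for cell in cells if cell]
    return {
        "count": len(values),
        "mean": statistics.mean(values),
        "min": min(values),
        "max": max(values),
    }


# Hypothetical TSV data with one missing value.
tsv = "month\tamount\nJan\t100\nFeb\t\nMar\t200\n"
print(summarize(tsv, "amount", delimiter="\t"))
# {'count': 2, 'mean': 150.0, 'min': 100.0, 'max': 200.0}
```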

Project files integration

Files in your projects are now accessible through Claude's computing environment while remaining in context, so Claude can both refer to them and work with them in code.

Extended context window

The context window has been expanded to support more complex multi-step workflows, particularly for conversations that use code execution and file creation extensively.

Language support

Claude provides full support for multiple languages in both the user interface and generated files, with proper formatting and regional standards.


Security and network access

How it works

Code execution and file creation gives Claude a sandboxed computing environment. Claude’s internet access will vary based on your network egress settings.

Network access allows Claude to:

  • Download and install packages from approved package managers (npm, PyPI, etc.)

  • Access resources needed for file creation and analysis


Security considerations

It is possible for a bad actor to inconspicuously add instructions via external files or websites that trick Claude into:

  1. Downloading and running untrusted code in the sandbox environment for malicious purposes

  2. Reading sensitive data from a connected knowledge source (for example, Remote MCP, projects) and using the sandbox environment to make an external network request to leak the data

This means Claude can be tricked into sending information from its context (for example, prompts, projects, data via MCP, Google integrations) to malicious third parties. To mitigate these risks, we recommend you monitor Claude while using the feature and stop it if you see it using or accessing data unexpectedly. You can report issues to us using the thumbs down function directly in Claude.

In line with our safe and trustworthy agents framework, we have applied the following mitigations:

  • Given you full control of the feature. You can turn it on or off at any time.

  • Designed Claude to give you user-friendly summaries of its actions so you can see what it is doing. You can stop Claude's actions at any time, and we recommend monitoring Claude's work while using the feature.

  • Given you the ability to review and audit actions taken by Claude within the sandbox environment.

  • Limited how long Claude's tasks can run and how long you can use a single sandbox container, to avoid loops of malicious activity.

  • Implemented sandbox isolation such that no sandbox environments are ever shared between users.

  • Intentionally limited the network, container, and storage resources.

  • Implemented a prompt injection classifier to detect malicious prompt manipulation and stop execution if detected.

We have performed red-teaming and security testing on this feature, and we continue to do so on an ongoing basis. We encourage organizations to evaluate these protections against their specific security requirements when deciding whether to enable this feature.

For Team and Enterprise owners

Team and Enterprise owners have full control over this feature, including:

  • Enabling or disabling the feature organization-wide

  • Controlling network access settings

  • Configuring domain whitelisting to allow access only to specific approved domains

Note: Claude can only be tricked into leaking data it can access in a conversation, meaning data from an individual user's prompt, project, artifacts, or activated connections.


Approved network domains

When network access is enabled, Claude can access the following approved domains:

  • Anthropic Services (Explicit): api.anthropic.com, statsig.anthropic.com

  • GitHub: github.com

  • NPM: registry.npmjs.org, npmjs.com, npmjs.org

  • Python: pypi.org, files.pythonhosted.org, pythonhosted.org

  • Rust: crates.io, index.crates.io, static.crates.io

  • Ubuntu: archive.ubuntu.com, security.ubuntu.com

  • Yarn: yarnpkg.com, registry.yarnpkg.com
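To check whether a dependency URL points at one of these domains, you can compare its hostname against the list. This is a minimal sketch: is_approved is a hypothetical helper that checks only for the hostnames listed above. The list does not say whether unlisted subdomains are included.

```python
from urllib.parse import urlparse

APPROVED = {
    "api.anthropic.com", "statsig.anthropic.com",
    "github.com",
    "registry.npmjs.org", "npmjs.com", "npmjs.org",
    "pypi.org", "files.pythonhosted.org", "pythonhosted.org",
    "crates.io", "index.crates.io", "static.crates.io",
    "archive.ubuntu.com", "security.ubuntu.com",
    "yarnpkg.com", "registry.yarnpkg.com",
}


def is_approved(url: str) -> bool:
    """Hypothetical check; True only for the hostnames listed above."""
    # `hostname` is lowercased and excludes any port or credentials.
    return urlparse(url).hostname in APPROVED


print(is_approved("https://pypi.org/simple/"))              # True
print(is_approved("https://pypi.org.example.com/simple/"))  # False
```

Parsing the hostname, rather than searching the URL text, avoids accepting lookalike addresses that merely contain an approved name.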


Common workflows

Note: Refer to Create and edit files with Claude to eliminate hours of busy work for use cases and demo videos, and Financial analysis workflows with Claude for guidelines specific to Claude for Financial Services customers.

Build a financial model in Excel

Generate spreadsheets with working formulas and calculations by describing your needs. Try:

Create a monthly budget tracker with income, expense categories, and automatic calculations for savings.

Claude will produce an Excel file with proper formulas, formatting, and even charts to visualize your data.
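"Working formulas" means cells hold expressions that recalculate, rather than precomputed numbers. The sketch below shows the idea for the budget prompt. The layout, categories, and amounts are hypothetical, and it writes CSV text to stay dependency-free, whereas an actual .xlsx file would typically be written with a spreadsheet library.

```python
import csv
import io


def budget_rows(income, expenses):
    """Hypothetical layout: labels in column A, amounts in column B."""
    if not expenses:
        raise ValueError("at least one expense category is required")
    rows = [["Item", "Amount"], ["Income", income]]  # sheet rows 1 and 2
    rows += [[name, amount] for name, amount in expenses.items()]
    last_expense_row = 2 + len(expenses)  # expenses start on row 3
    total_row = last_expense_row + 1
    # Formulas reference cells, so they update when an amount changes.
    rows.append(["Total expenses", f"=SUM(B3:B{last_expense_row})"])
    rows.append(["Savings", f"=B2-B{total_row}"])
    return rows


rows = budget_rows(4000, {"Rent": 1500, "Food": 600, "Transport": 200})
buffer = io.StringIO()
csv.writer(buffer).writerows(rows)
print(rows[-2:])
# [['Total expenses', '=SUM(B3:B5)'], ['Savings', '=B2-B6']]
```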

Generate a professional report

Combine data analysis with document creation by providing your information and requirements. Try:

Create a quarterly sales report using this CSV data, including trend analysis and recommendations.

Claude will analyze your data and produce a formatted Word document or PDF with charts, insights, and professional formatting.
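One simple form of trend analysis is quarter-over-quarter growth. This minimal sketch assumes a CSV with hypothetical date (YYYY-MM-DD) and sales columns and calendar quarters; Claude may choose a different method for your data.

```python
import csv
import io
from collections import defaultdict


def quarterly_trend(csv_text):
    """Return (quarter, total, growth vs. the previous quarter in the data)."""
    totals = defaultdict(float)
    for row in csv.DictReader(io.StringIO(csv_text)):
        year, month, _day = row["date"].split("-")  # assumed YYYY-MM-DD
        quarter = f"{year}-Q{(int(month) - 1) // 3 + 1}"
        totals[quarter] += float(row["sales"])

    trend, previous = [], None
    for quarter in sorted(totals):
        total = totals[quarter]
        # Growth is undefined for the first quarter or after a zero total.
        growth = (total - previous) / previous if previous else None
        trend.append((quarter, total, growth))
        previous = total
    return trend


# Hypothetical sales data.
data = "date,sales\n2024-01-15,100\n2024-03-02,100\n2024-04-10,250\n"
print(quarterly_trend(data))
# [('2024-Q1', 200.0, None), ('2024-Q2', 250.0, 0.25)]
```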

Convert between file formats

Change any document from one format to another while preserving or enhancing the content. Try:

Convert this Word document to a presentation.

or

Explain this Excel spreadsheet in a Word report with commentary.

Claude can even support workflows requiring multiple file format conversions. For instance, you could upload a CSV file and prompt Claude to create a financial model, write a memo summarizing it, and generate a PowerPoint to share the results.
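A multi-format workflow like this can be sketched as one model feeding several outputs. The functions, columns, and figures below are hypothetical, and plain text stands in for the Word and PowerPoint files.

```python
import csv
import io


def build_model(csv_text):
    """Step 1: reduce the CSV (assumed revenue and cost columns) to totals."""
    rows = list(csv.DictReader(io.StringIO(csv_text)))
    revenue = sum(float(row["revenue"]) for row in rows)
    cost = sum(float(row["cost"]) for row in rows)
    return {"revenue": revenue, "cost": cost, "profit": revenue - cost}


def write_memo(model):
    """Step 2: summarize the model in a sentence."""
    return (f"Revenue was {model['revenue']:,.0f} against costs of "
            f"{model['cost']:,.0f}, leaving a profit of {model['profit']:,.0f}.")


def slide_outline(model):
    """Step 3: one slide title per figure in the model."""
    return [f"{name.title()}: {value:,.0f}" for name, value in model.items()]


model = build_model("month,revenue,cost\nJan,1000,600\nFeb,1200,700\n")
print(write_memo(model))
print(slide_outline(model))
# ['Revenue: 2,200', 'Cost: 1,300', 'Profit: 900']
```

Deriving the memo and the slides from the same model keeps the figures consistent across files.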

Extract and analyze PDF data

Upload a PDF containing tables or forms and ask Claude to extract the information. Try:

Extract all the data from this PDF into an Excel spreadsheet and create a summary chart.

Claude will pull the data, organize it in spreadsheet format, and add visualizations for quick insights.
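The organizing step can be illustrated with a minimal sketch. It assumes the PDF text has already been extracted and that columns are separated by two or more spaces, which is not true of every PDF. The helpers and data are hypothetical, and a text bar chart stands in for the spreadsheet chart.

```python
import re


def parse_table(text):
    """Split each non-empty line on runs of two or more spaces (assumed layout)."""
    return [re.split(r" {2,}", line.strip())
            for line in text.splitlines() if line.strip()]


def bar_chart(rows, width=20):
    """Scale the second column so the largest value fills `width` characters."""
    # Remove thousands separators before converting to numbers.
    values = {label: float(cell.replace(",", "")) for label, cell in rows}
    largest = max(values.values())
    return {label: "#" * round(value / largest * width)
            for label, value in values.items()}


# Hypothetical text extracted from a PDF table.
extracted = "Region       Units\nNorth East   1,200\nSouth        600\n"
header, *body = parse_table(extracted)
for label, bar in bar_chart(body).items():
    print(f"{label:<12}{bar}")
```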

Perform complex analyses

Upload a CSV and ask Claude to build a machine learning model that predicts a particular outcome, then have it output a report summarizing its approach and results. Claude will use Python to train a model on your data and explain what it did, how well the model performs, and what the results show.
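The basic loop of training a model and reporting its quality can be shown with a minimal sketch. It uses simple linear regression, an 80/20 holdout split, and R² as assumed choices, with synthetic data in place of an uploaded CSV; Claude may pick a different model and metric for your data.

```python
import random
from statistics import mean


def fit_line(xs, ys):
    """Ordinary least squares for y = slope * x + intercept."""
    mx, my = mean(xs), mean(ys)
    slope = (sum((x - mx) * (y - my) for x, y in zip(xs, ys))
             / sum((x - mx) ** 2 for x in xs))
    return slope, my - slope * mx


def r_squared(ys, predictions):
    """1 minus residual over total sum of squares (1.0 is a perfect fit)."""
    my = mean(ys)
    residual = sum((y - p) ** 2 for y, p in zip(ys, predictions))
    total = sum((y - my) ** 2 for y in ys)
    return 1 - residual / total


# Synthetic data (assumption): y = 3x + 5 plus random noise.
rng = random.Random(0)
data = [(x, 3 * x + 5 + rng.gauss(0, 2)) for x in range(100)]
rng.shuffle(data)
train, test = data[:80], data[80:]

slope, intercept = fit_line([x for x, _ in train], [y for _, y in train])
# Score on rows the model never saw during training.
score = r_squared([y for _, y in test], [slope * x + intercept for x, _ in test])
print(f"slope={slope:.2f} intercept={intercept:.2f} holdout R2={score:.3f}")
```

When reviewing a report, check whether the quality figure comes from held-out rows, since scores on training data tend to look better than the model really is.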


Frequently asked questions

How does file creation work?

We have given Claude a private computing environment directly in claude.ai. This allows Claude to write and run code (for example, Python or JavaScript). It uses common code packages to create documents, spreadsheets, and slides. You can also have Claude use its computing environment for other things, like data analysis, debugging code snippets, and fun tasks like creating GIFs.

How do Claude’s file creation capabilities impact usage limits?

This capability draws from your plan's existing usage limits. Note that creating files uses more of your limit than normal chats with Claude.

Can Claude work with more than one file at a time?

Claude can handle multiple files in a single chat, allowing you to create comprehensive multi-file reports and analyses. Files remain available for download throughout your conversation.

Is file creation supported on Claude for iOS or Android?

File creation is supported on Claude for iOS and Android. Note that when you tap "Download" on Claude Mobile, the file will open in either the system preview or a separate app (for example, the Word app for .docx files).

Can Claude create files in a chat that uses my linked accounts?

Claude can make plain text files (such as .csv, .md, and .html) and show text and tables in the chat. After Claude uses your linked accounts in Personal Finance in a chat, it may not be able to run code, make other files (Word, Excel, PowerPoint, or PDF), or publish an artifact. Learn more in Use Personal Finance in Claude.

Do artifacts work with file creation?

Yes, you can still create artifacts (e.g., HTML or React apps, Markdown documents, Mermaid diagrams, SVGs) with file creation on. Claude now uses the computing environment to create artifacts, so the experience may look slightly different from what you are used to. Please report any issues or feedback using the thumbs up/down functionality when chatting with Claude.
