Import and export your memory from Claude

Memory imports are available for Free, Pro, Max, Ultra, Team, and Enterprise plans on the web and Claude Desktop. They aren't currently available for Enterprise organizations that use the legacy memory experience.

You can transfer memory in both directions: import memories from another AI provider into Claude, or export your Claude memory for backup or migration.

Important: We've introduced an improved experience for memory from chats. The new experience is available on all plans (Free, Pro, Max, Ultra, Team, and Enterprise). A small number of users on these plans still use the legacy experience.

  • If you see Settings > Memory, or a "Generate memory from chats" setting in Settings > Your Claude in the updated Settings layout, you're using the new memory experience, and the main sections that follow apply to you.

  • If you see Memory in Settings > Capabilities, or a "Generate memory from chat history" setting in the updated Settings layout, you're using the legacy memory experience and can skip to the section "Information for legacy memory users."

Import memory into Claude

You can bring your memory over from other AI providers using Claude's built-in import flow.

Step 1: Export your memory from your current AI service

We recommend sending the following prompt to your current AI service. It's written to collect all of your context in a single chat.

I'm moving to another service and need to export my data. List every memory you have stored about me, as well as any context you've learned about me from past conversations. Output everything in a single code block so I can easily copy it. Format each entry as: [date saved, if available] - memory content. Make sure to cover all of the following — preserve my words verbatim where possible: Instructions I've given you about how to respond (tone, format, style, 'always do X', 'never do Y'). Personal details: name, location, job, family, interests. Projects, goals, and recurring topics. Tools, languages, and frameworks I use. Preferences and corrections I've made to your behavior. Any other stored context not covered above. Do not summarize, group, or omit any entries. After the code block, confirm whether that is the complete set or if any remain.

You can customize this prompt to exclude sensitive information so that it never reaches the import. If your current service can generate files, you can also ask it to export your memory as a Markdown file and keep a copy for your records.
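
If you'd rather screen the exported text yourself before pasting it, a short script can set aside entries that mention terms you choose. This is a minimal sketch that treats each line of the exported text as one entry. The function name, blocked terms, and sample entries are hypothetical.

```python
def filter_entries(exported_text, blocked_terms):
    """Hypothetical helper: split exported lines into (kept, dropped) lists."""
    terms = [term.lower() for term in blocked_terms]
    kept, dropped = [], []
    # Treat each non-empty line as one "[date] - content" entry.
    for raw_line in exported_text.splitlines():
        line = raw_line.strip()
        if not line:
            continue  # Skip blank lines between entries.
        # Case-insensitive substring match against the whole line.
        if any(term in line.lower() for term in terms):
            dropped.append(line)
        else:
            kept.append(line)
    return kept, dropped


# Hypothetical sample export.
sample = """[2024-03-01] - Prefers concise answers
[2024-03-05] - Home address is 1 Example Street
[] - Uses TypeScript at work"""

kept, dropped = filter_entries(sample, ["address"])
print("\n".join(kept))
```

Keyword matching only catches the exact terms you list, so read through the kept entries before you import them.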

Step 2: Open the import flow in Claude

To start the import, go to Settings > Your Claude (or Settings > Memory in the older Settings layout) and select "Import."

The import flow displays the prompt shown above, along with a text box where you can paste the results.

Step 3: Paste your exported memory and import

Paste the text exported from your previous AI provider into the text box and click "Add to memory." Claude extracts key information and stores it as individual memory entries, which you can review in the memory panel.

Your updated memory appears shortly after the import completes. Click "See what Claude learned about you" to start a new conversation with this prompt: "I updated my memory. What did you learn about me?"

Claude's memory focuses on work-related topics so that Claude can be a more effective collaborator. As a result, Claude may not retain imported personal details unrelated to work. To add specific information to Claude's memory, go to Settings > Your Claude and select "Open" next to Claude's memory (or go to Settings > Memory in the older Settings layout), then enter it in the "Tell Claude what to change" box. You can also ask Claude to add it in a chat.

Important: Memory imports are experimental and still in active development, so Claude may not always incorporate imported memories successfully.
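
To spot entries that may not have carried over, you can compare the text you imported with the memory Claude writes out afterward. Claude extracts key information rather than copying lines exactly, so this sketch uses simple word overlap instead of exact matching. It assumes both texts have one entry per line; the function names, the 0.5 threshold, and the sample text are hypothetical.

```python
import re


def words(text):
    """Return the set of lowercase alphanumeric words in text."""
    return set(re.findall(r"[a-z0-9]+", text.lower()))


def possibly_missing(imported_text, claude_text, threshold=0.5):
    """Hypothetical helper: list imported entries with no close match."""
    saved = [words(line) for line in claude_text.splitlines() if line.strip()]
    missing = []
    for line in imported_text.splitlines():
        # Assumption: entries start with a "[date] - " prefix; remove it.
        content = re.sub(r"^\s*\[[^\]]*\]\s*-\s*", "", line).strip()
        entry = words(content)
        if not entry:
            continue
        # Best fraction of this entry's words found in any one saved line.
        best = max((len(entry & other) / len(entry) for other in saved), default=0.0)
        if best < threshold:
            missing.append(content)
    return missing


# Hypothetical sample texts.
imported = "[2024-03-01] - Uses Python and PostgreSQL at work\n[] - Has a dog named Rex"
from_claude = "Works with Python and PostgreSQL at work"

print(possibly_missing(imported, from_claude))  # ['Has a dog named Rex']
```

Treat the result as a list to review by hand: a heavily reworded entry can be flagged even though Claude kept it.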

Export memory from Claude

To view your saved memory, go to Settings > Your Claude and select "Open" next to Claude's memory (or go to Settings > Memory in the older Settings layout). This view doesn't include Claude Duet's working notes. To remove those notes, delete your Claude Duet data.

Alternatively, you can retrieve your memory directly in a chat by asking Claude, "Write out your memories of me verbatim, exactly as they appear in your memory." Copy the response into a local file on your computer to keep it as a backup or to bring it to another AI service.

To download your memory as a .zip of Markdown files, go to Settings > Your Claude on the web or Claude Desktop and select "Export" next to "Export memory." This option doesn't appear if memory is off or data export is blocked. On Team and Enterprise plans, users see it only if "Allow members to export their own data" is turned on for their organization. Owners on these plans don't see it.
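
If you want to paste the downloaded memory into another service, it can help to merge the Markdown files into one block of text. This is a minimal sketch, assuming the files are UTF-8 encoded and end in .md. The function name and the file names in the sample archive are hypothetical and may not match your export.

```python
import io
import zipfile


def combine_markdown(zip_source):
    """Hypothetical helper: join every .md file in a .zip into one string."""
    sections = []
    # zip_source can be a file path or a binary file-like object.
    with zipfile.ZipFile(zip_source) as archive:
        # Sort names so the output order is stable between runs.
        for name in sorted(archive.namelist()):
            if name.lower().endswith(".md"):
                # Assumption: files are UTF-8 encoded.
                text = archive.read(name).decode("utf-8").strip()
                sections.append(f"## {name}\n\n{text}")
    return "\n\n".join(sections)


# Build a small in-memory archive with hypothetical file names.
buffer = io.BytesIO()
with zipfile.ZipFile(buffer, "w") as demo:
    demo.writestr("projects.md", "Building a reporting dashboard\n")
    demo.writestr("preferences.md", "Prefers concise answers\n")

combined = combine_markdown(buffer)
print(combined)
```

To use it on a real download, pass the path of your .zip file to combine_markdown instead of the in-memory sample.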


Information for legacy memory users

Important: We've introduced an improved experience for memory from chats. If you see Settings > Memory, or a "Generate memory from chats" setting in Settings > Your Claude in the updated Settings layout, you're using the new memory experience and the sections above apply to you. The sections below apply only to people on the legacy memory experience, who see Memory in Settings > Capabilities, or a "Generate memory from chat history" setting in the updated Settings layout.

Import memory into Claude

Memory imports aren't currently available for Enterprise plans on the legacy memory experience.

You can bring your memory over from other AI providers using Claude's built-in import flow.

Step 1: Export your memory from your current AI service

We recommend sending the following prompt to your current AI service. It's written to collect all of your context in a single chat.

I'm moving to another service and need to export my data. List every memory you have stored about me, as well as any context you've learned about me from past conversations. Output everything in a single code block so I can easily copy it. Format each entry as: [date saved, if available] - memory content. Make sure to cover all of the following — preserve my words verbatim where possible: Instructions I've given you about how to respond (tone, format, style, 'always do X', 'never do Y'). Personal details: name, location, job, family, interests. Projects, goals, and recurring topics. Tools, languages, and frameworks I use. Preferences and corrections I've made to your behavior. Any other stored context not covered above. Do not summarize, group, or omit any entries. After the code block, confirm whether that is the complete set or if any remain.

You can customize this prompt to exclude sensitive information so that it never reaches the import. If your current service can generate files, you can also ask it to export your memory as a Markdown file and keep a copy for your records.

Step 2: Open the import flow in Claude

There are two ways to start the import:

  • Go to Settings > Your Claude (or Settings > Capabilities in the older Settings layout), find the Memory section, and select "Import."

  • From the home screen, click "Get started" on the "Import memory to Claude" card.

The import flow displays the prompt shown above, along with a text box where you can paste the results.

Step 3: Paste your exported memory and import

Paste the text exported from your previous AI provider into the text box and click "Add to memory." Claude extracts key information and stores it as individual memory edits, which you can review by clicking "Manage edits."

Your updated memory appears within 24 hours after the import completes. Click "See what Claude learned about you" to start a new conversation with this prompt: "I updated my memory. What did you learn about me?"

Claude's memory focuses on work-related topics so that Claude can be a more effective collaborator. As a result, Claude may not retain imported personal details unrelated to work. To add specific information to Claude's memory, go to Settings > Your Claude and select "Open" or "Manage" next to Claude's memory (or, in the older Settings layout, go to Settings > Capabilities and click "View and manage memory"), then add the information as an edit.

Important: Memory imports are experimental and still in active development, so Claude may not always incorporate imported memories successfully.

Export memory from Claude

To view your saved memory, go to Settings > Your Claude and select "Open" or "Manage" next to Claude's memory (or, in the older Settings layout, go to Settings > Capabilities and click "View and manage memory"). This view doesn't include Claude Duet's working notes. To remove those notes, delete your Claude Duet data.

Alternatively, you can retrieve your memory directly in a chat by asking Claude, "Write out your memories of me verbatim, exactly as they appear in your memory." Copy the response into a local file on your computer to keep it as a backup or to bring it to another AI service.
