# Import and export your memory from Claude

Memory imports are available for Free, Pro, Max, Ultra, Team, and Enterprise plans on the web and Claude Desktop.

You can transfer your memory between Claude and other AI providers in either direction: import memories from another provider into Claude, or export your Claude memory for backup or migration.

**Important:** We've introduced an improved experience for memory from chats. The new experience is available on all plans (Free, Pro, Max, Ultra, Team, and Enterprise). A small number of Team and Enterprise organizations still use the legacy experience.

- If you see **Settings > Memory**, or a **Memory from chats** setting in **Settings > Your Claude** in the updated Settings layout, you're using the new memory experience, and the main sections that follow apply to you.

- If you see **Memory** in **Settings > Capabilities**, or a **Generate memory from chat history** setting in the updated Settings layout, you're using the legacy memory experience and can skip to **Information for legacy memory users**.

## Import memory into Claude

You can bring your memory over from other AI providers using Claude's built-in import flow.

### Step 1: Export your memory from your current AI service

We recommend using the following prompt. It's written specifically to help you get all of your context in one chat.

*I'm moving to another service and need to export my data. List every memory you have stored about me, as well as any context you've learned about me from past conversations. Output everything in a single code block so I can easily copy it. Format each entry as: [date saved, if available] - memory content. Make sure to cover all of the following — preserve my words verbatim where possible: Instructions I've given you about how to respond (tone, format, style, 'always do X', 'never do Y'). Personal details: name, location, job, family, interests. Projects, goals, and recurring topics. Tools, languages, and frameworks I use. Preferences and corrections I've made to your behavior. Any other stored context not covered above. Do not summarize, group, or omit any entries. After the code block, confirm whether that is the complete set or if any remain.*

You can customize this prompt to exclude sensitive information you don't want to import into Claude. If your current service supports generating files, you can also ask it to export your memory as a Markdown file and keep a copy for your records.
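
If you'd rather screen the export yourself before pasting it, a short script can drop entries that mention terms you choose. This is a minimal sketch, assuming your current service returned one entry per line in the format the prompt requests. The sample entries, the term list, and the `remove_sensitive` helper are hypothetical and aren't part of Claude's import flow.

```python
# Hypothetical sample export; assumes one "[date] - memory content" entry per line.
exported = """\
[2024-03-02] - Prefers concise answers with code examples.
[2024-05-18] - Home address is 123 Example Street.
[2024-06-09] - Uses Python and PostgreSQL at work."""

# Assumption: replace these with the terms you consider sensitive.
SENSITIVE_TERMS = ["address", "phone", "salary"]


def remove_sensitive(text: str, terms: list[str]) -> str:
    """Hypothetical helper: keep only lines that contain none of the terms."""
    lowered = [term.lower() for term in terms]
    kept = [
        line
        for line in text.splitlines()
        # Case-insensitive substring match against every term.
        if not any(term in line.lower() for term in lowered)
    ]
    return "\n".join(kept)


cleaned = remove_sensitive(exported, SENSITIVE_TERMS)
print(cleaned)
# [2024-03-02] - Prefers concise answers with code examples.
# [2024-06-09] - Uses Python and PostgreSQL at work.
```

Keyword matching only catches the terms you list, so read through the result before you import it.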

### Step 2: Open the import flow in Claude

To start the import, go to **Settings > Your Claude** (or **Settings > Memory** in the older Settings layout) and select "Start import."

The import flow displays the prompt shown above, along with a text box where you can paste the results.

### Step 3: Paste your exported memory and import

Paste the exported text from your previous AI provider into the text box and click "Add to memory." Claude extracts key information and stores it as individual memory entries, which you can review in the memory panel.

Your updated memory appears shortly after the import is complete. Click the "See what Claude learned about you" button to start a new conversation using this prompt: "I updated my memory. What did you learn about me?"

Claude's memory is designed to focus on work-related topics so that Claude can be a more effective collaborator. As a result, Claude may not retain imported personal details unrelated to work. To add specific information to Claude's memory, go to **Settings > Your Claude** and select "Manage" next to **Your memory** (or go to **Settings > Memory** in the older Settings layout), then enter it in the "Tell Claude what to change or remove" box. You can also ask Claude to add it in chat.

**Important:** Memory imports are **experimental and still in active development**. At this stage, Claude may not always incorporate imported memories successfully.
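
To spot entries that may not have carried over, you can compare the text you imported with the memory Claude shows you afterward (see **Export memory from Claude**). Because Claude extracts key information rather than copying entries word for word, this sketch uses a rough keyword-overlap check instead of exact matching. The sample text, both helpers, and the 0.5 threshold are hypothetical, and it assumes one `[date] - memory content` entry per line.

```python
import re

# Hypothetical sample data: what you imported, and what Claude shows afterward.
imported = """\
[2024-03-02] - Prefers concise answers.
[2024-06-09] - Uses Python and PostgreSQL.
[2024-07-21] - Enjoys hiking on weekends."""
claude_memory = "Prefers concise answers. Works with Python and PostgreSQL."


def keywords(text: str) -> set[str]:
    """Hypothetical helper: lowercase runs of four or more letters or digits."""
    return set(re.findall(r"[a-z0-9]{4,}", text.lower()))


def possibly_missing(entries: str, memory: str, threshold: float = 0.5) -> list[str]:
    """Hypothetical helper: list entries whose keywords mostly don't appear in memory."""
    known = keywords(memory)
    missing = []
    for line in entries.splitlines():
        # Drop the "[date] - " prefix if there is one.
        content = line.split(" - ", 1)[-1].strip()
        words = keywords(content)
        # Assumption: overlap below the threshold means the entry is worth rechecking.
        if words and len(words & known) / len(words) < threshold:
            missing.append(content)
    return missing


result = possibly_missing(imported, claude_memory)
print(result)  # ['Enjoys hiking on weekends.']
```

Treat the output as a list to review by hand, since a heavily reworded entry can be flagged even when Claude kept its meaning.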

## Export memory from Claude

To view your memory exactly as Claude sees it, go to **Settings > Your Claude** and select "Manage" next to **Your memory** (or go to **Settings > Memory** in the older Settings layout). Alternatively, ask Claude in a chat: "Write out your memories of me verbatim, exactly as they appear in your memory." Copy and paste the result into a local file on your computer to keep it as a backup or bring it to another AI service.
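
If you back up your memory regularly, timestamped files make it easier to keep earlier versions. This is a minimal sketch, assuming you've already copied the memory text out of Claude. The `save_backup` helper and the file naming pattern are hypothetical, and the script doesn't connect to Claude.

```python
from datetime import datetime
from pathlib import Path


def save_backup(memory_text: str, folder: Path) -> Path:
    """Hypothetical helper: write copied memory text to a timestamped Markdown file."""
    # Create the folder (and any parent folders) if it doesn't exist yet.
    folder.mkdir(parents=True, exist_ok=True)

    # Assumption: this file name pattern is only an example.
    stamp = datetime.now().strftime("%Y-%m-%d-%H%M%S")
    path = folder / f"claude-memory-{stamp}.md"

    # Mode "x" raises FileExistsError instead of overwriting an existing backup.
    with path.open("x", encoding="utf-8") as backup:
        backup.write(memory_text)
    return path
```

For example, `save_backup(text, Path("memory-backups"))` writes the string `text` to a new file in a `memory-backups` folder and returns the file's path.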

---

## Information for legacy memory users

**Important:** We've introduced an improved experience for memory from chats. If you see **Settings > Memory**, or a **Memory from chats** setting in **Settings > Your Claude** in the updated Settings layout, you're using the new memory experience and the sections above apply to you. The sections below only apply to people who have the legacy memory experience and see **Memory** in **Settings > Capabilities**, or a **Generate memory from chat history** setting in the updated Settings layout.

### Import memory into Claude

You can bring your memory over from other AI providers using Claude's built-in import flow.

**Step 1: Export your memory from your current AI service**

We recommend using the following prompt. It's written specifically to help you get all of your context in one chat.

*I'm moving to another service and need to export my data. List every memory you have stored about me, as well as any context you've learned about me from past conversations. Output everything in a single code block so I can easily copy it. Format each entry as: [date saved, if available] - memory content. Make sure to cover all of the following — preserve my words verbatim where possible: Instructions I've given you about how to respond (tone, format, style, 'always do X', 'never do Y'). Personal details: name, location, job, family, interests. Projects, goals, and recurring topics. Tools, languages, and frameworks I use. Preferences and corrections I've made to your behavior. Any other stored context not covered above. Do not summarize, group, or omit any entries. After the code block, confirm whether that is the complete set or if any remain.*

You can customize this prompt to exclude sensitive information you don't want to import into Claude. If your current service supports generating files, you can also ask it to export your memory as a Markdown file and keep a copy for your records.

**Step 2: Open the import flow in Claude**

There are two ways to start the import:

- Go to **Settings > Your Claude** (or **Settings > Capabilities** in the older Settings layout), find the **Memory** section, and select "Start import."

- From the home screen, click "Get started" on the "Import memory to Claude" card.

The import flow displays the prompt shown above, along with a text box where you can paste the results.

**Step 3: Paste your exported memory and import**

Paste the exported text from your previous AI provider into the text box and click "Add to memory." Claude extracts key information and stores it as individual memory edits, which you can review by clicking "Manage edits."

Once the import is complete, you'll see your updated memory within 24 hours. Click the "See what Claude learned about you" button to start a new conversation using this prompt: "I updated my memory. What did you learn about me?"

Claude's memory is designed to focus on work-related topics so that Claude can be a more effective collaborator. As a result, Claude may not retain imported personal details unrelated to work. To add specific information to Claude's memory, go to **Settings > Your Claude** and select "Manage" next to **Your memory** (or, in the older Settings layout, go to **Settings > Capabilities** and click "View and manage memory"), then add that information as an edit.

**Important:** Memory imports are **experimental and still in active development**. At this stage, Claude may not always incorporate imported memories successfully.

### Export memory from Claude

To view your memory exactly as Claude sees it, go to **Settings > Your Claude** and select "Manage" next to **Your memory** (or, in the older Settings layout, go to **Settings > Capabilities** and click "View and manage memory"). Alternatively, ask Claude in a chat: "Write out your memories of me verbatim, exactly as they appear in your memory." Copy and paste the result into a local file on your computer to keep it as a backup or bring it to another AI service.