Memory imports are available for Free, Pro, Max, Ultra, Team, and Enterprise plans on the web and Claude Desktop. They aren't currently available for Enterprise organizations that use the legacy memory experience.
You can transfer your memory between Claude and other AI providers: import memories from another provider into Claude, or export your Claude memory for backup or migration.
Important: We've introduced an improved experience for memory from chats. The new experience is available on all plans (Free, Pro, Max, Ultra, Team, and Enterprise). A small number of users on these plans still use the legacy experience.
You're using the new memory experience if you see Settings > Memory or, in the updated Settings layout, a "Generate memory from chats" setting in Settings > Your Claude. The main sections that follow apply to you.
You're using the legacy memory experience if you see Memory in Settings > Capabilities or, in the updated Settings layout, a "Generate memory from chat history" setting. You can skip to Information for legacy memory users.
Import memory into Claude
You can bring your memory over from other AI providers using Claude's built-in import flow.
Step 1: Export your memory from your current AI service
We recommend using the following prompt, which is written to collect all of your context in one chat.
I'm moving to another service and need to export my data. List every memory you have stored about me, as well as any context you've learned about me from past conversations. Output everything in a single code block so I can easily copy it. Format each entry as: [date saved, if available] - memory content. Make sure to cover all of the following — preserve my words verbatim where possible: Instructions I've given you about how to respond (tone, format, style, 'always do X', 'never do Y'). Personal details: name, location, job, family, interests. Projects, goals, and recurring topics. Tools, languages, and frameworks I use. Preferences and corrections I've made to your behavior. Any other stored context not covered above. Do not summarize, group, or omit any entries. After the code block, confirm whether that is the complete set or if any remain.
You can customize this prompt to exclude sensitive information before you import the results into Claude. If your current service can generate files, you can also ask it to export your memory as a Markdown file and keep a copy for your records.
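If you'd rather screen the export yourself, here is a minimal sketch that sets aside entries containing keywords you choose. It assumes the other service returned one entry per line. The function name, keyword list, and sample entries are hypothetical and aren't part of Claude's import flow.

```python
def split_sensitive(export_text: str, keywords: list[str]) -> tuple[list[str], list[str]]:
    """Hypothetical helper: return (kept, removed) lines from a memory export."""
    lowered = [keyword.lower() for keyword in keywords]
    kept, removed = [], []
    # Assumption: each memory entry occupies exactly one line.
    for line in export_text.splitlines():
        # Case-insensitive substring match against any keyword.
        if any(keyword in line.lower() for keyword in lowered):
            removed.append(line)
        else:
            kept.append(line)
    return kept, removed


# Made-up entries for illustration only.
sample = """[2025-01-10] - Prefers concise answers
[2025-02-03] - Home address is 1 Example Street
[] - Uses Python at work"""

kept, removed = split_sensitive(sample, ["address"])
print("\n".join(kept))  # the text you would paste into the import box
```

Keyword matching misses anything phrased differently, so read through the kept lines before you paste them.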
Step 2: Open the import flow in Claude
To start the import, go to Settings > Your Claude (or Settings > Memory in the older Settings layout) and select "Import."
The import flow displays the prompt shown above, along with a text box where you can paste the results.
Step 3: Paste your exported memory and import
Paste the exported text from your previous AI provider into the text box and click "Add to memory." Claude extracts key information and stores it as individual memory entries, which you can review in the memory panel.
Your updated memory appears shortly after the import completes. Click "See what Claude learned about you" to start a new conversation with this prompt: "I updated my memory. What did you learn about me?"
Claude's memory is designed to focus on work-related topics so that Claude is a more effective collaborator. As a result, Claude may not retain imported personal details unrelated to work. To add specific information to Claude's memory, go to Settings > Your Claude and select "Open" next to Claude's memory (or go to Settings > Memory in the older Settings layout), then enter it in the "Tell Claude what to change" box. You can also ask Claude in chat.
Important: Memory imports are experimental and still in active development, so Claude may not always incorporate imported memories successfully.
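Because some entries may not carry over, it can help to compare what you pasted with what Claude's memory now contains. The sketch below uses simple word overlap to flag entries worth checking by hand. It assumes you've copied your current memory as plain text; the function names, the 0.6 threshold, and the sample text are illustrative assumptions, and this isn't how Claude itself matches memories.

```python
import re


def words(text: str) -> set[str]:
    """Hypothetical helper: lowercase alphanumeric tokens in the text."""
    return set(re.findall(r"[a-z0-9]+", text.lower()))


def possibly_missing(imported: str, memory: str, threshold: float = 0.6) -> list[str]:
    """Return imported entries whose words are mostly absent from memory.

    The threshold is an arbitrary assumption; tune it to taste.
    """
    memory_words = words(memory)
    missing = []
    for line in imported.splitlines():
        # Strip the "[date] - " prefix requested by the export prompt.
        content = re.sub(r"^\[[^\]]*\]\s*-\s*", "", line).strip()
        entry_words = words(content)
        if not entry_words:
            continue  # skip blank lines
        overlap = len(entry_words & memory_words) / len(entry_words)
        if overlap < threshold:
            missing.append(content)
    return missing


# Made-up text for illustration only.
imported = "[2025-01-10] - Prefers concise answers\n[2025-03-01] - Enjoys hiking on weekends"
memory = "The user prefers concise answers."
print(possibly_missing(imported, memory))  # ['Enjoys hiking on weekends']
```

An entry that was reworded can be flagged even though it was retained, so treat the result as a checklist rather than a verdict.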
Export memory from Claude
To view your saved memory, go to Settings > Your Claude and select "Open" next to Claude's memory (or go to Settings > Memory in the older Settings layout). This view doesn't include Claude Duet's working notes. To remove those notes, delete your Claude Duet data.
Alternatively, you can retrieve your memory directly in a chat by asking Claude, "Write out your memories of me verbatim, exactly as they appear in your memory." Copy the response into a local file on your computer to keep it as a backup or bring it to another AI service.
To download your memory as a .zip of Markdown files, go to Settings > Your Claude on the web or Claude Desktop and select "Export" next to Export memory. This option doesn't appear if memory is off or data export is blocked. On Team and Enterprise plans, members see it only if "Allow members to export their own data" is on for their organization; owners don't see it.
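One way to keep these copies organized is to save each one under a dated filename. This is a minimal sketch; the function name, filename pattern, and sample text are assumptions made for illustration.

```python
import tempfile
from datetime import date
from pathlib import Path


def save_backup(memory_text: str, folder: Path, day: date) -> Path:
    """Hypothetical helper: write memory text to a dated Markdown file."""
    folder.mkdir(parents=True, exist_ok=True)
    # The filename pattern is an assumption, not a Claude convention.
    path = folder / f"claude-memory-{day.isoformat()}.md"
    # Mode "x" raises FileExistsError instead of overwriting an earlier backup.
    with path.open("x", encoding="utf-8") as handle:
        handle.write(memory_text)
    return path


# Demo in a temporary folder; use a permanent folder for real backups.
with tempfile.TemporaryDirectory() as tmp:
    saved = save_backup("Prefers concise answers\n", Path(tmp), date(2025, 1, 10))
    saved_text = saved.read_text(encoding="utf-8")
    print(saved.name)  # claude-memory-2025-01-10.md
```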
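If the service you're moving to accepts a single block of text, you may want to merge the downloaded files first. The sketch below assumes the archive holds UTF-8 files ending in .md. The function name and the file names in the demo are hypothetical, since the archive's actual layout may differ.

```python
import io
import zipfile


def merge_markdown(archive) -> str:
    """Hypothetical helper: join every .md file in a zip (path or file object)."""
    with zipfile.ZipFile(archive) as zf:
        # Sort names so repeated runs produce the same order.
        names = sorted(n for n in zf.namelist() if n.lower().endswith(".md"))
        # Assumption: the files are UTF-8. Each gets a heading with its file name.
        parts = [
            f"# {name}\n\n{zf.read(name).decode('utf-8').strip()}" for name in names
        ]
    return "\n\n".join(parts)


# Build a stand-in archive in memory; these file names are made up.
demo = io.BytesIO()
with zipfile.ZipFile(demo, "w") as zf:
    zf.writestr("projects.md", "Leads the billing project\n")
    zf.writestr("preferences.md", "Prefers concise answers\n")

merged = merge_markdown(demo)
print(merged)
```

For a real export, pass the path of the downloaded .zip to merge_markdown instead of the in-memory archive.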
Information for legacy memory users
Important: We've introduced an improved experience for memory from chats. If you see Settings > Memory or, in the updated Settings layout, a "Generate memory from chats" setting in Settings > Your Claude, you're using the new memory experience and the sections above apply to you. The sections below apply only if you have the legacy memory experience, meaning you see Memory in Settings > Capabilities or, in the updated Settings layout, a "Generate memory from chat history" setting.
Import memory into Claude
Memory imports aren't currently available for Enterprise plans on the legacy memory experience.
You can bring your memory over from other AI providers using Claude's built-in import flow.
Step 1: Export your memory from your current AI service
We recommend using the following prompt, which is written to collect all of your context in one chat.
I'm moving to another service and need to export my data. List every memory you have stored about me, as well as any context you've learned about me from past conversations. Output everything in a single code block so I can easily copy it. Format each entry as: [date saved, if available] - memory content. Make sure to cover all of the following — preserve my words verbatim where possible: Instructions I've given you about how to respond (tone, format, style, 'always do X', 'never do Y'). Personal details: name, location, job, family, interests. Projects, goals, and recurring topics. Tools, languages, and frameworks I use. Preferences and corrections I've made to your behavior. Any other stored context not covered above. Do not summarize, group, or omit any entries. After the code block, confirm whether that is the complete set or if any remain.
You can customize this prompt to exclude sensitive information before you import the results into Claude. If your current service can generate files, you can also ask it to export your memory as a Markdown file and keep a copy for your records.
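Before pasting, you may want to confirm that the output follows the format the prompt asks for and see how many entries you received. This minimal sketch assumes the service kept the square brackets literally and wrote one entry per line. The function name and sample lines are hypothetical, and the check is optional rather than something the import flow is known to require.

```python
import re

# Assumption: entries look like "[date] - content", and the date may be empty.
ENTRY = re.compile(r"^\[(?P<date>[^\]]*)\]\s*-\s*(?P<content>\S.*)$")


def check_export(text: str) -> tuple[list[tuple[str, str]], list[str]]:
    """Hypothetical helper: return (date, content) pairs and lines that don't match."""
    entries, unmatched = [], []
    for raw in text.splitlines():
        line = raw.strip()
        if not line:
            continue  # ignore blank lines
        match = ENTRY.match(line)
        if match:
            entries.append((match["date"], match["content"]))
        else:
            unmatched.append(line)
    return entries, unmatched


# Made-up export for illustration only.
sample = """[2025-01-10] - Prefers concise answers
[] - Uses Python at work
That is the complete set."""

entries, unmatched = check_export(sample)
print(len(entries), unmatched)  # 2 ['That is the complete set.']
```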
Step 2: Open the import flow in Claude
There are two ways to start the import:
Go to Settings > Your Claude (or Settings > Capabilities in the older Settings layout), find the Memory section, and select "Import."
From the home screen, click "Get started" on the "Import memory to Claude" card.
The import flow displays the prompt shown above, along with a text box where you can paste the results.
Step 3: Paste your exported memory and import
Paste the exported text from your previous AI provider into the text box and click "Add to memory." Claude extracts key information and stores it as individual memory edits, which you can review by clicking "Manage edits."
Your updated memory appears within 24 hours after the import completes. Click "See what Claude learned about you" to start a new conversation with this prompt: "I updated my memory. What did you learn about me?"
Claude's memory is designed to focus on work-related topics so that Claude is a more effective collaborator. As a result, Claude may not retain imported personal details unrelated to work. To add specific information to Claude's memory, go to Settings > Your Claude and select "Open" or "Manage" next to Claude's memory (or, in the older Settings layout, go to Settings > Capabilities and click "View and manage memory"), then add that information as an edit.
Important: Memory imports are experimental and still in active development, so Claude may not always incorporate imported memories successfully.
Export memory from Claude
To view your saved memory, go to Settings > Your Claude and select "Open" or "Manage" next to Claude's memory (or, in the older Settings layout, go to Settings > Capabilities and click "View and manage memory"). This view doesn't include Claude Duet's working notes. To remove those notes, delete your Claude Duet data.
Alternatively, you can retrieve your memory directly in a chat by asking Claude, "Write out your memories of me verbatim, exactly as they appear in your memory." Copy the response into a local file on your computer to keep it as a backup or bring it to another AI service.
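If you save more than one copy over time, a line-by-line diff can show what changed between them. Here is a minimal sketch using Python's standard difflib module, assuming both copies are plain text with one memory per line. The function name and sample text are hypothetical.

```python
import difflib


def memory_changes(old: str, new: str) -> list[str]:
    """Hypothetical helper: list lines added ("+ ") or removed ("- ")."""
    # Assumption: one memory per line in both backups.
    diff = difflib.ndiff(old.splitlines(), new.splitlines())
    # Keep only additions and removals; drop unchanged lines and "? " hint lines.
    return [line for line in diff if line.startswith(("+ ", "- "))]


# Made-up backups for illustration only.
old = "Prefers concise answers\nUses Python at work"
new = "Prefers concise answers\nUses Python at work\nLeads the billing project"
print(memory_changes(old, new))  # ['+ Leads the billing project']
```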
