# Claude Code usage analytics

Claude Code usage analytics let Console users and owners of Team and Enterprise plans monitor how their organization uses Claude Code, including productivity metrics and adoption patterns across teams.

Claude Code usage analytics are available to:

- **Team plans:** Owners and Primary Owners

- **Enterprise plans:** Owners, Primary Owners, and Admins (requires a Chat + Claude Code seat on usage-based plans or a Premium seat on seat-based plans)

- **API Console:** Admin, Billing, and Developer roles

## Access Claude Code analytics

### Team and Enterprise plans

1. Log in to your Owner or Primary Owner account (or your Admin account on an Enterprise plan).

2. Click your initials or name in the lower left corner.

3. Navigate to **[Analytics > Claude Code](https://claude.ai/analytics/claude-code)**.

4. Select the **Usage** or **Value** tab.

### API Console users

1. Log in to your **[Claude Console account](https://platform.claude.com)**.

2. Go to the **[Claude Code](https://platform.claude.com/claude-code)** page.

---

## Usage tab

The **Usage** tab displays the following metrics for your organization. Data on this tab refreshes daily.

### Organization-level metrics

- **Lines of code accepted**: Total lines of code your team has accepted from Claude Code suggestions.

- **Suggestion accept rate**: Percentage of Claude Code suggestions that your team accepts.

- **Activity trends**: Daily view of active users and sessions over time.

- **Lines accepted over time**: Daily breakdown of accepted code lines.

- **Top commands**: The Claude Code commands used most often across your organization.

![](https://downloads.intercomcdn.com/i/o/lupk8zyo/1717579277/46c512f4b3ed05c359cecd78ed5c/e0ce2c19-39e2-411f-9a1f-cb1d46439a42?expires=1795530600&amp;signature=3066d6d35c8a0c4e7a79cb6f628cf8953c29888b41de0cf042365c638db82706&amp;req=dScmEcx5lINYXvMW1HO4zfiEPqNVjHnICX9h5MbdDjMU51ONLLHPagRcdw9I%0AW0fjBSecoDOfiO0OFhc%3D%0A)
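
The suggestion accept rate is a ratio, so periods with different amounts of activity can't simply be averaged. Here is a minimal sketch, where the rate is the percentage of suggestions that your team accepts. The function name and the counts are illustrative.

```python
def suggestion_accept_rate(accepted: int, total: int) -> float:
    """Return accepted suggestions as a percentage of all suggestions.

    Hypothetical helper.
    """
    if total == 0:
        return 0.0  # No suggestions were made, so avoid dividing by zero.
    return 100 * accepted / total


# Made-up (accepted, total) counts for a busy day and a quiet day.
daily = [(90, 100), (1, 10)]

# Pool the counts first, so each suggestion carries equal weight.
overall = suggestion_accept_rate(
    sum(a for a, _ in daily), sum(t for _, t in daily)
)

# Averaging the daily rates gives the quiet day as much weight as the busy one.
mean_of_days = sum(suggestion_accept_rate(a, t) for a, t in daily) / len(daily)

print(f"Pooled rate: {overall:.1f}%")           # Pooled rate: 82.7%
print(f"Mean of days: {mean_of_days:.1f}%")     # Mean of days: 50.0%
```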

### User-level metrics

**Individual usage**: View each team member's email address and total lines of code accepted for the current month. You can search for specific users, or click **Export** to generate a CSV of members' email addresses and total lines of code.

---

## Value tab

The **Value** tab summarizes usage and cost data so you can see at a glance what Claude Code returns to your organization. It displays the following metrics:

- **Estimated productivity lift**

- **Cost per commit**

- **Estimated annual value**

Every formula used on this tab is shown inline. Click any input to adjust it to match your organization's assumptions, and the estimates recalculate.

---

## Contribution metrics (beta)

Contribution metrics, now in public beta, help Team and Enterprise organizations measure how Claude Code affects engineering velocity. Once you connect your organization's GitHub account, these metrics track code shipped with and without Claude Code, so you can see where it's making a difference.

Contribution metrics require GitHub Cloud. They aren't available to Console users or to organizations with zero data retention (ZDR) enabled for Claude Code.

For a more in-depth look at contribution metrics, see **[our Claude Code docs](https://code.claude.com/docs/en/analytics#enable-contribution-metrics)**.

### Set up contribution metrics

Contribution metrics require a few steps beyond the base analytics setup:

1. Install the **[Claude GitHub App](https://github.com/apps/claude)** on your organization's GitHub account.

2. Log in with an Owner or Primary Owner account.

3. Navigate to **[Organization settings > Claude Code](https://claude.ai/admin-settings/claude-code)**.

4. Enable the Claude Code analytics feature if you haven't already.

5. Toggle on **GitHub analytics**.

6. Select the GitHub organization(s) you want included in the comparison.

After setup, metrics begin populating automatically. Allow up to 24 hours for data to appear. The dashboard currently processes data once daily.

If you see "GitHub app required. Install the GitHub app to view analytics," the GitHub App hasn't been installed yet. If the app is authenticated but no data appears, confirm that the GitHub App is installed on your organization's GitHub account and that your team has started using Claude Code.

### Available contribution metrics

Once contribution metrics are enabled, the following appear in your Claude Code analytics dashboard:

1. **Pull requests merged**: Total PRs merged with and without Claude Code assistance, at both the organization and user level.

2. **Lines of code committed**: Total lines committed with and without Claude Code assistance, at both the organization and user level.

3. **Pull requests opened per user**: Individual PR activity across your team.

Data is collected by correlating Claude Code session activity with GitHub commits and pull requests.

---

## Data reset and availability

Usage metrics cover the current calendar month and reset at the beginning of each month. Historical charts show data day by day so you can track trends over time.
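
The monthly reset means a total can drop sharply on the first of the month even when usage is steady. This minimal sketch shows the effect, assuming a monthly total is the sum of that month's daily values so far. The function name and daily values are hypothetical.

```python
from datetime import date


def month_to_date(daily: dict[date, int], today: date) -> int:
    """Sum daily values from the start of today's calendar month through today.

    Assumption: the monthly total is a plain sum of daily values.
    """
    return sum(
        value
        for day, value in daily.items()
        if (day.year, day.month) == (today.year, today.month) and day <= today
    )


# Made-up lines accepted per day, spanning a month boundary.
daily_lines = {
    date(2025, 1, 30): 100,
    date(2025, 1, 31): 150,
    date(2025, 2, 1): 80,
}

print(month_to_date(daily_lines, date(2025, 1, 31)))  # 250
print(month_to_date(daily_lines, date(2025, 2, 1)))   # 80 (January no longer counts)
```

If you want a record of each member's monthly total, one option is to export the CSV near the end of the month, before the reset.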

## Use analytics to optimize Claude Code adoption

Review your organization's suggestion accept rate to see whether teams find Claude Code's suggestions valuable. If the rate is lower than expected, consider offering additional training on effective prompting techniques.

Monitor individual usage patterns to identify power users who can share best practices with the broader team, or to spot team members who might benefit from additional support.
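
One simple way to surface both groups is to split members by quartile of lines accepted. The sketch below assumes you already have a mapping of email addresses to line counts. The quartile cutoffs, function name, and sample values are illustrative choices rather than anything the dashboard defines.

```python
from statistics import quantiles


def split_by_usage(usage: dict[str, int]) -> tuple[list[str], list[str]]:
    """Return (top-quartile users, bottom-quartile users). Hypothetical helper.

    Assumption: quartiles of lines accepted are a useful first filter.
    Expects at least two users.
    """
    q1, _, q3 = quantiles(usage.values(), n=4)
    high = sorted(email for email, lines in usage.items() if lines >= q3)
    low = sorted(email for email, lines in usage.items() if lines <= q1)
    return high, low


# Made-up monthly totals.
usage = {
    "a@example.com": 0,
    "b@example.com": 50,
    "c@example.com": 200,
    "d@example.com": 300,
    "e@example.com": 400,
    "f@example.com": 500,
    "g@example.com": 900,
    "h@example.com": 1500,
}

power_users, may_need_support = split_by_usage(usage)
print(power_users)       # ['g@example.com', 'h@example.com']
print(may_need_support)  # ['a@example.com', 'b@example.com']
```

Line counts depend heavily on role and the type of work, so treat these lists as a starting point for a conversation rather than a measure of performance.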

Track activity trends to understand when your team uses Claude Code most effectively and ensure adequate seat allocation during peak periods.
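
For a quick check on seat allocation, you could compare the busiest day's active users against your seat count. This sketch assumes you copy daily active user counts from the activity trends view. The function name, seat count, and daily values are hypothetical.

```python
from datetime import date


def peak_utilization(daily_active: dict[date, int], seats: int) -> tuple[date, float]:
    """Return the busiest day and its active users as a fraction of seats.

    Assumption: each active user occupies one seat. Hypothetical helper.
    """
    peak_day = max(daily_active, key=lambda day: daily_active[day])
    return peak_day, daily_active[peak_day] / seats


# Made-up daily active user counts.
daily_active = {
    date(2025, 1, 6): 32,
    date(2025, 1, 7): 45,
    date(2025, 1, 8): 38,
}

peak_day, utilization = peak_utilization(daily_active, seats=50)
print(f"{peak_day}: {utilization:.0%} of seats active")
# 2025-01-07: 90% of seats active
```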

---

## Frequently asked questions

### I'm using an individual paid plan; how can I access usage analytics for Claude Code?

Claude Code usage analytics are not available to individual Pro, Max, or Ultra plans at this time.

### I'm looking for a specific user but they're missing from the reports.

If a specific user isn't showing up in your analytics, ask them to update Claude Code to the most recent version. The first Claude Code version to support this feature is **version 2.0.28**. Users on an earlier version can run `claude update` to update manually.
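
If you're collecting version numbers from several users, a small script can flag which ones are below 2.0.28. This sketch assumes each user reports the output of `claude --version` and that it contains a `major.minor.patch` number. The helper names and sample versions are hypothetical.

```python
import re

MIN_VERSION = (2, 0, 28)  # First version that supports usage analytics.


def parse_version(text: str) -> tuple[int, ...]:
    """Extract the first major.minor.patch number from a string.

    Assumption: the reported text contains a three-part version number.
    """
    match = re.search(r"(\d+)\.(\d+)\.(\d+)", text)
    if match is None:
        raise ValueError(f"No version number found in {text!r}")
    return tuple(int(part) for part in match.groups())


def needs_update(text: str) -> bool:
    # Tuples of integers compare component by component.
    return parse_version(text) < MIN_VERSION


# Made-up reported versions.
for reported in ["2.0.9", "2.0.28", "2.1.0"]:
    print(reported, "run `claude update`" if needs_update(reported) else "ok")
# 2.0.9 run `claude update`
# 2.0.28 ok
# 2.1.0 ok
```

The comparison uses integers because a plain string comparison would wrongly rank `2.0.9` above `2.0.28`.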

### Where can I find more information?

See **[Analytics](https://code.claude.com/docs/en/analytics)** in our Claude Code docs for more information.