Use incognito chats

Note: If you have the new Claude experience, Claude can't create files or run code in incognito chats.

What are incognito chats?

Incognito chats are temporary conversations that aren't saved to your chat history or to Claude’s memory.

Incognito chats are available to all Claude users (Free, Pro, Max, Ultra, Team, and Enterprise plans).

Incognito chats differ from regular chats in several ways:

  • Incognito chats are not used for training. See our Privacy Center for more information.

  • While incognito chats aren't saved to your chat history, they are retained for 30 days by default, or longer in accordance with your organization's custom data retention setting (available for Enterprise plans).

  • Claude won’t pull information from incognito chats when searching previous conversations.

  • If you are using Claude’s memory:

    • Claude won’t use its existing memory in an incognito chat.

    • Incognito chats will not be included in future memory entries.

  • Your monthly recap is designed to leave out incognito chats. However, if you have the monthly recap, we still record the time you have Claude open, including time spent in incognito chats.


How to start an incognito chat

When starting a new chat with Claude outside of a project, you'll see a ghost icon in the upper right corner of your screen:

  1. Click the ghost icon to enable incognito mode.

  2. A black border and an “Incognito chat” label in the upper left corner indicate that you're in an incognito chat.

  3. Begin your conversation with Claude.

  4. When you’re finished chatting, click the “x” in the upper right corner to close the incognito chat.


Important information for Team and Enterprise plans

If you're using incognito chats on a Team or Enterprise plan:

  • Incognito chats are included in organizational data exports available to account Owners.

  • While incognito chats aren’t saved to your chat history, they are retained for 30 days for safety, or longer in accordance with your organization's data retention policy.

  • Incognito chats are included in the Compliance API (available for Enterprise plans).
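
If you need to estimate how long an incognito chat is kept, the retention rule above can be sketched in a few lines. This is only an illustration: the function and parameter names are hypothetical, and it follows the rule that chats are retained for 30 days, or longer under an organization's data retention policy.

```python
from typing import Optional

# Default retention period for incognito chats, in days.
DEFAULT_RETENTION_DAYS = 30


def estimated_retention_days(org_policy_days: Optional[int] = None) -> int:
    """Hypothetical helper: estimate how many days an incognito chat is retained."""
    days = DEFAULT_RETENTION_DAYS
    if org_policy_days is not None:
        # Retention is 30 days, or longer under the organization's policy.
        days = max(days, org_policy_days)
    return days


print(estimated_retention_days())    # 30 (30-day default)
print(estimated_retention_days(90))  # 90 (hypothetical 90-day policy)
```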


Frequently asked questions

What's the difference between an incognito chat and a chat with memory turned off?

An incognito chat isn't saved to your chat history or to memory. If you want Claude to skip memory for one conversation but still keep the chat, turn off "Memory" in the "+" menu before you send your first message. Claude won't use or add to memory in that chat, but the chat stays in your chat history, and Claude can still find it when searching past chats from your other conversations.
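
To make the comparison concrete, here is a minimal sketch that lists the two options side by side and picks one based on whether you want to keep the chat. The class, field, and function names are hypothetical and are not part of any Claude API; they only restate the behavior described in this article.

```python
from dataclasses import dataclass


@dataclass(frozen=True)
class ChatMode:
    """Hypothetical model of a chat option, for illustration only."""
    name: str
    saved_to_history: bool      # stays in your chat history
    found_in_chat_search: bool  # Claude can find it when searching past chats
    uses_memory: bool           # reads from existing memory
    adds_to_memory: bool        # contributes to future memory entries


# Both options skip memory; they differ in history and past-chat search.
INCOGNITO = ChatMode("incognito", False, False, False, False)
MEMORY_OFF = ChatMode("memory off", True, True, False, False)


def mode_without_memory(keep_chat: bool) -> ChatMode:
    """Hypothetical helper: choose the memory-free option that fits your goal."""
    return MEMORY_OFF if keep_chat else INCOGNITO


print(mode_without_memory(keep_chat=True).name)   # memory off
print(mode_without_memory(keep_chat=False).name)  # incognito
```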

Can Claude access my profile information (custom styles, personal preferences, etc.) in incognito chats?

Yes, Claude can access this information within an incognito chat.

Can I convert an incognito chat to a regular chat?

No, once you start an incognito chat, it cannot be converted to a regular chat or saved to your history.

Can I use incognito mode in projects?

Incognito mode is currently available only for chats outside of projects, so you won't see the ghost icon when starting a chat within a project. To skip memory for a single chat in a project, turn off "Memory" in the "+" menu before you send your first message.

What happens if I accidentally close an incognito chat?

Once closed, incognito chats cannot be reopened. Make sure to save any important information before ending your session.
