Use Claude in Xcode

Claude in Xcode is available to individuals on Pro and Max plans and to users with premium seats on Team and Enterprise plans.

Claude Sonnet 4 is now available in Xcode 26, bringing AI-powered coding assistance directly to Apple's integrated development environment (IDE).

What you can do with Claude in Xcode

Claude Sonnet 4 powers several coding intelligence features in Xcode:

Coding assistant

Ask questions about your code in natural language. Claude understands your project's context and remembers your conversation as you work. You can attach files and get help with debugging issues, improving code structure, and developing new features.

Coding tools

  • Generate documentation for your code

  • Get explanations of highlighted sections

  • Create SwiftUI previews and playgrounds

  • Make inline code changes directly in your editor

  • Automatically fix warnings and errors
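
To make the documentation and preview tools concrete, here is a minimal sketch of the kind of code you might end up with after asking for a documentation comment and a SwiftUI preview. It is hand-written for illustration, not actual Claude output, and the names greeting(for:) and GreetingView and the sample name "Ada" are hypothetical.

```swift
import SwiftUI

// Hypothetical example: these names are illustrative only.

/// Builds the greeting text shown for a user.
///
/// - Parameter name: The display name to greet.
/// - Returns: A personalized greeting, or a generic one when `name` is empty.
func greeting(for name: String) -> String {
    name.isEmpty ? "Hello!" : "Hello, \(name)!"
}

/// A small view that displays the greeting for `name`.
struct GreetingView: View {
    let name: String

    var body: some View {
        Text(greeting(for: name))
            .padding()
    }
}

// Renders the view with sample data in the Xcode canvas.
#Preview {
    GreetingView(name: "Ada")
}
```

Claude's actual suggestions will depend on your code and your request, so review them before accepting.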

Getting started with Claude in Xcode

To start using Claude in Xcode:

  1. Download Xcode 26 from the Mac App Store.

  2. Open Xcode preferences and navigate to the Intelligence settings.

  3. Log in with your Claude account.

Usage limits

Your Claude usage limits are shared across all platforms. Your chats with Claude and your coding work in Xcode draw from the same limit, which has a five-hour reset period, and both count toward your weekly usage limits. When you reach either limit, you will see this message: “You've reached your rate limit, please try again later.”
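
As a rough mental model, the sketch below shows how one shared pool with a five-hour limit and a weekly limit could behave. The types, the "units" of usage, and the limit values (10 and 15) are all hypothetical assumptions for illustration. They do not describe how Claude actually measures or enforces usage.

```swift
// Hypothetical model: names, units, and numbers are assumptions.
enum Platform { case chat, xcode }

struct SharedUsage {
    let fiveHourLimit: Int
    let weeklyLimit: Int
    var fiveHourUsed = 0
    var weeklyUsed = 0

    /// Returns false if the request would exceed either limit.
    /// The platform is ignored because every platform shares the same counters.
    mutating func record(_ units: Int, from _: Platform) -> Bool {
        guard fiveHourUsed + units <= fiveHourLimit,
              weeklyUsed + units <= weeklyLimit else { return false }
        fiveHourUsed += units
        weeklyUsed += units
        return true
    }

    /// Clears only the five-hour counter; weekly usage carries over.
    mutating func resetFiveHourWindow() {
        fiveHourUsed = 0
    }
}

var usage = SharedUsage(fiveHourLimit: 10, weeklyLimit: 15)
let first = usage.record(6, from: .chat)    // true
let second = usage.record(4, from: .xcode)  // true
let third = usage.record(1, from: .xcode)   // false: five-hour limit reached
usage.resetFiveHourWindow()
let fourth = usage.record(5, from: .xcode)  // true
let fifth = usage.record(1, from: .chat)    // false: weekly limit reached
print(first, second, third, fourth, fifth)
```

In this model, heavy chat use leaves less room for Xcode work, and a five-hour reset does not help once the weekly limit is used up.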
