Manage API key environment variables in Claude Code

Understanding how Claude Code prioritizes authentication methods helps you avoid unexpected API charges and ensures you're using the account you intend.

How authentication works

  • Claude Code prioritizes environment variable API keys over authenticated subscriptions.

  • This is intentional behavior designed to give you flexibility in choosing your authentication method.

  • When an API key is set as an environment variable, usage is billed at API pay-as-you-go rates to the API account associated with that key.

  • This happens even if you're logged into Claude Code with a claude.ai subscription or a different Console account.
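
The priority order above can be modeled in a few lines of shell. This is a minimal sketch, not Claude Code's actual logic: billed_account and its output labels are hypothetical, and the confirmation prompt shown during setup is left out.

```bash
# Hypothetical helper that models the priority order; not part of Claude Code.
# $1 is a label for the logged-in account (empty if not logged in).
billed_account() {
  if [ -n "${ANTHROPIC_API_KEY:-}" ]; then
    echo "api-key"      # the environment variable takes priority
  elif [ -n "${1:-}" ]; then
    echo "$1"           # otherwise the logged-in account is used
  else
    echo "none"
  fi
}

# Subshells keep these examples from changing your current session.
(unset ANTHROPIC_API_KEY; billed_account subscription)          # prints: subscription
(export ANTHROPIC_API_KEY="demo"; billed_account subscription)  # prints: api-key
```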

Best practices

To use Claude Code with your Claude subscription: Keep the ANTHROPIC_API_KEY environment variable unset.

  • This prevents unexpected API charges and ensures you're using your subscription's included usage.

  • If you need to use a specific API key occasionally, set it temporarily only when needed.

  • Run /status in Claude Code periodically to verify your current authentication method.
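
On macOS/Linux, one way to set a key only when needed is to scope it to a single command. The sketch below assumes bash or zsh; with_key and without_key are hypothetical helper names, and printenv stands in for the program you would actually launch.

```bash
# Hypothetical helper: run one command with an API key.
# The parentheses run the body in a subshell, so your session is unchanged.
with_key() (
  export ANTHROPIC_API_KEY="$1"
  shift
  exec "$@"
)

# Hypothetical helper: run one command with the variable removed.
without_key() (
  unset ANTHROPIC_API_KEY
  exec "$@"
)

with_key demo printenv ANTHROPIC_API_KEY   # prints: demo
```

For example, with_key 'your-api-key-here' claude passes the key to that run only, while without_key claude starts Claude Code without the variable even if your shell config exports it.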

Authentication conflict warnings

Claude Code will notify you when there's a conflict between your authenticated subscription and an environment variable API key:

  1. During initial setup, if an API key is detected in your environment variables, Claude Code will ask you to confirm which authentication method you want to use.

  2. After successful login, you'll see a notification if both credentials are active, alerting you to the potential for unexpected API charges.

Check your current configuration

To check whether an API key is set as an environment variable, run /status in Claude Code. It shows which authentication method is currently active.

To check the environment variable directly, run one of these commands in a terminal (outside of Claude Code). If no key is set, you'll see empty output, except in Windows CMD, which prints %ANTHROPIC_API_KEY% unchanged:

macOS/Linux:

echo $ANTHROPIC_API_KEY

Windows CMD:

echo %ANTHROPIC_API_KEY%

Windows PowerShell:

echo $env:ANTHROPIC_API_KEY
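
The commands above print the full key on screen. If you'd rather not expose it (for example, while screen sharing), a small check like this sketch reports only its state. It assumes bash or zsh, and key_status is a hypothetical name.

```bash
# Hypothetical helper: report whether the key is set without printing it.
key_status() {
  if [ -z "${ANTHROPIC_API_KEY+x}" ]; then
    echo "unset"                                     # variable does not exist
  elif [ -z "$ANTHROPIC_API_KEY" ]; then
    echo "set but empty"                             # exists, but has no value
  else
    echo "set (${#ANTHROPIC_API_KEY} characters)"    # show the length only
  fi
}

key_status
```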

Set an API key temporarily

If you need to use an API key for the current terminal session only:

macOS/Linux:

export ANTHROPIC_API_KEY='your-api-key-here'

Windows CMD:

set ANTHROPIC_API_KEY=your-api-key-here

Windows PowerShell:

$env:ANTHROPIC_API_KEY="your-api-key-here"
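
Typing the key as part of a command usually saves it in your shell history. On macOS/Linux, one alternative is to read it from a hidden prompt, as in this sketch. It assumes bash or zsh (the -s flag of read is not available in every shell), and load_key is a hypothetical name.

```bash
# Hypothetical helper: prompt for the key and export it for this session only.
# Assumption: bash or zsh, where read -s hides the typed input.
load_key() {
  printf 'API key: ' >&2
  IFS= read -rs ANTHROPIC_API_KEY   # -r keeps backslashes literal
  printf '\n' >&2
  export ANTHROPIC_API_KEY
}
```

Run load_key and paste the key at the prompt. The value is discarded when you close the terminal.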

Set an API key environment variable permanently

macOS/Linux:

For zsh (default on macOS):

# Add to shell config file
echo 'export ANTHROPIC_API_KEY="your-api-key-here"' >> ~/.zshrc

# Apply changes
source ~/.zshrc

For bash (login shells read ~/.bash_profile; on most Linux desktops, new terminal windows read ~/.bashrc, so use that file instead):

# Add to shell config file
echo 'export ANTHROPIC_API_KEY="your-api-key-here"' >> ~/.bash_profile

# Apply changes
source ~/.bash_profile
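
Because >> always appends, running these commands twice leaves two export lines in the file. A minimal sketch that checks first is shown here; persist_key is a hypothetical name, and it assumes the key contains no quotes, backslashes, backticks, or dollar signs.

```bash
# Hypothetical helper: persist_key <config-file> <key>
persist_key() {
  # Stop if the file already exports the variable.
  if grep -q '^export ANTHROPIC_API_KEY=' "$1" 2>/dev/null; then
    echo "ANTHROPIC_API_KEY is already exported in $1" >&2
    return 1
  fi
  # Assumption: the key needs no escaping inside double quotes.
  # The leading newline guards against a file with no trailing newline.
  printf '\nexport ANTHROPIC_API_KEY="%s"\n' "$2" >> "$1"
}
```

For example, run persist_key ~/.zshrc 'your-api-key-here', then source ~/.zshrc.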

Windows:

  1. Open System Properties → Advanced → Environment Variables

  2. Under "User variables", click "New"

  3. Variable name: ANTHROPIC_API_KEY

  4. Variable value: your-api-key-here

  5. Click OK and restart your terminal

Remove an API key environment variable

macOS/Linux (temporary):

unset ANTHROPIC_API_KEY

macOS (permanent):

# Remove from config file
sed -i '' '/ANTHROPIC_API_KEY/d' ~/.zshrc
source ~/.zshrc

Linux (permanent)

sed -i '/ANTHROPIC_API_KEY/d' ~/.zshrc
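
The sed commands above delete every line that mentions the variable and keep no backup. A more cautious sketch that should work on both macOS and Linux removes only export lines and saves a copy first. remove_key is a hypothetical name, and it assumes the key was added with a single export line.

```bash
# Hypothetical helper: remove_key <config-file>...
remove_key() {
  for rc in "$@"; do
    [ -f "$rc" ] || continue   # skip files that don't exist
    # -i.bak edits in place and saves the original as <file>.bak.
    # Assumption: the key is defined on one "export ANTHROPIC_API_KEY=" line.
    sed -i.bak '/^[[:space:]]*export[[:space:]]\{1,\}ANTHROPIC_API_KEY=/d' "$rc"
  done
  unset ANTHROPIC_API_KEY      # also clear it from the current session
}
```

For example, run remove_key ~/.zshrc ~/.bashrc ~/.bash_profile. A .bak copy of a file that exported the key still contains it, so delete the backups once you've checked the result.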

Windows CMD (temporary):

set ANTHROPIC_API_KEY=

Windows PowerShell (temporary):

Remove-Item Env:ANTHROPIC_API_KEY

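Windows (permanent): Open System Properties → Advanced → Environment Variables, delete the variable from "User variables" (or "System variables", if it was set there), and restart your terminal.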

Common issues to avoid

  • Setting environment variables in shell configuration files and forgetting about them.

  • Not restarting your terminal after changing environment variables.

  • Assuming you're using your subscription when an API key is configured in your environment.
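
To track down a forgotten key on macOS/Linux, you can search your shell startup files. This sketch prints file names only, so the key stays hidden. find_key_files is a hypothetical name, and the file list is an assumption covering common bash and zsh setups; other files or tools may also set the variable.

```bash
# Hypothetical helper: list startup files in directory $1 that mention the variable.
find_key_files() {
  # Assumption: these are the startup files your shell reads.
  for name in .zshenv .zprofile .zshrc .profile .bash_profile .bashrc; do
    if [ -f "$1/$name" ] && grep -q 'ANTHROPIC_API_KEY' "$1/$name"; then
      echo "$1/$name"
    fi
  done
}

find_key_files "$HOME"
```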

If you have any questions, please contact our Support team.
