Report a Concern: Australian DIS Standard compliance

Users in Australia can report concerns about Anthropic's compliance with the Digital Industry Standard (DIS Standard) here.

Information about the role and functions of the eSafety Commissioner

The eSafety Commissioner is the Australian Government’s independent online safety regulator. Its role is to help safeguard Australians at risk of online harms and to promote safer, more positive online experiences.

The eSafety Commissioner’s functions include the following:

  • raising public awareness about online safety issues, how to prevent risks, how to deal with harms, and the best pathways to support.

  • empowering individuals and communities through training and education.

  • producing free, evidence-based, easy-to-use information and advice for general and diverse audiences.

  • protecting Australians across most online services and platforms by using its legal powers through its complaints reporting schemes.

  • investigating complaints and helping to stop, remove and limit the impact of online risks.

For further information, please visit the eSafety Commissioner’s website here.

How to report content to us

We are committed to our users’ safety across our products. We provide a reporting tool within Claude: clicking the ‘thumbs down’ button on Claude’s response begins the reporting process. Additional reporting options are available here. You can also make a complaint to us about harmful material or other aspects of the online safety standards here.

How to refer a matter to the eSafety Commissioner

If you wish to refer a matter to the eSafety Commissioner, please follow the instructions provided here.
