Request a refund for a paid Claude plan

Important: Except as expressly provided in our Consumer Terms of Service, where required by law, or in cases of fraud, all payments are non-refundable.

To request a refund for a payment defined as refundable in our Terms of Service, follow these instructions:

  1. Log in to your account and click on your initials or name in the lower left corner.

  2. Select "Help" from the menu, and then select "Get help."

  3. Open the messenger on the right side of the window.

  4. Click the "Send us a message" button.

  5. Click "Accept," then select "Claude Refund Request" from the available options.

  6. Select your refund reason from the available options.

  7. Follow the prompts to check your refund eligibility.

  8. If eligible, continue in the support messenger to cancel and refund your plan.

Note: If you’ve claimed monthly API credits on a Max, Ultra, or Team plan, new credits stop when your plan is refunded. Credits you already have stay usable until they expire and can’t be refunded.


Refunds for customers in the European Economic Area (EEA) and the United Kingdom (UK)

In the EEA and the UK, you may receive a refund within 14 days of purchase. This option may be available in your Settings. Your refund will be prorated according to your use.
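
To get a rough sense of whether you're still inside the 14-day window, you can count days from your purchase date. This is a minimal sketch. The function name and dates are hypothetical, and the refund flow makes the actual eligibility decision.

```python
from datetime import date

WINDOW_DAYS = 14  # from the article


def within_refund_window(purchase_date: date, request_date: date) -> bool:
    """Hypothetical helper: True if the request falls within 14 days of purchase."""
    elapsed = (request_date - purchase_date).days
    return 0 <= elapsed <= WINDOW_DAYS


# Hypothetical dates.
print(within_refund_window(date(2025, 3, 1), date(2025, 3, 10)))  # True
print(within_refund_window(date(2025, 3, 1), date(2025, 3, 20)))  # False
```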


Refunds for usage credits

Usage credit purchases are non-refundable, including when you cancel your subscription or delete your account. However, unused credits you bought directly from us are refunded when you upgrade to a Team plan in place, when you move your personal account to an organization (for example, with Bring what you can), when you close it with Start fresh, or when it closes at a domain claim deadline. Credits you've already used are never refunded.

Exceptions also apply where local law gives you a refund right for unused credits, and in cases of fraud.

If you're eligible, follow the refund request steps at the top of this article. Learn more about managing usage credits for paid Claude plans.
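
The usage credit rules in this section can be read as a short decision check. This is a minimal sketch covering unused credits only. The event labels, function name, and parameters are hypothetical stand-ins for the situations described above, not values used by Claude or our Support team.

```python
# Hypothetical labels for the account changes that trigger a refund.
REFUND_EVENTS = {
    "team_upgrade_in_place",
    "moved_to_organization",
    "closed_with_start_fresh",
    "closed_at_domain_claim_deadline",
}


def unused_credits_may_be_refundable(
    event: str,
    bought_directly: bool,
    local_law_right: bool = False,
    fraud: bool = False,
) -> bool:
    """Hypothetical helper: one reading of the rules for unused credits."""
    # Local law and fraud are exceptions regardless of the event.
    if local_law_right or fraud:
        return True
    # Otherwise the credits must be a direct purchase and the event must qualify.
    return bought_directly and event in REFUND_EVENTS


print(unused_credits_may_be_refundable("canceled_subscription", True))  # False
print(unused_credits_may_be_refundable("team_upgrade_in_place", True))  # True
```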

What should I do if I can't access the account I'm requesting a refund for?

If you're unable to log in to the account associated with your payment (for example, if you can't access the email account you used to sign up), you'll need to contact our Support team using another email and 'cc' the email address tied to the account you can't access. Write back to cancel your paid plan and request a refund so our team can assist.
​

I paid for my plan on Claude for iOS. What's the process for requesting a refund?

If you paid for your plan on Claude for iOS, your subscription was purchased through the Apple App Store. Apple processed the payment, so only Apple can review and issue a refund. Our Support team can't access or refund App Store charges.

To request a refund from Apple:

  1. Sign in at reportaproblem.apple.com with the Apple Account you used to purchase your subscription.

  2. Tap or click "I'd like to," then choose "Request a refund."

  3. Choose the reason for your refund request, then click "Next."

  4. Select your Claude subscription, then click "Submit."

Apple will review your request and notify you of its decision. You can check the status of your request at any time by returning to reportaproblem.apple.com. Refunds for App Store purchases are granted at Apple's discretion.

Note: Requesting a refund doesn't cancel your subscription. To avoid future charges, you'll also need to cancel. For instructions, see Cancel your Pro, Max, or Ultra subscription.

I paid for my plan on Claude for Android. What's the process for requesting a refund?

If you have an active subscription purchased on Claude for Android, our Support team will need to check your eligibility before assisting with a refund. When contacting us, provide any relevant details upfront so our team can help with your request.

If you're requesting a refund for an inactive subscription, contact our Support team with the email address associated with your Google Play account or your GPA order number so we can review the charge and your refund eligibility. The order number is on your Google Play receipt, formatted GPA.xxxx-xxxx-xxxx-xxxxx.
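
To pull the order number out of pasted receipt text, a simple pattern match can help. This is a minimal sketch, assuming each "x" in the GPA format is a digit. The function name and the sample order number are hypothetical.

```python
import re
from typing import Optional

# Assumption: every "x" in GPA.xxxx-xxxx-xxxx-xxxxx is a digit.
# The trailing (?!\d) rejects a last group longer than five digits.
GPA_PATTERN = re.compile(r"GPA\.\d{4}-\d{4}-\d{4}-\d{5}(?!\d)")


def find_gpa_order_number(receipt_text: str) -> Optional[str]:
    """Hypothetical helper: return the first GPA order number found, or None."""
    match = GPA_PATTERN.search(receipt_text)
    return match.group(0) if match else None


# Hypothetical receipt line with a made-up order number.
print(find_gpa_order_number("Order number: GPA.1234-5678-9012-34567"))
# GPA.1234-5678-9012-34567
```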

I upgraded from Pro, Max, or Ultra to Team. When do I get my refund?

If you bought your Pro, Max, or Ultra plan directly from us and upgrade to a Team plan in place, your individual subscription is cancelled automatically and you receive a prorated refund for the unused portion of your billing period. You don't need to request it manually. The refund is issued about 24 hours after your Team payment goes through and, depending on your bank, can take several more business days to appear on your statement.

For Google Play purchases, we ask Google Play to cancel your subscription and refund your unused time. These refunds usually take one to two weeks. Check Google Play, and cancel there if your plan is still active.

Any unused credits you bought directly from us are refunded.

If you claimed monthly API credits on your Max or Ultra plan, your Max/Ultra link ends. A Team Owner or Primary Owner can claim the team’s credits once the Team plan has been active for seven days.

If you signed up for Pro, Max, or Ultra through the Apple App Store, you can't upgrade to Team in place. Cancel your iOS subscription through your Apple ID settings first, then start the Team upgrade. Request App Store subscription refunds directly from Apple, as described above.

For full upgrade details, see Get started with the Team plan.

How do I request a refund when I'm disputing the payment?

Our Support team can't process a refund while a dispute is pending, because the disputed funds are pulled back immediately. You can either keep working with your bank until the dispute is resolved or withdraw the dispute, which will allow us to process a refund.
