Request a refund for a paid Claude plan

Important: Except as expressly provided in our Consumer Terms of Service or where required by law, all payments are non-refundable.

To request a refund for a payment defined as refundable in our Terms of Service, follow these instructions:

  1. Log in to your account and click your initials or name in the lower-left corner.

  2. Select "Get help" from the menu to open a messenger on the right side of the window.

  3. Click the "Send us a message" button.

  4. Click "Accept," then "Claude Refund Request" from the available options.

  5. Select your refund reason from the available options.

  6. Follow the prompts to check your refund eligibility.

  7. If eligible, continue in the support messenger to cancel and refund your plan.

Note: If you’ve claimed monthly API credits on a Max, Ultra, or Team plan, new credits stop when your plan is refunded. Credits you already have stay usable until they expire and can’t be refunded.


Refunds for customers in the European Economic Area (EEA) and the United Kingdom (UK)

In the EEA and the UK, you may receive a refund within 14 days of purchase. This option may be available in your Settings. Refunds are prorated according to your use.


What should I do if I can't access the account I'm requesting a refund for?

If you can't log in to the account associated with your payment (for example, because you can't access the email account you used to sign up), contact our Support team from another email address and cc the email address tied to the account you can't access. Then write back asking to cancel your paid plan and request a refund so our team can assist.

I paid for my plan on Claude for iOS. What's the process for requesting a refund?

If you paid for your plan on Claude for iOS, your subscription was purchased through the Apple App Store. Because Apple processed the payment, only Apple can review and issue a refund. Our Support team can't access or refund App Store charges.

To request a refund from Apple:

  1. Sign in at reportaproblem.apple.com with the Apple Account you used to purchase your subscription.

  2. Tap or click "I'd like to," then choose "Request a refund."

  3. Choose the reason for your refund request, then click "Next."

  4. Select your Claude subscription, then click "Submit."

Apple will review your request and notify you of its decision. You can check the status of your request at any time by returning to reportaproblem.apple.com. Refunds for App Store purchases are granted at Apple's discretion.

Note: Requesting a refund doesn't cancel your subscription. To avoid future charges, you'll also need to cancel. For instructions, see Cancel your Pro, Max, or Ultra subscription.

I paid for my plan on Claude for Android. What's the process for requesting a refund?

If you have an active subscription purchased on Claude for Android, our Support team needs to check your eligibility before assisting with a refund. When you contact us, provide any relevant details up front so our team can help with your request.

If you're requesting a refund for an inactive subscription, contact our Support team with either the email address associated with your Google Play account or your GPA order number (found on your Google Play receipt, formatted GPA.xxxx-xxxx-xxxx-xxxxx) so our team can review the charge and your refund eligibility.
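
If you have the receipt as text, a pattern match can pull out the order number. Here is a minimal sketch, assuming each "x" in GPA.xxxx-xxxx-xxxx-xxxxx stands for a digit. The function name, receipt text, and order number are hypothetical.

```python
import re
from typing import Optional

# Three groups of four characters, then one group of five.
# Assumption: every "x" in the format is a digit.
# The lookahead rejects a final group longer than five digits.
GPA_PATTERN = re.compile(r"GPA\.[0-9]{4}-[0-9]{4}-[0-9]{4}-[0-9]{5}(?![0-9])")


def find_order_number(receipt_text: str) -> Optional[str]:
    """Hypothetical helper: the first order number in the text, or None."""
    match = GPA_PATTERN.search(receipt_text)
    return match.group(0) if match else None


# Hypothetical receipt line with a made-up order number.
receipt = "Order number: GPA.1234-5678-9012-34567"
print(find_order_number(receipt))  # GPA.1234-5678-9012-34567
```

A match only confirms that the text has the right shape. It doesn't confirm that the order exists or is eligible for a refund.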

I upgraded from Pro, Max, or Ultra to Team. When do I get my refund?

When you upgrade to a Team plan from a Pro, Max, or Ultra plan, your individual subscription is cancelled automatically and you receive a prorated refund for the unused portion of your billing period. You don't need to request it manually. The refund is issued about 24 hours after your Team payment goes through, and depending on your bank, it can take several more business days to appear on your statement. Google Play purchases don't have the 24-hour wait, but the refund can still take a few days to appear. Any prepaid usage credits on your individual account are also refunded.
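
For a rough idea of the amount, multiply the price you paid by the unused fraction of the billing period. Here is a minimal sketch, assuming proration by whole days, rounding to the nearest cent, and no taxes or prepaid usage credits. The function name, price, and dates are hypothetical, and your actual refund may be calculated differently.

```python
from datetime import date
from decimal import Decimal, ROUND_HALF_UP


def estimate_prorated_refund(
    price: Decimal, period_start: date, next_renewal: date, upgrade_date: date
) -> Decimal:
    """Hypothetical helper: price * unused days / days in the billing period.

    Assumptions: whole-day proration, the upgrade day counts as unused,
    and taxes and prepaid usage credits are ignored.
    """
    if not period_start <= upgrade_date < next_renewal:
        raise ValueError("upgrade_date must fall inside the billing period")
    total_days = (next_renewal - period_start).days
    unused_days = (next_renewal - upgrade_date).days
    refund = price * unused_days / total_days
    # Assumption: round half up to the nearest cent.
    return refund.quantize(Decimal("0.01"), rounding=ROUND_HALF_UP)


# Hypothetical: a 30.00 plan with 20 of 30 days unused.
estimate = estimate_prorated_refund(
    Decimal("30.00"), date(2025, 4, 1), date(2025, 5, 1), date(2025, 4, 11)
)
print(estimate)  # 20.00
```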

If you claimed monthly API credits on your Max or Ultra plan, your Max/Ultra link ends when you upgrade. A Team Owner or Primary Owner can claim the team’s credits once the Team plan has been active for seven days.

If you signed up for Pro, Max, or Ultra through the Apple App Store, you can't upgrade to Team in place. Cancel your iOS subscription through your Apple ID settings first, then start the Team upgrade. App Store subscription refunds need to be requested through Apple directly, as described above.

For full upgrade details, see Get started with the Team plan.

How do I request a refund when I'm disputing the payment?

Our Support team can't process a refund while a dispute is pending, because the disputed funds are pulled back immediately. You can either continue working with your bank until the dispute is resolved or withdraw the dispute, which will allow us to process a refund.
