Claude Code FAQ

This article compiles commonly asked questions about Claude Code authentication, integrations, configuration, and more. To learn more about Claude Code, refer to our Claude Docs here: Claude Code overview.

How do I set up single sign-on (SSO) for Claude Code?

We have detailed instructions for setting up single sign-on for a Team, Enterprise, or Console organization here: Set up single sign-on (SSO).

Is there a way to disable Opus model access across our entire organization in Claude Code?

If you are a Claude Console user, you can configure this through rate limiting in your Console organization. If you are using Bedrock or Vertex, set the Opus rate limit to 0 in your Bedrock or Vertex project settings. Note that even if Opus is disabled in Vertex, users may still be able to switch models in Claude Code, so rate limiting is the most effective approach.

What are Claude Code dynamic workflows, and how do we control access?

Dynamic workflows (available for Claude Enterprise plans) let Claude run large engineering tasks, such as migrations, audits, and codebase-wide bug hunts, from start to finish in a single Claude Code session. They become available and turn on by default for your whole Enterprise organization on June 8, 2026. Because a single run can last for hours and use more tokens than a typical session, admins should decide who has access before that date.

You have three ways to control access:

  1. At the role level (Enterprise plans with custom roles): Grant or restrict the Claude Code dynamic workflows capability per group. This only affects members whose role is set to "Custom." See Manage custom roles on Enterprise plans.

  2. Organization-wide, via managed-settings.json: Add "disableWorkflows": true to your managed settings. This holds both before and after June 8.

  3. Organization-wide, via Organization settings: After June 8, an owner can disable dynamic workflows for everyone by going to Organization settings > Claude Code and toggling Workflows off.

We apply the more restrictive of your managed settings and custom role permissions on a per-user basis. If either one disables workflows for a given user, that user won't have access.
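
The "more restrictive wins" rule can be sketched as a small per-user check. The `disableWorkflows` key comes from option 2; the `has_workflow_access` helper and its `role_grants_workflows` flag are hypothetical, and treating a missing key as "not disabled" is an assumption. The sketch leaves out the Organization settings toggle from option 3.

```python
import json

# managed-settings.json content using the setting from option 2.
managed_settings = json.loads('{"disableWorkflows": true}')


def has_workflow_access(managed: dict, role_grants_workflows: bool) -> bool:
    """Hypothetical helper: access needs both controls to allow workflows."""
    # Assumption: a missing key means managed settings do not disable workflows.
    disabled_by_settings = managed.get("disableWorkflows", False)
    return role_grants_workflows and not disabled_by_settings


print(has_workflow_access(managed_settings, role_grants_workflows=True))  # False
print(has_workflow_access({}, role_grants_workflows=False))  # False
print(has_workflow_access({}, role_grants_workflows=True))  # True
```

Only the last case grants access: neither control can override a restriction set by the other.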

Does Claude Code support Microsoft Visual Studio IDE integration (not VS Code)?

No, there is currently no Visual Studio 2022 integration. Claude Code supports VS Code, Cursor (and other VS Code forks), IntelliJ, and PyCharm (and other JetBrains IDEs).

How can we implement PR review automation with Claude Code?

There isn't a turnkey PR reviewer yet, but you can use the Claude Code GitHub Actions integration for automated reviews. For now, start from the security review action as a template and customize it for general PR reviews. This is also a good use case for the Claude Code SDK.
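
As a rough illustration of the review step itself, the sketch below pipes a branch diff into the CLI instead of using the Action or the SDK. It assumes `claude -p` runs a single non-interactive prompt and accepts piped input; the prompt text, the function names, and the `main` base branch are hypothetical.

```python
import subprocess

# Hypothetical review instructions; adjust them to your team's standards.
REVIEW_PROMPT = "Review this diff for bugs, missing tests, and unclear code."


def review_commands(base_branch: str) -> tuple:
    """Hypothetical helper: build the diff command and the review command."""
    # Three dots: changes on this branch since it diverged from the base branch.
    diff_cmd = ["git", "diff", f"{base_branch}...HEAD"]
    # Assumption: -p runs one non-interactive prompt and reads piped input.
    claude_cmd = ["claude", "-p", REVIEW_PROMPT]
    return diff_cmd, claude_cmd


def review_pull_request(base_branch: str = "main") -> str:
    """Hypothetical helper: return the review text for the current branch."""
    diff_cmd, claude_cmd = review_commands(base_branch)
    diff = subprocess.run(diff_cmd, capture_output=True, text=True, check=True).stdout
    if not diff.strip():
        return "No changes to review."
    review = subprocess.run(
        claude_cmd, input=diff, capture_output=True, text=True, check=True
    )
    return review.stdout
```

A CI job could call `review_pull_request()` after checking out the branch with enough history to include the base, then post the returned text as a PR comment.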

I’m getting an error message that Claude Max, Ultra, or Pro is required to connect to Claude Code, but I should have access through my organization’s Team or Enterprise plan. How can I troubleshoot this?

This indicates that you selected the wrong login method from the Claude Code setup screen. Try running /login again and selecting the account associated with your primary work email address. If you’re still unable to connect, see Having trouble using your Team or Enterprise account to access Claude Code?

What data is sent to Anthropic when using Claude Code with Bedrock/Vertex API keys?

When Claude Code is configured to use Bedrock/Vertex and CLAUDE_CODE_DISABLE_NONESSENTIAL_TRAFFIC is set, only essential telemetry is sent to Anthropic. All model API requests go directly to your Bedrock/Vertex endpoints. Review the data flow documentation for complete details.
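
A minimal sketch of that configuration, expressed as the environment Claude Code is launched with. CLAUDE_CODE_DISABLE_NONESSENTIAL_TRAFFIC comes from this answer; the provider switches CLAUDE_CODE_USE_BEDROCK and CLAUDE_CODE_USE_VERTEX and the value "1" are assumptions to confirm against the setup guides, and the helper names are hypothetical.

```python
import os
import subprocess

# Assumption: these variables select the cloud provider.
PROVIDER_SWITCH = {
    "bedrock": "CLAUDE_CODE_USE_BEDROCK",
    "vertex": "CLAUDE_CODE_USE_VERTEX",
}


def claude_env(provider: str) -> dict:
    """Hypothetical helper: copy the current environment and add both settings."""
    env = dict(os.environ)
    env[PROVIDER_SWITCH[provider]] = "1"
    # Assumption: "1" is an accepted value for turning this setting on.
    env["CLAUDE_CODE_DISABLE_NONESSENTIAL_TRAFFIC"] = "1"
    return env


def launch(provider: str) -> int:
    """Hypothetical helper: start Claude Code and return its exit code."""
    return subprocess.run(["claude"], env=claude_env(provider)).returncode
```

Calling `launch("bedrock")` still relies on the provider's credentials and region being configured separately.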

Is there a way to access Claude Code via Bedrock/Vertex without exposing a secret key/access key?

Yes. Our setup guides for Bedrock and Vertex show how to enable this. For example, with Bedrock you can run `aws configure` to configure the AWS CLI, add the necessary configuration, and then run Claude Code with Bedrock. Alternatively, you can use Bedrock API keys, a new AWS feature that lets you use Bedrock without full AWS credentials.
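
The two Bedrock options can be compared in a short sketch that builds the extra environment variables for each. The variable names (CLAUDE_CODE_USE_BEDROCK, AWS_REGION, AWS_PROFILE, AWS_BEARER_TOKEN_BEDROCK) are assumptions to check against the Bedrock setup guide; the helper, region, and profile name are hypothetical.

```python
from typing import Optional


def bedrock_env(
    region: str, profile: Optional[str] = None, api_key: Optional[str] = None
) -> dict:
    """Hypothetical helper: variables for exactly one Bedrock auth method."""
    if (profile is None) == (api_key is None):
        raise ValueError("pass either profile or api_key, but not both")
    # Assumption: these two variables select Bedrock and its region.
    env = {"CLAUDE_CODE_USE_BEDROCK": "1", "AWS_REGION": region}
    if profile is not None:
        # Refers to credentials stored earlier with `aws configure`.
        env["AWS_PROFILE"] = profile
    else:
        # Assumption: Bedrock API keys are read from this variable.
        env["AWS_BEARER_TOKEN_BEDROCK"] = api_key
    return env


# Hypothetical region and profile name.
print(bedrock_env("us-east-1", profile="dev"))
```

In both cases the launch environment holds no access key or secret key: it names a stored profile or carries a Bedrock API key instead. The API key is still a secret, so load it from a secrets manager rather than hardcoding it.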

How can we deploy Claude Code with custom environment variables and permissions across our organization?

Create wrapper scripts that set environment variables before running Claude Code. For permissions, use .claude/settings.json files with allow/deny lists. Note that wildcard patterns (*) don't always match as expected, so test permissions thoroughly. Enterprise teams also often inject standardized CLAUDE.md files to keep configurations consistent.
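
A minimal sketch of such a wrapper, together with a settings file. The `permissions.allow` and `permissions.deny` layout is an assumption to confirm in the settings documentation; the example rules, the choice of environment variable, and the helper names are hypothetical.

```python
import json
import os
import tempfile
from pathlib import Path

# Hypothetical organization-wide environment variables.
ORG_ENV = {"CLAUDE_CODE_DISABLE_NONESSENTIAL_TRAFFIC": "1"}

# Assumption: allow/deny lists live under "permissions". The rules are examples.
SETTINGS = {
    "permissions": {
        "allow": ["Bash(git diff:*)"],
        "deny": ["Read(./.env)"],
    }
}


def write_project_settings(project: Path) -> Path:
    """Hypothetical helper: write .claude/settings.json, replacing any existing file."""
    path = project / ".claude" / "settings.json"
    path.parent.mkdir(parents=True, exist_ok=True)
    path.write_text(json.dumps(SETTINGS, indent=2) + "\n")
    return path


def wrapper_env() -> dict:
    """Hypothetical helper: organization values override the user's own values."""
    return {**os.environ, **ORG_ENV}


def launch(args: list) -> None:
    """Hypothetical helper: replace this process with Claude Code."""
    os.execvpe("claude", ["claude", *args], wrapper_env())


# Demo in a throwaway directory so no real project is modified.
with tempfile.TemporaryDirectory() as tmp:
    print(write_project_settings(Path(tmp)).read_text())
```

A deployed wrapper would end with `launch(sys.argv[1:])` (after importing `sys`) so that users' arguments pass through unchanged.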

Does Claude Code have public code filtering or attribution capabilities on the roadmap?

No, public code filtering and attribution capabilities are not currently on the roadmap. Some customers use Black Duck for code scanning, though feedback on its cost and false positives has been mixed. We are aware that this is a blocker for scaling Claude Code to more users and are looking into solutions.

Are subagents available in the Claude Code SDK and GitHub Actions?

Subagents are available via the Claude Code SDK. They're not yet integrated into GitHub Actions, but we are considering this. To keep the output manageable, the interface collapses outputs when more than three subagents run in parallel.

Can subagents be configured to use specific MCP tools?

Yes. When creating a subagent, you can specify which tools it has access to using the `tools` field in its configuration file. Omit the `tools` field to inherit all tools from the main thread, including MCP tools, or list individual tools separated by commas for more granular control. Learn more about this in our Claude Docs: Subagents - Available tools.
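
To show the difference between the two choices, this sketch renders a subagent configuration file with and without the `tools` field. It assumes the file is Markdown with YAML frontmatter (`name`, `description`, `tools`) and that MCP tools follow an `mcp__<server>__<tool>` naming pattern; the helper, the subagent, and the `tracker` server are hypothetical.

```python
from typing import List, Optional


def render_subagent(
    name: str, description: str, prompt: str, tools: Optional[List[str]] = None
) -> str:
    """Hypothetical helper. Values are not YAML-escaped, so keep them simple."""
    # Assumption: frontmatter holds the settings and the body is the prompt.
    lines = ["---", f"name: {name}", f"description: {description}"]
    if tools is not None:
        # A comma-separated list limits the subagent to these tools.
        lines.append("tools: " + ", ".join(tools))
    lines += ["---", "", prompt, ""]
    return "\n".join(lines)


# Restricted: one built-in tool plus one hypothetical MCP tool.
restricted = render_subagent(
    "issue-triager",
    "Summarizes open issues",
    "Summarize each issue in two sentences.",
    tools=["Read", "mcp__tracker__get_issue"],
)

# No tools field: the subagent inherits all tools from the main thread.
inherits_all = render_subagent(
    "issue-triager", "Summarizes open issues", "Summarize each issue in two sentences."
)

print(restricted)
print(inherits_all)
```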

How can we manage Claude Code costs, especially for automated workflows?

For automated workflows like security reviews, reduce costs by switching from Opus to Sonnet with the `claude --model <alias|name>` option. You can also monitor usage through your Console dashboard and set appropriate rate limits. Workspaces let you set more granular spend limits for different user groups. Read more about Workspaces here: Creating and managing Workspaces in the Claude Console. You can also view spend per API key in the Console. Refer to this article for more information: Cost and Usage Reporting in the Claude Console.
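
A small sketch of choosing the model per workflow. The `--model` option comes from this answer; the `sonnet` and `opus` aliases and the `-p` flag for non-interactive runs are assumptions, and the helper and prompt are hypothetical.

```python
import shlex


def claude_command(prompt: str, cost_sensitive: bool) -> list:
    """Hypothetical helper: pick Sonnet for cost-sensitive automated runs."""
    # Assumption: "sonnet" and "opus" are accepted model aliases.
    model = "sonnet" if cost_sensitive else "opus"
    # Assumption: -p runs a single non-interactive prompt.
    return ["claude", "--model", model, "-p", prompt]


command = claude_command("Review this repo for security issues", cost_sensitive=True)
print(shlex.join(command))
# claude --model sonnet -p 'Review this repo for security issues'
```

Passing the model explicitly keeps an automated job on the intended model regardless of the default configured on the machine that runs it.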

Can Claude Code work through corporate proxies like LiteLLM?

Yes, Claude Code supports corporate proxies as long as they support the Anthropic API spec. Follow the proxy setup instructions in our Claude Docs: Proxy configuration. In restricted environments, blocked ports are a common source of issues.
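
Because port restrictions are a common culprit, it can help to test the connection before debugging Claude Code itself. This sketch only checks that a TCP connection to the proxy can be opened, not that the proxy supports the API spec. The helper names and the example URL are hypothetical.

```python
import socket
from urllib.parse import urlparse


def proxy_address(base_url: str) -> tuple:
    """Hypothetical helper: return (host, port), using the scheme's default port."""
    parsed = urlparse(base_url)
    default_port = 443 if parsed.scheme == "https" else 80
    return parsed.hostname, parsed.port or default_port


def is_reachable(base_url: str, timeout: float = 3.0) -> bool:
    """Hypothetical helper: True if a TCP connection to the proxy succeeds."""
    try:
        with socket.create_connection(proxy_address(base_url), timeout=timeout):
            return True
    except OSError:
        # Covers refused connections, timeouts, and DNS failures.
        return False


# Hypothetical proxy URL.
print(proxy_address("https://proxy.example.com:4000"))  # ('proxy.example.com', 4000)
```

If `is_reachable(...)` returns False for your proxy URL, the problem is likely the network path (firewall, port, or DNS) rather than your Claude Code configuration.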

How do we add users to Claude Code when using a Console account?

Add users directly to your Console organization with a Claude Code User or Developer role; no other setup is needed. Users then run /login from within Claude Code and select the intended Console account. Do not try to manually create API keys in the Claude Code workspace.

Is there team-based memory or knowledge sharing beyond CLAUDE.md files?

Currently, CLAUDE.md files are the primary mechanism. IT teams can inject standardized CLAUDE.md files into every machine's .claude directory for org-wide configurations. More advanced team memory features are being explored but are not yet available.
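
A minimal sketch of the install step an IT team might run on each machine. It assumes the target is the .claude directory in the user's home folder and that the filename is uppercase (CLAUDE.md); the helper, the backup naming, and the sample content are hypothetical.

```python
import shutil
import tempfile
from pathlib import Path


def install_claude_md(source: Path, home: Path) -> Path:
    """Hypothetical helper: copy the standard file into <home>/.claude."""
    target_dir = home / ".claude"  # Assumption: user-level .claude directory.
    target_dir.mkdir(parents=True, exist_ok=True)
    target = target_dir / "CLAUDE.md"
    backup = target_dir / "CLAUDE.md.bak"
    # Back up an existing file once so later runs do not overwrite the backup.
    if target.exists() and not backup.exists():
        shutil.copy2(target, backup)
    shutil.copyfile(source, target)
    return target


# Demo in a throwaway directory so no real home folder is modified.
with tempfile.TemporaryDirectory() as tmp:
    standard = Path(tmp) / "org-standard.md"
    standard.write_text("Run the test suite before committing.\n")
    installed = install_claude_md(standard, Path(tmp) / "home")
    print(installed.read_text())
```

The backup matters because users may already keep personal instructions in that file.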

How do permissions work in Claude Code, and why aren’t my allow lists being respected?

Permissions use pattern matching in .claude/settings.json or settings.local.json. Wildcard syntax can be tricky: a rule like "Bash(atlassian-api:*)" should work, but you may need to match the exact command instead. Use "Yes, and don't ask again for similar commands" to build up permissions incrementally. Check both the global (~/.claude/settings.json) and local settings files.
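
To check the global and local files in one pass, a sketch like this can list every rule next to the file it came from. It assumes rules live under `permissions.allow` and `permissions.deny` and that settings.local.json sits in the project's .claude directory; the helper is hypothetical. It only lists rules, does not reproduce Claude Code's matching logic, and skips managed settings.

```python
import json
from pathlib import Path


def collect_rules(home: Path, project: Path) -> list:
    """Hypothetical helper: return (file, kind, rule) for each rule found."""
    paths = [
        home / ".claude" / "settings.json",  # global settings
        project / ".claude" / "settings.json",  # project settings
        project / ".claude" / "settings.local.json",  # assumed location
    ]
    found = []
    for path in paths:
        if not path.is_file():
            continue
        # Assumption: rules are stored under the "permissions" key.
        permissions = json.loads(path.read_text()).get("permissions", {})
        for kind in ("allow", "deny"):
            for rule in permissions.get(kind, []):
                found.append((path, kind, rule))
    return found


for path, kind, rule in collect_rules(Path.home(), Path.cwd()):
    print(f"{kind:5} {rule}  ({path})")
```

When an allow rule seems to be ignored, look in the output for a deny rule that covers the same command. A JSON parse error from this script is also worth fixing, since it means one of the files is malformed.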

Does Claude Code index my entire codebase or use a vector database to store information about my codebase?

No. Claude Code has a system prompt and a set of tools that it uses to navigate your codebase on demand. For example, if Claude Code needs to understand something about your codebase, it will use a search tool to find the relevant code and then read those files. We find that this is more effective and flexible than full codebase indexing: Claude Code is really good at sifting through a codebase to gather the context it needs on the fly!
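
The search-then-read pattern can be pictured with two plain functions and no index. This is a conceptual sketch, not Claude Code's actual tools; the function names, parameters, and sample file are hypothetical.

```python
import re
import tempfile
from pathlib import Path


def search(root: Path, pattern: str, glob: str = "*.py") -> list:
    """Hypothetical search tool: scan the files as they are now for a regex."""
    regex = re.compile(pattern)
    hits = []
    for path in sorted(root.rglob(glob)):
        if not path.is_file():
            continue
        lines = path.read_text(errors="ignore").splitlines()
        for number, line in enumerate(lines, start=1):
            if regex.search(line):
                hits.append((path, number))
    return hits


def read_around(path: Path, number: int, context: int = 1) -> str:
    """Hypothetical read tool: return a line plus its neighboring lines."""
    lines = path.read_text(errors="ignore").splitlines()
    return "\n".join(lines[max(0, number - 1 - context) : number + context])


# Demo on a tiny hypothetical codebase.
with tempfile.TemporaryDirectory() as tmp:
    (Path(tmp) / "billing.py").write_text("RATE = 2\ndef total(n):\n    return n * RATE\n")
    for hit_path, hit_line in search(Path(tmp), r"def total"):
        print(read_around(hit_path, hit_line))
```

Because each search reads the current files, there is no stored index that could fall out of date after an edit.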

Can Claude Code integrate with CI/CD, version control, and observability platforms?

Yes, Claude Code integrates with GitHub Actions for CI/CD, supports git operations, and can connect to other platforms via MCP servers. See our Claude Docs for more information.

Why am I seeing "Workflow validation failed" errors in GitHub Actions?

This typically occurs with reusable workflows. Check that your workflow syntax is correct and that all required parameters are passed. If the error persists, file an issue here with your workflow configuration: github.com/anthropics/claude-code-action.
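
One way to check the parameters is to compare the inputs a reusable workflow declares (under `on.workflow_call.inputs`) with the ones the caller passes (under `with`). This sketch assumes both sections are already loaded as dictionaries; the helper and the input names are hypothetical, and it does not cover secrets or other causes of the error.

```python
def check_inputs(declared: dict, passed: dict) -> tuple:
    """Hypothetical helper: return (missing required inputs, undeclared inputs)."""
    missing = sorted(
        name
        for name, spec in declared.items()
        if spec.get("required") and name not in passed
    )
    undeclared = sorted(set(passed) - set(declared))
    return missing, undeclared


# Hypothetical inputs declared by the reusable workflow.
declared_inputs = {
    "prompt": {"type": "string", "required": True},
    "model": {"type": "string", "required": False},
}
# Hypothetical caller that omits "prompt" and misspells "model".
passed_inputs = {"modle": "sonnet"}

print(check_inputs(declared_inputs, passed_inputs))  # (['prompt'], ['modle'])
```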
