Manage usage credits for paid Claude plans

This article explains how usage credits work on your paid Claude plan (Pro, Max, or Ultra). Usage credits let you keep working with Claude after you reach your plan's usage limits by switching to pay-as-you-go pricing.

What are usage credits?

Usage credits let individual subscribers to paid Claude plans (Pro, Max, and Ultra) keep using Claude after reaching their included usage limits. Most paid plans have a session limit that resets every five hours and a weekly limit. The Ultra plan has a weekly limit, and verified Ultra accounts don't have a five-hour limit (learn more). Max and Ultra plans also have a separate weekly limit for Fable. Instead of being blocked when you reach one of your plan's limits, you can switch to pay-as-you-go pricing at standard API rates and continue your work without interruption.

Usage credits are separate from the monthly API credits included with Max and Ultra plans. Monthly API credits don’t apply to usage credits in Claude, Claude Code, or Claude Cowork. Learn more about monthly API credits for Max, Ultra, and Team plans.

Note: You can buy usage credits and set a spend limit in the Claude mobile apps where in-app purchases are available. Auto-reload is only available on the web.


How usage credits work

When usage credits are enabled and you fully use one of your plan’s included usage limits (any five-hour session limit, your weekly limit, or your Fable weekly limit on Max and Ultra plans):

  • Your requests switch to pay-as-you-go pricing on usage credits and keep working.

  • You may briefly still see the notification that you’re approaching your usage limit. Once your next request goes through on usage credits, it changes to “Now using credits.” You haven’t been cut off; your work continues.

  • Your subsequent usage is billed at standard API rates.

  • Your usage continues until you reach your monthly spend limit, or your balance runs out with auto-reload off.

  • Any session limit resets every five hours and your weekly limits reset once a week, as usual.

Note: Usage credits are charged separately from your paid Claude subscription and appear as additional charges on your bill.
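The rules above amount to a short decision about how your next request is handled. Here is a minimal sketch of that decision, for illustration only. The Account class, its fields, and the billing_source function are hypothetical names, not an Anthropic API, and the order of the checks is an assumption.

```python
from dataclasses import dataclass
from typing import Optional


# Hypothetical model for illustration only; not an Anthropic API.
@dataclass
class Account:
    included_limit_reached: bool        # session, weekly, or Fable weekly limit
    credits_enabled: bool
    balance_cents: int                  # remaining usage credit balance
    auto_reload: bool
    spent_this_month_cents: int
    monthly_limit_cents: Optional[int]  # None means "Set to unlimited"


def billing_source(account: Account) -> str:
    """Return "included", "credits", or "blocked" for the next request."""
    # Included usage comes first.
    if not account.included_limit_reached:
        return "included"
    # Without usage credits, reaching a plan limit stops usage until it resets.
    if not account.credits_enabled:
        return "blocked"
    # Usage stops at the monthly spend limit, if one is set.
    limit = account.monthly_limit_cents
    if limit is not None and account.spent_this_month_cents >= limit:
        return "blocked"
    # An empty balance only stops usage when auto-reload is off.
    if account.balance_cents <= 0 and not account.auto_reload:
        return "blocked"
    return "credits"


# Example: plan limit reached, $15 balance, $5 spent of a $20 monthly limit.
example = Account(True, True, 1500, False, 500, 2000)
print(billing_source(example))  # prints "credits"
```

In this sketch, once the limit you reached resets, requests go back to included usage regardless of your credit balance.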


Enable usage credits

To enable usage credits on your paid Claude plan:

  1. Navigate to Settings > Usage in your Claude account.

  2. Locate the Usage credits section and click the toggle to enable them.

  3. Set up a payment method if you haven't already.

  4. Configure your spending preferences.

  5. Click “Adjust limit” to set a monthly spend limit, or select “Set to unlimited” if you don't want one.

  6. Purchase credits to cover usage beyond your plan's limits: click “Buy usage credits,” choose the amount you want to purchase, then click “Continue.” The expiration date for your purchase is shown before you confirm.

  7. Optionally, enable auto-reload to purchase more credits automatically when your balance falls below a threshold you set.


Set spend limits

Control your usage credit spending with:

  • Monthly spend limit: Set the maximum amount you're willing to spend on usage credits each month.

  • Auto-reload settings: Automatically purchase additional credits when your balance drops below a threshold.

  • Usage alerts: Receive notifications when approaching your usage credit limits.


Usage credit pricing

Usage credits are billed at standard API rates; see our pricing page for details.

Prices and plans are subject to change at Anthropic's discretion.
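To get a rough sense of what a request costs, you can multiply token counts by the published rates. This sketch assumes separate per-million-token rates for input and output, and it ignores caching and other pricing adjustments. The function name and rates are placeholders, not real prices; substitute the current values for your model from the pricing page.

```python
from decimal import Decimal

TOKENS_PER_MILLION = 1_000_000


# Hypothetical helper for illustration only.
def estimate_cost(
    input_tokens: int,
    output_tokens: int,
    input_rate: Decimal,   # dollars per million input tokens
    output_rate: Decimal,  # dollars per million output tokens
) -> Decimal:
    """Estimate the dollar cost of one request."""
    total = input_tokens * input_rate + output_tokens * output_rate
    return total / TOKENS_PER_MILLION


# Placeholder rates, not actual prices: $2 input and $10 output per million.
cost = estimate_cost(50_000, 4_000, Decimal("2.00"), Decimal("10.00"))
print(f"${cost:.2f}")  # prints "$0.14"
```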


Expiration and refunds

Expiration. Generally, usage credits purchased on or after December 7, 2026 expire 12 months after the purchase date. This applies to one-time purchases, usage bundles, and auto-reload purchases. Any unused credits are removed from your balance when they expire. Credits purchased before December 7, 2026 don't expire.

Expiration dates may vary in certain countries. For more information, see the Consumer Credit Terms.

Your expiration dates are shown on the Usage page in Settings, and we'll email you before your purchased credits expire.
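The general expiration rule can be sketched as a date calculation. The function name is hypothetical, and February 29 purchases and country-specific rules aren't covered, so rely on the dates shown on the Usage page.

```python
from datetime import date
from typing import Optional

# Credits purchased on or after this date generally expire.
EXPIRATION_START = date(2026, 12, 7)


# Hypothetical helper for illustration only.
def expiration_date(purchased: date) -> Optional[date]:
    """Return the expiration date, or None if the credits don't expire."""
    if purchased < EXPIRATION_START:
        return None
    # Twelve months later is the same calendar day in the next year.
    return purchased.replace(year=purchased.year + 1)


print(expiration_date(date(2026, 12, 6)))  # prints "None"
print(expiration_date(date(2026, 12, 7)))  # prints "2027-12-07"
```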

Refunds. Usage credit purchases are non-refundable, including if you cancel your subscription or delete your account. However, credits you bought directly from us are refunded when you upgrade to Team in place, when you move your personal account to an organization (for example, with Bring what you can) or close it with Start fresh, or when your account closes at a domain claim deadline. Credits you've already used are never refunded. Exceptions apply where local law requires them, or in cases of fraud. Learn more about requesting a refund for a paid Claude plan.

Manage your usage credits

Monitor usage and costs

Track your usage credits through:

  • Usage dashboard: View real-time consumption in Settings > Usage.

  • Current spending: Monitor your month-to-date usage credit costs.

  • Usage history: Review past consumption patterns to optimize future usage.

Tips for cost-effective usage

To manage usage credit costs while maintaining productivity:

  • Choose efficient models: Use our most efficient Haiku model or the most recent Sonnet model for most tasks. These models perform well at a lower cost per token than Opus models.

  • Use your plan’s included usage first: If your plan has a session limit, plan intensive work sessions around your five-hour usage windows.

  • Start new conversations: Begin fresh chats for new topics to minimize the size of your context window.

  • Use projects effectively: Store frequently referenced documents in project knowledge instead of re-uploading.

  • Set appropriate limits: Start with a conservative spend limit and adjust it based on your needs.
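The tip about starting new conversations comes down to arithmetic. This simplified sketch assumes that each request processes the whole conversation so far as input, that every turn adds the same number of tokens, and that no caching applies. The function name and numbers are hypothetical.

```python
# Hypothetical helper for illustration only.
def total_input_tokens(turns: int, tokens_per_turn: int) -> int:
    """Sum the input tokens processed across every turn of one conversation."""
    # Assumption: turn k processes k turns' worth of tokens as input.
    return sum(k * tokens_per_turn for k in range(1, turns + 1))


# The same 20 turns, as one long chat or as two separate 10-turn chats.
one_long_chat = total_input_tokens(20, 1_000)
two_short_chats = 2 * total_input_tokens(10, 1_000)
print(one_long_chat, two_short_chats)  # prints "210000 110000"
```

Under these assumptions, total input grows roughly with the square of a conversation's length, so splitting unrelated topics into separate chats processes fewer tokens.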


How usage credits work with other features

Claude Code

Usage credits apply to both Claude conversations and Claude Code terminal usage. Your combined usage across both interfaces counts toward your limits.

Research mode

In Research mode, usage credits apply once you exceed your plan's included limits. Research sessions may consume tokens more quickly because they involve multiple searches and comprehensive analysis.

Projects and files

Documents stored in project files count toward your context when used in conversations. Usage credits apply to all tokens processed, including project content.


Frequently asked questions

Can I disable usage credits after enabling them?

Yes, you can disable usage credits at any time through Settings > Usage. Once disabled, you'll only have access to your plan's included usage.

How quickly do my regular usage limits reset?

Most paid plans include two usage limits: a session limit that resets every five hours, and a weekly limit that resets once a week. Verified Ultra accounts don't have a five-hour limit (learn more). Max and Ultra plans also have a separate weekly limit for Fable that resets once a week. Usage credits don’t affect the reset timing of any of these limits.

Can I keep using Claude after I reach my weekly limit?

Yes. With usage credits enabled, once one of your included limits is fully used (any five-hour session limit or one of your weekly limits), your requests switch to pay-as-you-go pricing on usage credits and keep working. Your usage continues until you reach your monthly spend limit or your usage credit balance runs out with auto-reload off.

I subscribed to a paid Claude plan through the App Store or Play Store. How can I access usage credits?

If you purchased your paid plan through one of the Claude mobile apps, you can buy usage credits and set a spend limit in the app where in-app purchases are available. Auto-reload is only available on the web.

Can I track usage credits separately from my included usage?

Yes, the usage dashboard shows your plan's included usage separately from your usage credit consumption.

Will I get a warning before switching to usage credits?

Yes. You’ll see a notification when you’re approaching your session limit or one of your weekly limits. That notification may still be showing at the moment your usage switches to usage credits, so it can look like you’ve been cut off. If usage credits are enabled and you have funds available, your next request goes through on usage credits and the notification changes to “Now using credits.”

Do usage credits expire?

Yes. Generally, usage credits purchased on or after December 7, 2026 expire 12 months after purchase. Credits purchased before that date don't expire. Expiration dates may vary in certain countries. You can view expiration dates on the Usage page in Settings, and we'll email you before your purchased credits expire. Learn more in Expiration and refunds above.

What happens to my usage credits if I cancel my subscription?

Your credits aren't refunded when you cancel. Your balance stays on your account, but usage credits can only be used with an active paid plan.

What happens to my usage credits if I delete my account?

Any remaining usage credits are forfeited when you delete your account, and they aren't refunded, so use your balance before deleting your account. However, credits you bought directly from us are refunded when you upgrade to Team in place, when you move your personal account to an organization (for example, with Bring what you can) or close it with Start fresh, or when your account closes at a domain claim deadline.

Can I get a refund for usage credits?

Usage credit purchases are non-refundable except where local law requires a refund, in cases of fraud, or for certain account changes such as upgrading to Team in place. See Expiration and refunds above for details.
