# Manage usage credits for paid Claude plans

This article explains how usage credits work on your paid Claude plan (Pro, Max, or Ultra). With usage credits, you can keep working with Claude after reaching your plan's usage limits by switching to pay-as-you-go pricing.

## What are usage credits?

Usage credits let subscribers on paid Claude plans (Pro, Max, and Ultra) continue using Claude after reaching their included usage limits. Most paid plans have a session limit that resets every five hours and a weekly limit. The Ultra plan has a weekly limit, but verified Ultra accounts don't have a five-hour limit (**[learn more](https://support.claude.com/en/articles/17728952-what-is-the-ultra-plan#h_ff4fcea367)**). Max and Ultra plans also have a separate weekly limit for Fable. Instead of being blocked when you reach one of your plan's limits, you can switch to consumption-based pricing at standard API rates and continue your work without interruption.

Usage credits are separate from the monthly API credits included with Max and Ultra plans. Monthly API credits don’t apply to usage credits in Claude, Claude Code, or Claude Cowork. Learn more about **[monthly API credits for Max, Ultra, and Team plans](https://support.claude.com/en/articles/17154008)**.

**Note:** You can buy usage credits and set a spend limit in the Claude mobile apps where in-app purchases are available. Auto-reload is only available on the web.

---

## How usage credits work

If usage credits are enabled and you fully use one of your plan’s included usage limits (any five-hour session limit, your weekly limit, or your Fable weekly limit on Max and Ultra plans):

- Your requests switch to pay-as-you-go pricing on usage credits and keep working.

- You may briefly still see the notification that you’re approaching your usage limit. Once your next request goes through on usage credits, it changes to “Now using credits.” You haven’t been cut off; your work continues.

- Your subsequent usage will be billed at standard API pricing rates.

- Your usage continues until you reach your monthly spend limit, or your balance runs out with auto-reload off.

- Any session limit resets every five hours and your weekly limits reset once a week, as usual.

**Note:** Usage credits are charged separately from your paid Claude subscription and appear as additional charges on your bill.
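
The switching rules above can be sketched as a short decision function. This is a minimal illustration of the behavior described in this article, not how billing is actually implemented; the `Account` class, its fields, and the `billing_source` function are all hypothetical names.

```python
from dataclasses import dataclass
from typing import Optional


@dataclass
class Account:
    """Hypothetical snapshot of the settings described in this article."""
    limit_reached: bool                 # an included limit is fully used
    credits_enabled: bool               # usage credits toggle is on
    balance_cents: int                  # remaining usage credit balance
    auto_reload: bool                   # auto-reload is on
    month_spend_cents: int              # month-to-date usage credit spend
    monthly_limit_cents: Optional[int]  # None means no spend limit is set


def billing_source(account: Account) -> str:
    """Hypothetical helper: return what covers the next request."""
    if not account.limit_reached:
        return "included"  # plan usage covers requests until a limit is hit
    if not account.credits_enabled:
        return "blocked"   # no credits, so wait for the limit to reset
    limit = account.monthly_limit_cents
    if limit is not None and account.month_spend_cents >= limit:
        return "blocked"   # monthly spend limit reached
    if account.balance_cents <= 0 and not account.auto_reload:
        return "blocked"   # balance is empty and will not be topped up
    return "credits"       # billed at standard API rates


# Limit reached, $15 balance, $5 spent against a $20 monthly spend limit
print(billing_source(Account(True, True, 1500, False, 500, 2000)))  # credits
```

In this sketch, reaching a limit only blocks you if usage credits are off, your spend limit is reached, or your balance is empty with auto-reload off.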

---

## Enable usage credits

To enable usage credits on your paid Claude plan:

1. Navigate to **[Settings > Usage](https://claude.ai/settings/usage)** in your Claude account.

2. Locate the **Usage credits** section and click the toggle to enable them.

3. Set up your payment method if not already configured.

4. Configure your spending preferences.

5. Click “Adjust limit” to control costs with a monthly spend limit. You can also select “Set to unlimited” if you prefer no spending restrictions.

6. Purchase credits to cover usage beyond your plan's limits. Click “Buy usage credits,” choose the amount you want to purchase, then click “Continue.” The expiration date for your purchase is shown before you confirm.

7. You can also enable auto-reload to automatically make a purchase when your balance falls below a threshold you set.

---

## Set spend limits

Control your usage credit spending with:

- **Monthly spend limit:** Set the maximum amount you're willing to spend on usage credits each month.

- **Auto-reload settings:** Automatically purchase additional credits when your balance drops below a threshold.

- **Usage alerts:** Receive notifications when approaching your usage credit limits.
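
To show how an auto-reload threshold behaves, here is a minimal sketch. The `apply_charge` function, its parameters, and the dollar amounts are hypothetical.

```python
from typing import Tuple


def apply_charge(
    balance_cents: int,
    charge_cents: int,
    threshold_cents: int,
    auto_reload: bool,
) -> Tuple[int, bool]:
    """Hypothetical helper: return (balance after the charge, whether auto-reload triggers)."""
    balance = balance_cents - charge_cents  # deduct the cost of the usage
    # Auto-reload makes a purchase once the balance
    # drops below the threshold you set.
    reload_triggered = auto_reload and balance < threshold_cents
    return balance, reload_triggered


# $12 balance, $3 of usage, $10 threshold
print(apply_charge(1200, 300, 1000, auto_reload=True))   # (900, True)
print(apply_charge(1200, 300, 1000, auto_reload=False))  # (900, False)
```

With auto-reload off, the balance keeps falling with each charge until it runs out.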

---

## Usage credit pricing

Usage credits are billed at standard API rates; see our **[pricing page](https://claude.com/pricing#api)** for details.

Prices and plans are subject to change at Anthropic's discretion.
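
For a rough estimate of what a request costs in usage credits, you can multiply token counts by per-token rates. This sketch assumes separate input and output rates quoted per million tokens and ignores any other pricing factors. The `estimate_cost` function is hypothetical and the rates shown are made-up placeholders, so substitute the current rates from the pricing page.

```python
from decimal import Decimal

TOKENS_PER_MILLION = Decimal(1_000_000)


def estimate_cost(
    input_tokens: int,
    output_tokens: int,
    input_rate: Decimal,
    output_rate: Decimal,
) -> Decimal:
    """Hypothetical helper: estimated USD cost, rates are per million tokens."""
    total = input_tokens * input_rate + output_tokens * output_rate
    return total / TOKENS_PER_MILLION


# Placeholder rates for illustration only, not actual prices
cost = estimate_cost(50_000, 5_000, Decimal("2.00"), Decimal("8.00"))
print(f"${cost:.2f}")  # $0.14
```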

---

## Expiration and refunds

**Expiration.** Generally, usage credits purchased on or after December 7, 2026 expire 12 months after the purchase date. This applies to one-time purchases, usage bundles, and auto-reload purchases. Any unused credits are removed from your balance when they expire. Credits purchased before December 7, 2026 don't expire.

Expiration dates may vary in certain countries. For more information, see the **[Consumer Credit Terms](https://www.anthropic.com/legal/consumer-credit-terms)**.

Your expiration dates are shown on the **Usage** page in Settings, and we'll email you before your purchased credits expire.
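
The general expiration rule can be sketched as a date calculation. The `expiration_date` function is hypothetical, and February 29 purchases and country-specific rules aren't modeled, so treat the date on your **Usage** page as the one that applies.

```python
from datetime import date
from typing import Optional

EXPIRATION_START = date(2026, 12, 7)  # purchases before this date don't expire


def expiration_date(purchased: date) -> Optional[date]:
    """Hypothetical helper: 12 months after purchase, or None if no expiry."""
    if purchased < EXPIRATION_START:
        return None
    return purchased.replace(year=purchased.year + 1)


print(expiration_date(date(2026, 12, 6)))  # None
print(expiration_date(date(2027, 3, 15)))  # 2028-03-15
```

Because the 12 months count from the purchase date, purchases made on different days expire on different days.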

**Refunds.** Usage credit purchases are generally non-refundable, including if you cancel your subscription or delete your account. However, unused credits you bought directly from us are refunded when you upgrade to Team in place, move your personal account to an organization, or close it using the **Start fresh** option, or when the account closes at a domain claim deadline. Credits you've already used are never refunded. Exceptions apply where local law requires them, or in cases of fraud. Learn more about **[requesting a refund for a paid Claude plan](https://support.claude.com/en/articles/12386328)**.
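
The refund rules above can be summarized in a minimal sketch. The event names and the `refund_cents` function are hypothetical, and the exceptions for local law and fraud aren't modeled.

```python
# Hypothetical labels for the account events that lead to a refund
REFUND_EVENTS = {
    "upgrade_to_team_in_place",
    "move_to_organization",
    "start_fresh",
    "domain_claim_deadline",
}


def refund_cents(event: str, unused_cents: int, bought_directly: bool) -> int:
    """Hypothetical helper: amount refunded, ignoring legal and fraud exceptions."""
    if bought_directly and event in REFUND_EVENTS:
        return unused_cents  # only the unused balance, never used credits
    return 0  # for example, canceling a subscription or deleting an account


print(refund_cents("start_fresh", 800, bought_directly=True))     # 800
print(refund_cents("delete_account", 800, bought_directly=True))  # 0
```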

---

## Manage your usage credits

### Monitor usage and costs

Track your usage credits through:

- **Usage dashboard:** View real-time consumption in **[Settings > Usage](https://claude.ai/settings/usage)**.

- **Current spending:** Monitor your month-to-date usage credit costs.

- **Usage history:** Review past consumption patterns to optimize future usage.

### Tips for cost-effective usage

To manage usage credit costs while maintaining productivity:

- **Choose efficient models:** For most tasks, use our most efficient Haiku model or the most recent Sonnet model. These provide excellent performance at lower token costs than Opus models.

- **Use your plan’s included usage first:** If your plan has a session limit, plan intensive work sessions around your five-hour usage windows.

- **Start new conversations:** Begin fresh chats for new topics to minimize the size of your context window.

- **Use projects effectively:** Store frequently referenced documents in project knowledge instead of re-uploading.

- **Set appropriate limits:** Start with a conservative monthly spend limit and adjust it based on your needs.
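
To see why starting new conversations can reduce costs, consider this simplified model. It assumes every turn adds the same number of tokens, that the full conversation so far is processed as input on each turn, and that no caching applies. The `total_input_tokens` function and the numbers are hypothetical.

```python
def total_input_tokens(turns: int, tokens_per_turn: int) -> int:
    """Hypothetical helper: input tokens processed across one conversation."""
    # Assumption: turn k processes the content of all k turns so far
    return sum(k * tokens_per_turn for k in range(1, turns + 1))


one_long_chat = total_input_tokens(20, 1_000)
two_short_chats = 2 * total_input_tokens(10, 1_000)

print(one_long_chat)    # 210000
print(two_short_chats)  # 110000
```

Under these assumptions, splitting the same 20 turns into two chats nearly halves the input tokens processed.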

---

## How usage credits work with other features

### Claude Code

Usage credits apply to both Claude conversations and Claude Code terminal usage. Your combined usage across both interfaces counts toward your limits.

### Research mode

When you use Research mode, usage credits apply once you exceed your plan's included limits. Research sessions may consume tokens more quickly because they involve multiple searches and comprehensive analysis.

### Projects and files

Documents stored in project files count toward your context when used in conversations. Usage credits apply to all tokens processed, including project content.

---

## Frequently asked questions

### Can I disable usage credits after enabling them?

Yes, you can disable usage credits at any time through **[Settings > Usage](https://claude.ai/settings/usage)**. Once disabled, you'll only have access to your plan's included usage.

### How quickly do my regular usage limits reset?

Most paid plans include two usage limits: a session limit that resets every five hours, and a weekly limit that resets once a week. Verified Ultra accounts don't have a five-hour limit (**[learn more](https://support.claude.com/en/articles/17728952-what-is-the-ultra-plan#h_ff4fcea367)**). Max and Ultra plans also have a separate weekly limit for Fable that resets once a week. Usage credits don’t affect the reset timing of any of these limits.

### Can I keep using Claude after I reach my weekly limit?

Yes. With usage credits enabled, once one of your included limits is fully used (any five-hour session limit or one of your weekly limits), your requests switch to pay-as-you-go pricing on usage credits and keep working. Your usage continues until you reach your monthly spend limit or your usage credit balance runs out with auto-reload off.

### I subscribed to a paid Claude plan on the App Store or Play Store. How can I access usage credits?

If you purchased your paid plan through one of the Claude mobile apps, you can buy usage credits and set a spend limit in the app where in-app purchases are available. Auto-reload is only available on the web.

### Can I track usage credits separately from my included usage?

Yes, the usage dashboard clearly distinguishes between your included plan usage limits and any usage credit consumption.

### Will I get a warning before switching to usage credits?

Yes. You’ll see a notification when you’re approaching your session limit or one of your weekly limits. That notification may still be showing at the moment your usage switches to usage credits, so it can look like you’ve been cut off. If usage credits are enabled and you have funds available, your next request goes through on usage credits and the notification changes to “Now using credits.”

### Do usage credits expire?

Yes. Generally, usage credits purchased on or after December 7, 2026 expire 12 months after purchase. Credits purchased before that date don't expire. **[Expiration dates may differ](https://www.anthropic.com/legal/consumer-credit-terms)** in certain jurisdictions. You can view expiration dates on the **Usage** page in Settings, and we'll email you before your purchased credits expire. Learn more in **[Expiration and refunds](#h_3499c80e6a)** above.

### What happens to my usage credits if I cancel my subscription?

Your credits aren't refunded when you cancel. Your balance stays on your account, but usage credits can only be used with an active paid plan.

### What happens to my usage credits if I delete my account?

Any remaining usage credits are forfeited when you delete your account, and they aren't refunded, so use your balance before deleting your account. By contrast, unused credits you bought directly from us are refunded when you upgrade to Team in place, move your personal account to an organization, or close it with the **Start fresh** option, or when the account closes at a domain claim deadline.

### Can I get a refund for usage credits?

Usage credit purchases are generally non-refundable. Exceptions apply where local law requires a refund, in cases of fraud, and for certain account changes, such as upgrading to Team in place. See **[Expiration and refunds](#h_3499c80e6a)** above for details.