Troubleshoot Claude error messages

This article explains common error messages and warnings you may see when using Claude, and how to address them.

Usage limit warnings and errors

A usage limit warning appears when you're approaching your plan’s limit within a five-hour session: “Approaching 5-hour limit.”

If you hit your plan’s limit after the warning appears, you’ll see a blocking error message letting you know when you can use Claude again: “5-hour limit reached - resets [time].”

Looking for ways to maximize your Claude usage? Refer to Usage limit best practices.

Usage credits

Users on paid plans who have enabled usage credits in Usage settings will see a slightly different usage limit message: "5-hour limit resets [time] - continuing with usage credits." This message appears only for members with access to usage credits.
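
The three usage limit messages look alike but mean different things. The minimal sketch below tells them apart and extracts the reset time, assuming the wording matches the quotes in this article exactly and that [time] is free text. The function name classify_usage_message and the labels "warning", "blocked", "credits", and "unknown" are hypothetical names chosen for illustration.

```python
import re

# Assumption: the wording matches the messages quoted in this article.
# The labels are hypothetical, not official terms.
PATTERNS = [
    (re.compile(r"Approaching 5-hour limit"), "warning"),
    (re.compile(r"5-hour limit reached - resets (?P<time>.+?)\.?$"), "blocked"),
    (
        re.compile(
            r"5-hour limit resets (?P<time>.+?) - continuing with usage credits"
        ),
        "credits",
    ),
]


def classify_usage_message(message: str):
    """Hypothetical helper: return (label, reset time or None)."""
    for pattern, label in PATTERNS:
        # match() anchors each pattern at the start of the message.
        found = pattern.match(message.strip())
        if found:
            # The warning has no time group, so get() returns None for it.
            return label, found.groupdict().get("time")
    return "unknown", None


# "3pm" is a made-up reset time.
print(classify_usage_message("5-hour limit reached - resets 3pm."))
# prints ('blocked', '3pm')
```

Of the three messages, only the "blocked" one stops you from using Claude until the reset time.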

For more information about usage credits, refer to the article for your plan.

Length limit errors

You may see a length limit error when your message exceeds the maximum input length: "Your message will exceed the length limit for this chat. Try attaching fewer or smaller files or starting a new conversation." You'll need to shorten the message before sending it to Claude.

For users on paid plans with code execution enabled, Claude automatically manages long conversations by summarizing earlier messages as the conversation approaches the context limit, so most of these users will rarely see length limit errors during normal use. Your full chat history is preserved, and Claude can reference it even after summarization. In the rare cases where you still see this error (such as when sending a very large first message), you can:

  • Break your content into smaller chunks and process them separately

  • Summarize or extract key sections before sending to Claude

  • Use Claude to first identify the most relevant portions of your content

  • Start a new conversation
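
The first option, breaking content into smaller chunks, can be done with a short script. This is a minimal sketch that groups whole paragraphs into chunks under a character budget, assuming paragraphs are separated by blank lines. The function name split_into_chunks is hypothetical, and the 8,000-character default is an arbitrary assumption, not Claude's actual limit.

```python
def split_into_chunks(text: str, max_chars: int = 8000) -> list[str]:
    """Hypothetical helper: split text into chunks of at most max_chars.

    Assumption: 8000 is an arbitrary budget, not an official limit.
    """
    if max_chars < 1:
        raise ValueError("max_chars must be positive")

    chunks: list[str] = []
    current = ""
    for paragraph in text.split("\n\n"):
        paragraph = paragraph.strip()
        # Cut an oversized paragraph into slices; empty ones yield nothing.
        for start in range(0, len(paragraph), max_chars):
            piece = paragraph[start:start + max_chars]
            candidate = f"{current}\n\n{piece}" if current else piece
            if len(candidate) <= max_chars:
                current = candidate  # Still fits: keep filling this chunk.
            else:
                chunks.append(current)  # Full: close it and start a new one.
                current = piece
    if current:
        chunks.append(current)
    return chunks


print(split_into_chunks("aaa\n\nbbb\n\ncccccccccc", max_chars=8))
# prints ['aaa\n\nbbb', 'cccccccc', 'cc']
```

Splitting on paragraph boundaries keeps each chunk readable on its own. A paragraph is cut mid-text only when it exceeds the budget by itself.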

Login errors

If you see a generic error message when logging in to your Claude account (e.g., "There was an error logging you in"), try the following troubleshooting steps:

  • Ensure you’re not using a VPN when accessing Claude.

  • Disable any active browser extensions.

  • Clear your browser’s cache and cookies.

If you're still seeing an error, check our status page at status.claude.com for active incidents.

Capacity constraints

Capacity issues occur when Claude’s infrastructure experiences high demand system-wide. When capacity is constrained, you may see this message when chatting with Claude: "Due to unexpected capacity constraints, Claude is unable to respond to your message. Please try again soon."

Important: Capacity constraints are not outages. The system is functioning normally but managing high demand across all users. These issues are temporary and typically resolve as demand patterns shift throughout the day. If you encounter this message, try again in a few minutes.

Capacity issues will not appear on our status page because they represent normal load management rather than technical problems.
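
The advice to try again in a few minutes can be pictured as a retry loop. This minimal sketch uses exponential backoff (doubling the wait after each failure), which is a general technique rather than something this article prescribes. CapacityError, send_with_retry, and the send callable are hypothetical, and the attempt count and wait times are assumptions.

```python
import time


class CapacityError(Exception):
    """Hypothetical error standing in for the capacity message."""


def send_with_retry(send, attempts=4, first_wait=60.0, sleep=time.sleep):
    """Hypothetical helper: call send(), retrying only on CapacityError.

    Assumption: 4 attempts and a 60-second first wait are illustrative.
    """
    if attempts < 1:
        raise ValueError("attempts must be at least 1")

    wait = first_wait
    for attempt in range(1, attempts + 1):
        try:
            return send()
        except CapacityError:
            if attempt == attempts:
                raise  # Out of attempts: let the caller see the error.
            sleep(wait)
            wait *= 2  # Double the wait before the next retry.
```

With the default values, the waits are 1, 2, and 4 minutes. Spacing retries out gives demand time to shift instead of adding to it.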

Service incidents and outages

Service incidents are disruptions in which Claude is unavailable or significantly degraded for all or most users. Unlike capacity constraints, they are technical problems with our systems. To check for confirmed incidents, visit status.claude.com, where you'll find real-time updates on the scope, impact, and resolution progress of any active incident.
