Troubleshoot Claude error messages

This article explains common error messages and warnings you may see when using Claude and how to address them.

Usage limit warnings and errors

Your plan has a weekly limit and, except on verified Ultra accounts, a five-hour session limit. Some plans have an additional weekly limit that applies specifically to Fable. A warning appears when you're approaching any of these limits: "Approaching session limit" or "Approaching weekly limit." When the percentage is available, the warning instead shows how much of your limit you've used, for example: "You've used X% of your weekly limit."

If you reach a limit and don’t have usage credits enabled, you’ll see an error message letting you know when you can use Claude again: "5-hour limit reached - resets [time]" or "You've reached your weekly limit. It resets [day] at [time]."

If you see "You've reached your team's shared daily usage limit" or "You've reached your team's shared weekly usage limit," your Team plan has a limit on the whole team's total usage. It's separate from your own limits, so you can see this even if you have usage left. You'll continue on usage credits if they're turned on. Otherwise, you'll need to wait until the limit resets.

Looking for ways to maximize your Claude usage? Refer to Usage limit best practices.

Usage credits

If you’re on a paid Claude plan with usage credits enabled in Usage settings, reaching any five-hour session limit or any of your weekly limits doesn’t stop your work. Your requests switch to pay-as-you-go pricing on usage credits and keep working until you reach your monthly spend limit or your usage credit balance runs out with auto-reload off. Instead of the error above, you’ll see "5-hour limit resets [time] - continuing with usage credits" or "Now using credits. Your plan limit resets [day] at [time]".

Note: The warning that you’re approaching your limit may still be visible when your requests switch to usage credits. It can look like you’ve been cut off, but your work continues, and the message changes to "Now using credits" once your next request goes through.
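
The rules above can be read as a short decision sequence. Here is a minimal sketch of that reading, not Claude's actual billing logic: the UsageState fields, the next_request_outcome function, and the returned labels are all hypothetical names used for illustration.

```python
from dataclasses import dataclass


@dataclass
class UsageState:
    """Hypothetical account snapshot; all field names are illustrative."""

    limit_reached: bool        # a session, weekly, or shared team limit
    credits_enabled: bool      # usage credits turned on in Usage settings
    spend_limit_reached: bool  # monthly spend limit hit
    balance_empty: bool        # usage credit balance has run out
    auto_reload: bool          # auto-reload turned on


def next_request_outcome(state: UsageState) -> str:
    """Return an illustrative label for how the next request is handled."""
    # No limit reached: the request counts against normal plan usage.
    if not state.limit_reached:
        return "plan usage"
    # Limit reached without credits: you see the limit error.
    if not state.credits_enabled:
        return "blocked"
    # Credits stop at the monthly spend limit.
    if state.spend_limit_reached:
        return "blocked"
    # An empty balance only stops requests when auto-reload is off.
    if state.balance_empty and not state.auto_reload:
        return "blocked"
    # Otherwise the request continues at pay-as-you-go pricing.
    return "usage credits"


example = UsageState(
    limit_reached=True,
    credits_enabled=True,
    spend_limit_reached=False,
    balance_empty=True,
    auto_reload=True,
)
print(next_request_outcome(example))  # prints "usage credits"
```

In this model, the credit settings only matter after a limit has been reached.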

Refer to these articles for more information about this feature depending on your plan:

Length limit errors

You may see a length limit error when your message to Claude, including any attached files, exceeds the maximum input length: "Your message will exceed the length limit for this chat. Try attaching fewer or smaller files or starting a new conversation." You'll need to shorten the message before you can send it.

On paid plans with code execution enabled, Claude automatically manages long conversations by summarizing earlier messages as the conversation approaches the context limit, so length limit errors are rare during normal use. Your full chat history is preserved, so Claude can still reference it after summarization. If you still encounter this error (for example, when sending a very large first message), you can:

  • Break your content into smaller chunks and process them separately

  • Summarize or extract key sections before sending to Claude

  • Use Claude to first identify the most relevant portions of your content

  • Start a new conversation
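
If you have a long text file, a small script can handle the first option. This is a minimal sketch, assuming paragraphs are separated by blank lines; the split_into_chunks function is hypothetical, and the 20,000-character default is an arbitrary starting point rather than Claude's actual length limit.

```python
def split_into_chunks(text: str, max_chars: int = 20_000) -> list[str]:
    """Group paragraphs into chunks of at most max_chars characters.

    Hypothetical helper; the default size is an assumption, not a Claude limit.
    """
    if max_chars < 1:
        raise ValueError("max_chars must be at least 1")

    chunks: list[str] = []
    current = ""
    for paragraph in text.split("\n\n"):
        # Try to add this paragraph to the chunk being built.
        candidate = f"{current}\n\n{paragraph}" if current else paragraph
        if len(candidate) <= max_chars:
            current = candidate
            continue
        # It doesn't fit, so close the current chunk.
        if current:
            chunks.append(current)
        # Hard-split any single paragraph that is longer than max_chars.
        while len(paragraph) > max_chars:
            chunks.append(paragraph[:max_chars])
            paragraph = paragraph[max_chars:]
        current = paragraph

    # Keep whatever is left after the last paragraph.
    if current:
        chunks.append(current)
    return chunks


print(split_into_chunks("aaaa\n\nbbbb\n\ncccc", max_chars=10))
# prints ['aaaa\n\nbbbb', 'cccc']
```

Splitting on paragraph boundaries keeps each chunk readable on its own. If a chunk still triggers the error, lower max_chars and try again.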

Login errors

If you see a generic error message when you try to log in to your Claude account (e.g., "There was an error logging you in"), try the following troubleshooting steps:

  • Ensure you’re not using a VPN when accessing Claude.

  • Disable any browser extensions that you currently have active.

  • Clear your browser’s cache and cookies.

If you're still seeing an error, check our status page for active incidents.

Capacity constraints

Capacity issues occur when Claude’s infrastructure is under high demand system-wide. When capacity is constrained, you may see this message in a chat: "Due to unexpected capacity constraints, Claude is unable to respond to your message. Please try again soon."

Important: Capacity constraints are not outages. The system is functioning normally but managing high demand across all users. These issues are temporary and typically resolve as demand patterns shift throughout the day. If you encounter this message, try again in a few minutes.

Capacity issues will not appear on our status page because they represent normal load management rather than technical problems.
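
One way to put "try again in a few minutes" into practice is to wait longer after each failed attempt, a general technique called exponential backoff with jitter. This is a minimal sketch, not something this article prescribes: CapacityError, retry_with_backoff, the send callback, and the delay values are all hypothetical.

```python
import random
import time
from typing import Callable


class CapacityError(Exception):
    """Hypothetical error standing in for the capacity constraints message."""


def retry_with_backoff(
    send: Callable[[], str],
    attempts: int = 4,         # assumed value
    base_delay: float = 60.0,  # seconds; assumed value
    sleep: Callable[[float], None] = time.sleep,
) -> str:
    """Call send(), doubling the base wait after each CapacityError."""
    for attempt in range(attempts):
        try:
            return send()
        except CapacityError:
            # Out of attempts: let the caller see the error.
            if attempt == attempts - 1:
                raise
            # Double the delay each time and add random jitter so that
            # many clients don't all retry at the same moment.
            delay = base_delay * 2**attempt
            sleep(delay + random.uniform(0, base_delay / 2))
    # Only reached when the loop never ran.
    raise ValueError("attempts must be at least 1")
```

With these defaults, the waits are roughly one, two, and four minutes before the final attempt.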

Service incidents and outages

Service incidents are disruptions where Claude is unavailable or significantly degraded for all or most users. These represent actual technical problems with our systems. To check for confirmed incidents, visit status.claude.com, where you'll find real-time updates on scope, impact, and resolution progress for any active incidents.
