Use enterprise search

Updated today

Enterprise search capabilities are available for users on Claude for Work (Team and Enterprise) plans.

Enterprise search adds a dedicated project for searching across your organization's knowledge sources, with search-optimized instructions and built-in connector integrations.

What is enterprise search?

We’ve added a pre-configured “Ask Your Org” project that appears in your sidebar. It gives you one place to access knowledge across your company's tools and data sources. This dedicated workspace provides:

  • Guided setup: Easy onboarding flow for connecting your work apps.

  • Organization-wide availability: Available to all members of your organization after an Owner completes the initial setup process.

    • Owners can control which apps are connected to the project.

    • Users need to authenticate with the connected apps before they can start using them.

  • Optimized instructions: Specialized system prompts maintained by Anthropic for effective searches.

  • Unified access: Search across multiple data sources (Slack, Microsoft 365, and more) in one place.


Get started

For Owners

The enterprise search project is enabled by default in Admin settings for all Team and Enterprise plan organizations, but an Owner must complete this initial setup before other members can use it:

  1. Click “Ask Your Org” in the menu on the left of your screen.

  2. Click the “Set up for your org” button to continue or “Disable” to turn the project off for your team.

  3. If you continue with setup, you’ll be prompted to connect tools to the project.

    1. You must choose a connector for both Documents and Chat; Email is recommended but optional.

    2. Only enabled connectors will be available in the enterprise search project.

  4. Click “+ Add more” to set up any other tools your team needs.

    1. Choose either “Select another MCP” to open the Connectors directory or “+ Add custom connector.”

  5. Click “Next” when you’re finished.

  6. On the last screen, you can edit the name of your project. The name follows the format “Ask [Name field],” so what you enter here determines the label shown in the left panel.

  7. Enter a description, then click “Finish set up.”
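The setup rules above (Documents and Chat required, only enabled connectors available, and the “Ask [Name field]” label) can be sketched as a small validation function. This is a minimal illustration, not a Claude API: the function finish_setup, its parameters, and the organization name “Acme” are all hypothetical.

```python
# Hypothetical model of the Owner setup rules; not a real Claude API.
REQUIRED_CATEGORIES = ("Documents", "Chat")  # Email is recommended but optional


def finish_setup(name, chosen, enabled):
    """Validate setup choices and return the label shown in the sidebar.

    chosen maps a category to a connector name; enabled is the set of
    connectors turned on for the organization.
    """
    missing = [c for c in REQUIRED_CATEGORIES if c not in chosen]
    if missing:
        raise ValueError(f"Choose a connector for: {', '.join(missing)}")

    # Only enabled connectors can be used in the project.
    unavailable = sorted(set(chosen.values()) - enabled)
    if unavailable:
        raise ValueError(f"Not enabled: {', '.join(unavailable)}")

    return f"Ask {name}"


label = finish_setup(
    "Acme",  # hypothetical organization name
    {"Documents": "Google Drive", "Chat": "Slack"},
    {"Google Drive", "Slack", "Gmail"},
)
print(label)  # Ask Acme
```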

To stop using the project after setup, an Owner must disable the feature organization-wide, which removes it from users’ accounts:

  1. Locate “Ask Your Org.”

  2. Click the “Disable” button to turn the feature off.

For users

The enterprise search project will be starred in your sidebar by default when the feature is enabled for your organization.

First-time setup:

  1. Click on the "Ask {org name}" project in your sidebar.

  2. Follow the guided onboarding flow to connect to recommended services.

  3. Authenticate with the services you want to search (Slack, Google, Microsoft 365).

    1. The more connectors you enable, the more comprehensive your search results will be.

  4. Start asking Claude questions about your organization’s knowledge.

Customize your enterprise search project

Connecting additional tools:

After initial setup, you can enable additional connectors in your search project by clicking “Connect” in the Instructions section and allowing access to the tools and connectors shown in the modal.

To unstar or hide the project:

  1. Click the “...” next to the project in your sidebar.

  2. Select "Unstar."

To adjust connected tools:

  1. Open the search project.

  2. Click "Search and tools" in the lower left.

  3. Enable or disable specific connectors.

  4. Changes apply to new conversations in the project.


How does enterprise search work?

When you ask a question within your organization’s dedicated project, Claude searches across all your connected data sources to generate comprehensive, well-cited responses.

Example queries:

  • "What is our company's remote work policy?"

  • "Summarize discussions about the Q4 product roadmap."

  • "Find information about our customer onboarding process."

  • "What were the key decisions from last week's leadership meetings?"

Claude searches your connected tools (such as SharePoint documents, Slack conversations, Gmail threads, and Google Drive files) and synthesizes what it finds into a single response with source citations.
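The general pattern is to search several sources, then merge the hits and cite their sources. Here is a minimal sketch of that pattern, using made-up sample titles and simple keyword matching in place of real connector searches. The names SOURCES, search_source, search_all, and cite are hypothetical, and the sketch omits the step where Claude writes the answer.

```python
# Hypothetical sample data standing in for connected tools.
SOURCES = {
    "SharePoint": ["Remote work policy", "Expense guide"],
    "Slack": ["Thread: remote work questions"],
    "Gmail": ["Budget review"],
}


def search_source(source, query):
    """Return (source, title) pairs whose title contains every query term."""
    terms = query.lower().split()
    return [
        (source, title)
        for title in SOURCES[source]
        if all(term in title.lower() for term in terms)
    ]


def search_all(query):
    """Query every source and flatten the hits."""
    return [hit for source in SOURCES for hit in search_source(source, query)]


def cite(hits):
    """Label each hit with its source so an answer can refer back to it."""
    return [f"{title} ({source})" for source, title in hits]


for line in cite(search_all("remote work")):
    print(line)
# Remote work policy (SharePoint)
# Thread: remote work questions (Slack)
```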

Compare enterprise search to standard projects

Feature           Projects                          Enterprise search
---------------   -------------------------------   ---------------------------------------------
System prompt     Customizable by users             Managed by Anthropic (optimized for search)
Purpose           General-purpose workspace         Specialized for organization knowledge search
Connector setup   Manual configuration each time    Guided onboarding with recommended connectors
Availability      User-created                      Automatically provisioned for organization
Updates           Static unless manually changed    Automatic improvements from Anthropic

Use cases

Enterprise search is particularly valuable for:

Executive briefings:

  • "What happened yesterday while I was out?"

  • "Summarize key updates across the business."

Project research:

  • "What are the main reasons customers cite for choosing our competitors?"

  • "What are the current blockers on the Infrastructure project?"

Policy and process questions:

  • "What is our vacation policy?"

  • "How do I submit an expense report?"

Onboarding:

  • "How does our authentication system work?"

  • "Who should I talk to if I want to learn about X?"

Performance reviews:

  • "Find discussions and documents related to [employee]'s Q3 projects."

  • "Summarize team contributions to the Platform initiative."


Privacy and permissions

  • Permission-aware: You only see search results from data you have permission to access in the original systems.

  • User-level authentication for connectors: Each user authenticates with their own credentials to enable connectors.

  • No external indexing: Search results are generated by making Model Context Protocol (MCP) calls. No data from connected services is indexed in our systems to serve queries.

  • Data security: All data access follows your organization's existing security controls and policies.
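To show how per-user credentials and live MCP calls fit together, the sketch below builds a single MCP tools/call request (MCP messages use JSON-RPC 2.0). The tool name “search,” its query argument, and the bearer tokens are placeholders for illustration; real connectors define their own tools, and session setup and transport details are omitted.

```python
import json


def build_search_call(request_id, query, user_token):
    """Build headers and body for one MCP tools/call request (hypothetical helper)."""
    headers = {
        # Each user authenticates with their own credentials.
        "Authorization": f"Bearer {user_token}",
        "Content-Type": "application/json",
    }
    body = json.dumps({
        "jsonrpc": "2.0",
        "id": request_id,
        "method": "tools/call",
        # Hypothetical tool name and argument schema.
        "params": {"name": "search", "arguments": {"query": query}},
    })
    return headers, body


# Same question from two users: identical body, different credentials.
headers_a, body_a = build_search_call(1, "vacation policy", "token-user-a")
headers_b, body_b = build_search_call(1, "vacation policy", "token-user-b")
print(body_a == body_b)  # True
print(headers_a == headers_b)  # False
```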

Best practices

Be specific about sources: Instead of "Find information about the product launch," try "Search Slack and Google Drive for discussions about the Q4 product launch."

Use date ranges: "Summarize emails from last week about the budget review."

Combine multiple sources: "Compile information from SharePoint documents, Slack discussions, and meeting notes about our hiring process."

Break complex queries into steps: For thorough research, ask Claude to search one source at a time, then synthesize findings.
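These practices can be combined into a reusable prompt template: name a source, add a date range, ask about one source at a time, and finish with a synthesis request. A minimal sketch follows; the stepwise_prompts helper and its wording are hypothetical, and its output is just text you could paste into the project.

```python
def stepwise_prompts(topic, sources, date_range=None):
    """Return one prompt per source plus a final synthesis prompt (hypothetical helper)."""
    when = f" from {date_range}" if date_range else ""
    prompts = [f"Search {s} for discussions{when} about {topic}." for s in sources]
    # The last prompt asks Claude to merge the per-source findings.
    prompts.append(f"Combine these findings about {topic} into one summary.")
    return prompts


steps = stepwise_prompts("the Q4 product launch", ["Slack", "Google Drive"], "last week")
for step in steps:
    print(step)
# Search Slack for discussions from last week about the Q4 product launch.
# Search Google Drive for discussions from last week about the Q4 product launch.
# Combine these findings about the Q4 product launch into one summary.
```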


Troubleshooting

The search project isn't appearing in my sidebar

  • Verify you’re using a Team or Enterprise plan.

  • Have an Owner check that the feature is enabled for your organization.

  • Try refreshing your browser or signing out and back in.

I can't connect a recommended connector

  • Check that an Owner has enabled the connector at the organization level.

  • Confirm that you have an active account with the service.

  • Ensure your organization's policies don't block third-party integrations.

  • Make sure you've completed the authentication flow properly.

  • Contact your administrator or IT department if problems persist.

My search results seem incomplete

  • Verify you've connected the relevant services through the onboarding flow.

  • Check that you've authenticated successfully with each connected service.

  • Confirm you have permission to access the content in the original systems.

  • Try being more specific about which tools to search or what information you need.

  • Narrow your search with date ranges or specific keywords.

  • Break complex queries into smaller, focused questions.

Connected tools aren't working

  • Revisit Settings > Connectors to verify authentication status.

  • Try disconnecting and reconnecting the problematic connector.

  • Check if the connector was recently disabled at the organization level.

Claude is responding slowly in my search project. What should I do?

Possible causes:

  • Searching across many large data sources takes time

  • Network connectivity issues

  • High load on connected services

Try:

  • Narrowing your search scope

  • Searching one tool at a time

  • Being more specific about what you're looking for

What happens if a connector stops working?

If a connector fails:

  1. Claude will continue searching the remaining connected tools.

  2. You'll see a notice about the failed connector.

  3. Try reconnecting the tool through Settings > Connectors.

  4. Contact an organization Owner if the issue persists.
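The first two points describe graceful degradation: one failing connector produces a notice instead of stopping the whole search. A minimal sketch of that pattern, assuming each connector is a plain function that raises ConnectionError on failure; the function names, sample result, and notice wording are hypothetical.

```python
def search_with_notices(query, connectors):
    """Search every connector, collecting a notice for each failure (hypothetical)."""
    results, notices = [], []
    for name, search in connectors.items():
        try:
            results.extend(search(query))
        except ConnectionError as exc:
            # Record the failure and move on to the next connector.
            notices.append(f"{name} failed: {exc}")
    return results, notices


# Hypothetical stand-ins for one working and one broken connector.
def drive_search(query):
    return [f"Google Drive result for {query}"]


def slack_search(query):
    raise ConnectionError("authentication expired")


results, notices = search_with_notices(
    "roadmap", {"Slack": slack_search, "Google Drive": drive_search}
)
print(results)  # ['Google Drive result for roadmap']
print(notices)  # ['Slack failed: authentication expired']
```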


Frequently asked questions

Can I add my own custom connectors to the search project?

Yes. You can add any connector available through Settings > Connectors, plus custom connectors if your organization permits them. The guided onboarding recommends a few connectors, but you're not limited to those.

Can I use enterprise search on mobile or desktop apps?

The search project mirrors the availability of regular projects and is fully functional on the Claude web app, Claude Desktop, and Claude Mobile (iOS/Android).

Will using the search project count against my usage limits?

Yes. Search queries within the project count toward your plan's standard usage limits, just like other projects and conversations.

How is this feature different from using Research?

Research:

  • Designed for deep, multi-step research on specific topics

  • Performs extensive web and internal data searches automatically

  • Takes longer and may use more messages

  • Best for complex research projects

Enterprise search:

  • Optimized for quick knowledge retrieval

  • Searches internal sources you've connected

  • Faster responses for finding specific information

  • Best for everyday knowledge access

What data can Claude access in my search project?

Within the project, Claude can only access data that:

  1. Comes from connectors you've individually added and authenticated with.

  2. You have permission to view in the original systems.

  3. Is potentially relevant to your search queries.
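Read together, the three conditions act as a filter in which all must hold. The sketch below illustrates this with made-up items and users; the Item class, the accessible function, and keyword matching as a stand-in for relevance are for illustration only.

```python
from dataclasses import dataclass


# Hypothetical record type and sample data for illustration only.
@dataclass(frozen=True)
class Item:
    connector: str
    title: str
    readers: frozenset


ITEMS = [
    Item("Slack", "Roadmap thread", frozenset({"ana", "ben"})),
    Item("Slack", "Roadmap budget", frozenset({"ben"})),
    Item("Gmail", "Roadmap email", frozenset({"ana"})),
    Item("Slack", "Lunch plans", frozenset({"ana"})),
]


def accessible(items, user, authenticated, query):
    """Return titles that satisfy all three conditions."""
    terms = query.lower().split()
    return [
        item.title
        for item in items
        if item.connector in authenticated  # 1. connector added and authenticated
        and user in item.readers  # 2. permission in the original system
        and any(t in item.title.lower() for t in terms)  # 3. relevance (keyword match as a stand-in)
    ]


print(accessible(ITEMS, "ana", {"Slack"}, "roadmap"))  # ['Roadmap thread']
```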

Does everyone in my organization see the same search results?

No. Search results are permission-aware. You only see data that you have permission to access in each connected system.

Is my search history visible to others?

No. Like other conversations with Claude, conversations in your search project are private to you unless you choose to share them. However, on Enterprise plans, conversations follow your organization's data retention policies.

How long are search results retained?

Search results are retained with the conversation they appear in, so deleting that conversation deletes its search data. Enterprise organizations may have custom data retention policies that apply to all conversations, including those within the search project. Check with your organization Owner for details.
