What are skills?

Skills are folders of instructions, scripts, and resources that Claude loads dynamically to improve performance on specialized tasks. Skills teach Claude how to complete specific tasks in a repeatable way, whether that's creating documents with your company's brand guidelines, analyzing data using your organization's specific workflows, or automating personal tasks.

Skills are available for users on Free, Pro, Max, Ultra, Team, and Enterprise plans. This feature requires code execution to be enabled. Skills are also available in Claude Code, and in beta for all API users using the code execution tool.


How do skills work?

Skills improve Claude’s consistency, speed, and performance on many tasks. They work through progressive disclosure: Claude determines which skills are relevant and loads only the information it needs for the task at hand, which helps prevent context window overload.

When you ask Claude to complete a task, it reviews available skills, loads relevant ones, and applies their instructions.
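
The review-then-load sequence can be pictured with a minimal sketch, assuming each skill exposes a short description up front and keeps its full instructions behind a loader. The Skill class, build_context, the sample skills, and the keyword matching are all hypothetical. Claude judges relevance itself, so keyword overlap is only a stand-in here.

```python
from dataclasses import dataclass
from typing import Callable


@dataclass
class Skill:
    """Hypothetical model of a skill, for illustration only."""
    name: str
    description: str              # short summary, always visible
    load_body: Callable[[], str]  # full instructions, read only on demand


def keywords(text: str) -> set:
    # Keep words longer than three characters, lowercased, without punctuation.
    return {w.strip(".,").lower() for w in text.split() if len(w) > 3}


def build_context(task: str, skills: list) -> list:
    # Step 1: review every skill using only its name and description.
    index = [f"{s.name}: {s.description}" for s in skills]
    # Step 2: pick relevant skills (assumption: keyword overlap replaces Claude's judgment).
    relevant = [s for s in skills if keywords(task) & keywords(s.description)]
    # Step 3: load full instructions for the relevant skills only.
    return index + [s.load_body() for s in relevant]


skills = [
    Skill("brand-style", "Apply brand colors and fonts to slides",
          lambda: "BRAND INSTRUCTIONS"),
    Skill("meeting-notes", "Format meeting notes",
          lambda: "NOTES INSTRUCTIONS"),
]

context = build_context("Clean up these meeting notes.", skills)
print(context)
```

Each unused skill costs only one short line of context, so adding more skills does not mean loading all of their instructions.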


Types of skills

Anthropic skills

These are skills created and maintained by Anthropic, such as the skills for enhanced creation of Excel, Word, PowerPoint, and PDF files. Anthropic skills are available to all users, and Claude invokes them automatically when relevant.

Custom skills

These are skills you or your organization create for specialized workflows and domain-specific tasks. Here are some potential workflows you could enable using custom skills:

  • Apply brand style guidelines to documents and presentations.

  • Generate communications following company email templates.

  • Structure meeting notes with company-specific formats.

  • Create tasks in company tools (JIRA, Asana, Linear) following team conventions.

  • Execute company-specific data analysis workflows.

  • Automate personal workflows and customize Claude to match your work style.
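
To make one of these workflows concrete, here is a sketch of a meeting-notes skill written to disk. It assumes the skill folder holds a SKILL.md file that starts with name and description fields; check the Agent Skills specification for the exact requirements. The skill name, the section list, and the write_skill helper are hypothetical.

```python
import tempfile
from pathlib import Path

# Hypothetical skill content. Assumption: frontmatter with name and description,
# followed by Markdown instructions.
SKILL_MD = """---
name: meeting-notes
description: Format meeting notes in the company layout. Use when asked to clean up notes.
---

# Meeting notes

1. Start with the date and the attendee list.
2. List decisions before discussion points.
3. End with action items, each with an owner and a due date.
"""


def write_skill(root: Path, name: str, text: str) -> Path:
    """Hypothetical helper: create the skill folder and write SKILL.md into it."""
    folder = root / name
    folder.mkdir(parents=True, exist_ok=True)
    path = folder / "SKILL.md"
    path.write_text(text, encoding="utf-8")
    return path


path = write_skill(Path(tempfile.mkdtemp()), "meeting-notes", SKILL_MD)
print(path.read_text(encoding="utf-8"))
```

The description says both what the skill does and when to use it, which gives Claude something specific to match against a request.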

Organization-provisioned skills

For Team and Enterprise plans, organization Owners can provision skills for all users. Skills provisioned in this way appear automatically in every team member's skills list and can be set as enabled or disabled by default. This allows organizations to:

  • Distribute approved workflows consistently across all employees.

  • Ensure teams use standardized procedures and best practices.

  • Deploy new capabilities without requiring individual uploads.
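
One way to think about provisioning defaults is the rough model that follows. It assumes a team member can change a provisioned skill's default for their own account. The skill names and the effective_skills function are hypothetical and do not correspond to a real admin API.

```python
# Hypothetical org settings: skill name -> enabled by default?
ORG_SKILLS = {"brand-style": True, "quarterly-report": False}


def effective_skills(org_defaults: dict, user_choices: dict) -> dict:
    """Every provisioned skill appears in the list, enabled or not.

    Assumption: a user's own choice, when present, takes priority over the default.
    """
    return {name: user_choices.get(name, default)
            for name, default in org_defaults.items()}


new_member = effective_skills(ORG_SKILLS, {})
analyst = effective_skills(ORG_SKILLS, {"quarterly-report": True})
print(new_member)  # {'brand-style': True, 'quarterly-report': False}
print(analyst)     # {'brand-style': True, 'quarterly-report': True}
```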

Learn more about provisioning skills in Provision and manage skills for your organization.

Partner skills

The Skills Directory features professionally built skills from partners such as Notion, Figma, and Atlassian. Each is designed to work with that partner's MCP (Model Context Protocol) connector, enabling integrated workflows.


Key benefits

Better performance on specific tasks: Skills provide specialized capabilities for document creation, data analysis, and domain-specific work that goes beyond Claude's general knowledge.

Organizational knowledge capture: Package your company's workflows, best practices, and institutional knowledge for Claude to use consistently across your team.

Easy customization: Anyone can create skills by writing instructions in Markdown. Simple skills require no coding, though you can attach executable scripts to custom skills for more advanced functionality.

Centralized management for organizations: Team and Enterprise plan Owners can provision skills organization-wide, ensuring consistent workflows across teams without requiring individual setup from each user.
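
As an illustration of the customization point, this sketch builds a skill that pairs Markdown instructions with an executable script, then runs the script the way the instructions describe. The skill name, the CSV column, and the sample data are made up for the example.

```python
import subprocess
import sys
import tempfile
from pathlib import Path

# Hypothetical instructions that tell Claude when to call the bundled script.
SKILL_MD = """---
name: expense-total
description: Total the amount column of an expense CSV.
---

Run ${CLAUDE_SKILL_DIR}/scripts/total.py with the CSV path and report the number it prints.
"""

# Hypothetical bundled script: sums the "amount" column of the given CSV file.
SCRIPT = '''import csv
import sys

with open(sys.argv[1], newline="") as f:
    rows = list(csv.DictReader(f))
print(sum(float(row["amount"]) for row in rows))
'''

root = Path(tempfile.mkdtemp())
skill = root / "expense-total"
(skill / "scripts").mkdir(parents=True)  # scripts/ folder next to SKILL.md
(skill / "SKILL.md").write_text(SKILL_MD, encoding="utf-8")
(skill / "scripts" / "total.py").write_text(SCRIPT, encoding="utf-8")

# Sample input, then run the script in a separate process and capture its output.
data = root / "expenses.csv"
data.write_text("amount\n10\n32.5\n", encoding="utf-8")
result = subprocess.run(
    [sys.executable, str(skill / "scripts" / "total.py"), str(data)],
    capture_output=True, text=True, check=True,
)
print(result.stdout.strip())  # 42.5
```

Moving arithmetic into a script makes that step repeatable, while the Markdown stays readable for people who maintain the skill.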


Agent Skills open standard

The Agent Skills specification is published as an open standard at agentskills.io. This means skills you create aren't locked to Claude: the same skill format works across any AI platform or tool that adopts the standard. A reference Python SDK is also available for developers adding skills support to their own platforms.
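
To show what supporting the format might involve, here is a minimal reader, assuming a skill file with flat "key: value" frontmatter and required name and description fields. The parse_skill function is hypothetical and is not part of the reference SDK. A real implementation should follow the specification and use a full YAML parser.

```python
import re


def parse_skill(text: str) -> tuple:
    """Hypothetical parser: split a skill file into metadata and instructions."""
    match = re.match(r"---\n(.*?)\n---\n(.*)", text, re.DOTALL)
    if match is None:
        raise ValueError("missing frontmatter")
    header, body = match.groups()

    # Assumption: flat "key: value" lines only, no nested YAML.
    meta = {}
    for line in header.splitlines():
        key, _, value = line.partition(":")
        meta[key.strip()] = value.strip()

    # Assumption: these two fields are required.
    missing = {"name", "description"} - set(meta)
    if missing:
        raise ValueError(f"missing fields: {sorted(missing)}")
    return meta, body.strip()


sample = "---\nname: greeter\ndescription: Write short greetings.\n---\nKeep it brief.\n"
meta, body = parse_skill(sample)
print(meta["name"], "|", body)  # greeter | Keep it brief.
```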


Skills compared to other Claude capabilities

Skills vs. projects

Projects provide static background knowledge that's always loaded when you start chats within them. Skills provide specialized procedures that activate dynamically when needed and work everywhere across Claude.

Skills vs. MCP (Model Context Protocol)

MCP connects Claude to external services and data sources. Skills provide procedural knowledge: instructions for how to complete specific tasks or workflows. You can use both together. MCP connections give Claude access to tools, while skills teach Claude how to use those tools effectively.
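
This division of labor can be sketched with two stand-ins. The create_issue function plays the role of a tool reached over MCP, and file_bug plays the role of Claude following a skill's conventions. Both functions, their parameters, and the conventions are hypothetical, and no real MCP call is made.

```python
tracker = []  # in-memory stand-in for an external issue tracker


def create_issue(title: str, labels: list) -> dict:
    """Hypothetical tool: provides access, but knows nothing about team conventions."""
    issue = {"id": len(tracker) + 1, "title": title, "labels": labels}
    tracker.append(issue)
    return issue


def file_bug(component: str, summary: str) -> dict:
    """Hypothetical skill procedure: decides how the tool should be called."""
    # Assumed team conventions: prefix the title with the component,
    # and label every bug with "bug" plus the lowercase component name.
    return create_issue(f"[{component}] {summary}", ["bug", component.lower()])


issue = file_bug("Billing", "Invoice total is rounded incorrectly")
print(issue["title"])  # [Billing] Invoice total is rounded incorrectly
```

If the team changes its conventions, only the procedure changes; the connection to the tracker stays the same.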

Skills vs. custom instructions

Custom instructions apply broadly to all your conversations. Skills are task-specific and load only when relevant, making them better suited to specialized workflows.
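
The difference between custom instructions, projects, and skills comes down to when each one loads. This simplified sketch encodes those three rules. The loaded_sources function, the sample names, and the substring check for relevance are hypothetical stand-ins, not a description of how Claude assembles context internally.

```python
from typing import Optional

# Hypothetical skills: name -> trigger word used as a crude relevance test.
SKILLS = {"meeting-notes": "notes", "brand-style": "slides"}


def loaded_sources(task: str, project: Optional[str] = None) -> list:
    sources = ["custom instructions"]          # every conversation
    if project is not None:
        sources.append(f"project: {project}")  # every chat inside that project
    for name, trigger in SKILLS.items():
        if trigger in task.lower():            # only when relevant to the task
            sources.append(f"skill: {name}")
    return sources


print(loaded_sources("Tidy my notes"))
# ['custom instructions', 'skill: meeting-notes']
print(loaded_sources("Say hello", project="launch"))
# ['custom instructions', 'project: launch']
```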


Learn more about skills

To discover available skills, go to the skills page. Click "+" and then "Browse skills" to open the directory. For more information, see Browse skills, connectors, and plugins in one directory.

On the Enterprise plan, organizations can turn on skill scanning to check uploaded skills and plugins for malicious content. Learn more about skill and plugin scanning.

For more details about how skills work, see Agent Skills in our Claude Docs.
