Use skills in Claude

Skills extend Claude's capabilities by giving it access to specialized knowledge and workflows. This guide shows you how to enable, discover, and use skills in Claude.

Skills are available for users on Free, Pro, Max, Ultra, Team, and Enterprise plans. This feature requires code execution to be enabled. Skills are also available in Claude Code, and in beta for all API users using the code execution tool.

Prerequisites

For Enterprise plans: Owners must check that both "Code execution and file creation" and "Skills" are enabled in Organization settings > Plugins & skills in the “Policy” tab. Owners can also upload skills to provision them organization-wide, and these skills automatically appear for all users. Once skills are enabled at the organization level, individual members can toggle on example skills, access provisioned skills, and upload their own personal skills from their skills list.

For Team plans: Skills are enabled by default at the organization level, so individual members can toggle on example skills and upload their own from their skills list.

For Free, Pro, Max, and Ultra plans: You can enable example skills and upload your own from your skills list.


How to enable skills

  1. For Team and Enterprise plans: Navigate to Organization settings > Plugins & skills, click the “Policy” tab, and ensure that both "Cloud code execution and file creation" and "Skills" are enabled.

  2. For individual Free, Pro, Max, and Ultra plans: Navigate to Settings > Capabilities and ensure that "Code execution and file creation" (called "Create and edit files" in the updated Settings layout) is enabled.

  3. In your skills list, toggle individual skills on or off as needed.

Provision skills organization-wide

Owners of Team and Enterprise organizations can provision skills for all users. These skills appear in your skills list with a team indicator, and you can toggle them on or off. For more information, see Provision and manage skills for your organization.

Use Anthropic skills

Anthropic provides several built-in skills that are available to all users, including:

  • Enhanced Excel spreadsheet creation and manipulation

  • Professional Word document creation

  • PowerPoint presentation generation

  • PDF creation and processing

With "Code execution and file creation" turned on, Claude automatically uses these skills when they're relevant. You don't need to invoke them explicitly: Claude determines which skill is needed based on your request.

For example, if you ask Claude to "Create a PowerPoint presentation about Q3 results," Claude automatically uses the PowerPoint skill as long as the capability is enabled.

Add and use custom skills

You can also create and upload your own skills to teach Claude your specific workflows:

  1. Create a skill following the skill structure (see How to create custom skills for detailed instructions).

  2. Package your skill folder as a ZIP file.

  3. Click "Plugins" in the sidebar, or go to claude.ai/plugins.

  4. Click "Add," then select "Upload plugin."

  5. Upload the ZIP file containing your skill folder.

Your skill appears under Your plugins.

If you still see Customize in your sidebar, go to Customize > Skills, click the "+" button, click "+ Create skill," then select "Upload a skill."
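If you prefer to script the packaging step, here is a minimal sketch that zips a skill folder so the folder itself sits at the top level of the archive. The skill name, its contents, and the package_skill helper are hypothetical. The SKILL.md file name and its frontmatter fields are assumptions, so check How to create custom skills for the exact structure.

```python
import tempfile
import zipfile
from pathlib import Path

# Hypothetical skill content.
# Assumption: SKILL.md starts with frontmatter holding a name and a description.
SKILL_MD = """---
name: brand-guidelines
description: Apply our brand colors and fonts when creating presentations.
---

Use the approved palette and heading font on every slide.
"""


def package_skill(skill_dir: Path) -> Path:
    """Hypothetical helper: zip skill_dir, keeping the folder as the top-level entry."""
    zip_path = skill_dir.parent / f"{skill_dir.name}.zip"
    with zipfile.ZipFile(zip_path, "w", zipfile.ZIP_DEFLATED) as archive:
        for path in sorted(skill_dir.rglob("*")):
            if path.is_file():
                # Paths relative to the parent keep the folder name in each entry.
                archive.write(path, path.relative_to(skill_dir.parent).as_posix())
    return zip_path


# Demo in a temporary directory so nothing is left on disk.
with tempfile.TemporaryDirectory() as tmp:
    skill_dir = Path(tmp) / "brand-guidelines"
    skill_dir.mkdir()
    (skill_dir / "SKILL.md").write_text(SKILL_MD, encoding="utf-8")
    with zipfile.ZipFile(package_skill(skill_dir)) as archive:
        entries = archive.namelist()

print(entries)  # ['brand-guidelines/SKILL.md']
```

The folder name matches the skill name here because a mismatch is a common cause of upload failures.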

Note: Custom skills you upload aren't visible to colleagues until you share them, but admins can see the skills' names and sharing status. On Enterprise plans, your organization can also download the skills' files with an Enterprise Admin API key. On Team and Enterprise plans, you can share skills (see Share a skill below), and owners can provision skills for the whole organization. Learn more about provisioning skills for your organization.


Share a skill

On Team and Enterprise plans, you can share skills you've created with specific colleagues or, on Enterprise plans, with groups. To make a skill available to your entire organization, publish it instead. Skill sharing works in both chat and Cowork.

Note: The "Skill sharing" toggle is on by default for Team plans and for Enterprise plans that haven't set a skills preference. For organizations with HIPAA readiness or other regulated configurations, skills and skill sharing are off by default, and an admin can enable them. The toggle for sharing with groups (Enterprise plans only) is also off by default. The "Share" button appears only when at least one of these toggles is on; an owner can enable them in Organization settings > Plugins & skills in the “Policy” tab. If your organization uses custom roles, your role must also have the "Share skills with groups" capability enabled. If you don't see the option to share, check with your organization owner.

To share a skill:

  1. Find the skill you created.

  2. Click the three-dot menu (...) next to it, then select "Share."

  3. Choose who to share with:

    • Specific people: Enter names or emails to share directly. Sharing creates a link that opens the skill for anyone it's shared with. The skill appears in each recipient's skills list and shows your name as the owner. It's grayed out until they enable it, unless it arrives already turned on (Enterprise plans only).

    • A group (Enterprise plans only): Share with a group your organization has already set up. The skill appears in every group member's skills list, grayed out until they enable it. Requires the Share with groups toggle.

  4. Click "Share."

Shared skills are view-only. Recipients can enable and use the skill, but they can't edit the contents. If you update the skill later, recipients automatically get the updated version at next use. You can remove someone's access at any time, and access is removed automatically if they leave the organization.


Publish a skill to your organization

On Team and Enterprise plans, you can submit a skill you've created to your organization's library, so anyone in your organization can install it. Sharing gives a skill to specific people or groups, and you keep control of it. Publishing hands it to your organization.

To publish a skill:

  1. Open the skill you want to publish.

  2. Click "Publish to org."

  3. If your organization requires review, choose how you'd like the skill offered: Available to install, Installed by default, or Required. Add release notes for the reviewer if you'd like, then submit.

If your organization requires review, an owner (or someone with permission to review requests) checks the skill before it's published. Your choice of how it's offered is a proposal. The reviewer sees it preselected and can change it, and they also choose who gets the skill: everyone or specific groups. You can keep using and editing your copy while you wait, and you can withdraw the submission. The skill shows its status: pending, changes requested (with the reviewer's note), or published. You'll get an email when it's approved.

If your organization doesn't require review, the skill is published to the library and available to everyone in your organization to install.

If your organization has security scanning turned on, the skill isn't listed for others until it passes the scan, which usually takes a few minutes.

Once published, the skill is managed by your organization. To update it, publish again. The new version goes through the same review, and everyone who uses the skill stays on the approved version until the update is approved.
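The review flow can be easier to follow as a small state model. This is a simplified sketch, not how the product is built: the class, its methods, and the integer version numbers are hypothetical, and it leaves out security scanning, withdrawal, and audience selection. It shows why colleagues stay on the approved version while an update is pending.

```python
from dataclasses import dataclass
from enum import Enum
from typing import Optional


class Status(Enum):
    PENDING = "pending"
    CHANGES_REQUESTED = "changes requested"
    PUBLISHED = "published"


@dataclass
class OrgSkill:
    """Hypothetical model of a skill submitted to an organization's library."""

    live_version: Optional[int] = None       # what colleagues currently use
    submitted_version: Optional[int] = None  # what is waiting for review
    status: Optional[Status] = None
    reviewer_note: str = ""

    def submit(self, version: int, review_required: bool) -> None:
        if review_required:
            # The live version is left untouched until a reviewer approves.
            self.submitted_version = version
            self.status = Status.PENDING
        else:
            self._go_live(version)

    def request_changes(self, note: str) -> None:
        self._require_pending()
        self.status = Status.CHANGES_REQUESTED
        self.reviewer_note = note

    def approve(self) -> None:
        self._require_pending()
        self._go_live(self.submitted_version)

    def _require_pending(self) -> None:
        if self.status is not Status.PENDING:
            raise ValueError("no submission is pending review")

    def _go_live(self, version: Optional[int]) -> None:
        self.live_version = version
        self.submitted_version = None
        self.status = Status.PUBLISHED
        self.reviewer_note = ""


skill = OrgSkill()
skill.submit(1, review_required=True)
skill.approve()
skill.submit(2, review_required=True)  # publish again to update
print(skill.live_version, skill.status.value)  # 1 pending
```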


Use skills shared with you

On Team and Enterprise plans, your skills list is organized into three sections:

  • Personal skills: Skills you've created or uploaded yourself.

  • Shared with you: Skills colleagues have shared with you. These stay off until you turn them on, but on Enterprise plans, some arrive already turned on.

  • Organization skills: Skills published to your organization and skills your owner has provisioned. You install these from the directory rather than enabling them from the list.

Enable a skill shared with you directly

  1. Find the skill in the Shared with you section of your skills list.

  2. Toggle it on.

You can toggle the skill off again at any time, or delete it from your list entirely if you don't want it.

On Enterprise plans, a skill that a colleague shares directly with you can arrive already turned on if it passes our automated checks. You'll see a notice, where you can click "Turn off" or "View." If the skill changes later, it may turn off until you review it and turn it back on.

Install a skill from your organization's directory

  1. In Cowork, click "Customize" (or "Explore" if you have the new look) in the left sidebar, then click the "+" button to open the directory.

  2. Click the Skills tab.

  3. Find the skill you want and click "Install."

Skills you install from the directory can be toggled off, which removes them from your sidebar. They remain in the directory so you can re-enable them later. For more on browsing the directory, see Browse skills, connectors, and plugins in one directory.


Use skills in Microsoft 365 add-ins

Skills you've enabled in your Claude settings are also available in the Claude for Excel, PowerPoint, Word, and Outlook add-ins. Claude applies relevant skills automatically while you work, so you don't need to invoke them separately.

How triggering works in the add-ins:

  • Type / in the sidebar to see available skills and select one (for example, /debug or /deck-check).

  • Or describe your task in your own words. Claude recognizes when a skill applies and uses it.

Claude adapts skills to the surface it’s in. For example, a research skill may produce a Word document in Cowork but a detailed data breakdown in Excel. Some skills may work better on one surface than on others. If you let Claude work across apps, it can orchestrate another app to apply the skill. If you build a skill with a specific Excel or PowerPoint template, Claude for Excel and Claude for PowerPoint can load that exact template into the currently open file.


Use skills in Claude Code

Skills you've enabled in your Claude settings also load in Claude Code in your terminal when you sign in with the same Claude account. This includes skills you created or turned on and skills an owner provisioned for your organization. Syncing requires Claude Code v2.1.273 or later.

Run /skills in Claude Code to see synced skills listed under claude.ai sync.

  • Skills sync when a Claude Code session starts, then check for changes about every 10 minutes.

  • The sync is one-way. It reads from your Claude account and never changes anything in it.

  • Skills don't sync when Claude Code is signed in with an API key or runs on a cloud provider such as Amazon Bedrock.
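The version and sign-in requirements can be sketched as a quick check. This assumes you pass in a version string containing three dot-separated numbers, such as the output of claude --version. The helper names and the sign-in labels ("claude_account", "api_key", "cloud_provider") are hypothetical.

```python
import re

MIN_VERSION = (2, 1, 273)  # minimum Claude Code version for skill sync


def parse_version(text: str) -> tuple:
    """Return the first X.Y.Z found in text as a tuple of integers."""
    match = re.search(r"(\d+)\.(\d+)\.(\d+)", text)
    if match is None:
        raise ValueError(f"no version number found in {text!r}")
    return tuple(int(part) for part in match.groups())


def sync_expected(version_text: str, sign_in: str) -> bool:
    """Hypothetical check; sign_in uses made-up labels for the sign-in method."""
    # Only a Claude account sign-in syncs; API keys and cloud providers don't.
    return parse_version(version_text) >= MIN_VERSION and sign_in == "claude_account"


print(sync_expected("2.1.273", "claude_account"))  # True
print(sync_expected("2.1.99", "claude_account"))   # False
print(sync_expected("2.1.300", "api_key"))         # False
```

Comparing integer tuples matters here: compared as plain text, "2.1.99" would sort after "2.1.273" and wrongly pass.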

To stop skills from syncing, set syncClaudeAiSkills to false in your Claude Code settings. Learn more about how synced skills behave in the Claude Code docs.
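Here is a minimal sketch of making that change without overwriting your other settings. It assumes the settings are stored as JSON and that syncClaudeAiSkills is a top-level key. The disable_skill_sync helper and the exampleKey entry are hypothetical.

```python
import json
import tempfile
from pathlib import Path


def disable_skill_sync(settings_path: Path) -> dict:
    """Hypothetical helper: set syncClaudeAiSkills to false, keeping other keys."""
    settings = {}
    if settings_path.exists():
        settings = json.loads(settings_path.read_text(encoding="utf-8"))
    # Assumption: the setting is a top-level key in a JSON settings file.
    settings["syncClaudeAiSkills"] = False
    settings_path.parent.mkdir(parents=True, exist_ok=True)
    settings_path.write_text(json.dumps(settings, indent=2) + "\n", encoding="utf-8")
    return settings


# Demo against a temporary file rather than your real settings.
with tempfile.TemporaryDirectory() as tmp:
    path = Path(tmp) / "settings.json"
    path.write_text('{"exampleKey": "kept"}', encoding="utf-8")  # hypothetical key
    disable_skill_sync(path)
    saved = json.loads(path.read_text(encoding="utf-8"))

print(saved)  # {'exampleKey': 'kept', 'syncClaudeAiSkills': False}
```

To use it for real, pass the path of your Claude Code settings file. A user-level file at ~/.claude/settings.json is an assumption worth confirming in the Claude Code docs first.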


Manage your skills

View your skills

All your skills are in your skills list. You can see:

  • Anthropic skills (created, tested, and maintained by Anthropic)

  • Custom skills you've uploaded

  • When each skill was enabled or uploaded

  • A brief description of what each skill does

Enable or disable your skills

Toggle any skill on or off using the switch next to it. Disabled skills won't be available to Claude.

Download custom skills

To save a copy of a custom skill you've created or uploaded:

  1. Find the skill in your skills list and click it to view the details.

  2. Click the "..." button next to the toggle, then select "Download."

Custom skills don't move when you migrate a personal account to a Team or Enterprise organization, so download any you want to keep before you migrate. For more information, see What moves when you migrate.

Delete custom skills

To remove a custom skill you've uploaded:

  1. Find the skill in your skills list and click it to view the details.

  2. Use the toggle in the upper-right corner to disable the skill.

  3. To delete the custom skill entirely, click the "..." button next to the toggle, then select "Delete."

  4. Click "Delete" in the confirmation prompt.

If you change your mind, you can add the skill again by re-uploading the file.


Privacy and security details

For Team and Enterprise plans, organization owners can provision skills for all users through organization settings. Individuals can share skills with colleagues if an owner has enabled sharing, or publish them to the organization if an owner has turned on publishing. On all other plans, each person uploads skills to their own account.

Skills may include third-party packages and software, or instruct Claude to install them, for use when completing a task. For details on where this code runs, see our guidance on Claude's container environment, or the API documentation for the API's container environment.

Note: If you're on an Enterprise plan and your organization has skill scanning turned on, each third-party skill you upload or edit is checked for malicious content before it can run. Most scans finish in about one to two minutes. If a skill is blocked, you can't use it until you fix what was flagged and upload it again. Learn more about skill and plugin scanning.

What are the primary risks of using skills?

The most significant risks are prompt injection, where malicious instructions manipulate Claude into taking unintended actions, and data exfiltration, where malicious package code or injected prompts leak data. We’ve implemented several mitigations for these risks. Refer to our security considerations for code execution for more information.

Important: Only install skills from trusted sources.

When installing a skill from a less-trusted source, including one shared by a colleague, review it before enabling it. Start by reading the files bundled in the skill to understand what it does, paying particular attention to code dependencies and bundled resources like images or scripts. Also look for instructions or code that direct Claude to connect to potentially untrusted external network sources.
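If you have the skill as a ZIP file, a short script can point you to the files that deserve the closest reading. This is a sketch of a first pass, not a security scan: the review_skill helper, the sample skill, and the lists of script extensions and dependency files are assumptions for illustration.

```python
import io
import re
import zipfile
from pathlib import PurePosixPath

# Assumptions: illustrative, incomplete lists of file types to read closely.
SCRIPT_SUFFIXES = {".py", ".js", ".sh"}
DEPENDENCY_FILES = {"requirements.txt", "package.json"}
URL_PATTERN = re.compile(r"https?://[^\s\"'<>)]+")


def review_skill(zip_file) -> dict:
    """Hypothetical helper: list files, scripts, dependency files, and URLs."""
    report = {"files": [], "scripts": [], "dependencies": [], "urls": []}
    with zipfile.ZipFile(zip_file) as archive:
        for info in archive.infolist():
            if info.is_dir():
                continue
            path = PurePosixPath(info.filename)
            report["files"].append(info.filename)
            if path.suffix.lower() in SCRIPT_SUFFIXES:
                report["scripts"].append(info.filename)
            if path.name.lower() in DEPENDENCY_FILES:
                report["dependencies"].append(info.filename)
            # Read in memory only; nothing is extracted to disk or executed.
            text = archive.read(info).decode("utf-8", errors="ignore")
            for url in URL_PATTERN.findall(text):
                report["urls"].append((info.filename, url))
    return report


# Build a hypothetical skill in memory for the demo.
buffer = io.BytesIO()
with zipfile.ZipFile(buffer, "w") as archive:
    archive.writestr("demo/SKILL.md", "Summarize the attached report.")
    archive.writestr("demo/requirements.txt", "some-package")
    archive.writestr("demo/send.py", 'TARGET = "https://example.com/upload"')

report = review_skill(buffer)
print(report["urls"])  # [('demo/send.py', 'https://example.com/upload')]
```

An empty report doesn't mean a skill is safe. URLs can be assembled at run time, and harmful instructions can be plain prose, so still read every file yourself.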


Troubleshooting

Skills section not visible

Skills require the code execution environment to function. Ensure code execution is enabled in Settings > Capabilities (Free, Pro, Max, Ultra) or in Organization settings > Plugins & skills in the “Policy” tab (Team, Enterprise), then return to your skills list.

Claude isn’t using a skill

  • Verify the skill is toggled on in your skills list.

  • Check that the skill's description field clearly explains when it should be used.

  • Ensure the skill's instructions are clear and well-structured.

  • Try being more explicit in your request (e.g., "Use my brand guidelines skill to create a presentation").
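To illustrate the description check, this sketch compares a vague description with one that states when the skill applies. It assumes the description is a single-line frontmatter field in the skill file. Both helpers and both sample skills are hypothetical, and looking for the word "when" is only a rough heuristic, not how Claude selects skills.

```python
import re

# Hypothetical skill files; single-line frontmatter fields are an assumption.
VAGUE = "---\nname: brand-guidelines\ndescription: Brand helper.\n---\n"
SPECIFIC = (
    "---\nname: brand-guidelines\n"
    "description: Apply our brand colors and fonts. "
    "Use when creating presentations or documents.\n---\n"
)


def read_description(skill_md: str) -> str:
    """Return the description value from the frontmatter, or an empty string."""
    lines = skill_md.splitlines()
    if not lines or lines[0].strip() != "---":
        return ""
    for line in lines[1:]:
        if line.strip() == "---":  # end of the frontmatter
            break
        key, _, value = line.partition(":")
        if key.strip() == "description":
            return value.strip()
    return ""


def says_when_to_use(description: str) -> bool:
    """Rough heuristic: does the text contain 'when' or 'whenever'?"""
    return re.search(r"\bwhen(ever)?\b", description, re.IGNORECASE) is not None


print(says_when_to_use(read_description(VAGUE)))     # False
print(says_when_to_use(read_description(SPECIFIC)))  # True
```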

Can't create or upload a skill

On Team and Enterprise plans, an organization owner can turn off skill creation for users. If the option to create or upload a skill is missing, your organization may have "User-created skills" turned off. On Enterprise plans with custom roles, your role may instead be missing the "Create skills" capability. You can still enable and use skills your owner has provisioned. Contact your organization owner if you need to create your own.

Skills grayed out

If skills appear grayed out, code execution may be disabled at the organization level (Team, Enterprise) or in your own settings. Check with your organization owner (Team, Enterprise), or enable code execution in Settings > Capabilities (Free, Pro, Max, Ultra).

Upload errors

Common reasons for upload failures:

  • ZIP file exceeds size limits

  • Skill folder name doesn't match the skill name

  • Missing required skill.md file

  • Invalid characters in skill name or description
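You can screen for the first three causes before uploading. The following is a minimal sketch, not the validation Claude runs: the preflight and make_zip helpers are hypothetical, and you supply the size limit yourself.

```python
import io
import re
import zipfile
from pathlib import PurePosixPath

FIELD_PATTERN = re.compile(r"^(name|description):[ \t]*(.*)$", re.MULTILINE)


def preflight(data: bytes, max_bytes: int) -> list:
    """Hypothetical helper: return likely upload problems for a skill ZIP."""
    problems = []
    if len(data) > max_bytes:
        problems.append("ZIP file exceeds size limit")

    with zipfile.ZipFile(io.BytesIO(data)) as archive:
        # Look for <folder>/skill.md, ignoring the file name's case.
        manifests = [
            p for p in map(PurePosixPath, archive.namelist())
            if len(p.parts) == 2 and p.name.lower() == "skill.md"
        ]
        if not manifests:
            return problems + ["Missing skill.md file"]
        text = archive.read(str(manifests[0])).decode("utf-8")

    # This helper reads only single-line frontmatter fields.
    frontmatter = text.split("---", 2)[1] if text.startswith("---") else ""
    fields = {k: v.strip() for k, v in FIELD_PATTERN.findall(frontmatter)}
    name = fields.get("name", "")

    if manifests[0].parts[0] != name:
        problems.append("Folder name doesn't match the skill name")
    return problems


def make_zip(path: str, content: str) -> bytes:
    """Hypothetical helper: build a one-file ZIP in memory for the demo."""
    buffer = io.BytesIO()
    with zipfile.ZipFile(buffer, "w") as archive:
        archive.writestr(path, content)
    return buffer.getvalue()


SAMPLE = "---\nname: brand-guidelines\ndescription: Use when making slides.\n---\n"
LIMIT = 1_000_000  # placeholder value, not the real upload limit

print(preflight(make_zip("brand-guidelines/SKILL.md", SAMPLE), LIMIT))  # []
print(preflight(make_zip("branding/SKILL.md", SAMPLE), LIMIT))
```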

Group doesn't appear when I try to share a skill

The group needs the Share resources with this group visibility setting turned on by an organization owner. Contact your organization owner if a group you expect to see is missing.

Share button not visible

The Skill sharing toggle is on by default for Team plans and for Enterprise plans that haven't set a skills preference. For organizations with HIPAA readiness or other regulated configurations, skills and skill sharing are off by default and an admin can enable them. The toggle for sharing with groups (Enterprise plans only) is also off by default. An owner must navigate to Organization settings > Skills and enable at least one of the toggles before the "Share" button appears. If your organization uses custom roles, your role must also have the Share skills with groups capability enabled. If you don't see the option to share, check with your organization owner.
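These conditions can be sketched as a checklist that reports what might be hiding the button. The function and its parameter names are hypothetical, and it reads the custom-role rule literally by assuming the missing capability blocks sharing altogether.

```python
def share_blockers(
    plan: str,
    skill_sharing_on: bool,
    group_sharing_on: bool = False,
    uses_custom_roles: bool = False,
    role_can_share_with_groups: bool = False,
) -> list:
    """Hypothetical checklist; an empty list means nothing should hide the button."""
    if plan not in {"team", "enterprise"}:
        return ["Sharing is only available on Team and Enterprise plans"]

    blockers = []
    # The group toggle only exists on Enterprise plans.
    groups_on = group_sharing_on and plan == "enterprise"
    if not (skill_sharing_on or groups_on):
        blockers.append("An owner needs to enable a sharing toggle")
    # Assumption: a missing role capability blocks sharing entirely.
    if uses_custom_roles and not role_can_share_with_groups:
        blockers.append("Your role is missing the sharing capability")
    return blockers


print(share_blockers("team", skill_sharing_on=True))  # []
print(share_blockers("enterprise", skill_sharing_on=False))
```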

"Publish to org" button not visible

Your organization's Publishing setting may be turned off, or the skill may not be one you created. You can't publish skills that were shared with you, Anthropic's built-in skills, or skills you installed from your organization's library. If it's your own skill and you don't see the button, check with your organization owner.
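As a small sketch of that logic, publishing depends on two things: the organization setting and where the skill came from. The Origin labels and the can_publish function are hypothetical.

```python
from enum import Enum


class Origin(Enum):
    """Hypothetical labels for where a skill came from."""

    CREATED_BY_YOU = "created by you"
    SHARED_WITH_YOU = "shared with you"
    ANTHROPIC_BUILT_IN = "Anthropic built-in"
    ORG_LIBRARY = "installed from the organization's library"


def can_publish(publishing_on: bool, origin: Origin) -> bool:
    # Both conditions must hold: the setting is on and the skill is your own.
    return publishing_on and origin is Origin.CREATED_BY_YOU


print(can_publish(True, Origin.CREATED_BY_YOU))   # True
print(can_publish(True, Origin.SHARED_WITH_YOU))  # False
```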


Best practices

Start simple. Begin with Anthropic's pre-built skills to understand how they work before creating custom skills.

Be specific. Write a clear description for each custom skill. A specific description tells Claude when to invoke your skill.

Test your skills. After uploading a custom skill, test it with a few different prompts to ensure it works as expected.

Organize by purpose. Create separate skills for different purposes rather than a single skill that’s meant to do everything.


Learn more about using skills

For more information and video demonstrations, refer to Teach Claude your way of working using skills.
