Use skills in Claude

Skills extend Claude's capabilities by giving it access to specialized knowledge and workflows. This guide shows you how to enable, discover, and use skills in Claude.

Skills are available for users on Free, Pro, Max, Ultra, Team, and Enterprise plans. This feature requires code execution to be enabled. Skills are also available in Claude Code, and in beta for all API users using the code execution tool.

Prerequisites

For Enterprise plans: Owners must check that both Code execution and file creation and Skills are enabled in Organization settings > Plugins & skills in the “Policy” tab. Owners can also upload skills to provision them organization-wide, and these skills automatically appear for all users. Once skills are enabled at the organization level, individual members can toggle on example skills, access provisioned skills, and upload their own personal skills in Customize > Skills.

For Team plans: This feature is enabled by default at the organization level. While it's enabled, individual members can toggle on example skills and upload their own in Customize > Skills.

For Free, Pro, Max, and Ultra plans: You can enable example skills and upload your own in Customize > Skills.


How to enable skills

  1. For Team / Enterprise plans: Navigate to Organization settings > Plugins & skills, click the “Policy” tab, and ensure that both Cloud code execution and file creation and Skills are enabled.

  2. For individual Free, Pro, Max, and Ultra plans: Navigate to Settings > Capabilities and ensure that Code execution and file creation (called Create and edit files in the updated Settings layout) is enabled.

  3. Navigate to Customize > Skills and toggle individual skills on or off as needed.

Provision skills organization-wide

Owners of Team and Enterprise organizations can provision skills for all users. These skills appear in your individual skills list with a team indicator, and you can toggle them on or off as you prefer. For more information, see Provision and manage skills for your organization.

Use Anthropic skills

Anthropic provides several built-in skills that are available to all users, including:

  • Enhanced Excel spreadsheet creation and manipulation

  • Professional Word document creation

  • PowerPoint presentation generation

  • PDF creation and processing

With Code execution and file creation on, Claude automatically uses these skills when they're relevant. You don't need to invoke them explicitly, because Claude determines when each skill is needed based on your request.

For example, if you ask Claude to "Create a PowerPoint presentation about Q3 results," it automatically uses the PowerPoint skill as long as the capability is enabled.

Add and use custom skills

You can also create and upload your own skills to teach Claude your specific workflows:

  1. Create a skill following the skill structure (see How to create custom skills for detailed instructions).

  2. Package your skill folder as a ZIP file.

  3. Navigate to Customize > Skills.

  4. Click the "+" button, then "+ Create skill."

  5. Select "Upload a skill."

  6. Upload the ZIP file containing your skill folder.

  7. Your skill appears in your skills list, where you can toggle it on or off.
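Steps 1 and 2 can be scripted. The following is a minimal sketch, assuming the skill's main file is named SKILL.md, starts with YAML frontmatter holding name and description fields, and sits inside a folder that becomes the top level of the ZIP file. The create_skill and package_skill helpers are hypothetical; check How to create custom skills for the exact structure.

```python
import json
import zipfile
from pathlib import Path


def create_skill(parent, name, description, instructions):
    """Hypothetical helper: create a folder named after the skill."""
    folder = Path(parent) / name
    folder.mkdir(parents=True, exist_ok=True)
    # Assumption: SKILL.md with name and description in YAML frontmatter.
    # json.dumps quotes the description so a colon in it doesn't break the YAML.
    quoted = json.dumps(description, ensure_ascii=False)
    text = f"---\nname: {name}\ndescription: {quoted}\n---\n\n{instructions}\n"
    (folder / "SKILL.md").write_text(text, encoding="utf-8")
    return folder


def package_skill(folder):
    """Hypothetical helper: zip the folder and save the ZIP file next to it."""
    folder = Path(folder)
    zip_path = folder.with_name(folder.name + ".zip")
    with zipfile.ZipFile(zip_path, "w", zipfile.ZIP_DEFLATED) as archive:
        for path in sorted(folder.rglob("*")):
            if path.is_file():
                # Store paths relative to the parent so the skill folder
                # itself is the top-level entry in the archive.
                archive.write(path, path.relative_to(folder.parent).as_posix())
    return zip_path
```

For example, package_skill(create_skill("skills", "brand-guidelines", "Use when creating branded documents.", "Apply our colors and fonts.")) writes skills/brand-guidelines.zip, which you would then upload in step 6. Using one name for both the folder and the skill avoids a name mismatch at upload time.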

Note: Custom skills you upload aren't visible to colleagues until you share them. Admins can see their names and sharing status, but not their files. On Team and Enterprise plans, you can share skills (see Share a skill below) or provision them for your organization. Learn more about provisioning skills for your organization.


Share a skill

On Team and Enterprise plans, you can share skills you've created with specific colleagues or groups. To make a skill available to your entire organization, publish it instead. Skill sharing works in both chat and Cowork.

Note: The Skill sharing toggle is on by default for Team plans and for Enterprise plans that haven't set a skills preference. For organizations with HIPAA readiness or other regulated configurations, skills and skill sharing are off by default and an admin can enable them. The Share with organization and Share with groups toggles are also off by default. An owner must navigate to Organization settings > Plugins & skills, click the “Policy” tab, and enable at least one of the toggles before the "Share" button appears. If your organization uses custom roles, your role must also have the Share skills with groups capability enabled. If you don't see the option to share, check with your organization owner.

To share a skill:

  1. Navigate to Customize > Skills.

  2. Find the skill you created.

  3. Click the three-dot menu (...) next to it, then select "Share."

  4. Choose who to share the skill with:

    • Specific people: Enter names or emails to share directly. Sharing creates a link that opens the item for anyone it's shared with. The skill appears in each recipient's skills list, grayed out until they enable it, and shows your name as the owner.

    • A group (Enterprise plans only): Share with a group your organization has already set up. The skill appears in every group member's skills list, grayed out until they enable it. Requires the Share with groups toggle.

  5. Click "Share."

Shared skills are view-only. Recipients can enable and use the skill, but they can't edit the contents. If you update the skill later, recipients automatically get the updated version at next use. You can remove someone's access at any time, and access is removed automatically if they leave the organization.


Publish a skill to your organization

On Team and Enterprise plans, you can submit a skill you've created to your organization's library, so anyone in your organization can install it. Sharing gives a skill to specific people or groups, and you keep control of it. Publishing hands it to your organization.

To publish a skill:

  1. Navigate to Customize > Skills.

  2. Open the skill you want to publish.

  3. Click "Publish to org."

  4. If your organization requires review, choose how you'd like the skill offered: Available to install, Installed by default, or Required. Add release notes for the reviewer if you'd like, then submit.

If your organization requires review, an owner (or someone with permission to review requests) checks the skill before it's published. Your choice of how it's offered is a proposal. The reviewer sees it preselected and can change it, and they also choose who gets the skill: everyone or specific groups. You can keep using and editing your copy while you wait, and you can withdraw the submission. The skill shows its status: pending, changes requested (with the reviewer's note), or published. You'll get an email when it's approved.

If your organization doesn't require review, the skill is published to the library and available to everyone in your organization to install.

If your organization has security scanning turned on, the skill isn't listed for others until it passes the scan, which usually takes a few minutes.

Once published, the skill is managed by your organization. To update it, publish again. The new version goes through the same review, and everyone who uses the skill stays on the approved version until the update is approved.
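The review and update rules can be pictured as a small state model. This is a rough sketch for reasoning about which version colleagues get, not how Claude implements publishing. The class and its methods are the sketch's own, and withdrawing a submission and security scanning are left out.

```python
from dataclasses import dataclass
from typing import Optional


@dataclass
class OrgSkill:
    """Hypothetical model of a skill moving through publishing."""

    requires_review: bool
    approved_version: Optional[int] = None  # the version colleagues use
    submitted_version: Optional[int] = None  # the version awaiting review
    status: Optional[str] = None  # pending, changes requested, or published
    reviewer_note: str = ""

    def publish(self, version):
        if self.requires_review:
            # The approved version stays untouched while review is pending.
            self.submitted_version = version
            self.status = "pending"
        else:
            self.approved_version = version
            self.status = "published"

    def request_changes(self, note):
        self.reviewer_note = note
        self.status = "changes requested"

    def approve(self):
        # Approval is the only step that promotes a reviewed submission.
        self.approved_version = self.submitted_version
        self.submitted_version = None
        self.status = "published"
```

In this model, if version 1 is approved and you then publish version 2, approved_version stays at 1 until approve() is called again.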


Use skills shared with you

On Team and Enterprise plans, your skills list in Customize > Skills is organized into three sections:

  • Personal skills: Skills you've created or uploaded yourself.

  • Shared with you: Skills colleagues have shared with you directly. These stay off until you turn them on.

  • Organization skills: Skills published to your organization and skills your owner has provisioned. You install these from the directory rather than enabling them from the list.

Enable a skill shared with you directly

  1. Find the skill in the Shared with you section of your skills list.

  2. Toggle it on.

You can toggle the skill off again at any time, or delete it from your list entirely if you don't want it.

Install a skill from your organization's directory

  1. In Cowork, click "Customize" (or "Explore" if you have the new look) in the left sidebar, then click the "+" button to open the directory.

  2. Click the Skills tab.

  3. Find the skill you want and click "Install."

Skills you install from the directory can be toggled off, which removes them from your sidebar. They remain in the directory so you can re-enable them later. For more on browsing the directory, see Browse skills, connectors, and plugins in one directory.


Use skills in Microsoft 365 add-ins

Skills you've enabled in your Claude settings are also available in the Claude for Excel, PowerPoint, Word, and Outlook add-ins. Claude applies relevant skills automatically while you work, so you don't need to invoke them separately.

How triggering works in the add-ins:

  • Type / in the sidebar to see available skills and select one (for example, /debug or /deck-check).

  • Or describe your task naturally, and Claude recognizes when a skill applies and uses it.

Claude adapts skills to the surface it’s in. A research skill may produce a Word document in Cowork but a detailed data breakdown in Excel, and some skills may work better on one surface than on others. If you let Claude work across apps, it can orchestrate another app to apply the skill. If you build a skill with a specific Excel or PowerPoint template, Claude for Excel and PowerPoint can load that exact template into the currently open file.


Use skills in Claude Code

Skills you've enabled in your Claude settings also load in Claude Code in your terminal when you sign in with the same Claude account. This includes skills you created or turned on and skills an owner provisioned for your organization. Syncing requires Claude Code v2.1.273 or later.
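If you check versions in a setup script, compare them as numbers rather than as text. This is a minimal sketch, assuming your version string (for example, the output of claude --version) contains a major.minor.patch number. The supports_skill_sync helper is hypothetical.

```python
import re

# Minimum Claude Code version that loads skills from your Claude account.
MIN_VERSION = (2, 1, 273)


def supports_skill_sync(version_text):
    """Hypothetical helper: True if the version meets the minimum."""
    # Assumption: the text contains a major.minor.patch number.
    match = re.search(r"(\d+)\.(\d+)\.(\d+)", version_text)
    if match is None:
        raise ValueError(f"no version number found in {version_text!r}")
    # Integer tuples compare element by element, left to right.
    return tuple(int(part) for part in match.groups()) >= MIN_VERSION
```

A plain string comparison would rank "2.1.99" above "2.1.273"; the integer comparison correctly treats it as too old.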

Run /skills in Claude Code to see your synced skills listed under claude.ai sync.

  • Skills sync when a Claude Code session starts, then check for changes about every 10 minutes.

  • The sync is one-way. It reads from your Claude account and never changes anything in it.

  • Skills don't sync when Claude Code is signed in with an API key or runs on a cloud provider such as Amazon Bedrock.

To stop skills from syncing, set syncClaudeAiSkills to false in your Claude Code settings. Learn more about how synced skills behave in the Claude Code docs.
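As a minimal sketch of that change, the script below assumes your settings live in a JSON file (such as ~/.claude/settings.json) and that syncClaudeAiSkills is a top-level key. The disable_skill_sync helper is hypothetical; confirm the file location in the Claude Code docs.

```python
import json
from pathlib import Path


def disable_skill_sync(settings_path):
    """Hypothetical helper: set syncClaudeAiSkills to false in a JSON file."""
    path = Path(settings_path).expanduser()
    # Load existing settings first so other keys are preserved.
    if path.exists():
        settings = json.loads(path.read_text(encoding="utf-8"))
    else:
        settings = {}
    # Assumption: the key sits at the top level of the settings object.
    settings["syncClaudeAiSkills"] = False
    path.parent.mkdir(parents=True, exist_ok=True)
    path.write_text(json.dumps(settings, indent=2) + "\n", encoding="utf-8")
    return settings
```

Calling disable_skill_sync("~/.claude/settings.json") has the same effect as adding "syncClaudeAiSkills": false to that file by hand.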


Manage your skills

View your skills

All your skills are listed in Customize > Skills. You can see:

  • Anthropic skills (created, tested, and maintained by Anthropic)

  • Custom skills you've uploaded

  • When each skill was enabled or uploaded

  • A brief description of what each skill does

Enable/disable your skills

Toggle any skill on or off using the switch next to it. Disabled skills won't be available to Claude.

Download custom skills

To save a copy of a custom skill you've created or uploaded:

  1. Navigate to Customize > Skills.

  2. Find the skill in your skills list and click on it to view the details.

  3. Click the "..." button next to the toggle, then select "Download."

Custom skills don't move when you migrate a personal account to a Team or Enterprise organization, so download any you want to keep before you migrate. For more information, see What moves when you migrate.

Delete custom skills

To remove a custom skill you've uploaded:

  1. Navigate to Customize > Skills.

  2. Find the skill in your skills list and click on it to view the details.

  3. Use the toggle in the upper right corner to disable the skill.

  4. To delete the custom skill entirely, click the "..." button next to the toggle, then select "Delete."

  5. Click "Delete" in the confirmation prompt.

If you change your mind, you can add the skill again by re-uploading the file.


Privacy and security details

For Team and Enterprise plans, organization owners can provision skills for all users through organization settings. Individuals can share skills with colleagues if an owner has enabled sharing, or publish them to the organization if an owner has turned on publishing. On all other plans, each person uploads skills to their own account.

Skills may include, or instruct Claude to install, third-party packages and software for Claude to use when completing a task. For details, see our guidance on Claude's container environment, or the API documentation for the API's container environment.

Note: If you're on the Enterprise plan and your organization has skill scanning turned on, each third-party skill you upload or edit is checked for malicious content before it can run. Most scans finish in about one to two minutes. If a skill is blocked, you can't use it until you fix what was flagged and upload it again. Learn more about skill and plugin scanning.

What are the primary risks of using skills?

The most significant risks are prompt injection, in which Claude is manipulated into taking unintended actions, and data exfiltration, caused by malicious package code or prompt-injected data leaks. We’ve implemented several mitigations for these risks. Refer to our security considerations for code execution for more information.

Important: Only install skills from trusted sources.

When installing a skill from a less-trusted source (including one shared by a colleague), review it before enabling it. Start by reading the files bundled in the skill to understand what it does, paying particular attention to code dependencies and bundled resources like images or scripts. Also look for instructions or code that direct Claude to connect to potentially untrusted external network sources.
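If you have the skill as a ZIP file, a short script can show you where to start reading. This is a minimal sketch that lists the bundled files and flags scripts, URLs, and package install commands without running anything. The review_skill helper, the file extensions, and the search patterns are assumptions, and an empty report doesn't mean a skill is safe.

```python
import re
import zipfile
from pathlib import PurePosixPath

# Assumed, non-exhaustive patterns for things worth a closer look.
SCRIPT_SUFFIXES = {".py", ".sh", ".js", ".ts"}
URL_PATTERN = re.compile(r"https?://[^\s\"'<>)]+")
INSTALL_PATTERN = re.compile(r"\b(?:pip3?|npm)\s+install\b[^\n]*")


def review_skill(zip_path):
    """Hypothetical helper: summarize a skill ZIP file for manual review."""
    report = {"files": [], "scripts": [], "urls": [], "installs": []}
    with zipfile.ZipFile(zip_path) as archive:
        for info in archive.infolist():
            if info.is_dir():
                continue
            name = info.filename
            report["files"].append(name)
            if PurePosixPath(name).suffix.lower() in SCRIPT_SUFFIXES:
                report["scripts"].append(name)
            # Read in memory; undecodable bytes (such as image data) are dropped.
            text = archive.read(info).decode("utf-8", errors="ignore")
            report["urls"] += [(name, url) for url in URL_PATTERN.findall(text)]
            report["installs"] += [
                (name, command.strip()) for command in INSTALL_PATTERN.findall(text)
            ]
    return report
```

Each flagged URL or command is paired with the file it came from, so you can open that file and read the surrounding context.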


Troubleshooting

Skills section not visible

Ensure code execution is enabled in Settings > Capabilities (Free, Pro, Max, Ultra) or Organization settings > Plugins & skills in the “Policy” tab (Team, Enterprise). Then navigate to Customize > Skills to access your skills. Skills require the code execution environment to function.

Claude isn’t using a skill

  • Verify the skill is toggled on in Customize > Skills.

  • Check that the skill's description field clearly explains when it should be used.

  • Ensure the skill's instructions are clear and well-structured.

  • Try being more explicit in your request (e.g., "Use my brand guidelines skill to create a presentation").

Can't create or upload a skill

On Team and Enterprise plans, an organization owner can turn off skill creation for users. If the option to create or upload a skill is missing, your organization may have User-created skills turned off. On Enterprise plans with custom roles, your role may not include the Create skills capability. You can still enable and use skills your owner has provisioned. Contact your organization owner if you need to create your own.

Skills grayed out

If skills appear grayed out, code execution may be disabled at the organization level (Team, Enterprise) or for your individual account. Check with your organization owner (Team, Enterprise), or enable code execution in Settings > Capabilities (Free, Pro, Max, Ultra).

Upload errors

Common reasons for upload failures:

  • ZIP file exceeds size limits

  • Skill folder name doesn't match the skill name

  • Missing required skill.md file

  • Invalid characters in skill name or description
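You can check for these four causes before uploading. The following is a minimal sketch under several assumptions: skill.md sits directly inside a top-level folder and starts with single-line YAML frontmatter fields, names use only lowercase letters, numbers, and hyphens, and descriptions avoid angle brackets. The preflight helper is hypothetical, and you supply the size limit yourself because it isn't listed here.

```python
import re
import zipfile
from pathlib import Path, PurePosixPath


def preflight(zip_path, max_bytes):
    """Hypothetical helper: return likely upload problems as a list."""
    problems = []
    if Path(zip_path).stat().st_size > max_bytes:
        problems.append("ZIP file exceeds size limit")

    with zipfile.ZipFile(zip_path) as archive:
        # Assumption: the file is at <folder>/skill.md, in any letter case.
        found = [
            entry for entry in archive.namelist()
            if len(PurePosixPath(entry).parts) == 2
            and PurePosixPath(entry).name.lower() == "skill.md"
        ]
        if not found:
            return problems + ["missing skill.md file"]
        text = archive.read(found[0]).decode("utf-8")

    # Assumption: single-line fields between the opening --- markers.
    header = re.match(r"---\r?\n(.*?)\r?\n---", text, re.DOTALL)
    pairs = re.findall(
        r"^(name|description):(.*)$", header.group(1) if header else "", re.MULTILINE
    )
    fields = {key: value.strip().strip("\"'") for key, value in pairs}
    name = fields.get("name", "")

    if PurePosixPath(found[0]).parts[0] != name:
        problems.append("folder name doesn't match skill name")
    # Assumed character rules; the real rules may differ.
    if not re.fullmatch(r"[a-z0-9-]+", name):
        problems.append("invalid characters in name")
    if re.search(r"[<>]", fields.get("description", "")):
        problems.append("invalid characters in description")
    return problems
```

An empty list only means these local checks passed; the upload can still fail for other reasons.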

Group doesn't appear when I try to share a skill

The group needs the Share resources with this group visibility setting turned on by an organization owner. Contact your organization owner if a group you expect to see is missing.

Share button not visible

The Skill sharing toggle is on by default for Team plans and for Enterprise plans that haven't set a skills preference. For organizations with HIPAA readiness or other regulated configurations, skills and skill sharing are off by default and an admin can enable them. The Share with organization and Share with groups toggles are also off by default. An owner must navigate to Organization settings > Skills and enable at least one of the toggles before the "Share" button appears. If your organization uses custom roles, your role must also have the Share skills with groups capability enabled. If you don't see the option to share, check with your organization owner.

"Publish to org" button not visible

Your organization's Publishing setting may be turned off, or the skill may not be one you created. You can't publish skills that were shared with you, Anthropic's built-in skills, or skills you installed from your organization's library. If it's your own skill and you don't see the button, check with your organization owner.
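Read as a checklist, those conditions reduce to two questions. This is a rough sketch of that logic rather than the product's actual rule; the function name and the origin labels are hypothetical.

```python
def why_publish_is_hidden(publishing_enabled, origin):
    """Hypothetical helper: return the likely cause, or None if none applies.

    Assumed origin labels: "created", "shared", "anthropic", "library".
    """
    # Only skills you created yourself can be published.
    if origin != "created":
        return "not a skill you created"
    # For your own skill, the organization setting is the next thing to check.
    if not publishing_enabled:
        return "Publishing setting is off; check with your organization owner"
    return None
```

The skill's origin comes first because you can confirm it yourself, while the Publishing setting needs an owner.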


Best practices

Start simple. Begin with Anthropic's pre-built skills to understand how they work before creating custom skills.

Be specific. Give each custom skill a clear description. A specific description tells Claude when to invoke your skill.

Test your skills. After uploading a custom skill, test it with a few different prompts to ensure it works as expected.

Organize by purpose. Create separate skills for different purposes rather than a single skill that’s meant to do everything.


Learn more about using skills

For more information and video demonstrations, refer to Teach Claude your way of working using skills.
