How to create custom skills

Skills are available for users on Free, Pro, Max, Ultra, Team, and Enterprise plans. This feature requires code execution to be enabled. Skills are also available in beta for Claude Code users and for all API users using the code execution tool.

Custom skills let you enhance Claude with specialized knowledge and workflows specific to your organization or personal work style. This article explains how to create, structure, and test your own skills.

Skills can be as simple as a few lines of instructions or as complex as multi-file packages with executable code. The best skills:

  • Solve a specific, repeatable task

  • Have clear instructions that Claude can follow

  • Include examples when helpful

  • Define when they should be used

  • Are focused on one workflow rather than trying to do everything


Record a skill

You can record a skill in Cowork in Claude for Mac on Pro, Max, Ultra, and Team plans. Recording isn't available in chat, on Windows, or on Free and Enterprise plans.

Instead of writing a skill by hand, you can record yourself doing a task and let Claude build the skill from what it observes. You send Claude a recording of your screen, clicks, typing, and voice, and Claude proposes a skill for you to review before you save it.

Before you record

  1. Update to the latest version of Claude for Mac.

  2. Grant the macOS permissions Claude asks for the first time you record: Accessibility for mouse and keyboard tracking, and Screen recording for screen visibility. macOS may ask you to restart Claude.

  3. Close any files, apps, or conversations you don't want captured.

Warning: Don't type passwords or secrets, or display sensitive information or private conversations while recording. Everything on your screen is captured for the length of the session, along with anything you say.

Record your workflow

  1. Open Cowork in Claude for Mac.

  2. Start a recording in one of two ways:

    • Click the "+" button in the composer, then select "Record a skill."

    • Go to your skills, click "Add," then select "Record your screen."

  3. Click "Start recording." To narrate as you work, leave the microphone on. Use the microphone control to mute it or choose a different input.

  4. Do the task the way you normally would. The capture bar shows that recording is in progress and counts the steps captured so far.

  5. Click "Done" when you're finished, or "Discard" to throw the recording away without creating anything.

A recording can run for about 10 minutes. A countdown appears in the capture bar when you have about a minute left. When it reaches zero, recording stops and everything you've captured up to that point is sent to Claude, the same as if you'd clicked "Done."

Tip: Talk through what you're doing while you record. Narration gives Claude context it can't get from your screen alone, like why you skip a step or how you choose between two options.

What happens after you click Done

Claude starts a Cowork task and reviews the recording, then proposes a skill. Depending on what it finds, you'll see one of two things:

  • A new skill, marked NEW on the proposal card. Click "Save" to keep it, or "Dismiss" to discard the proposal.

  • An update to an existing skill. If the recording overlaps a skill you already have, Claude proposes changes to that skill instead. The card shows which skill the proposal is based on. Click "Update" to apply the changes, or "Dismiss" to discard them.

Expand Content on the proposal card to read the skill before you decide.

Skills you save from a recording appear in your skills list and work like any other skill: you can edit, share, and delete them the same way.

What's kept from a recording

The video and audio from your recording aren't retained. Claude reviews the recording to build the skill, and what's saved afterward is a set of screenshots from the session. You can view them by expanding the Recorded demonstration step in the task.

Because those screenshots live in the Cowork task, deleting the task removes them. See Get started with Claude Cowork for how task deletion and retention work.


Create a skill.md file

Every skill is a directory containing, at minimum, a skill.md file, which is the core of the skill. This file must start with YAML frontmatter that holds the two required metadata fields, name and description. The file can also hold additional metadata and instructions for Claude, and the directory can include reference files, executable scripts, or tools.

Required metadata fields

name: A human-friendly name for your skill (64 characters maximum)

  • Example: Brand Guidelines

description: A clear description of what the skill does and when to use it.

  • This field is critical: Claude uses it to determine when to invoke your skill (1,024 characters maximum).

  • Example: Apply Acme Corp brand guidelines to presentations and documents, including official colors, fonts, and logo usage.

Optional metadata fields

dependencies: Software packages required by your skill.

  • Example: python>=3.8, pandas>=1.5.0
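
If you want to catch metadata mistakes early, you can check the fields above with a short script. This is a minimal sketch, assuming the frontmatter is a flat list of single-line "key: value" pairs; it isn't a full YAML parser or the validation Claude runs on upload. The function names are hypothetical, and the length limits come from this article.

```python
NAME_MAX = 64           # limit stated in this article
DESCRIPTION_MAX = 1024  # limit stated in this article


def parse_frontmatter(text):
    """Hypothetical helper: return the fields between the two '---' lines.

    Assumption: flat, single-line "key: value" pairs only, not full YAML.
    """
    lines = text.splitlines()
    if not lines or lines[0].strip() != "---":
        raise ValueError("file must start with a '---' line")
    fields = {}
    for line in lines[1:]:
        if line.strip() == "---":
            return fields
        key, sep, value = line.partition(":")
        if sep:
            fields[key.strip()] = value.strip()
    raise ValueError("frontmatter has no closing '---' line")


def check_metadata(text):
    """Hypothetical helper: list missing or overlong required fields."""
    fields = parse_frontmatter(text)
    problems = []
    for key, limit in (("name", NAME_MAX), ("description", DESCRIPTION_MAX)):
        value = fields.get(key, "")
        if not value:
            problems.append(f"missing required field: {key}")
        elif len(value) > limit:
            problems.append(f"{key} is {len(value)} characters (maximum {limit})")
    return problems


sample = """---
name: Brand Guidelines
description: Apply Acme Corp brand guidelines to presentations and documents.
dependencies: python>=3.8, pandas>=1.5.0
---
"""
print(check_metadata(sample))  # []
```

An empty list means both required fields are present and within their limits. If your frontmatter uses multi-line or nested values, parse it with a real YAML library instead.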

The metadata in the skill.md file serves as the first level of a progressive disclosure system, providing just enough information for Claude to know when the skill should be used without having to load all of the content.

Markdown body

The Markdown body is the second level of detail. If the metadata indicates that the skill is relevant to your task, Claude reads the rest of the skill.md file and uses the skill.
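
To picture how the two levels work together, here's a rough model: read every skill's metadata, then load the body only for skills that look relevant. This is a sketch of the idea, not how Claude is implemented. Keyword overlap stands in for Claude's judgment about relevance, and the function names and sample skills are hypothetical.

```python
import re
import tempfile
from pathlib import Path


def read_metadata(path):
    """Level 1: read the frontmatter and stop at the closing '---' line."""
    fields = {}
    with open(path, encoding="utf-8") as f:
        next(f)  # skip the opening '---' line
        for line in f:
            if line.strip() == "---":
                break
            key, _, value = line.partition(":")
            fields[key.strip()] = value.strip()
    return fields


def read_body(path):
    """Level 2: return the Markdown that follows the frontmatter."""
    text = Path(path).read_text(encoding="utf-8")
    return text.split("\n---\n", 1)[1].strip()


def keywords(text):
    """Lowercase words of four or more letters."""
    return set(re.findall(r"[a-z]{4,}", text.lower()))


def load_relevant(paths, request):
    """Load a body only when its description shares a keyword with the request.

    Assumption: keyword overlap is a stand-in for Claude's own judgment.
    """
    loaded = {}
    for path in paths:
        meta = read_metadata(path)
        if keywords(meta["description"]) & keywords(request):
            loaded[meta["name"]] = read_body(path)
    return loaded


# Hypothetical skills: name -> (description, body)
skills = {
    "brand": ("Apply brand guidelines to presentations", "Use Montserrat Bold."),
    "sales": ("Summarize weekly sales spreadsheets", "Group rows by region."),
}

with tempfile.TemporaryDirectory() as tmp:
    paths = []
    for name, (description, body) in skills.items():
        path = Path(tmp, name, "skill.md")
        path.parent.mkdir()
        path.write_text(
            f"---\nname: {name}\ndescription: {description}\n---\n{body}\n",
            encoding="utf-8",
        )
        paths.append(path)
    loaded = load_relevant(paths, "Make a slide deck using our brand colors")

print(loaded)  # {'brand': 'Use Montserrat Bold.'}
```

The sales skill's body is never loaded, which is why the description has to carry enough detail on its own.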

Example skill.md

Brand guidelines skill

## Metadata
name: Brand Guidelines
description: Apply Acme Corp brand guidelines to all presentations and documents

## Overview
This skill provides Acme Corp's official brand guidelines for creating consistent, professional materials. When creating presentations, documents, or marketing materials, apply these standards to ensure all outputs match Acme's visual identity. Claude should reference these guidelines whenever creating external-facing materials or documents that represent Acme Corp.

## Brand Colors

Our official brand colors are:
- Primary: #FF6B35 (Coral)
- Secondary: #004E89 (Navy Blue)
- Accent: #F7B801 (Gold)
- Neutral: #2E2E2E (Charcoal)

## Typography

Headers: Montserrat Bold
Body text: Open Sans Regular
Size guidelines:
- H1: 32pt
- H2: 24pt
- Body: 11pt

## Logo Usage

Always use the full-color logo on light backgrounds. Use the white logo on dark backgrounds. Maintain minimum spacing of 0.5 inches around the logo.

## When to Apply

Apply these guidelines whenever creating:
- PowerPoint presentations
- Word documents for external sharing
- Marketing materials
- Reports for clients

## Resources

See the resources folder for logo files and font downloads.

Add resources

If you have too much information for a single skill.md file (e.g., sections that only apply to specific scenarios), move it into separate files in your skill directory. For example, put supplemental material in a REFERENCE.md file. Mention that file in skill.md so Claude can decide whether it needs the resource when executing the skill.
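
As one possible starting point, this sketch creates a skill folder whose skill.md points to a REFERENCE.md file and says when to read it. The scaffold function, the print-materials scenario, and the file contents are hypothetical, and the Markdown link is just one way to reference the file.

```python
import tempfile
from pathlib import Path

# Hypothetical content: core rules stay in skill.md.
SKILL_MD = """---
name: my-skill
description: Apply Acme Corp brand guidelines to presentations and documents
---

## Overview
Apply the brand colors and fonts to all external-facing materials.

## Resources
For print materials only, read [REFERENCE.md](REFERENCE.md) before you start.
"""

# Hypothetical content: scenario-specific detail moves to the reference file.
REFERENCE_MD = """# Print materials
Add print-only rules here.
"""


def scaffold(parent, name):
    """Hypothetical helper: create the skill folder and return its path."""
    skill_dir = Path(parent, name)
    skill_dir.mkdir()
    (skill_dir / "skill.md").write_text(SKILL_MD, encoding="utf-8")
    (skill_dir / "REFERENCE.md").write_text(REFERENCE_MD, encoding="utf-8")
    return skill_dir


with tempfile.TemporaryDirectory() as tmp:
    created = sorted(p.name for p in scaffold(tmp, "my-skill").iterdir())

print(created)  # ['REFERENCE.md', 'skill.md']
```

Stating the condition ("for print materials only") gives Claude a reason to skip the extra file on tasks that don't need it.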

Add scripts

For more advanced skills, add executable code files to your skill directory alongside skill.md so Claude can run them. For example, our document skills use the following programming languages and packages:

  • Python (pandas, numpy, matplotlib)

  • JavaScript/Node.js

  • Packages to help with file editing

  • Visualization tools

Note: Claude and Claude Code can install packages from standard repositories (PyPI for Python, npm for JavaScript) when loading skills. Skills used through the API can't install additional packages at runtime, so all dependencies must be pre-installed in the container.
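
For a sense of what a bundled script might look like, here's a small sketch for the brand guidelines example that flags colors outside the approved palette. The palette comes from that example; the function name and sample CSS are hypothetical, and the script assumes colors are written as six-digit hex codes.

```python
import re

# Palette from the brand guidelines example.
BRAND_COLORS = {"#FF6B35", "#004E89", "#F7B801", "#2E2E2E"}

# Assumption: only six-digit hex codes are checked (no rgb() or named colors).
HEX_COLOR = re.compile(r"#[0-9A-Fa-f]{6}\b")


def off_brand_colors(text):
    """Hypothetical helper: return hex colors in text that aren't in the palette."""
    found = {color.upper() for color in HEX_COLOR.findall(text)}
    return sorted(found - BRAND_COLORS)


css = "h1 { color: #004e89; } .note { color: #FF0000; }"
print(off_brand_colors(css))  # ['#FF0000']
```

The script uses only the Python standard library, so it has no extra packages to install.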


Package your skill

Once your skill folder is complete:

  1. Ensure the folder name matches your skill's name.

  2. Create a ZIP file of the folder.

  3. Confirm that the skill folder itself is the top-level item in the ZIP and isn't nested inside another folder.

Correct structure:

my-skill.zip
└── my-skill/
    ├── skill.md
    └── resources/

Incorrect structure:

my-skill.zip
└── (files directly in ZIP root)
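
Any ZIP tool works, but if you'd rather script the packaging steps, this minimal sketch builds the archive and checks its layout. The function names and the placeholder logo.txt file are hypothetical, and the layout check only mirrors the structures shown here.

```python
import tempfile
import zipfile
from pathlib import Path


def package_skill(skill_dir, zip_path):
    """Hypothetical helper: zip skill_dir and return the archived names."""
    skill_dir = Path(skill_dir).resolve()
    with zipfile.ZipFile(zip_path, "w", zipfile.ZIP_DEFLATED) as zf:
        for path in sorted(skill_dir.rglob("*")):
            if path.is_file():
                # Paths relative to the parent keep the folder name as a prefix.
                zf.write(path, path.relative_to(skill_dir.parent).as_posix())
        return zf.namelist()


def has_correct_layout(names):
    """Hypothetical check: one top-level folder with skill.md directly inside."""
    roots = {name.split("/")[0] for name in names}
    return len(roots) == 1 and f"{roots.pop()}/skill.md" in names


with tempfile.TemporaryDirectory() as tmp:
    skill = Path(tmp, "my-skill")
    (skill / "resources").mkdir(parents=True)
    (skill / "skill.md").write_text("---\nname: my-skill\ndescription: Demo\n---\n")
    (skill / "resources" / "logo.txt").write_text("placeholder")
    names = package_skill(skill, Path(tmp, "my-skill.zip"))

print(names)  # ['my-skill/resources/logo.txt', 'my-skill/skill.md']
print(has_correct_layout(names))  # True
```

Write the ZIP outside the skill folder so the archive doesn't include itself. This sketch adds files only, so empty folders are left out.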


Test your skill

Before uploading

  1. Review your skill.md for clarity.

  2. Check that the description accurately reflects when Claude should use the skill.

  3. Verify all referenced files exist in the correct locations.

  4. Test with example prompts to ensure Claude invokes it appropriately.
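
You can partly automate step 3. This sketch assumes your skill.md refers to files with Markdown links and relative paths, so it won't notice files mentioned only in plain text. The function name and sample files are hypothetical.

```python
import re
import tempfile
from pathlib import Path

# Captures the target of a Markdown link, up to any "#section" suffix.
LINK_TARGET = re.compile(r"\]\(([^)#\s]+)")


def missing_references(skill_dir):
    """Hypothetical helper: list linked local files that don't exist."""
    skill_dir = Path(skill_dir)
    text = (skill_dir / "skill.md").read_text(encoding="utf-8")
    # Assumption: a target containing ":" is a URL, not a local file.
    local = [t for t in LINK_TARGET.findall(text) if ":" not in t]
    return [t for t in local if not (skill_dir / t).exists()]


with tempfile.TemporaryDirectory() as tmp:
    Path(tmp, "skill.md").write_text(
        "See the [reference](REFERENCE.md), the [logo](resources/logo.png), "
        "and the [spec](https://agentskills.io).",
        encoding="utf-8",
    )
    Path(tmp, "REFERENCE.md").write_text("Details", encoding="utf-8")
    missing = missing_references(tmp)

print(missing)  # ['resources/logo.png']
```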

After uploading to Claude

  1. Enable the skill in your skills list.

  2. Try several different prompts that should trigger it.

  3. Review Claude's thinking to confirm it's loading the skill.

  4. Iterate on the description if Claude isn't using it when expected.

When you're iterating on a skill with Claude in chat, you can edit the skill files directly where they open beside the conversation. Highlight the text you want changed, click "Edit with Claude," and type your request. For skills with multiple files, leave edit requests across the files and send them together, and Claude applies them in one pass. Learn more about editing artifacts.

Note for Team and Enterprise plans: To make a skill available to all users in your organization, see Provision and manage skills for your organization.


Best practices

Keep it focused: Create separate skills for different workflows. Multiple focused skills compose better than one large skill.

Write clear descriptions: Claude uses descriptions to decide when to invoke your skill. Be specific about when it applies.

Start simple: Begin with basic instructions in Markdown before adding complex scripts. You can always expand on the skill later.

Use examples: Include example inputs and outputs in your skill.md file to help Claude understand what success looks like.

Test incrementally: Test after each significant change rather than building a complex skill all at once.

Skills can build on each other: While skills can't explicitly reference other skills, Claude can use multiple skills together automatically. This composability is one of the most powerful parts of the skills feature.

Review the open Agent Skills specification: Follow the guidelines at agentskills.io so the skills you create can work across platforms that adopt the standard.

For a more in-depth guide to skill creation, refer to Skill authoring best practices in our Claude Docs.


Security considerations

  • Exercise caution when adding scripts to your skill.

  • Don't hardcode sensitive information (API keys, passwords).

  • Review any skills you download before enabling them.

  • Use appropriate MCP connections for external service access.
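
A quick scan can help you spot hardcoded credentials before you share or enable a skill. This is a rough heuristic, assuming secrets appear as quoted values assigned to names like "password" or "api_key"; it can miss real secrets and flag harmless lines. The function name, the pattern, and the ACME_TOKEN variable are hypothetical.

```python
import re

# Assumption: a secret-sounding name, then ":" or "=", then a quoted literal.
SUSPECT = re.compile(
    r"""(?:api[_-]?key|password|secret|token)\w*["']?\s*[:=]\s*["'][^"']+["']""",
    re.IGNORECASE,
)


def suspect_lines(text):
    """Hypothetical helper: return 1-based numbers of lines that match."""
    return [
        number
        for number, line in enumerate(text.splitlines(), start=1)
        if SUSPECT.search(line)
    ]


# Line 2 hardcodes a value; line 3 reads a hypothetical environment variable.
script = '''import os
api_key = "replace-me"
token = os.environ["ACME_TOKEN"]
'''
print(suspect_lines(script))  # [2]
```

Treat the result as a list of lines to look at first, then read through the rest of the files yourself.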


Example skills to reference

Visit our repository on GitHub for example skills you can use as templates: https://github.com/anthropics/skills/tree/main/skills.
