Set up the Microsoft 365 connector

This article walks admins through enabling the Microsoft 365 connector for their organization in Claude, including granting Microsoft Entra consent, restricting access, and managing permissions. Once setup is complete, people in your tenant can connect Microsoft 365 to their own Claude accounts and search SharePoint, OneDrive, Outlook, and Teams from Claude. You can also enable write tools, which let Claude send email, manage calendar events, create and update files, and send Teams messages on a member's behalf.

The Microsoft 365 connector is available on all Claude plans: Free, Pro, Max, Ultra, Team, and Enterprise.

For end-user instructions on connecting and using Microsoft 365 once setup is complete, see Connect to Microsoft 365.

Important: This article covers work and school accounts, which require a Microsoft Entra tenant. Personal Microsoft accounts need no admin setup and aren't shown on Team and Enterprise plans. Learn more in Connect to Microsoft 365.


Setup overview

Two things need to happen before anyone in your organization can connect Microsoft 365, plus an optional third step if you want to enable write tools:

  1. On Team and Enterprise plans: A Claude organization Owner enables the Microsoft 365 connector for the organization.

  2. In every tenant: A Microsoft Entra Global Administrator grants a one-time consent that authorizes the integration for your tenant.

  3. To enable write tools: A Microsoft Entra administrator consents to the updated permission set, and you enable write tools for your organization. See Enable write tools below.

Once these steps are complete, members can connect Microsoft 365 to their own Claude accounts by following the steps in Connect to Microsoft 365.

Enable the connector for your organization

This step applies to Team and Enterprise plans only. On Free, Pro, Max, and Ultra plans, skip to the next section.

  1. Sign in to Claude and go to Organization settings > Connectors.

  2. Click “+ Add” at the top of the page, then “All available.”

  3. Find Microsoft 365 and click “Add to your team.”

Grant Microsoft Entra admin consent

A Microsoft Entra Global Administrator in your tenant needs to authorize the integration before anyone can connect. There are two ways to do this.

Option 1: Consent through Claude

If your Microsoft Entra Global Administrator has a Claude account, they can grant consent during the standard connection flow:

  1. Go to Customize > Connectors, find Microsoft 365, and click “Connect.”

  2. Choose “Work or school account,” if you're asked.

  3. Authenticate with Microsoft 365 credentials.

  4. Review and accept the requested permissions, checking the box to grant access on behalf of the whole organization.

After this, other people in the same Entra tenant can connect by following the standard end-user steps. They won't see the consent prompt; they only need to authenticate before using the integration.

Option 2: Manual setup in Microsoft Entra ID

Use this path if your Microsoft Entra Global Administrator doesn't have a Claude account, or if you need to troubleshoot the app install and permissions setup. You can add the connector apps and grant admin consent directly in Microsoft Entra ID.

This process adds two service principals to your tenant, one for each of the two M365 MCP for Claude app registrations. Each service principal gives its app an identity in your tenant, which lets the app access your organization's data and resources through the Microsoft Graph API.

1. Add the service principals

Using Microsoft Graph Explorer, add both required service principals:

M365 MCP Client for Claude:

POST https://graph.microsoft.com/v1.0/servicePrincipals
{"appId":"08ad6f98-a4f8-4635-bb8d-f1a3044760f0"}

M365 MCP Server for Claude:

POST https://graph.microsoft.com/v1.0/servicePrincipals
{"appId":"07c030f6-5743-41b7-ba00-0a6e85f37c17"}
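
If you'd rather script these two requests than run them in Graph Explorer, here is a minimal Python sketch. The URL and app IDs come from the requests above. The build_request helper and the GRAPH_TOKEN environment variable are hypothetical, and the sketch assumes that token is allowed to create service principals (for example, through Application.ReadWrite.All).

```python
import json
import os
import urllib.error
import urllib.request

GRAPH_URL = "https://graph.microsoft.com/v1.0/servicePrincipals"

# App IDs from the two requests above.
APPS = {
    "M365 MCP Client for Claude": "08ad6f98-a4f8-4635-bb8d-f1a3044760f0",
    "M365 MCP Server for Claude": "07c030f6-5743-41b7-ba00-0a6e85f37c17",
}


def build_request(app_id, token):
    """Hypothetical helper: build the POST that adds one service principal."""
    return urllib.request.Request(
        GRAPH_URL,
        data=json.dumps({"appId": app_id}).encode("utf-8"),
        headers={
            "Authorization": f"Bearer {token}",
            "Content-Type": "application/json",
        },
        method="POST",
    )


# Assumption: GRAPH_TOKEN holds a Microsoft Graph access token.
# Nothing is sent when the variable is unset.
token = os.environ.get("GRAPH_TOKEN")
if token:
    for name, app_id in APPS.items():
        try:
            with urllib.request.urlopen(build_request(app_id, token)) as resp:
                print(name, resp.status)
        except urllib.error.HTTPError as err:
            # Print the error body and continue with the next app.
            print(name, err.code, err.read().decode("utf-8"))
```

Each request is handled separately, so an error for one app (for example, if its service principal already exists) doesn't stop the other from being added.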

2. Grant admin consent

Construct and visit the following URLs in your browser, replacing {your-tenant-id} with your organization's tenant ID.

M365 MCP Client for Claude:

https://login.microsoftonline.com/{your-tenant-id}/adminconsent?client_id=08ad6f98-a4f8-4635-bb8d-f1a3044760f0

M365 MCP Server for Claude:

https://login.microsoftonline.com/{your-tenant-id}/adminconsent?client_id=07c030f6-5743-41b7-ba00-0a6e85f37c17

When you visit each URL, you'll be prompted to consent to the delegated permissions required by the integration on behalf of your organization.
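
As a small sketch, the two consent URLs can be generated from your tenant ID. The URL pattern and client IDs come from this step. The admin_consent_url helper is hypothetical, the all-zero tenant ID is a placeholder, and the sketch assumes you supply the tenant ID in its GUID form.

```python
import uuid

CLIENT_IDS = {
    "M365 MCP Client for Claude": "08ad6f98-a4f8-4635-bb8d-f1a3044760f0",
    "M365 MCP Server for Claude": "07c030f6-5743-41b7-ba00-0a6e85f37c17",
}


def admin_consent_url(tenant_id, client_id):
    """Hypothetical helper: fill in the admin consent URL template."""
    # Assumption: the tenant ID is a GUID. This raises ValueError otherwise,
    # which catches a leftover {your-tenant-id} placeholder.
    tenant = uuid.UUID(tenant_id)
    return (
        f"https://login.microsoftonline.com/{tenant}"
        f"/adminconsent?client_id={client_id}"
    )


# Placeholder value: replace it with your organization's tenant ID.
TENANT_ID = "00000000-0000-0000-0000-000000000000"
for name, client_id in CLIENT_IDS.items():
    print(name, admin_consent_url(TENANT_ID, client_id))
```

The Global Administrator still needs to open each printed URL in a browser and accept the prompt.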

3. Finish setup

  • Team and Enterprise plans: A Claude organization Owner needs to enable the connector in Organization settings > Connectors. Then members can connect individually.

  • Free, Pro, Max, and Ultra plans: Members can connect by navigating to Customize > Connectors, finding Microsoft 365, and clicking “Connect.” They choose “Work or school account,” if they're asked.

Restrict who can use the connector

To limit which people in your tenant can authenticate to Microsoft 365 through Claude:

  1. Go to the Microsoft Entra admin center at entra.microsoft.com.

  2. Navigate to the M365 MCP Server for Claude enterprise application.

  3. Go to Properties and set Assignment required? to “Yes.”

  4. Under Users and groups, add the specific users or groups who should have access.

  5. Repeat the same steps for the M365 MCP Client for Claude enterprise application.

Both components need to be restricted to the same set of authorized people.
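
One way to check that the two lists match is to compare each application's assignments. This sketch assumes you fetched them in Graph Explorer with GET https://graph.microsoft.com/v1.0/servicePrincipals(appId='{app-id}')/appRoleAssignedTo, once per application, and that each response fits on one page. The helper names and sample entries are hypothetical.

```python
def assigned(response):
    """Map principal ID to display name for one appRoleAssignedTo response."""
    return {a["principalId"]: a["principalDisplayName"] for a in response["value"]}


def assignment_gaps(server_response, client_response):
    """Hypothetical helper: list principals assigned to only one of the apps."""
    server, client = assigned(server_response), assigned(client_response)
    return {
        "server_only": sorted(server[p] for p in server.keys() - client.keys()),
        "client_only": sorted(client[p] for p in client.keys() - server.keys()),
    }


# Hypothetical sample data, trimmed to the two fields used above.
server_sample = {"value": [
    {"principalId": "id-1", "principalDisplayName": "Pilot group"},
    {"principalId": "id-2", "principalDisplayName": "Finance group"},
]}
client_sample = {"value": [
    {"principalId": "id-1", "principalDisplayName": "Pilot group"},
]}

print(assignment_gaps(server_sample, client_sample))
# {'server_only': ['Finance group'], 'client_only': []}
```

The comparison covers direct assignments only. A person assigned individually on one application and through a group on the other shows up as a gap, so assigning the same group to both keeps the check simple.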

Restrict which permissions the connector can use

To limit which types of resources the integration can access, selectively revoke permissions from the default set of authorized scopes. This requires Microsoft Entra admin access.

  1. As a Microsoft Entra admin, go to entra.microsoft.com.

  2. Select “Enterprise Applications.”

  3. Next to the search box, remove the application type filter.

  4. Search for and click “M365 MCP Server for Claude.”

  5. Go to Permissions.

  6. On the Admin consent tab, find the permission you want to revoke in the Microsoft Graph list and click the “…” button.

  7. Select “Revoke permission” and confirm with “Yes, revoke.”

Once a permission is revoked, attempts to access a resource that needs it return a "Failed to call tool" error.

Note: Some Microsoft Graph permissions overlap, so revoking one doesn’t always remove the access. For example, Files.Read.All also covers files stored in SharePoint. For which permissions to revoke, see Granular permission revocation under Restrict access in the Microsoft 365 connector security guide.

Members can also turn off specific tools in their own Microsoft 365 settings so Claude doesn't try to use a tool whose permission has been revoked.

To restore a revoked permission, follow the steps to grant admin consent described in Option 2: Manual setup in Microsoft Entra ID. This adds back every permission the connector requests, including the write permissions, so revoke again any you still want removed.
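
Because repeating consent restores everything, it can help to keep a list of the permissions you want removed and compare it with what is currently granted. This sketch assumes you fetched the grants with GET https://graph.microsoft.com/v1.0/servicePrincipals(appId='07c030f6-5743-41b7-ba00-0a6e85f37c17')/oauth2PermissionGrants. The helper names, the KEEP_REVOKED list, and the sample response are hypothetical.

```python
# Hypothetical policy: permissions this tenant wants to keep revoked.
KEEP_REVOKED = {"Mail.Send", "Chat.Create"}


def admin_consented_scopes(response):
    """Collect scopes from tenant-wide (admin consent) grants only."""
    scopes = set()
    for grant in response["value"]:
        if grant["consentType"] == "AllPrincipals":
            # The scope field is a space-separated string.
            scopes.update(grant["scope"].split())
    return scopes


def needs_revoking(response, keep_revoked):
    """Return the unwanted permissions that are currently granted."""
    return sorted(admin_consented_scopes(response) & keep_revoked)


# Hypothetical sample response, trimmed to the fields used above.
sample = {"value": [
    {"consentType": "AllPrincipals", "scope": "User.Read Mail.Read Mail.Send"},
]}

print(needs_revoking(sample, KEEP_REVOKED))
# ['Mail.Send']
```

The check matches permission names only, so it doesn't account for overlapping permissions such as Files.Read.All.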


Enable write tools

Write tools let Claude send email, manage drafts and calendar events, update mailbox settings, create and update files in OneDrive and SharePoint, and send messages in Microsoft Teams. Read and search tools work the same whether or not write tools are enabled.

1. Re-consent to the updated permissions

The connector's permission set now includes additional Microsoft Graph scopes to support write tools. If your tenant consented before write tools or the Teams write tools launched, a Microsoft Entra Global Administrator needs to review and approve the updated permission set in your tenant's Enterprise Applications consent flow before write tools activate.

2. Enable write tools for your organization

Go to Organization settings > Connectors, find “Microsoft 365,” and choose a setting for each write tool: Always allow, Needs approval, or Blocked. Your changes apply as soon as you save. Enterprise plans can enable write tools for a subset of users through custom roles.

For Microsoft Teams, set each write tool individually: the send, post, and reply tools can be set to Needs approval (members confirm each send) or Blocked, and starting a new chat can also be set to Always allow. If your organization added the Microsoft 365 connector for the first time after November 9, 2026, the send, post, and reply tools can also be set to Always allow, and members can then choose Always allow for them. Removing the connector and adding it again usually keeps your organization's original install date.

If your Team or Enterprise organization added the connector before November 9, 2026, members can't choose Always allow for 11 Outlook, Calendar, and Teams tools until at least December 9, 2026 (listed in Coming on or after December 9, 2026: changes to write tools below). If you see a notice about these tools, you can set them to Always allow now in Review write tools, in Review tool restrictions, or on the Tools tab. The limit ends right away for each tool you set to Always allow, and members can then choose Always allow for it. If a member chose Always allow for that tool in the past, that earlier choice can take effect right away, so Claude can stop asking them. Outside "Automatically approve" mode, Claude asks everyone else by default until they choose Always allow.

If you have more than one Microsoft 365 connector, save the tool's setting on each one. An Always allow setting saved before November 9, 2026 doesn't end the limit until you save it again. For the rest of these tools, members must still approve each use until the limit is removed on or after December 9, 2026. Any of these tools you haven't set by then will change to Needs approval, unless the whole connector is set to Blocked.

Changes apply as soon as you save them, so a tool that was blocked by default turns on as soon as you set it to Always allow. With Always allow, Claude may use a tool without asking anyone first, including in "Automatically approve" mode and in some scheduled tasks, such as a cloud scheduled task set to "Automatically approve" or a Claude Code routine. Scheduled tasks can lose access to tools set to Needs approval. In Cowork, members can choose Always allow for write tools only when the organization setting Allow “Always allow” for connector tools is on.

Setting a connector's default restriction to No restriction doesn't turn on a tool that is blocked by default.

Organizations that have enabled HIPAA aren't part of these changes to default blocks and limits: they don't get a notice, and neither setting Always allow nor adding the connector for the first time ends this limit.

If your Team or Enterprise organization added the connector before November 9, 2026, two limits apply until at least December 9, 2026:

  • Some write tools are blocked by default if your organization was using the connector before write tools or the Teams write tools launched. To turn them on sooner, go to Organization settings > Connectors, find "Microsoft 365," and choose a setting for each tool. On or after December 9, 2026, any tool that is still blocked by default will be set to Needs approval, unless the whole connector is set to Blocked. If a blocked tool is also one of the 11 Outlook, Calendar, and Teams tools described in the next item, you can set it to Always allow now. It turns on right away, and once it's saved on each of your Microsoft 365 connectors, the limit ends for that tool and members can choose Always allow for it. Claude may then use it without asking anyone first, as described above.

  • Users can't choose Always allow for 11 tools, so in chat and Cowork, they confirm each use. These are the tools that send email or Teams messages, create, change, delete, or respond to calendar events, or set automatic replies. Starting a new Teams chat is not one of them and can be set to Always allow.

Both limits end on or after December 9, 2026. See Coming on or after December 9, 2026: changes to write tools below.

3. Verify

Once enabled, ask Claude to perform a low-risk write action, such as "Draft an email to myself, but don't send it," to confirm write tools are active.

Note: Emails Claude sends include an attribution header identifying them as agent-initiated. File writes, calendar writes, and Teams messages aren't currently tagged. When Claude creates or updates a calendar event, Microsoft 365 automatically sends attendees an invitation or update notice. Attachments aren’t supported in write tools, so sending, forwarding, and drafting all reject messages with attachments. Write tools are also subject to per-user limits on writes, sends, and recipients.

Coming on or after December 9, 2026: changes to write tools

This applies to Team and Enterprise organizations that added the Microsoft 365 connector before November 9, 2026.

On or after December 9, 2026, Anthropic will remove a limit on 11 tools. While the limit applies to a tool, Claude asks users in chat and Cowork before every use of it.

The 11 tools:

  • Outlook: send an email, forward an email, send a draft, set automatic replies

  • Calendar: create, change, delete, or respond to an event

  • Teams: send a chat message, post in a channel, reply in a channel

What you can do now:

  • Choose a setting for any write tool. Your changes apply as soon as you save.

  • If you see a notice about these tools, you can set them to Always allow now. Users must still approve each use until the limit is removed.

  • A blocked tool turns on right away when you set it to Always allow or Needs approval.

  • A cloud scheduled task set to Automatically approve, or a Claude Code routine, can use a tool set to Always allow without asking anyone. Scheduled tasks can lose access to tools on Needs approval.

When the limit is removed:

  • Any of the 11 tools you have not set individually will be set to Needs approval, even if the connector's default restriction is No restriction.

  • Settings you have saved are kept. A tool you set to Blocked stays Blocked.

  • Users can choose Always allow for one of these tools only if you set that tool to Always allow. In Cowork, Allow "Always allow" for connector tools must also be on. It is off by default.

  • Write tools that are still blocked by default, and that you have not changed, will be turned on and set to Needs approval. To keep a tool off, set it to Blocked.

  • If you have set the whole connector to Blocked, its tools stay blocked.

Removing the connector and adding it again doesn't remove the limit. Organizations that add the connector for the first time after November 9, 2026 don't have it.
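
To predict how each tool will end up, the rules above can be sketched as a small decision function. This is only an illustration of the article's rules, not Claude's implementation. The function and parameter names are hypothetical, and it doesn't apply to organizations that have enabled HIPAA.

```python
ALWAYS, APPROVAL, BLOCKED = "Always allow", "Needs approval", "Blocked"


def setting_after_change(saved, is_one_of_11, blocked_by_default, connector_blocked):
    """Hypothetical model: a tool's setting once the limit is removed.

    saved is the setting an admin saved for the tool, or None.
    Returns None when these rules don't change the tool.
    """
    if connector_blocked:
        # If the whole connector is set to Blocked, its tools stay blocked.
        return BLOCKED
    if saved is not None:
        return saved  # Saved settings are kept.
    if is_one_of_11 or blocked_by_default:
        return APPROVAL
    return None


def member_can_always_allow(setting, in_cowork, cowork_setting_on=False):
    """Whether a member may choose Always allow for one of the 11 tools."""
    if setting != ALWAYS:
        return False
    # Cowork also needs the organization setting, which is off by default.
    return cowork_setting_on or not in_cowork


# One of the 11 tools that no admin has set individually:
print(setting_after_change(None, True, False, False))
# Needs approval
```

In this model, the only way to keep a single tool off is to save it as Blocked, which matches the advice above.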


Permissions reference

The Microsoft 365 connector uses delegated permissions, meaning Claude acts on behalf of each individual user and can only access data that user already has permission to view in Microsoft 365. Permissions are read-only by default. Claude can only send, create, or update content if you enable write tools.

During authentication, the integration requests the following permissions:

Basic access

  • User.Read: Sign in and read user profile

  • openid: Sign in with organizational account

  • offline_access: Maintain access to data

  • email: View email address

  • profile: View basic profile information

Email (Outlook)

  • Mail.Read: Read email messages

  • Mail.ReadBasic: Read email metadata (sender, subject, date)

  • Mail.Read.Shared: Read emails in mailboxes the user has access to

    • Note: Shared mailbox access is included through the Mail.Read.Shared permission. Users can search shared mailboxes they have delegate access to in Microsoft 365, including full access and folder-level delegation. No setup is needed beyond standard admin consent and the delegate permissions already configured in Microsoft 365.

  • MailboxFolder.Read: Read mailbox folder structure

  • MailboxItem.Read: Read items in mailbox

  • MailboxSettings.Read: Read mailbox settings, like the user's timezone

Note: Email search covers each user's primary mailbox, including its Archive folder, and any shared mailboxes they can access. It doesn't cover the separate Online Archive mailbox (also called the In-Place Archive), so messages that a retention policy has moved there won't appear in results.

Calendar

  • Calendars.Read: Read calendar events

  • Calendars.Read.Shared: Read calendars shared with the user

Teams chat

  • Chat.Read: Read Teams chat messages

  • Chat.ReadBasic: Read Teams chat metadata

  • ChatMember.Read: Read information about chat participants

  • ChatMessage.Read: Read Teams chat messages

Teams channels

  • Team.ReadBasic.All: Read the names and descriptions of teams

  • Channel.ReadBasic.All: Read channel names and descriptions

  • ChannelMessage.Read.All: Read channel messages

Meetings

  • OnlineMeetings.Read: Read online meetings

  • OnlineMeetingTranscript.Read.All: Read meeting transcripts

Note: By default, Microsoft doesn't let apps access Teams meeting transcripts, whatever permissions they've been granted. To let Claude read transcripts, have a Teams admin go to Meetings > Meeting settings in the Teams admin center and turn on Microsoft Graph access under Transcript API access. To include speaker attribution, select “Configure” and turn on Include speaker attribution, which is also off by default. Learn more in Microsoft's guide to transcript API access.

Files (OneDrive and SharePoint)

  • Files.Read: Read user files

  • Files.Read.All: Read all files the user can access

  • Sites.Read.All: Read items in SharePoint sites

Write permissions

The following permissions support write tools and are included in the updated consent set:

  • Mail.Send: Send and forward email

  • Mail.ReadWrite: Create, update, and delete drafts; move and label messages

  • Calendars.ReadWrite: Create, update, delete, and respond to calendar events

  • Files.ReadWrite.All: Create, update, and delete files and folders in OneDrive and SharePoint. Deleted items go to the recycle bin.

  • MailboxSettings.ReadWrite: Manage categories, inbox rules, and automatic replies

  • ChatMessage.Send: Send a Teams chat message on the user's behalf

  • ChannelMessage.Send: Post or reply in a Teams channel

  • Chat.Create: Start a new chat on the user’s behalf

User directory

  • User.ReadBasic.All: Read basic profile information for all users in the organization

  • People.Read: Find people in the organization, for example to start a chat with them

The Microsoft 365 connector searches SharePoint across the entire tenant using each user's own permissions. Restricting search to specific sites isn't supported.
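
To see how your tenant's consent compares with this reference, here is a minimal sketch. The permission names are the ones listed above. The audit helper and the sample are hypothetical, and the sketch assumes you can supply the permissions your tenant granted as one space-separated string.

```python
# Read and sign-in permissions listed in this reference.
READ_SCOPES = set("""
User.Read openid offline_access email profile
Mail.Read Mail.ReadBasic Mail.Read.Shared
MailboxFolder.Read MailboxItem.Read MailboxSettings.Read
Calendars.Read Calendars.Read.Shared
Chat.Read Chat.ReadBasic ChatMember.Read ChatMessage.Read
Team.ReadBasic.All Channel.ReadBasic.All ChannelMessage.Read.All
OnlineMeetings.Read OnlineMeetingTranscript.Read.All
Files.Read Files.Read.All Sites.Read.All
User.ReadBasic.All People.Read
""".split())

# Write permissions listed in this reference.
WRITE_SCOPES = set("""
Mail.Send Mail.ReadWrite Calendars.ReadWrite Files.ReadWrite.All
MailboxSettings.ReadWrite ChatMessage.Send ChannelMessage.Send Chat.Create
""".split())


def audit(granted_text):
    """Hypothetical helper: compare granted permissions with the reference."""
    granted = set(granted_text.split())
    return {
        "missing_read": sorted(READ_SCOPES - granted),
        "missing_write": sorted(WRITE_SCOPES - granted),
        "not_in_reference": sorted(granted - READ_SCOPES - WRITE_SCOPES),
    }


# Hypothetical tenant: no write permissions and no Team.ReadBasic.All.
sample = " ".join(READ_SCOPES - {"Team.ReadBasic.All"})
print(audit(sample)["missing_read"])
# ['Team.ReadBasic.All']
```

A missing permission can mean either that someone revoked it on purpose or that your tenant consented before it was added.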

Privacy and security

  • Permission inheritance: Claude mirrors each user's existing Microsoft 365 permissions. Members can't access anything through Claude that they couldn't already see directly in Microsoft 365.

  • Sensitivity labels (Enterprise plans): Owners and Primary Owners can choose Microsoft Purview sensitivity labels to block. Learn more in Block files and email from Claude by sensitivity label.

  • On your request: Claude accesses Microsoft 365 when you ask, or when a scheduled task you set up needs it.

  • Revocable access: Members can disconnect their own integration through Customize > Connectors. Team and Enterprise plan Owners can also remove the connector for the entire organization in Organization settings > Connectors.

For more detail, see the Microsoft 365 connector security guide.


Troubleshooting

A member can't authenticate

  1. Confirm their account is tied to a Microsoft Entra tenant, not a personal Microsoft account.

  2. Confirm their Microsoft 365 license is active.

  3. Confirm admin consent has been granted using Option 1 or Option 2 above.

  4. Check whether a Conditional Access policy in your tenant is blocking the connection. See below: Conditional Access is blocking the connection.

Members are seeing "Failed to call tool" errors

A permission may have been selectively revoked in Microsoft Entra. Members can turn off the corresponding tool in their Microsoft 365 settings to suppress the error, or you can restore the permission by repeating the admin consent steps in Option 2: Manual setup in Microsoft Entra ID.

A Teams tool returns a 403 “Missing scope” error

The connector’s permission set now includes Team.ReadBasic.All, which Claude needs to list the teams a user belongs to. If your tenant consented before this permission was added, Teams tools that rely on it return a 403 “Missing scope” error. To fix it, have a Microsoft Entra Global Administrator repeat the admin consent steps in Option 2: Manual setup in Microsoft Entra ID. Connecting again through Claude doesn’t show the consent screen once your tenant has approved the connector, so it doesn’t add the permission.

Note: Repeating admin consent grants the connector’s full current permission set, including the write permissions. If you revoked any write permissions on purpose, revoke them again afterward.

Write tools aren't appearing for members

  1. Confirm a Microsoft Entra administrator has consented to the updated permission set that includes write scopes.

  2. Confirm write tools are enabled in the Microsoft 365 connector configuration, or that the member is covered by a role-based access policy that grants them.

  3. Have the member disconnect and reconnect Microsoft 365 in Customize > Connectors.

Claude doesn’t find files that SharePoint search finds

This only applies when SharePoint’s own search finds a file and Claude doesn’t. When Claude searches SharePoint and OneDrive files, it adds isDocument=true to every query, so it only finds files that your tenant’s search index marks as documents. If the index doesn’t mark some files, Claude won’t find them, and no error is shown.

To check whether this is the cause:

  1. Sign in to Graph Explorer as a user who can open a missing file. Consent to Files.Read.All, if you’re asked.

  2. Run this search, replacing budget with a word from the missing file. Choose a word that few other files contain:

    1. POST https://graph.microsoft.com/v1.0/search/query 
      {"requests":[{"entityTypes":["driveItem"],"query":{"queryString":"
      (budget)"},"size":100,"sortProperties":
      [{"name":"LastModifiedTime","isDescending":true}]}]}
  3. Run it again with the document filter added, using the same word:

    1. POST https://graph.microsoft.com/v1.0/search/query 
      {"requests":[{"entityTypes":["driveItem"],"query":{"queryString":"(budget) AND
      isDocument=true"},"size":100,"sortProperties":
      [{"name":"LastModifiedTime","isDescending":true}]}]}
  4. Compare the results:

    1. If a Word, Excel, PowerPoint, or PDF file you expected appears only in the first search, your search index isn’t marking it as a document. Open a case with Microsoft Support and share both searches.

    2. If the file doesn’t appear in either search, this isn’t the cause.
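
With up to 100 results per search, comparing by eye is slow. This sketch builds the two request bodies from the steps above and lists documents that appear only in the first response. It assumes the Microsoft Graph search response shape (value, hitsContainers, hits, resource). The helper names, the extension list, and the sample results are hypothetical.

```python
# Assumption: extensions that count as Word, Excel, PowerPoint, or PDF.
DOC_EXTENSIONS = (".doc", ".docx", ".xls", ".xlsx", ".ppt", ".pptx", ".pdf")


def search_body(word, documents_only):
    """Build the JSON body for POST /v1.0/search/query."""
    query = f"({word})" + (" AND isDocument=true" if documents_only else "")
    return {"requests": [{
        "entityTypes": ["driveItem"],
        "query": {"queryString": query},
        "size": 100,
        "sortProperties": [{"name": "LastModifiedTime", "isDescending": True}],
    }]}


def hits(response):
    """Map hit ID to file name for every result in a search response."""
    found = {}
    for result in response["value"]:
        for container in result.get("hitsContainers", []):
            for hit in container.get("hits", []):
                found[hit["hitId"]] = hit["resource"].get("name", "")
    return found


def unmarked_documents(first_response, second_response):
    """List document files found without the filter but not with it."""
    first, second = hits(first_response), hits(second_response)
    return sorted(
        name for hit_id, name in first.items()
        if hit_id not in second and name.lower().endswith(DOC_EXTENSIONS)
    )


def sample(*names):
    """Hypothetical sample response, trimmed to the fields used above."""
    items = [{"hitId": n, "resource": {"name": n}} for n in names]
    return {"value": [{"hitsContainers": [{"hits": items}]}]}


print(unmarked_documents(sample("a.docx", "b.xlsx", "c.png"), sample("a.docx")))
# ['b.xlsx']
```

Any file in the output is a candidate to include in your Microsoft Support case.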

Claude can't open a file or email, or leaves email out of a list

If your organization blocks sensitivity labels (Enterprise plans), the connector refuses content with a blocked label, and content whose label it can't determine, such as a password-protected file. Mail folder lists leave these emails out. Members can still open the content in Microsoft 365. An Owner or Primary Owner can check which labels are blocked in Organization settings > Data and privacy under Blocked sensitivity labels.

Conditional Access is blocking the connection

This section covers the Microsoft 365 connector. An ofid_ code from another connector doesn't by itself mean Conditional Access is blocking it.

A Conditional Access block shows up in one of three ways:

  • A user sees "Authorization with the MCP server failed" and a reference code starting with ofid_ when they try to connect. Our Support team can look up that code.

  • A member who is already connected gets an error when Claude uses a Microsoft 365 tool. The error includes an AADSTS code, a note that the request was blocked by a Conditional Access policy, and the Trace ID and Correlation ID you can search for in Entra.

  • Members are asked to reconnect Microsoft 365 on a regular cycle, much more often than the normal 90-day expiry. This usually means a sign-in frequency policy.

Connecting Microsoft 365 involves more than the sign-in the member sees. After the member signs in to Microsoft in their browser, Claude's servers exchange that sign-in for access tokens, and later exchange those tokens for Microsoft 365 access on the member's behalf.

In our testing, Entra evaluates your Conditional Access policies against these server-side requests as coming from Anthropic’s outbound IP addresses. The requests identify the member and carry the device recorded when the member connected, not the member's current device or network. As a result, a policy can pass the member's own sign-in and still block the connection a moment later or days later. Learn more about Anthropic’s outbound IP addresses.

Find the policy that's blocking the connection

  1. In the Microsoft Entra admin center, go to Sign-in logs and open the User sign-ins (non-interactive) tab. The member's own sign-in appears on the interactive tab and usually shows as successful, so the block is rarely there.

  2. Filter by the affected member. The blocked requests can appear under either M365 MCP Server for Claude or M365 MCP Client for Claude, so filtering by member is more reliable than filtering by application. Don't filter by resource, which hides some of the rows.

  3. Open the failed entry and select the Conditional Access tab. It names the policy that blocked the request.
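
The same lookup can be sketched against the sign-in logs API. This assumes the Microsoft Graph beta endpoint and its signInEventTypes filter for non-interactive sign-ins (beta APIs can change), and an account allowed to read sign-in logs and Conditional Access details. The helper names, the member address, and the sample entry are hypothetical.

```python
from urllib.parse import quote, urlencode


def signin_log_url(user_principal_name):
    """Build a GET URL for one member's non-interactive sign-ins."""
    upn = user_principal_name.replace("'", "''")  # Escape quotes for OData.
    # Filter by member only, not by application or resource.
    odata_filter = (
        f"userPrincipalName eq '{upn}' and "
        "signInEventTypes/any(t: t eq 'nonInteractiveUser')"
    )
    query = urlencode({"$filter": odata_filter}, quote_via=quote, safe="$")
    # Assumption: the beta endpoint supports this filter.
    return f"https://graph.microsoft.com/beta/auditLogs/signIns?{query}"


def blocking_policies(response):
    """List (app, error code, policy) for failed sign-ins with a failed policy."""
    rows = []
    for entry in response["value"]:
        code = entry["status"]["errorCode"]
        if code == 0:
            continue  # Skip successful sign-ins.
        for policy in entry.get("appliedConditionalAccessPolicies", []):
            if policy["result"] == "failure":
                rows.append((entry["appDisplayName"], code, policy["displayName"]))
    return rows


# Hypothetical sample response, trimmed to the fields used above.
sample = {"value": [{
    "appDisplayName": "M365 MCP Server for Claude",
    "status": {"errorCode": 53003},
    "appliedConditionalAccessPolicies": [
        {"displayName": "Office network only", "result": "failure"},
        {"displayName": "Require MFA", "result": "success"},
    ],
}]}

print(signin_log_url("member@contoso.example"))
print(blocking_policies(sample))
```

Run the printed URL in Graph Explorer, then pass the parsed JSON response to blocking_policies.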

The error code tells you what kind of policy it is:

  • AADSTS70043: a sign-in frequency policy. See the next section.

  • AADSTS53003: a policy set to block access. The Conditional Access tab tells you which one. If it's based on location, see the next section.

  • AADSTS50076: a policy required multi-factor authentication on a server-side request. Disconnecting and reconnecting Microsoft 365 clears it. If it keeps happening, see the Microsoft 365 connector security guide.

  • AADSTS50158: a policy required an external security check, such as a third-party MFA provider or terms of use. The Conditional Access tab can show which policy required it.

  • AADSTS53000: a policy requires a compliant device. The similar code AADSTS530003 means a policy requires a managed device. In both cases the member needs to reconnect from a device that meets the policy. Learn more in the Microsoft 365 connector security guide.
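
If members send you error text, a short script can pull out the code and the IDs to search for in Entra. The code meanings come from the list above. The triage helper and the sample message are hypothetical, and the sketch assumes the message labels the IDs as "Trace ID:" and "Correlation ID:".

```python
import re

# Policy types from the list above.
POLICY_TYPES = {
    "70043": "sign-in frequency",
    "53003": "block access",
    "50076": "multi-factor authentication",
    "50158": "external security check",
    "53000": "compliant device",
    "530003": "managed device",
}


def triage(message):
    """Hypothetical helper: extract the code, policy type, and IDs."""
    def first(pattern):
        match = re.search(pattern, message)
        return match.group(1) if match else None

    # \d+ takes every digit, so 530003 isn't misread as 53000.
    code = first(r"AADSTS(\d+)")
    return {
        "code": code,
        "policy_type": POLICY_TYPES.get(code, "unknown"),
        # Assumption: the labels below appear in the error text.
        "trace_id": first(r"Trace ID:\s*([0-9a-fA-F-]{36})"),
        "correlation_id": first(r"Correlation ID:\s*([0-9a-fA-F-]{36})"),
    }


# Hypothetical message with placeholder IDs.
sample = (
    "AADSTS530003: blocked. "
    "Trace ID: 11111111-1111-1111-1111-111111111111 "
    "Correlation ID: 22222222-2222-2222-2222-222222222222"
)
print(triage(sample)["policy_type"])
# managed device
```

The code narrows down the type of policy; the Conditional Access tab is still where you confirm which policy it was.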

Exclude Anthropic’s IP ranges from sign-in frequency and location policies

Because the server-side requests come from Anthropic’s IP ranges, a policy that limits sign-ins to your own network, or that enforces a sign-in frequency, blocks them for every member. Excluding the two Claude applications from the policy isn’t enough on its own. We recommend excluding Anthropic’s IP ranges from the policy as well.

Note: Don't use this exclusion for a device compliance policy. The server-side requests carry the device recorded when the member connected, so a device policy still applies to them, and excluding Anthropic’s IP ranges would turn the device check off for the connector. Members blocked by a device policy need to reconnect from a device that meets it. Learn more in the Microsoft 365 connector security guide.

If the policy that blocked the request is a sign-in frequency or location policy:

  1. In the Microsoft Entra admin center, go to Conditional Access > Named locations and create an IP range location. Add every current IPv4 range, in full, from Anthropic’s Outbound IP addresses list. Leave Mark as trusted location unchecked so the exclusion doesn’t affect other policies that use trusted locations. If Anthropic adds a range to that list, add it to this location too.

  2. Open the policy that blocked the request and go to Conditions > Locations > Exclude.

  3. Add the named location you created. Keep any existing exclusions for the Claude applications in place.

  4. Save the policy and wait a few minutes for the change to apply.

  5. Have an affected member disconnect and reconnect Microsoft 365 in Customize > Connectors.
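
Step 1 can also be sketched as a request body for POST https://graph.microsoft.com/v1.0/identity/conditionalAccess/namedLocations, along with a check for ranges added later. The location name and helper names are hypothetical. The ranges shown are reserved documentation addresses, not Anthropic’s, so replace them with the current list.

```python
import json
from ipaddress import IPv4Network


def named_location_body(name, ranges):
    """Build an untrusted IP named location from IPv4 CIDR ranges."""
    return {
        "@odata.type": "#microsoft.graph.ipNamedLocation",
        "displayName": name,
        "isTrusted": False,  # Same as leaving Mark as trusted location unchecked.
        "ipRanges": [
            {
                "@odata.type": "#microsoft.graph.iPv4CidrRange",
                # IPv4Network raises ValueError for a malformed range.
                "cidrAddress": str(IPv4Network(r)),
            }
            for r in ranges
        ],
    }


def missing_ranges(location, published):
    """Return published ranges that the named location doesn't list yet."""
    have = {IPv4Network(r["cidrAddress"], strict=False) for r in location["ipRanges"]}
    return [r for r in published if IPv4Network(r, strict=False) not in have]


# Placeholder ranges and a hypothetical name: use Anthropic's published list.
location = named_location_body("Anthropic outbound IPs", ["203.0.113.0/24"])
print(json.dumps(location, indent=2))
print(missing_ranges(location, ["203.0.113.0/24", "198.51.100.0/24"]))
# Last line: ['198.51.100.0/24']
```

The missing_ranges check compares whole ranges, so a range you entered only partially is reported as missing. Creating the location doesn't change any policy; you still need to add it as an exclusion.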

Note: Excluding the ranges lifts the policy for every request that comes from Anthropic's addresses, which means all Microsoft 365 connector activity for all of your members. For a sign-in frequency policy, this also means the connector's background requests are no longer subject to it, so a connection stays signed in until it expires after 90 days of inactivity.

If you'd rather keep the periodic reconnects, leave the policy as it is. Members who are asked to reconnect can sign out of Microsoft in their browser, or use a private browsing window, before reconnecting. If you want to check the effect of a change before making it, clone the policy in report-only mode first.


Frequently asked questions

What happens if a member tries to connect before consent is granted?

They'll see an error message indicating that an administrator must grant app permissions before they can use the integration. The connection will fail until a Microsoft Entra Global Administrator approves the necessary permissions.

Can the Microsoft 365 connector be used with enterprise search?

Yes. When enterprise search is enabled, it can query Microsoft 365 alongside other connected services for unified search across Slack, Google Workspace, Microsoft 365, and more.

What file types can the connector read?

Claude reads Word, Excel, PowerPoint (including older .doc, .xls, and .ppt files), PDF, and plain-text formats such as .txt, .md, and .csv from SharePoint and OneDrive. Other formats, including OneNote, can't be read. For the full list, see Connect to Microsoft 365.

Can the integration modify Microsoft 365 data?

Only after an Entra admin grants write scopes and write tools are enabled. With write tools on, Claude can send email, manage drafts and calendar events, update mailbox settings, create and update files in OneDrive and SharePoint, and send messages in Microsoft Teams (post or reply in a channel, send a chat message, or start a new chat on the user's behalf), always within each member's existing Microsoft 365 permissions. Without them, the integration is read-only. In Teams, Claude can only send messages; it can't change settings or permissions.
