Enabling and using the desktop extension allowlist

The desktop extension allowlist is available for Owners and Primary Owners of Team and Enterprise plans.

This article explains how Team and Enterprise plan Owners can use the desktop extension allowlist to manage their organization’s access to extensions.

How to enable the allowlist

Important: If you’ve previously configured Enterprise policy controls at the user-machine level, those controls override the in-app allowlist. Ensure that neither isDesktopExtensionDirectoryEnabled nor isDesktopExtensionEnabled is set to "false" so the allowlist can populate the available registry. Refer to our desktop enterprise configuration documentation for more information.
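
The following is a minimal sketch of that check, assuming you have already exported a machine's policy values into a dictionary. Only the two key names come from this article. The helper name blocking_policies is hypothetical.

```python
# The two policy keys that must not be "false" for the allowlist to work.
POLICY_KEYS = (
    "isDesktopExtensionDirectoryEnabled",
    "isDesktopExtensionEnabled",
)


def blocking_policies(policy):
    """Hypothetical helper: list the keys in `policy` that are set to false."""
    # A missing key is treated as not blocking.
    return [
        key
        for key in POLICY_KEYS
        if str(policy.get(key, "")).strip().lower() == "false"
    ]


# Hypothetical policy values exported from one machine.
machine_policy = {"isDesktopExtensionEnabled": "false"}
print(blocking_policies(machine_policy))  # ['isDesktopExtensionEnabled']
```

An empty result means neither key is set to "false" on that machine.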

The desktop extension allowlist is disabled by default, so an organization Owner needs to switch it on manually. Until you enable it, users can access every desktop extension in the registry. To restrict access, turn on the allowlist, which blocks all desktop extensions by default, then add only the extensions your team needs.

To turn on the allowlist:

  1. Open Claude Desktop.

  2. Click your initials or name in the lower left corner.

  3. Navigate to Organization settings > Connectors.

  4. Switch to the "Desktop" tab.

  5. Toggle Allowlist on.

On the Enterprise plan, you can also choose "Block all desktop extensions" under the allowlist switch, which turns off installed extensions, even those on your list, and stops new installs. Learn more in Enterprise configuration for Claude Desktop.

What happens after enabling the allowlist?

Once the allowlist is enabled:

  • The Claude desktop app turns off any installed desktop extensions that aren't on the allowlist. The extensions stay installed, and users see a message that lists the ones that were turned off.

  • Users can no longer install new desktop extensions that aren't on the allowlist.

  • Users can download extensions only from the sanctioned in-app registry; they can no longer drag or click to install MCP Bundles (MCPBs).
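
The install rules can be sketched as a small decision function. This is an illustrative model of the behavior described in this article, not the app's actual code. The function name, its parameters, the "registry" and "file" labels, and the extension names are all hypothetical.

```python
def can_install(name, source, allowlist_on, allowlist, block_all=False):
    """Hypothetical model: may a user install extension `name`?

    `source` is "registry" or "file" (assumed labels for the in-app
    registry and for a dragged or clicked .mcpb file).
    """
    if block_all:
        # Enterprise "Block all desktop extensions" stops every new install.
        return False
    if not allowlist_on:
        # Assumption: with the allowlist off, it places no limit on installs.
        return True
    # With the allowlist on, both conditions must hold.
    return source == "registry" and name in allowlist


approved = {"example-notes"}  # hypothetical extension name
print(can_install("example-notes", "registry", True, approved))  # True
print(can_install("example-notes", "file", True, approved))      # False
```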

Note that the allowlist does not guard against individuals tampering with local MCP file contents after installation.

Consider completing the allowlist setup during off-hours to minimize disruption to existing users. If a user's installed extension is turned off while the allowlist is being configured, it turns back on after you add it to the allowlist. This happens the next time the Claude desktop app checks the allowlist, and the user doesn't need to reinstall it.

Only extensions installed from the in-app registry turn back on this way. An extension that a user installed from a file stays turned off, even if you upload the same file as a custom extension. In that case, the user needs to install the allowlisted copy from the registry.
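
As a rough model of what one allowlist check does to extensions that are already installed, consider the sketch below. It assumes the allowlist is enabled and that a copy installed from a file never counts as allowlisted. The class, function, field, and extension names are hypothetical and do not come from the app.

```python
from dataclasses import dataclass


@dataclass(frozen=True)
class Installed:
    """Hypothetical record of an installed extension."""
    name: str
    source: str  # assumed labels: "registry" or "file"


def turned_on_after_check(installed, allowlist, block_all=False):
    """Return the names that are on after a check. Nothing is uninstalled."""
    if block_all:
        # "Block all" turns off even extensions that are on the list.
        return set()
    # Assumption: only registry copies on the allowlist are turned on.
    return {
        ext.name
        for ext in installed
        if ext.source == "registry" and ext.name in allowlist
    }


installed = [
    Installed("example-notes", "registry"),
    Installed("example-internal", "file"),
]
# Adding both names turns on only the registry copy.
allowlist = {"example-notes", "example-internal"}
print(turned_on_after_check(installed, allowlist))  # {'example-notes'}
```

In this model, example-internal turns on only after the user installs the allowlisted copy from the registry.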

Managing allowed extensions

After enabling the allowlist, you can choose which extensions to allow:

  1. Navigate to Organization settings > Connectors and select the “Desktop” tab.

  2. Click “Browse extensions” to view the list of available extensions.

  3. Select the extension you want to add.

  4. Click the “Add to your team” button.

  5. The extension will appear in your allowlist.

To remove an extension from the allowlist, click the “...” button, then select “Remove from allowlist.”

Uploading custom extensions

You can also upload custom extensions to deploy across your organization via Organization settings > Connectors > Desktop.

Note: Ensure the name field in manifest.json does not match the name of any existing MCPB. Each MCPB (desktop extension) must have a unique name.

  1. Click “Add custom extension.”

  2. In the file picker that opens, select the .mcpb file.

  3. The extension will appear under Custom team extensions.

  4. Click “...” and then “Add to team” to add it to your allowlist and enable it for your team.

When you allowlist a custom extension, it's scoped to your organization and can't be used by other organizations. For more information about creating custom extensions with MCP Bundles (.mcpb), refer to our desktop extension developer documentation.
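
You can check the unique name requirement before you upload. This is a minimal sketch, assuming the .mcpb file is a zip archive with manifest.json at its root and that you keep your own list of names already in use. The helper names and the sample names are hypothetical.

```python
import io
import json
import zipfile


def read_manifest(bundle):
    """Hypothetical helper: load manifest.json from a path or file object."""
    # Assumption: the bundle is a zip with manifest.json at the top level.
    with zipfile.ZipFile(bundle) as archive:
        return json.loads(archive.read("manifest.json"))


def name_is_available(bundle, existing_names):
    """Return True if the bundle's name is not already in use."""
    return read_manifest(bundle)["name"] not in existing_names


# Build a stand-in bundle in memory with a hypothetical name.
sample = io.BytesIO()
with zipfile.ZipFile(sample, "w") as archive:
    manifest = {"name": "example-ticket-search", "version": "1.0.0"}
    archive.writestr("manifest.json", json.dumps(manifest))

print(name_is_available(sample, {"example-notes"}))  # True
```

To check a real bundle, pass the path to your .mcpb file instead of sample.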

Updating custom extensions

You can update previously installed custom extensions to new versions without removing and reinstalling them.

To upload a new MCPB version:

  1. In manifest.json, set the version field to a value higher than the currently uploaded version.

  2. Leave the name value unchanged. Changing the name creates a new custom desktop extension rather than a new version of the existing one.

  3. Navigate to the custom upload pane, select "Upload new version" from the kebab menu, and upload the new file.
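
The two manifest rules (same name, higher version) can be checked before you upload. This is a minimal sketch, assuming versions are plain dotted numbers such as 1.2.0; the app may compare versions differently. The function names and sample manifests are hypothetical.

```python
def parse_version(text):
    """Turn "1.2.0" into (1, 2, 0) so that parts compare as numbers."""
    # Assumption: no pre-release suffixes such as "-beta".
    return tuple(int(part) for part in text.split("."))


def update_problems(current, candidate):
    """Hypothetical helper: list reasons `candidate` is not a valid update."""
    problems = []
    if candidate["name"] != current["name"]:
        problems.append("name changed")
    if parse_version(candidate["version"]) <= parse_version(current["version"]):
        problems.append("version not incremented")
    return problems


# Hypothetical manifest values.
uploaded = {"name": "example-ticket-search", "version": "1.9.0"}
update = {"name": "example-ticket-search", "version": "1.10.0"}
print(update_problems(uploaded, update))  # []
```

Comparing numeric parts matters here: compared as plain strings, "1.10.0" sorts before "1.9.0".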
