Deploy Claude Desktop for macOS

Updated over a month ago

Administrators on Team or Enterprise plans can automate deployment of Claude Desktop and manage installations and updates centrally. Claude Desktop installs to `/Applications` and updates automatically when a new version is released, unless auto-updates are disabled via enterprise policies.

Available installation formats

  • `.pkg` - Standard macOS installer package (recommended for enterprise)

  • `.dmg` - Drag-and-drop installation
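
To show how the two formats differ when scripted, here is a minimal sketch that lists the commands for each one using the standard macOS tools `installer`, `hdiutil`, and `ditto`. The file names, the mount point, the helper name, and the assumption that the disk image holds `Claude.app` at its top level are all illustrative, so check them against your download.

```python
import shlex
from pathlib import Path


def install_steps(installer_path, mount_point="/Volumes/ClaudeInstall"):
    """Return the install commands as argument lists. Nothing is executed.

    Hypothetical helper; the default mount point is an arbitrary choice.
    """
    path = Path(installer_path)
    suffix = path.suffix.lower()
    if suffix == ".pkg":
        # One step: install onto the boot volume (run as root).
        return [["installer", "-pkg", str(path), "-target", "/"]]
    if suffix == ".dmg":
        # Scripted drag-and-drop: mount the image, copy the app, unmount.
        # Assumption: Claude.app sits at the top level of the image.
        return [
            ["hdiutil", "attach", str(path), "-nobrowse", "-mountpoint", mount_point],
            ["ditto", f"{mount_point}/Claude.app", "/Applications/Claude.app"],
            ["hdiutil", "detach", mount_point],
        ]
    raise ValueError(f"unsupported installer format: {suffix}")


if __name__ == "__main__":
    # "Claude.pkg" is a placeholder file name.
    for step in install_steps("Claude.pkg"):
        print(shlex.join(step))  # prints: installer -pkg Claude.pkg -target /
```

The `.pkg` route is a single command, while the `.dmg` route needs a mount, a copy, and an unmount.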

Cowork requirements

Cowork is installed automatically when you install Claude Desktop for macOS.

Download

The Universal build is compatible with both Intel and Apple Silicon machines and supports all Mac hardware.
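
If you want to confirm that an installed copy is the Universal build, one option is to read the universal ("fat") Mach-O header of the app's main executable and look for both an `x86_64` and an `arm64` slice. This is a sketch rather than an official check; the helper names are hypothetical and it assumes a standard app bundle layout.

```python
import plistlib
import struct
from pathlib import Path

# Mach-O CPU type constants for Intel and Apple Silicon.
CPU_NAMES = {0x01000007: "x86_64", 0x0100000C: "arm64"}
# Fat header magic number -> size in bytes of each architecture entry.
ENTRY_SIZE = {0xCAFEBABE: 20, 0xCAFEBABF: 32}


def fat_architectures(header):
    """Return the architectures in a fat header (empty set if not fat)."""
    if len(header) < 8:
        return set()
    magic, count = struct.unpack_from(">II", header, 0)  # big-endian fields
    entry_size = ENTRY_SIZE.get(magic)
    if entry_size is None:
        return set()
    archs = set()
    for i in range(count):
        # The CPU type is the first field of each entry.
        (cpu,) = struct.unpack_from(">I", header, 8 + i * entry_size)
        archs.add(CPU_NAMES.get(cpu, hex(cpu)))
    return archs


def is_universal(app_path):
    """Hypothetical helper: True if the main executable has both slices."""
    contents = Path(app_path) / "Contents"
    info = plistlib.loads((contents / "Info.plist").read_bytes())
    # Assumption: standard layout, executable under Contents/MacOS.
    with open(contents / "MacOS" / info["CFBundleExecutable"], "rb") as binary:
        header = binary.read(4096)
    return {"x86_64", "arm64"} <= fat_architectures(header)


if __name__ == "__main__":
    app = Path("/Applications/Claude.app")
    if app.exists():
        print("Universal build:", is_universal(app))
```

The sketch inspects only the main executable, not the frameworks or helpers bundled with it.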

Deploy via MDM

Upload the PKG to your MDM solution (for example, Jamf, Kandji, or Microsoft Intune) and deploy it to the target machines.
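
Before uploading, you may want to check that Gatekeeper accepts the package and record its checksum so you can tell later which file was deployed. The following is an optional, minimal sketch built on the macOS `spctl` tool; the package name and helper names are placeholders, and this step is not an MDM requirement.

```python
import hashlib
import subprocess
from pathlib import Path


def sha256_of(path):
    """Hash the file in 1 MiB chunks so large packages fit in memory."""
    digest = hashlib.sha256()
    with open(path, "rb") as pkg:
        for chunk in iter(lambda: pkg.read(1024 * 1024), b""):
            digest.update(chunk)
    return digest.hexdigest()


def preflight(pkg_path, run=subprocess.run):
    """Hypothetical helper: report Gatekeeper's verdict and the checksum."""
    # spctl exits with status 0 when the assessment passes.
    result = run(
        ["spctl", "--assess", "--type", "install", str(pkg_path)],
        capture_output=True,
    )
    return {"accepted": result.returncode == 0, "sha256": sha256_of(pkg_path)}


if __name__ == "__main__":
    pkg = Path("Claude.pkg")  # placeholder name for the downloaded PKG
    if pkg.exists():
        print(preflight(pkg))
```

Run it on a Mac, since `spctl` is not available on other platforms.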

Configuration

To configure Claude Desktop settings such as auto-updates, extensions, and MCP servers, see the Enterprise Configuration article.

Troubleshooting

Users cannot update Claude Desktop

Claude Desktop can be installed in either the user's Applications folder or the system Applications folder. The location determines which permissions a user needs to update it.

  • `~/Applications` (user folder): Users can update without administrator privileges

  • `/Applications` (system folder): Users need administrator access and write permissions to `/Applications`, `Claude.app`, and all contained files
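
To find out which path is blocking an update, you can list everything the affected user cannot write to: the containing folder, `Claude.app`, and the files inside it. This is a diagnostic sketch with a hypothetical helper name; it checks write permissions only and does not reproduce the updater's own logic or test for administrator access.

```python
import os
from pathlib import Path


def unwritable_paths(app_path):
    """Hypothetical helper: list paths the current user cannot write to."""
    app = Path(app_path).expanduser()
    # The containing folder and the bundle itself must be writable.
    candidates = [app.parent, app]
    for root, dirs, files in os.walk(app):
        for name in dirs + files:
            entry = Path(root) / name
            # Skip symlinks; targets inside the bundle are checked separately.
            if not entry.is_symlink():
                candidates.append(entry)
    return [p for p in candidates if not os.access(p, os.W_OK)]


if __name__ == "__main__":
    for location in ("~/Applications/Claude.app", "/Applications/Claude.app"):
        if Path(location).expanduser().exists():
            blocked = unwritable_paths(location)
            print(f"{location}: {len(blocked)} unwritable path(s)")
            for path in blocked[:10]:  # show the first few only
                print("  ", path)
```

Run it as the affected user and without `sudo`, because root passes ordinary permission checks and would hide the problem.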

For shared machines, disable auto-updates via enterprise policies and manage updates centrally through your MDM solution.
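
When updates are managed centrally, it helps to know which machines are behind. As a rough sketch, the script below reads the installed version from the app's `Info.plist` and compares it with the version you intend to deploy. It assumes a dotted numeric version in the standard `CFBundleShortVersionString` key; the helper names and the target version are placeholders.

```python
import plistlib
from pathlib import Path


def installed_version(app_path):
    """Return the bundle's version string, or None if it is not installed."""
    info_plist = Path(app_path).expanduser() / "Contents" / "Info.plist"
    if not info_plist.exists():
        return None
    return plistlib.loads(info_plist.read_bytes()).get("CFBundleShortVersionString")


def needs_update(installed, target):
    """Hypothetical helper: True if missing or older than the target."""
    if installed is None:
        return True
    # Assumption: dotted numbers only. Comparing integers rather than
    # strings makes 1.10 sort after 1.9.
    installed_parts = [int(part) for part in installed.split(".")]
    target_parts = [int(part) for part in target.split(".")]
    return installed_parts < target_parts


if __name__ == "__main__":
    target_version = "1.0.0"  # placeholder, not a real release number
    current = installed_version("/Applications/Claude.app")
    print(f"installed={current} needs_update={needs_update(current, target_version)}")
```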
