# Use Claude Code in the cloud

A cloud session is a Claude Code session that runs on cloud infrastructure instead of on your machine, working with code from your GitHub repositories. You can start one from Claude Desktop, from Claude Code on the web at claude.ai/code, from Claude Mobile, or from your terminal with `claude --cloud`. This article explains how cloud sessions work, when to use them instead of a local session in Claude Desktop, your terminal, or your IDE, and what workflows they enable.

## What cloud sessions provide

Cloud sessions let you delegate tasks to Claude that run without your active supervision. You select a GitHub repository, describe what you want done, and Claude works on the task in the cloud. Once Claude Code has started working on a task, you can leave the page completely; Claude will continue its work. When finished, Claude will automatically create a pull request with changes for you to review.

Cloud sessions also work with repositories you don't have on your local machine. You can kick off tasks on any GitHub repository you have access to without cloning it or setting up a development environment. This makes them useful for projects you contribute to occasionally or for exploring codebases you're still learning.

Cloud sessions enable asynchronous development workflows. In a local session in your terminal or editor, you typically work synchronously: you make a request, wait for Claude to respond, review the changes, then make another request. Synchronous work like this gives you fine-grained control but requires your attention throughout the process. A cloud session handles this differently: you can assign a larger task, let Claude work independently, and return later to review the completed work.

![](https://downloads.intercomcdn.com/i/o/lupk8zyo/1786446157/07ec74cd46317f8278083a317841/6448f3ee-c6df-4417-8a13-90d8c2ca3d55?expires=1795626000&amp;signature=1c032d6e0d76e3174bbb7364525121f47d75cd668de27b3b6136962762b85354&amp;req=dScvEM16m4BaXvMW1HO4zR8%2BAVaGQJt27XrRA1YwWGtExnJEHNDa7t9PlX7X%0AUq8ye12QkvCarX9tghY%3D%0A)

You can also run multiple tasks in parallel. Since each task runs in its own isolated environment, you can have Claude working on several different issues or repositories simultaneously. Each task proceeds independently and creates its own pull request when complete. More than one task can work on the same repository at the same time.
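
To see why parallel tasks don't interfere with each other, here is a minimal local model, assuming each task gets a private copy of the repository. A temporary directory stands in for the isolated environment. The function names, branch names, and `notes.txt` file are hypothetical, and this is not how Claude Code itself is implemented.

```python
import shutil
import tempfile
from concurrent.futures import ThreadPoolExecutor
from pathlib import Path


def run_task(repo: Path, branch: str, edit: str) -> tuple[str, str]:
    """Hypothetical stand-in for one task: edit a private copy of the repo."""
    # Assumption: a temporary directory plays the role of the isolated environment.
    with tempfile.TemporaryDirectory() as sandbox:
        workdir = Path(sandbox) / "repo"
        shutil.copytree(repo, workdir)  # each task starts from its own copy
        target = workdir / "notes.txt"  # hypothetical file to change
        target.write_text(target.read_text() + edit)
        return branch, target.read_text()


def run_parallel(repo: Path, tasks: dict[str, str]) -> dict[str, str]:
    """Run every task concurrently and map each branch name to its result."""
    with ThreadPoolExecutor() as pool:
        futures = [pool.submit(run_task, repo, b, e) for b, e in tasks.items()]
        return dict(future.result() for future in futures)


if __name__ == "__main__":
    with tempfile.TemporaryDirectory() as tmp:
        source = Path(tmp)
        (source / "notes.txt").write_text("base\n")
        print(run_parallel(source, {"fix-login": "A\n", "fix-search": "B\n"}))
```

Neither task sees the other's edit, and the source copy is left unchanged. The trade-off is the usual one for Git branches: if two tasks change the same lines, you may need to resolve a conflict when merging the second one.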

---

## How it works

When you start a cloud session, Claude Code creates an isolated virtual machine for your work. Your GitHub repository is cloned into this environment, which comes pre-configured with common development tools and language ecosystems.

![](https://downloads.intercomcdn.com/i/o/lupk8zyo/1786446158/c092f1383826cb871493f74169d4/97b7cb98-5da2-438e-a920-e170b8b9790e?expires=1795626000&amp;signature=19e0a89f3a86aab60a62447f703b4ac365faf99166216732ac33b14837f331ba&amp;req=dScvEM16m4BaUfMW1HO4zcR0rJMyje%2FA7DtpMiX%2FBYkw%2BqECFuOnCeLCzfuq%0AUrjFciNNw3o7zbF04X8%3D%0A)

Claude prepares the environment by running any setup commands you've defined in your repository's configuration. These can install dependencies, set up databases, or perform other initialization steps your project needs. If your task requires network access, for example to install packages or fetch data, you can configure the level of internet access the environment has.
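
As an illustration, a project's setup script could list its steps, mark the ones that need the network, and stop at the first failure. This is a minimal sketch, assuming a Python project with a `requirements.txt` file and a SQLite database; `Step`, `run_setup`, the `network_allowed` parameter, and `dev.db` are hypothetical names, not part of Claude Code's configuration format.

```python
import subprocess
import sys
from typing import NamedTuple


class Step(NamedTuple):
    """One hypothetical setup step."""

    name: str
    command: list[str]
    needs_network: bool = False


def run_setup(steps: list[Step], network_allowed: bool) -> list[str]:
    """Run steps in order and return the names of the completed steps."""
    # Fail before running anything if a step needs network access we lack.
    blocked = [s.name for s in steps if s.needs_network and not network_allowed]
    if blocked:
        raise RuntimeError(f"network access required for: {', '.join(blocked)}")

    done = []
    for step in steps:
        # check=True raises CalledProcessError on a non-zero exit status.
        subprocess.run(step.command, check=True)
        done.append(step.name)
    return done


# Assumption: the project uses requirements.txt and a local SQLite file.
STEPS = [
    Step(
        "install dependencies",
        [sys.executable, "-m", "pip", "install", "-r", "requirements.txt"],
        needs_network=True,
    ),
    Step(
        "create database",
        [sys.executable, "-c", "import sqlite3; sqlite3.connect('dev.db').close()"],
    ),
]

if __name__ == "__main__":
    try:
        run_setup(STEPS, network_allowed=False)
    except RuntimeError as error:
        print(error)
```

Failing early with a clear message matters more when nobody is watching the session, because a half-finished setup can otherwise surface later as confusing test failures.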

Once the environment is ready, Claude begins working on your task. Claude reads your code, makes changes, writes tests, and runs commands to verify the work. You can monitor progress and provide guidance through the web interface if needed.

![](https://downloads.intercomcdn.com/i/o/lupk8zyo/1786446156/83ecf0a5b98eddc9ffc9694c50f7/353589ce-b678-441d-8909-71b45fa2d065?expires=1795626000&amp;signature=ccdec58846e8c8f82168f650a89478365b2b5bec6fde5aea20e917529388827f&amp;req=dScvEM16m4BaX%2FMW1HO4zVbcTWaF4cLOUQl3YqgIJdbZyVkaDhpLgnWPbd0U%0AS2fVty2PgctZHB3GBWY%3D%0A)

When Claude completes the task, it pushes the changes to a new branch in your GitHub repository. You receive a notification and can review the changes, then create a pull request directly from the interface. The pull request includes all of Claude's work, ready for your review and any additional changes you want to make.

Each task runs in complete isolation. The virtual machine exists only for that specific task and includes security controls like restricted network access and protected credential handling. Your GitHub authentication is managed through a secure proxy, so credentials never exist directly in the environment where Claude is working.
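
The general idea behind a credential proxy can be sketched as follows, assuming the sandbox holds only a temporary, repository-scoped token that the proxy exchanges for the real credential. The token scheme, `CredentialProxy`, and its methods are assumptions for illustration, not a description of the actual service.

```python
import secrets
from collections.abc import Callable


class CredentialProxy:
    """Hypothetical proxy that holds the real token on the sandbox's behalf."""

    def __init__(self, real_token: str, upstream: Callable[[str, str, str], str]):
        self._real_token = real_token
        # Assumption: upstream(token, repo, action) stands in for the Git host.
        self._upstream = upstream
        self._sessions: dict[str, str] = {}  # session token -> permitted repo

    def open_session(self, repo: str) -> str:
        """Issue a random token that is valid for one repository only."""
        session_token = secrets.token_hex(16)
        self._sessions[session_token] = repo
        return session_token

    def close_session(self, session_token: str) -> None:
        """Revoke the token when the task ends."""
        self._sessions.pop(session_token, None)

    def forward(self, session_token: str, repo: str, action: str) -> str:
        """Check the scope, then call upstream with the real credential."""
        if self._sessions.get(session_token) != repo:
            raise PermissionError("session is not valid for this repository")
        return self._upstream(self._real_token, repo, action)


if __name__ == "__main__":
    proxy = CredentialProxy("real-secret", lambda t, r, a: f"{a} on {r}: ok")
    token = proxy.open_session("example/app")  # all the sandbox ever receives
    print(proxy.forward(token, "example/app", "push"))
```

In this sketch everything shares one process for brevity. The pattern only protects the credential when the proxy runs outside the sandbox, where code in the task cannot read its memory.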

---

## When to use cloud sessions vs. local sessions

Some tasks are well suited to running asynchronously in the cloud, while others are best run locally in Claude Desktop, your terminal, or your IDE.

### Use cloud sessions for:

- **Well-defined tasks with clear requirements:** When you can describe exactly what needs to be done and don't expect to steer Claude mid-task, a cloud session lets you start the work and return when it's complete.

- **Background work on bug backlogs:** You can assign Claude multiple issues from your backlog and let them run in parallel. Each task proceeds independently, allowing you to tackle several fixes at once without monitoring each one individually.

- **Repositories you don't have locally:** If you need to make changes to a repository you haven't cloned or don't want to set up on your machine, a cloud session handles the environment setup for you.

- **Tasks you want to queue up:** When you have a list of changes to make but don't want to work on them right now, you can start them in the cloud and review the results later. This lets you batch similar work or delegate tasks during times when you're focused on something else.

### Use local sessions in Claude Desktop, your terminal, or your IDE for:

- **Tasks needing frequent course correction:** When you're not sure exactly what the right approach is or expect you'll need to redirect Claude based on what you see, a local session gives you immediate feedback. You can adjust direction as Claude works rather than waiting for a complete result.

- **Exploratory work with unclear requirements:** If you're figuring out how to solve a problem or investigating different approaches, a local session lets you refine your request as you learn. The back-and-forth helps clarify requirements that weren't obvious at the start.

- **Local development with uncommitted changes:** When you're actively developing and have uncommitted work in your local repository, using Claude Code locally keeps everything in one place. You can iterate quickly on changes without needing to commit or push work that isn't ready yet.

- **Tasks requiring immediate feedback:** If you need to see results quickly and iterate rapidly, a local session provides lower latency. You can watch Claude work in real time and stop or redirect it if something goes wrong early in the process.

---

## Example use cases

### Backend changes with test-driven development

Let Claude write tests that define the expected behavior, then implement the code to make those tests pass. This works particularly well for backend changes where behavior can be validated through automated testing.

**Example prompt:**

```
Add rate limiting to the /api/search endpoint.

The rate limiter should:
- Allow 100 requests per minute per API key
- Return 429 status when limit exceeded
- Reset limits after 60 seconds
- Track different API keys independently

Use a TDD approach: write comprehensive tests first, then implement the rate limiting logic to pass them.
```

**When to use this approach:** This works well in a cloud session because the tests give Claude clear validation criteria to work toward. You don't need to monitor Claude's progress, since failing tests expose issues and guide iteration toward a working solution. The task is self-contained: Claude writes the tests and then makes them pass, so it doesn't require your input once started.

**What makes this effective:** Claude can iterate on the implementation without your supervision, using test failures to identify and fix problems. The task runs longer than a simple code change, but you can let it complete in the background. When you review the pull request, both the tests and the implementation are ready, and the passing tests show that the solution meets the behavior they cover.
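
To show how each requirement in the prompt maps to a test, here is a minimal sketch, assuming an in-memory fixed-window counter. The algorithm choice, the `RateLimiter` class, and the injectable clock are assumptions for illustration; Claude's actual output would depend on your framework and codebase.

```python
import time
from collections.abc import Callable


class RateLimiter:
    """Hypothetical fixed-window limiter that tracks each API key separately."""

    def __init__(
        self,
        limit: int = 100,
        window: float = 60.0,
        clock: Callable[[], float] = time.monotonic,
    ):
        self._limit = limit
        self._window = window
        self._clock = clock  # injectable so tests don't have to sleep
        self._state: dict[str, tuple[float, int]] = {}  # key -> (start, count)

    def check(self, api_key: str) -> int:
        """Return the HTTP status for one request: 200 or 429."""
        now = self._clock()
        start, count = self._state.get(api_key, (now, 0))
        if now - start >= self._window:
            start, count = now, 0  # the window expired, so start a new one
        if count >= self._limit:
            return 429
        self._state[api_key] = (start, count + 1)
        return 200


def test_allows_100_then_rejects():
    limiter = RateLimiter(clock=lambda: 0.0)
    assert all(limiter.check("a") == 200 for _ in range(100))
    assert limiter.check("a") == 429


def test_resets_after_60_seconds():
    now = [0.0]  # mutable fake clock
    limiter = RateLimiter(clock=lambda: now[0])
    for _ in range(100):
        limiter.check("a")
    now[0] = 59.9
    assert limiter.check("a") == 429
    now[0] = 60.0
    assert limiter.check("a") == 200


def test_keys_are_independent():
    limiter = RateLimiter(clock=lambda: 0.0)
    for _ in range(100):
        limiter.check("a")
    assert limiter.check("b") == 200


if __name__ == "__main__":
    test_allows_100_then_rejects()
    test_resets_after_60_seconds()
    test_keys_are_independent()
    print("all tests passed")
```

A fixed window matches "reset limits after 60 seconds" directly, but it allows bursts across a window boundary, and this version is neither thread-safe nor shared between servers. If those cases matter, state them in the prompt so the tests cover them.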

### Documentation updates

Generate or update technical documentation such as README files, API documentation, code comments, or user guides.

**Example prompt:**

```
Update CHANGELOG.md with all changes since the v2.3.0 release:
  - Review commits on main branch since that tag.
  - Categorize changes into "Added", "Changed", "Fixed", and "Removed" sections.
  - Include the commit hash for each entry.
```

**When to use this approach:** Changelog updates are well suited to a cloud session because Claude can review commit history independently and format entries without guidance. The task is tedious to do manually but straightforward enough that Claude can complete it without questions about which commits to include or how to categorize them.

**What makes this effective:** You can delegate the entire changelog update and review the result when complete. Claude reads through commits, extracts meaningful changes, and follows your existing changelog format.
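
The steps in the prompt can be sketched as a script, which may help when checking the result. This sketch swaps in a simple prefix rule (`feat:`, `fix:`, `remove:`) for the judgment Claude applies when reading commits; the prefixes, function names, output layout, and sample commits are all hypothetical.

```python
import subprocess

SECTIONS = ("Added", "Changed", "Fixed", "Removed")
# Assumption: commit subjects use these prefixes; anything else is "Changed".
PREFIXES = {"feat": "Added", "fix": "Fixed", "remove": "Removed"}


def commits_since(tag: str, branch: str = "main") -> list[tuple[str, str]]:
    """Return (short hash, subject) for commits on branch not reachable from tag."""
    output = subprocess.run(
        ["git", "log", f"{tag}..{branch}", "--pretty=format:%h %s"],
        capture_output=True,
        text=True,
        check=True,
    ).stdout
    commits = []
    for line in output.splitlines():
        sha, _, subject = line.partition(" ")
        commits.append((sha, subject))
    return commits


def render(commits: list[tuple[str, str]]) -> str:
    """Group commits by section, keeping the hash on every entry."""
    grouped: dict[str, list[str]] = {name: [] for name in SECTIONS}
    for sha, subject in commits:
        prefix, colon, rest = subject.partition(":")
        section = PREFIXES.get(prefix.strip().lower()) if colon else None
        text = rest.strip() if section else subject
        grouped[section or "Changed"].append(f"- {text} ({sha})")
    # Empty sections are left out.
    blocks = [
        f"### {name}\n" + "\n".join(entries)
        for name, entries in grouped.items()
        if entries
    ]
    return "\n\n".join(blocks)


if __name__ == "__main__":
    # Made-up sample data; inside a repository, use commits_since("v2.3.0").
    print(render([("a1b2c3d", "feat: add export"), ("d4e5f6a", "fix: empty query")]))
```

Because the prompt asks for a hash on each entry, you can compare the hashes from `git log v2.3.0..main` against the updated changelog to see which commits were left out.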

### Refactoring with clear scope

Restructure code to improve organization or readability when you can define clear boundaries for the change. This includes extracting code, splitting up large files, or organizing module structure.

**Example prompt:**

```
The UserService class in /src/services/user.go has 800 lines long.
Split it into three focused services:
  - UserAuthService (login/logout/sessions)
  - UserProfileService (profile CRUD operations)
  - UserPreferencesService (settings/preferences)

Ensure all tests still pass.
```

**When to use this approach:** Well-scoped refactoring works in a cloud session because you can state up front which boundaries Claude should follow. A test suite provides validation, letting Claude verify that the refactor didn't break existing functionality.

**What makes this effective:** The task takes time, but doesn't need your active input once the structure is defined. You can start the refactor and review the organized result later, rather than monitoring Claude as it works through the task. The clear scope means Claude is unlikely to need guidance mid-task.
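
One possible shape for the split is sketched here, written in Python rather than Go for brevity. It assumes `UserService` stays as a thin facade that delegates to the three new services so existing callers and tests keep working. The three service names come from the prompt; the methods and in-memory storage are hypothetical.

```python
class UserAuthService:
    """Login, logout, and sessions."""

    def __init__(self):
        self._sessions: set[str] = set()  # assumption: in-memory storage

    def login(self, user_id: str) -> None:
        self._sessions.add(user_id)

    def logout(self, user_id: str) -> None:
        self._sessions.discard(user_id)

    def is_logged_in(self, user_id: str) -> bool:
        return user_id in self._sessions


class UserProfileService:
    """Profile create, read, update, and delete operations."""

    def __init__(self):
        self._profiles: dict[str, dict[str, str]] = {}

    def save(self, user_id: str, **fields: str) -> None:
        # Creates the profile if it is missing, otherwise updates it.
        self._profiles.setdefault(user_id, {}).update(fields)

    def get(self, user_id: str) -> dict[str, str]:
        return dict(self._profiles.get(user_id, {}))  # return a copy

    def delete(self, user_id: str) -> None:
        self._profiles.pop(user_id, None)


class UserPreferencesService:
    """Settings and preferences."""

    def __init__(self):
        self._prefs: dict[tuple[str, str], str] = {}

    def set(self, user_id: str, key: str, value: str) -> None:
        self._prefs[(user_id, key)] = value

    def get(self, user_id: str, key: str, default: str = "") -> str:
        return self._prefs.get((user_id, key), default)


class UserService:
    """Hypothetical facade: keeps the old entry points and only delegates."""

    def __init__(self):
        self.auth = UserAuthService()
        self.profiles = UserProfileService()
        self.preferences = UserPreferencesService()

    def login(self, user_id: str) -> None:
        self.auth.login(user_id)

    def update_profile(self, user_id: str, **fields: str) -> None:
        self.profiles.save(user_id, **fields)

    def set_preference(self, user_id: str, key: str, value: str) -> None:
        self.preferences.set(user_id, key, value)
```

Whether to keep a facade or update every caller is the kind of decision worth stating in the prompt, since it determines how large the resulting diff is.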

---

## Tips for effective use

- Consider adding a test suite to your repository so Claude can more easily verify that it has completed a task successfully

- Specify success criteria rather than vague goals like "improve" or "fix"

- Define what should change and what should stay the same in your prompt

- Scope tasks with clear boundaries so Claude doesn't need guidance mid-task

- If you're thinking "I'll need to see how this goes first," consider a local session instead

- Use "Open in CLI" if you realize mid-task that you need to provide guidance