Enterprise configuration for Claude Desktop

Administrators on Team or Enterprise plans can control Claude Desktop through system policies.

On the Enterprise plan, owners can set several of these controls in Organization settings (beta) without a mobile device management (MDM) tool. See Manage Claude Desktop from Organization settings.

Note: Enterprise policies set on a user's machine override the in-app allowlist. To use the allowlist, make sure isDesktopExtensionEnabled and isDesktopExtensionDirectoryEnabled are not set to "false", so the allowlist can populate the available registry.
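
As a quick check on Windows, the following minimal sketch warns when either key is turned off. It assumes the keys are stored as DWORD values (0 means false) under SOFTWARE\Policies\Claude, and it doesn't detect values saved as another type.

```powershell
# Policy locations: machine-wide (HKLM) and per-user (HKCU)
$paths = 'HKLM:\SOFTWARE\Policies\Claude', 'HKCU:\SOFTWARE\Policies\Claude'
$names = 'isDesktopExtensionEnabled', 'isDesktopExtensionDirectoryEnabled'

foreach ($path in $paths) {
    if (-not (Test-Path -Path $path)) { continue }
    $key = Get-Item -Path $path
    foreach ($name in $names) {
        # Assumption: Booleans are DWORDs. An unset value returns $null, which is not equal to 0.
        if ($key.GetValue($name) -eq 0) {
            Write-Warning "$name is set to false under $path"
        }
    }
}
```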


macOS enterprise configuration

Deploy settings as configuration profiles through your MDM tool (for example, Jamf Pro, Kandji, or Microsoft Intune), targeting machines or user groups. Claude Desktop reads preferences from the domain `com.anthropic.claudefordesktop`. Configuration profiles let you manage these settings centrally, without user intervention.
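
To show what the preferences for that domain can look like, this minimal sketch writes a property list you could upload to an MDM tool. It assumes that Boolean and Integer keys map to the standard plist boolean and integer elements, and that your tool accepts a full plist file for a custom preference domain. The file name and values are illustrative, so check your tool's documentation for the format it expects.

```powershell
# Assumption: Boolean keys use <true/> or <false/>, and Integer keys use <integer>
$plist = @'
<?xml version="1.0" encoding="UTF-8"?>
<!DOCTYPE plist PUBLIC "-//Apple//DTD PLIST 1.0//EN" "http://www.apple.com/DTDs/PropertyList-1.0.dtd">
<plist version="1.0">
<dict>
    <key>disableAutoUpdates</key>
    <false/>
    <key>autoUpdaterEnforcementHours</key>
    <integer>72</integer>
    <key>isDesktopExtensionEnabled</key>
    <true/>
    <key>isLocalDevMcpEnabled</key>
    <true/>
</dict>
</plist>
'@

# Hypothetical file name, chosen to match the preference domain
$file = Join-Path -Path $PWD.Path -ChildPath 'com.anthropic.claudefordesktop.plist'

# WriteAllText saves the text as UTF-8 without a byte order mark
[System.IO.File]::WriteAllText($file, $plist)
```

On a Mac, you can check the file's syntax with `plutil -lint` before you upload it.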


Windows enterprise configuration

Deploy settings through your enterprise management solution using Group Policy or Intune policies. You can configure settings at the machine-wide (HKLM) or per-user (HKCU) level. When both are configured, machine-level settings take priority over user-level settings.

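# Set machine-wide settings (recommended). Run in an elevated PowerShell session.
# Create the key only if it's missing: New-Item -Force replaces an existing key and clears its values.
if (-not (Test-Path -Path "HKLM:\SOFTWARE\Policies\Claude")) { New-Item -Path "HKLM:\SOFTWARE\Policies\Claude" -Force | Out-Null }
# Boolean settings are DWORD values: 1 = true, 0 = false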
Set-ItemProperty -Path "HKLM:\SOFTWARE\Policies\Claude" -Name "disableAutoUpdates" -Value 0 -Type DWord
Set-ItemProperty -Path "HKLM:\SOFTWARE\Policies\Claude" -Name "autoUpdaterEnforcementHours" -Value 72 -Type DWord
Set-ItemProperty -Path "HKLM:\SOFTWARE\Policies\Claude" -Name "isDesktopExtensionEnabled" -Value 1 -Type DWord
Set-ItemProperty -Path "HKLM:\SOFTWARE\Policies\Claude" -Name "isDesktopExtensionDirectoryEnabled" -Value 1 -Type DWord
Set-ItemProperty -Path "HKLM:\SOFTWARE\Policies\Claude" -Name "isLocalDevMcpEnabled" -Value 1 -Type DWord
Set-ItemProperty -Path "HKLM:\SOFTWARE\Policies\Claude" -Name "isClaudeCodeForDesktopEnabled" -Value 1 -Type DWord
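
After a deployment, it can help to confirm what was written. This minimal sketch lists every value under the machine-wide and per-user policy keys, along with its registry type. The output column names are illustrative.

```powershell
# Read-only: list policy values from both locations
foreach ($path in 'HKLM:\SOFTWARE\Policies\Claude', 'HKCU:\SOFTWARE\Policies\Claude') {
    if (-not (Test-Path -Path $path)) { continue }
    $key = Get-Item -Path $path
    foreach ($name in $key.GetValueNames()) {
        # Hypothetical column names for display only
        [pscustomobject]@{
            Key   = $path
            Name  = $name
            Type  = $key.GetValueKind($name)
            Value = $key.GetValue($name)
        }
    }
}
```

HKCU refers to the account that runs the script, so run it as the user whose per-user settings you want to see.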

Enterprise policy options

| Key | Type | Default | Description |
| --- | --- | --- | --- |
| allowedWorkspaceFolders | string[] (JSON) | Unrestricted | File path or paths the user can mount to Cowork. Enterprise plan: also available in Organization settings. |
| autoUpdaterEnforcementHours | Integer (1-72) | 72 | Hours before Claude is forced to restart to apply a prepared update. Enterprise plan: also available in Organization settings. |
| disableAutoUpdates | Boolean | false | Disable automatic updates. Set this when your MDM manages Claude Desktop versions; leave it unset to let the app update itself after a one-time provisioned install. See Deploy Claude Desktop for Windows. Enterprise plan: also available in Organization settings. |
| disableConnectorSignInInApp | Boolean | false | When true, a connector sign-in started in Claude Desktop finishes in the browser. When false, Claude Desktop can finish it in the app. This setting does not cover a sign-in that a local Code session or Cowork task runs for its own MCP server. A misspelled value counts as true. Quit and reopen Claude Desktop after a change. Requires Claude Desktop 2.26454.0 or later. |
| effortLevel | string | null | Sets the default effort level (low, medium, high, xhigh, or max) for Claude Code sessions in Claude Desktop. The managed value is reapplied at the start of every session, even if someone changed the effort level from the picker in an earlier session. Requires Claude Desktop version 1.25927.0 or later. Doesn't apply to Cowork sessions in Claude Desktop. |
| forceLoginOrgUUID | string / array | null | Require the login to belong to a specific organization. Accepts a single UUID string, which also pre-selects that organization during login, or an array of UUIDs, in which case any listed organization is accepted without pre-selection. Login fails if the authenticated account does not belong to a listed organization. To list more than one organization, see Set forceLoginOrgUUID for multiple organizations below. |
| isClaudeCodeForDesktopEnabled | Boolean | true | Enable Claude Code access in Claude Desktop. |
| isDesktopExtensionEnabled | Boolean | true | Enable or disable extensions. Enterprise plan: also available in Organization settings. |
| isDesktopExtensionDirectoryEnabled | Boolean | true | Enable extension directory access. Enterprise plan: also available in Organization settings. |
| isLocalDevMcpEnabled | Boolean | true | Enable local MCP servers. Enterprise plan: also available in Organization settings. |
| secureVmFeaturesEnabled | Boolean | true | Enable Cowork access in Claude Desktop. |
| coworkEDRIntegration | string | Not set | Full path of your EDR vendor's signed sensor package on the user's computer (beta). If it isn't set, no package is installed. On Windows, set this under HKEY_LOCAL_MACHINE\SOFTWARE\Policies\Claude. |
| coworkEDRIntegrationVendor | string | Not set | Your EDR vendor's ID, in lowercase. On Windows, set this under HKEY_LOCAL_MACHINE\SOFTWARE\Policies\Claude. Learn more about running your EDR sensor in Claude Cowork. |
| computerUseEnabled | Boolean | Not set | Set to false to turn off computer use on this computer for every account. Setting it to true doesn't turn computer use on. Requires Claude Desktop version 5.1231.0 or later. On Windows, set it as a DWORD value of 0 under HKEY_LOCAL_MACHINE\SOFTWARE\Policies\Claude. While HKEY_LOCAL_MACHINE\SOFTWARE\Policies\Claude holds any value, Claude Desktop doesn't read HKEY_CURRENT_USER\SOFTWARE\Policies\Claude. Before you deploy it, see Keep computer use off on a computer in Set up computer use for Team and Enterprise plans. |
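
The option types above can be written to the Windows registry as in this minimal sketch, which sets one JSON array, one string, and one Boolean. It assumes that allowedWorkspaceFolders is stored as JSON text in a string value (REG_SZ), the same way forceLoginOrgUUID stores a list, and that effortLevel is a plain string value. The folder paths are hypothetical.

```powershell
# Run in an elevated PowerShell session
$policyKey = 'HKLM:\SOFTWARE\Policies\Claude'
if (-not (Test-Path -Path $policyKey)) { New-Item -Path $policyKey -Force | Out-Null }

# Hypothetical folders. Assumption: string[] (JSON) means JSON text in a REG_SZ value.
$folders = @('C:\Work\Projects', 'D:\Shared')
$foldersJson = ConvertTo-Json -InputObject $folders -Compress
Set-ItemProperty -Path $policyKey -Name 'allowedWorkspaceFolders' -Value $foldersJson -Type String

# Assumption: string options are plain REG_SZ values
Set-ItemProperty -Path $policyKey -Name 'effortLevel' -Value 'medium' -Type String

# A DWORD value of 0 turns off computer use for every account on this computer
Set-ItemProperty -Path $policyKey -Name 'computerUseEnabled' -Value 0 -Type DWord
```

ConvertTo-Json escapes the backslashes in each path, and passing the list with -InputObject keeps a one-item list as an array. Because these values go under HKLM, Claude Desktop stops reading any policies you previously set under HKCU, so move those to HKLM as well.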

Setting any Claude Desktop policy key hides the Release channel setting, and that device follows Stable. A device already on Latest keeps its version until a newer Stable version comes out. Learn more about choosing a release channel.

Note: If your policy template doesn't list disableConnectorSignInInApp, add the key by hand. If your MDM profile holds only app-behavior keys like this one, any value that a user or bootstrap server sets for another such key (for example, disableAutoUpdates) is ignored. Put all the keys you use in the profile.
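
One way to follow this note on Windows is to keep all the keys you use in a single list and write them together. This is a minimal sketch, assuming both keys are DWORD values under the machine-wide policy key. The values shown are examples, not recommendations.

```powershell
# Run in an elevated PowerShell session
$policyKey = 'HKLM:\SOFTWARE\Policies\Claude'
if (-not (Test-Path -Path $policyKey)) { New-Item -Path $policyKey -Force | Out-Null }

# Example values. Assumption: both keys are DWORDs (1 = true, 0 = false).
$policies = [ordered]@{
    disableConnectorSignInInApp = 1  # finish connector sign-in in the browser
    disableAutoUpdates          = 1  # MDM manages Claude Desktop versions
}

foreach ($entry in $policies.GetEnumerator()) {
    Set-ItemProperty -Path $policyKey -Name $entry.Key -Value $entry.Value -Type DWord
}
```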


Manage Claude Desktop from Organization settings (beta)

On the Enterprise plan, owners can set the following Claude Desktop controls in Organization settings (beta). You don't need an MDM tool unless you need behavior that only an MDM key provides, such as blocking other accounts before anyone signs in.

  • Turn on “Limit Claude Desktop to allowed organizations (shadow IT)” under “Security” in Organization settings > Organization and access: After a member signs in to your organization in Claude Desktop on a computer, the app on that computer blocks personal accounts and other organizations you haven't allowed, starting the next time it opens. To block them before anyone signs in, set forceLoginOrgUUID through MDM.

    • Limitations: This block isn’t permanent. It ends if a member doesn’t use your organization on that computer for 30 days, and anyone using the computer can remove it. If you allow more than one organization, set the same list of allowed organizations in each organization.

  • Turn off “Auto-updates” in Organization settings > Capabilities: Claude Desktop stops checking for and downloading updates. Users can still update from the app menu, and a downloaded update still installs.

  • Allow workspace folders in Organization settings > Capabilities: Choose “Allow only the folders on the list,” or turn it off to allow none. Mark a folder “Read only” and Claude’s file tools can’t change files there.

    • Limitations: “Read only” covers Claude’s file tools only. In the Code tab, commands, MCP servers, and hooks can still change those folders and reach others, and it’s ignored on folders holding Claude Desktop’s own data, such as a home folder. It doesn’t apply over SSH to Windows. Each computer uses its own OS list, and SSH sessions use the list of the computer they start from. WSL and localhost SSH are blocked when folders are limited. Missing folders aren’t created.

  • Turn off “Allow local MCP servers” (Organization settings > Plugins > Connectors): Local MCP servers that users add don’t start. Desktop extensions can still run local servers, so also choose “Block all desktop extensions” to stop those.

  • Choose “Block all desktop extensions” (Organization settings > Plugins > Connectors): Installed extensions stop working and none can be installed.

If a policy on the computer sets the matching key, the policy wins on that computer, even if it’s less strict. For Auto-updates, autoUpdaterEnforcementHours also counts as a matching key. These settings follow the account, so they don’t apply to a personal account. They require Claude Desktop 4.29.0 or later.
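
To see which of these controls a local policy might override on a Windows computer, you could compare the policy values that are set against the matching keys. This is a minimal sketch.

```powershell
$machine = 'HKLM:\SOFTWARE\Policies\Claude'
$user    = 'HKCU:\SOFTWARE\Policies\Claude'

# HKCU is not read while the HKLM key holds any value
$hasMachineValues = (Test-Path -Path $machine) -and ((Get-Item -Path $machine).ValueCount -gt 0)
$active = if ($hasMachineValues) { $machine } else { $user }
$names  = if (Test-Path -Path $active) { (Get-Item -Path $active).GetValueNames() } else { @() }

# Control-to-key mapping
$controls = [ordered]@{
    'Auto-updates'                 = 'disableAutoUpdates', 'autoUpdaterEnforcementHours'
    'Workspace folders'            = 'allowedWorkspaceFolders'
    'Allow local MCP servers'      = 'isLocalDevMcpEnabled'
    'Block all desktop extensions' = 'isDesktopExtensionEnabled'
}

foreach ($control in $controls.GetEnumerator()) {
    # Keep only the matching keys that are set on this computer
    $overrides = @($control.Value | Where-Object { $names -contains $_ })
    if ($overrides.Count -gt 0) {
        '{0}: local policy set by {1}' -f $control.Key, ($overrides -join ', ')
    }
}
```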


Set forceLoginOrgUUID for multiple organizations

To accept more than one organization, set forceLoginOrgUUID to a JSON array of organization UUIDs, saved as a single string value.

Windows

Use a string value (REG_SZ) whose data is the JSON text. Don’t use a multi-string value (REG_MULTI_SZ).

# Run in an elevated PowerShell session. The Claude policy key must already exist.
New-ItemProperty -Path 'HKLM:\SOFTWARE\Policies\Claude' -Name forceLoginOrgUUID `
    -PropertyType String -Value '["<uuid-1>","<uuid-2>"]' -Force
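
If you script this for several organizations, building the JSON text from a list can prevent quoting mistakes. In this minimal sketch, the UUIDs are hypothetical placeholders, and it assumes Claude Desktop accepts UUIDs in the lowercase, hyphenated form that .NET produces.

```powershell
# Run in an elevated PowerShell session
$policyKey = 'HKLM:\SOFTWARE\Policies\Claude'
if (-not (Test-Path -Path $policyKey)) { New-Item -Path $policyKey -Force | Out-Null }

# Hypothetical UUIDs: replace with your organization UUIDs.
# The [guid[]] cast raises an error if an entry is not a valid UUID.
[guid[]]$orgIds = '00000000-0000-0000-0000-000000000001', '00000000-0000-0000-0000-000000000002'

# Assumption: the lowercase, hyphenated form from ToString() is accepted
$json = ConvertTo-Json -InputObject @($orgIds | ForEach-Object { $_.ToString() }) -Compress

# Save the whole JSON array as one REG_SZ value
New-ItemProperty -Path $policyKey -Name 'forceLoginOrgUUID' -PropertyType String -Value $json -Force | Out-Null
```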

macOS

In your configuration profile for the com.anthropic.claudefordesktop domain, set the key as a string that contains the JSON text:

<key>forceLoginOrgUUID</key> 
<string>["<uuid-1>","<uuid-2>"]</string>

Claude Desktop reads this setting when it launches. After you change it, quit and reopen Claude Desktop. To check the value the app read, go to Help > Troubleshooting > Generate Diagnostic Report.
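
Before you reopen the app on Windows, you can also check the stored value directly. This minimal sketch assumes the value is already set under the machine-wide key. It confirms the registry type and lists the UUIDs, but it doesn't confirm what Claude Desktop read.

```powershell
# Assumption: forceLoginOrgUUID is already set under the machine-wide key
$key = Get-Item -Path 'HKLM:\SOFTWARE\Policies\Claude'

# The value must be REG_SZ (String), not REG_MULTI_SZ (MultiString)
$kind = $key.GetValueKind('forceLoginOrgUUID')
if ($kind -ne [Microsoft.Win32.RegistryValueKind]::String) {
    throw "forceLoginOrgUUID has type $kind; expected String"
}

# A value that starts with [ is parsed as a JSON array; anything else is treated as one UUID
$raw = $key.GetValue('forceLoginOrgUUID').Trim()
$orgIds = if ($raw.StartsWith('[')) { ConvertFrom-Json -InputObject $raw } else { $raw }
foreach ($id in $orgIds) { "Allowed organization: $id" }
```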
