Deploy Claude Desktop for Windows

Administrators on Team or Enterprise plans can deploy Claude Desktop automatically across their organization to manage installations and updates centrally. We offer MSIX packages for Windows deployments via Microsoft Intune, SCCM, Group Policy, or PowerShell.

Installation requirements

  • Individual installations with full feature support, including Claude Cowork, require administrator privileges. Users will see a Windows UAC prompt during installation. Users without admin access can still install Claude, but Cowork on desktop will not be available. Get the installer from our download page.

  • For silent deployment without user interaction, use the MSIX package directly with your enterprise management tool.

Cowork desktop requirements

Claude Desktop for Windows requires the Virtual Machine Platform feature to use Cowork. You can automate installation of this feature via most endpoint management solutions, or enable it manually by running the following command from an elevated PowerShell prompt:

Enable-WindowsOptionalFeature -Online -FeatureName VirtualMachinePlatform -All -NoRestart

The feature takes effect after the machine restarts. The -NoRestart flag suppresses the automatic restart for silent deployment, so schedule one through your management tool.
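For unattended rollouts, it can help to check the feature state first and report whether a restart is still outstanding. The following is a minimal sketch, assuming an elevated session. Enable-CoworkVirtualization is a hypothetical helper name, not part of Claude Desktop or Windows.

```powershell
# Hypothetical helper. Assumes an elevated (administrator or system) session.
# Returns $true when a restart still needs to be scheduled.
function Enable-CoworkVirtualization {
    $feature = Get-WindowsOptionalFeature -Online -FeatureName VirtualMachinePlatform

    # Already active: nothing to do.
    if ($feature.State -eq 'Enabled') { return $false }

    # Enabled earlier but still waiting on a restart.
    if ($feature.State -eq 'EnablePending') { return $true }

    # Enable without restarting, then pass the restart flag to the caller.
    $result = Enable-WindowsOptionalFeature -Online -FeatureName VirtualMachinePlatform -All -NoRestart
    return [bool]$result.RestartNeeded
}
```

A deployment script could then signal the pending restart with an exit code, assuming your management tool maps 3010 to a soft reboot:

if (Enable-CoworkVirtualization) { exit 3010 } else { exit 0 }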

Download

Installation commands

The Claude MSIX is packaged as a per-user application. Add-AppxPackage registers it for the current user only, while Add-AppxProvisionedPackage stages it machine-wide so it's available to every user on the device, including standard users without admin rights.

Install for single user

Add-AppxPackage -Path "Claude.msix"

For more details, see Microsoft's Add-AppxPackage documentation.

Install for all users (provisions machine-wide)

Add-AppxProvisionedPackage -Online -PackagePath "Claude.msix" -SkipLicense -Regions "all"

For more details, see Microsoft's Add-AppxProvisionedPackage documentation.
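To confirm which kind of install a device ended up with, you can query the per-user registration and the machine-wide provisioning separately. This is a sketch, assuming an elevated session and assuming the provisioned package's display name is Claude; verify that name on a test device. Get-ClaudeInstallScope is a hypothetical helper name.

```powershell
# Hypothetical helper. Assumes an elevated session.
function Get-ClaudeInstallScope {
    # Assumption: the provisioned DisplayName matches the package name.
    param([string]$PackageName = 'Claude')

    # Packages registered for the account running this script.
    $registered = @(Get-AppxPackage -Name $PackageName)

    # Packages staged machine-wide for every user on the device.
    $provisioned = @(Get-AppxProvisionedPackage -Online |
        Where-Object { $_.DisplayName -eq $PackageName })

    [pscustomobject]@{
        RegisteredForCurrentUser = ($registered.Count -gt 0)
        ProvisionedMachineWide   = ($provisioned.Count -gt 0)
    }
}
```

A device that reports RegisteredForCurrentUser but not ProvisionedMachineWide most likely received a single-user install.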

Deploy via MDM

Important: Because the MSIX is packaged per-user, uploading it to Intune as a line-of-business (LOB) app installs it in user context rather than machine-wide, and the install fails for standard users without admin rights. For machine-wide deployment, run Add-AppxProvisionedPackage against the package instead: either pre-stage it on target devices before users sign in, or deliver the command through a Win32 app or PowerShell script wrapper. An Intune LOB app can't run this command on your behalf.
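A script wrapper mainly needs to run the provisioning command and turn the outcome into an exit code your MDM can read. One possible sketch follows, assuming the script runs in system context and that your tool treats 0 as success and 1 as failure. Install-ClaudeMachineWide is a hypothetical helper name.

```powershell
# Hypothetical wrapper. Assumes system or elevated context.
# Returns 0 on success and 1 on failure (assumed MDM exit codes).
function Install-ClaudeMachineWide {
    param([Parameter(Mandatory)][string]$PackagePath)

    if (-not (Test-Path -LiteralPath $PackagePath)) {
        Write-Warning "Package not found: $PackagePath"
        return 1
    }

    try {
        # -ErrorAction Stop routes any provisioning failure to the catch block.
        Add-AppxProvisionedPackage -Online -PackagePath $PackagePath `
            -SkipLicense -Regions 'all' -ErrorAction Stop | Out-Null
        return 0
    }
    catch {
        Write-Warning "Provisioning failed: $($_.Exception.Message)"
        return 1
    }
}
```

Assuming Claude.msix is bundled in the same folder as the script, the last line of the wrapper could be:

exit (Install-ClaudeMachineWide -PackagePath (Join-Path $PSScriptRoot 'Claude.msix'))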

Claude Desktop can be deployed through various enterprise software distribution services, such as Microsoft Intune, SCCM, or Group Policy. Choose the method that aligns with your organization's existing infrastructure.

Manage auto-updates alongside your MDM

By default, Claude Desktop checks for updates approximately every four hours and applies them automatically, regardless of the version your MDM has assigned. To keep the in-app updater and your MDM from conflicting, choose one of these approaches before you deploy:

Option 1: Your MDM manages versions. Set the disableAutoUpdates policy to 1 and push new MSIX builds through your MDM on your own schedule. See Enterprise configuration for Claude Desktop for the policy location.

Option 2: Claude Desktop manages versions. Leave disableAutoUpdates unset. Deploy the MSIX once via a Win32-wrapped Add-AppxProvisionedPackage install, then use a custom detection script that checks Get-AppxPackage -Name Claude for a version greater than or equal to the one you provisioned. This keeps your MDM reporting Installed after the app self-updates.
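The detection check for Option 2 could look like the sketch below. It assumes the script runs in system context, so it adds -AllUsers to see packages registered to signed-in users. Test-ClaudeInstalled is a hypothetical helper name.

```powershell
# Hypothetical detection helper. Assumes system or elevated context.
# Returns $true if any Claude package is at or above the provisioned version.
function Test-ClaudeInstalled {
    param([Parameter(Mandatory)][version]$MinimumVersion)

    # -AllUsers is needed because the system account has no registration of its own.
    foreach ($package in @(Get-AppxPackage -AllUsers -Name Claude)) {
        # Cast to [version] so each part is compared numerically.
        if ([version]$package.Version -ge $MinimumVersion) { return $true }
    }
    return $false
}
```

The cast matters because a plain string comparison would rank 1.10 below 1.9. Intune treats an app as detected when the script exits with 0 and writes to standard output, so the script could end as follows, where 1.0.0.0 is a placeholder for the version you provisioned:

if (Test-ClaudeInstalled -MinimumVersion '1.0.0.0') { Write-Output 'Installed'; exit 0 } else { exit 1 }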

Configuration

To configure Claude Desktop settings such as auto-updates, extensions, and MCP servers, see Enterprise configuration.
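As an illustration, a script could set the disableAutoUpdates policy from Option 1 as sketched below. It assumes the policy is stored as a registry DWORD value; confirm the value type and the key path in Enterprise configuration, and pass that path in. Disable-ClaudeAutoUpdate and PolicyKey are hypothetical names.

```powershell
# Hypothetical helper. Assumes the policy is a registry DWORD value and that
# the session has rights to write to the key you pass in.
function Disable-ClaudeAutoUpdate {
    # Registry key path taken from the Enterprise configuration article.
    param([Parameter(Mandatory)][string]$PolicyKey)

    # Create the key only when it is missing.
    if (-not (Test-Path -LiteralPath $PolicyKey)) {
        New-Item -Path $PolicyKey -Force | Out-Null
    }

    # -Force overwrites this one value if it already exists.
    New-ItemProperty -Path $PolicyKey -Name 'disableAutoUpdates' `
        -PropertyType DWord -Value 1 -Force | Out-Null
}
```

The Test-Path guard is deliberate: New-Item -Force on an existing registry key recreates it, which would clear any other policy values stored there.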


Troubleshooting

MSIX package not working with AppLocker?

AppLocker policies may restrict packaged apps by default. Ensure your AppLocker rules allow MSIX packages, or add Claude Desktop to your allowed applications list. Consult your organization's security policies before making changes.
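Before changing any rules, you may want to see which packaged app rules currently apply to the device. This read-only sketch assumes the AppLocker PowerShell module is available; Get-AppxRuleSummary is a hypothetical helper name.

```powershell
# Hypothetical, read-only helper. Assumes the AppLocker module is available.
function Get-AppxRuleSummary {
    [xml]$policy = Get-AppLockerPolicy -Effective -Xml

    # Packaged app rules live in the rule collection of type Appx.
    $collection = $policy.SelectSingleNode("/AppLockerPolicy/RuleCollection[@Type='Appx']")
    if ($null -eq $collection) { return }

    # Emit one summary object per publisher rule.
    foreach ($rule in $collection.SelectNodes('FilePublisherRule')) {
        $condition = $rule.SelectSingleNode('Conditions/FilePublisherCondition')
        [pscustomobject]@{
            Enforcement = $collection.GetAttribute('EnforcementMode')
            Action      = $rule.GetAttribute('Action')
            Rule        = $rule.GetAttribute('Name')
            Publisher   = $condition.GetAttribute('PublisherName')
            Product     = $condition.GetAttribute('ProductName')
        }
    }
}
```

If the collection is enforced and no Allow rule covers the Claude package, AppLocker is a likely cause.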

"The parameter is incorrect" after MDM deployment

This usually means the in-app updater and your MDM have both registered the package, leaving duplicate entries under the Claude package family. Pick a single update owner using the guidance in Manage auto-updates alongside your MDM above.
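One way to check for this state is to group the installed packages by family name and list any family with more than one entry. This is a read-only sketch, assuming an elevated session; Find-DuplicateClaudePackage is a hypothetical helper name.

```powershell
# Hypothetical, read-only helper. Assumes an elevated session for -AllUsers.
function Find-DuplicateClaudePackage {
    Get-AppxPackage -AllUsers -Name Claude |
        Group-Object -Property PackageFamilyName |   # one group per package family
        Where-Object { $_.Count -gt 1 } |            # keep families with several entries
        ForEach-Object { $_.Group } |                # expand back to individual packages
        Select-Object PackageFamilyName, PackageFullName, Version
}
```

Treat any output as a hint rather than proof: on a shared device, different users may simply be on different versions.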

Install fails: "Administrator access is required to install Claude with full features," or error 0x80073D28

Claude Desktop for Windows includes a background service that runs Cowork's virtual machine, and Windows registers that service only when Claude is installed with administrator privileges.

  • Claude Setup (ClaudeSetup.exe): if the administrator prompt is declined or the elevated install fails, Claude Setup shows "Administrator access is required to install Claude with full features" and exits. Users who can't get administrator approval are offered the choice to install Claude without Cowork instead.

  • MSIX deployed per user (for example, an Intune line-of-business app assigned to users, or Add-AppxPackage run without administrator rights): Windows refuses the install with error 0x80073D28.

The MSIX package never installs without its Cowork service: either it registers completely, or the install fails.

To fix it, run Claude Setup with administrator approval on that device, or provision Claude machine-wide in system context with Add-AppxProvisionedPackage, as described in Deploy via MDM.
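If you deploy by script, a preflight check can stop the install with a clear message instead of letting it fail with 0x80073D28. The sketch below tests whether the current session is elevated or running as the system account; Test-ElevatedContext is a hypothetical helper name.

```powershell
# Hypothetical preflight helper (Windows only).
# Returns $true for the system account or an elevated administrator session.
function Test-ElevatedContext {
    $identity  = [Security.Principal.WindowsIdentity]::GetCurrent()
    $principal = [Security.Principal.WindowsPrincipal]::new($identity)
    $adminRole = [Security.Principal.WindowsBuiltInRole]::Administrator

    # With UAC on, IsInRole is $false until the session is actually elevated.
    return ($identity.IsSystem -or $principal.IsInRole($adminRole))
}
```

For example, at the top of an install script:

if (-not (Test-ElevatedContext)) { throw 'Run this script elevated or in system context.' }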

"Installation failed: AddPackage failed with HRESULT 0x80073CF6"

This error means a previous Claude install or update on the device didn’t finish cleanly and left the package partially registered, so Windows can’t register the new one.

Warning: On a device in this state, the installer’s automatic repair removes the previous package’s local app data, including app settings, the saved sign-in, and any files saved only inside Cowork. Chat history and files in the user’s own folders aren’t affected.

To resolve it:

  1. Restart the device. A pending removal often completes on restart.

  2. Run the current installer elevated (as an administrator).

  3. If the install fails again with the same error, contact Support and include the ClaudeSetup.log file from the user’s Temp folder. IT needs to recover the device in system context, and Support will provide the steps.
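To gather the log for Support, a short script along these lines may help. It is a sketch that assumes an elevated session; Save-ClaudeSupportBundle, its parameters, and claude-packages.txt are hypothetical names, and the package listing is an optional extra rather than something Support requires.

```powershell
# Hypothetical helper. Assumes an elevated session for -AllUsers.
function Save-ClaudeSupportBundle {
    param(
        [Parameter(Mandatory)][string]$Destination,
        # Defaults to the Temp folder of the account running the script.
        [string]$TempFolder = $env:TEMP
    )

    New-Item -ItemType Directory -Path $Destination -Force | Out-Null

    # Copy the installer log if it exists.
    $log = Join-Path $TempFolder 'ClaudeSetup.log'
    if (Test-Path -LiteralPath $log) {
        Copy-Item -LiteralPath $log -Destination $Destination
    }
    else {
        Write-Warning "Log not found: $log"
    }

    # Record the current package state (hypothetical file name).
    Get-AppxPackage -AllUsers -Name Claude |
        Format-List PackageFullName, Version, Status |
        Out-File -FilePath (Join-Path $Destination 'claude-packages.txt')
}
```

If you elevate with a different account than the affected user's, pass that user's Temp folder as TempFolder.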

Cowork reports missing HCS services or virtualization errors

If Cowork fails to start with an error like "Missing HCS services: HNS, vmcompute, vfpext," the Virtual Machine Platform service stack isn't registered on the machine, even if Claude installed successfully.

To diagnose and fix:

  1. From an elevated PowerShell prompt, check whether the feature is enabled and its services exist:

     Get-WindowsOptionalFeature -Online -FeatureName VirtualMachinePlatform
     Get-Service vmcompute, hns

  2. If the feature shows as disabled or the services are missing, re-enable it:

     Enable-WindowsOptionalFeature -Online -FeatureName VirtualMachinePlatform -All

  3. Restart the machine using Restart rather than shutting it down and powering it back on. With Windows Fast Startup enabled, a shutdown cycle can leave the virtualization services uninitialized.

  4. If VMware or VirtualBox is also installed on the machine, confirm the Windows hypervisor is set to launch at boot. Run bcdedit from an elevated prompt and check that hypervisorlaunchtype reads Auto. If it doesn't, run bcdedit /set hypervisorlaunchtype auto and restart.
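The checks above can be combined into a single read-only report, which may be handy when triaging several machines. This is a sketch, assuming an elevated session and that bcdedit prints hypervisorlaunchtype at the start of a line; Get-CoworkVirtualizationStatus is a hypothetical helper name.

```powershell
# Hypothetical, read-only helper. Assumes an elevated session.
function Get-CoworkVirtualizationStatus {
    $feature = Get-WindowsOptionalFeature -Online -FeatureName VirtualMachinePlatform

    # Suppress the error for missing services, then work out which are absent.
    $required = 'vmcompute', 'hns'
    $found    = @(Get-Service -Name $required -ErrorAction SilentlyContinue)
    $missing  = @($required | Where-Object { $found.Name -notcontains $_ })

    # Assumption: the setting is printed as "hypervisorlaunchtype <value>".
    $line = bcdedit /enum '{current}' |
        Select-String -Pattern '^hypervisorlaunchtype\s+(\S+)'
    $launchType = if ($line) { $line.Matches[0].Groups[1].Value } else { 'Not set' }

    [pscustomobject]@{
        FeatureState         = [string]$feature.State
        MissingServices      = $missing
        HypervisorLaunchType = $launchType
    }
}
```

On a healthy machine you would generally expect an enabled feature, no missing services, and a launch type of Auto.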

Note: Virtual machines and VDI environments without nested virtualization aren't supported, so Cowork can't run on these hosts. To see exactly which check is failing, go to Help > Troubleshooting > Show Logs in Claude Desktop and review supported-features-info.json.
