# Use quick entry with Claude Desktop on Mac

Quick entry is a redesigned experience in Claude Desktop on Mac that lets you open Claude instantly from any app. With quick entry, you can start chats, capture screenshots, share application windows, and dictate messages to Claude without leaving your current task.

Quick entry is available to all Claude users (Free, Pro, Max, Ultra, Team, and Enterprise plans) using Claude Desktop on macOS.

## Key features

Quick entry includes three main capabilities:

- **Instant access**: Double-tap the Option key to open Claude from any app.

- **Visual context**: Capture screenshots or click application windows to share what you're working on.

- **Voice input**: Press Caps Lock to dictate your message to Claude with real-time transcription.

## System requirements

To use quick entry, you need:

- macOS 12 or later for quick entry features

- macOS 14 or later for voice dictation

- Claude Desktop installed and running (can be in the background)
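
If you want to check the version requirements from a script (for example, across several Macs), here is a minimal sketch. It only compares the major macOS version against the two thresholds in this list. The function name `supported_features` and its dictionary keys are hypothetical and are not part of Claude Desktop.

```python
import platform


def supported_features(version: str) -> dict:
    """Hypothetical helper: map a macOS version like "13.6.1" to the requirements."""
    major = int(version.split(".")[0])  # Only the major version matters here
    return {
        "quick_entry": major >= 12,      # macOS 12 or later
        "voice_dictation": major >= 14,  # macOS 14 or later
    }


if __name__ == "__main__":
    # mac_ver() returns an empty version string on systems other than macOS
    current = platform.mac_ver()[0]
    if current:
        print(current, supported_features(current))
    else:
        print("This system is not running macOS.")
```

A Mac on macOS 13, for example, meets the requirement for quick entry but not for voice dictation.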

## Setting up quick entry

When you first open the updated version of Claude Desktop, you'll see a prompt to enable quick entry shortcuts.

### Enable the chat shortcut

1. Check the box for **Turn on shortcut** in the quick entry prompt.

2. Click "Continue."

3. Double-tap the Option key to test the shortcut.

4. To change this shortcut later, go to **Settings > Desktop app** (or **Settings > System**, under **This computer**, in the older Settings layout).

Once the shortcut is enabled, double-tapping Option opens a text box where you can type your message and start a new chat. You can also click "New chat" to see your five most recent conversations.

![](https://downloads.intercomcdn.com/i/o/lupk8zyo/1893088365/2ca4b782dda90abea1fe5f4150af/CleanShot+2025-12-18+at+13_14_30%402x.png?expires=1795530600&amp;signature=5d67c978d875f57a6d1890b7e82c5eba81544c8ee6f96611a30983941152e148&amp;req=dSguFcl2lYJZXPMW1HO4zWggDttUpZycRC8c%2FcM5c2ISY4TbQmnTudlhke3g%0AISRLORWCwZoXO1l5xjo%3D%0A)

### Enable the voice shortcut (optional)

The voice dictation shortcut is disabled by default because it takes over your Caps Lock key.

To enable voice dictation:

1. Check the box for **Turn on shortcut** in the voice dictation prompt.

2. Click "Continue."

3. Press Caps Lock once to start dictating.

4. Press Caps Lock again when you're finished speaking.

5. Click the arrow to send your transcribed message to Claude.

6. To change this shortcut later, go to **Settings > Desktop app** (or **Settings > System**, under **This computer**, in the older Settings layout).

## Using quick entry

### Start a quick conversation

1. Double-tap the Option key from any application.

2. Type your message in the text box that appears.

3. Click the arrow icon or press Enter to send your message to Claude.

### Capture a screenshot

1. Open quick entry by double-tapping the Option key.

2. Look for the "Drag to take a screenshot" prompt next to your cursor.

3. Click and drag to select the area of your screen you want to capture.

4. Confirm that the screenshot is attached to your message to Claude.

### Share an application window

1. Open quick entry by double-tapping the Option key.

2. Click an application window to attach its contents to your message.

3. Add any context or questions.

4. Send your message to Claude.

### Use voice dictation

1. Press Caps Lock to start dictating (if the voice shortcut is enabled).

2. Speak your message. You'll see your words transcribed in real time.

3. Press Caps Lock again to stop dictating.

4. Review your transcribed message.

5. Click the arrow to send it to Claude.
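
These steps treat Caps Lock as a toggle rather than a key you hold down. The following is a rough mental model of that flow, not how Claude Desktop is implemented. The `DictationSession` class and its methods are hypothetical, and the model assumes that speech outside the two key presses is not added to the message.

```python
class DictationSession:
    """Hypothetical model of the Caps Lock dictation toggle."""

    def __init__(self):
        self.listening = False
        self.phrases = []

    def press_caps_lock(self):
        # The first press starts dictation and the next press stops it
        self.listening = not self.listening

    def hear(self, text):
        # Assumption: speech is kept only while dictation is active
        if self.listening:
            self.phrases.append(text)

    def send(self):
        # Join the transcript into one message and clear the draft
        message = " ".join(self.phrases)
        self.phrases = []
        return message


session = DictationSession()
session.press_caps_lock()      # Start dictating
session.hear("Summarize")
session.hear("this error")
session.press_caps_lock()      # Stop dictating
session.hear("not captured")   # Ignored because dictation is off
print(session.send())          # prints "Summarize this error"
```

Stopping and sending are separate actions in this model, which leaves room to review the transcript before it goes to Claude.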

## Customizing shortcuts

You can customize quick entry shortcuts in your Claude Desktop settings.

1. Open Claude Desktop.

2. Go to **Settings > Desktop app** (or **Settings > System**, under **This computer**, in the older Settings layout).

3. Choose from the following next to **Quick access shortcut**:

   - Double-tap Option (default)

   - Option + Space

   - Custom keyboard shortcut

4. Click the dropdown next to **Voice shortcut** to:

   - Enable Caps Lock for voice input

   - Set a custom keyboard shortcut

   - Disable the shortcut entirely

## Permissions

Quick entry requires the following macOS permissions:

- **Screen recording**: Required to capture screenshots and share application windows.

- **Accessibility**: Required for quick entry functionality.

- **Speech recognition**: Required for voice dictation (macOS 14+ only).

You can review or change these permissions in **System Settings > Privacy & Security** (**System Preferences > Security & Privacy** on macOS 12).
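
To jump straight to one of these permission panes, you can try a small script that calls the macOS `open` command. This is a sketch that assumes the `x-apple.systempreferences:` URL scheme and the pane anchors in the code work on your macOS version; they may change between releases. The names `PANES` and `open_command` are hypothetical.

```python
import subprocess
import sys

# Assumption: this URL prefix and these anchors are accepted by your macOS version
BASE_URL = "x-apple.systempreferences:com.apple.preference.security?"
PANES = {
    "screen recording": "Privacy_ScreenCapture",
    "accessibility": "Privacy_Accessibility",
    "speech recognition": "Privacy_SpeechRecognition",
}


def open_command(permission: str) -> list:
    """Hypothetical helper: build the `open` command for one permission pane."""
    return ["open", BASE_URL + PANES[permission.lower()]]


if __name__ == "__main__" and sys.platform == "darwin":
    # Opens the pane only; it does not grant or revoke anything
    subprocess.run(open_command("Screen recording"), check=True)
```

The script only opens the settings pane. You still turn the permission on or off for Claude yourself.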

## Common use cases

Quick entry is designed for moments when you need Claude's help without breaking your flow:

- **Code review**: Share error messages or application windows directly with Claude for debugging assistance.

- **Quick answers**: Get instant assistance from Claude without switching away from your current task.

- **Research and writing**: Capture screenshots while browsing and ask contextual questions.

- **Brainstorming**: Use voice dictation for hands-free ideation while thinking or moving around.

## FAQ

### Do I need to keep Claude Desktop open to use quick entry?

Yes. Claude Desktop needs to be running on your Mac, but it can run in the background. You don't need to have the Claude window visible.
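
If a shortcut doesn't respond, one thing to check is whether the app is running at all. This minimal sketch looks for the process with `pgrep` and, if it isn't found, launches the app in the background with `open -g`. It assumes both the process and the application are named `Claude`; the helper `ensure_running` is hypothetical.

```python
import subprocess
import sys

APP_NAME = "Claude"  # Assumption: process name and application name


def ensure_running(name=APP_NAME, run=subprocess.run):
    """Hypothetical helper: return True if already running, else launch and return False."""
    # pgrep -x matches the exact process name and exits with 0 when it finds one
    if run(["pgrep", "-x", name], capture_output=True).returncode == 0:
        return True
    # -g asks macOS not to bring the app to the foreground; -a names the app
    run(["open", "-g", "-a", name], check=True)
    return False


if __name__ == "__main__" and sys.platform == "darwin":
    print("Already running" if ensure_running() else "Launched in the background")
```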

### Can I use quick entry on Windows?

No. Quick entry is currently available only on macOS. Windows users can still use Claude Desktop, but without the quick entry features.

### Is my voice recorded when I use dictation?

Voice dictation transcribes your speech to text in real time. The transcribed text is sent to Claude as part of your message, just like any other text input.

### Can I disable quick entry after enabling it?

Yes. You can disable quick entry shortcuts at any time in **Settings > Desktop app** (or **Settings > System**, under **This computer**, in the older Settings layout). You can turn off the quick access shortcut, voice shortcut, or both.

### What if the shortcuts conflict with other apps?

You can change the quick access shortcut to Option + Space or to a custom keyboard shortcut that doesn't conflict with your other applications. You can set the voice shortcut to Caps Lock or a custom keyboard shortcut, or disable it.