Microsoft 365 connector security guide

The Microsoft 365 connector is an Anthropic-hosted integration that enables Claude to securely access Microsoft 365 services (Outlook, SharePoint, OneDrive, Teams) through user-delegated permissions. Anthropic has completed Microsoft's publisher verification process, associating our verified Microsoft Partner Network account with these applications to confirm our organizational identity.

The Microsoft 365 connector is available on all Claude plans: Free, Pro, Max, Ultra, Team, and Enterprise.

This guide has a section for each account type: work or school accounts, and personal Microsoft accounts.

Work or school accounts

The connector operates as a secure proxy, and your original Microsoft 365 documents, emails, and files remain in your tenant. The connector retrieves data only on demand, during active queries, and doesn’t cache file content.

For some files and email attachments, Claude can request the original through the connector and save a copy outside Microsoft 365, in the cloud environment or on the computer where Claude is running. This capability is rolling out gradually and isn't available to every organization.

Credentials are encrypted and managed by Anthropic's backend infrastructure. The MCP server itself doesn’t store or manage these credentials. Microsoft's Azure SDK handles the On-Behalf-Of token exchange and per-user token caching for access to the Microsoft Graph API.

Restrict access

The connector provides multiple layers of access control to address your security requirements. For detailed information on administration of the Microsoft 365 connector, see Set up the Microsoft 365 connector.

1. Microsoft Entra tenant requirement

People connecting a work or school account must authenticate with a Microsoft 365 account tied to a Microsoft Entra tenant, on every Claude plan. A Microsoft Entra Global Administrator must complete a one-time consent process before anyone in the tenant can connect. To keep people from approving other apps' access to your Microsoft 365 data themselves, a Global Administrator can choose “Do not allow user consent” under Entra ID > Enterprise apps > Consent and permissions > User consent settings.

2. Organization-level gating (Team and Enterprise plans)

On Team and Enterprise plans, access to the connector requires a two-step approval process. First, Owners must explicitly enable the Microsoft 365 connector in Claude organization settings by navigating to Organization settings > Connectors > Browse connectors > Add "Microsoft 365." Until this approval is granted, team members have no access.

Second, after the Owner enables the connector, a Microsoft Entra Global Administrator must complete individual authentication and grant consent on behalf of the whole organization before any team members can connect.
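
The tenant requirement and the organization-level gating can be read as an ordered set of checks. The sketch below is a simplified model of those rules for troubleshooting, not the connector's actual code. ConnectAttempt, blocking_step, the field names, and the returned messages are all hypothetical.

```python
from dataclasses import dataclass
from typing import Optional

ORG_PLANS = {"team", "enterprise"}  # plans that add the Owner approval step


@dataclass(frozen=True)
class ConnectAttempt:
    """Hypothetical summary of one work or school connection attempt."""
    plan: str
    has_entra_tenant: bool
    admin_consented: bool
    owner_enabled: bool = False  # only checked on Team and Enterprise


def blocking_step(attempt: ConnectAttempt) -> Optional[str]:
    """Return the first unmet requirement, or None if the user can connect."""
    if not attempt.has_entra_tenant:
        return "account is not tied to an Entra tenant"
    if attempt.plan in ORG_PLANS and not attempt.owner_enabled:
        return "Owner has not enabled the connector"
    if not attempt.admin_consented:
        return "Global Administrator has not granted consent"
    return None


print(blocking_step(ConnectAttempt("team", True, admin_consented=True)))
# Owner has not enabled the connector
```

Admin consent is checked on every plan, while the Owner step applies only to Team and Enterprise.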

3. Granular permission revocation

You can turn off the connector entirely in Claude, or disable specific capabilities by revoking permissions in the Microsoft Entra admin center. For example:

| To restrict | Action | Effect |
| --- | --- | --- |
| All access | Disable connector in Claude organization settings | Complete shutdown |
| Read email | Revoke Mail.Read, Mail.ReadBasic, Mail.Read.Shared, Mail.ReadWrite, MailboxFolder.Read, and MailboxItem.Read in Entra | Blocks reading email. Because Mail.ReadWrite also allows reading, this also blocks working with drafts and moving or labeling messages. |
| Send and organize email | Revoke Mail.Send, Mail.ReadWrite, and MailboxSettings.ReadWrite in Entra | Blocks sending and forwarding email, working with drafts, moving or labeling messages, and changing categories, inbox rules, and automatic replies. |
| Read Teams chats | Revoke Chat.Read, Chat.ReadBasic, ChatMember.Read, and ChatMessage.Read in Entra | Blocks reading Teams chats. Channel messages stay readable unless you also revoke ChannelMessage.Read.All. |
| Send Teams messages | Revoke ChatMessage.Send, ChannelMessage.Send, and Chat.Create in Entra | Blocks Claude from sending Teams messages. |
| OneDrive and SharePoint files | Revoke Files.Read, Files.Read.All, Files.ReadWrite.All, and Sites.Read.All in Entra, and any other Files or Sites permission in your grant | Blocks file search, folder search, file reads, and file write tools. Revoking Sites.Read.All alone isn't enough, because Files.Read.All also covers files stored in SharePoint. Email keeps working, and email attachments stay readable with Mail.Read. |

The connector has no separate setting for OneDrive files or SharePoint files, and file search needs permissions that cover both (Files.Read.All, Files.ReadWrite.All, or Sites.Read.All). Running admin consent again restores every permission the connector requests, so afterward you need to revoke any you still want removed. Permissions granted to an individual user survive a tenant-wide revoke: they're listed on the app's User consent tab, and you need Microsoft Graph or PowerShell to remove them.
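
As a minimal sketch of the Microsoft Graph route, the code below builds the requests for finding and removing per-user grants. It relies on Graph's oauth2PermissionGrant resource, where consentType is AllPrincipals for tenant-wide consent and Principal for a single user. It only builds requests and sends nothing. The function names and sample IDs are hypothetical, and it assumes you look up the object ID of each Claude service principal in your own tenant.

```python
from urllib.parse import quote

GRAPH = "https://graph.microsoft.com/v1.0"


def list_grants_url(sp_object_id: str) -> str:
    """URL listing delegated grants held by one service principal.

    Assumption: sp_object_id is the enterprise app's object ID in your
    tenant, not its application (client) ID.
    """
    odata_filter = quote(f"clientId eq '{sp_object_id}'")
    return f"{GRAPH}/oauth2PermissionGrants?$filter={odata_filter}"


def per_user_deletes(grants: list) -> list:
    """Return (method, url) pairs that would remove single-user grants."""
    return [
        ("DELETE", f"{GRAPH}/oauth2PermissionGrants/{grant['id']}")
        for grant in grants
        if grant["consentType"] == "Principal"
    ]


# Hypothetical entries from the response's "value" array.
sample_grants = [
    {"id": "grant-1", "consentType": "AllPrincipals", "scope": "User.Read"},
    {"id": "grant-2", "consentType": "Principal", "scope": "Mail.Read"},
]
print(per_user_deletes(sample_grants))
```

Graph can page list results, so a real script would also follow @odata.nextLink. Review the list before you send any DELETE request.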

Some Microsoft Graph permissions overlap, so each row lists every permission the connector currently requests for that access. Your grant may include others, so check it too.

If your tenant allows user consent, require assignment on both Claude applications so that only an administrator can approve their permissions. Only the people you assign can then use the connector. See Restrict who can use the connector in Set up the Microsoft 365 connector.

Tenant-wide changes apply to everyone in your organization, except people who were granted permissions individually. People can also disable capabilities during a chat by toggling off individual connector tools.
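
Because permissions overlap, it can help to compare a grant against the revocation table after you change it. This sketch takes the permission names from that table and assumes the grant is available as a space-separated scope string. REVOKE_LISTS and remaining_access are hypothetical names, and the check won't flag overlapping mail or chat permissions that the table doesn't list.

```python
# Permission sets copied from the revocation table.
REVOKE_LISTS = {
    "Read email": {
        "Mail.Read", "Mail.ReadBasic", "Mail.Read.Shared",
        "Mail.ReadWrite", "MailboxFolder.Read", "MailboxItem.Read",
    },
    "Send and organize email": {
        "Mail.Send", "Mail.ReadWrite", "MailboxSettings.ReadWrite",
    },
    "Read Teams chats": {
        "Chat.Read", "Chat.ReadBasic", "ChatMember.Read", "ChatMessage.Read",
    },
    "Send Teams messages": {
        "ChatMessage.Send", "ChannelMessage.Send", "Chat.Create",
    },
}


def remaining_access(scope_string: str) -> dict:
    """Map each capability to the granted scopes that still allow it.

    Assumption: scope_string is a space-separated list of permission names.
    """
    granted = set(scope_string.split())
    remaining = {
        name: sorted(granted & scopes) for name, scopes in REVOKE_LISTS.items()
    }
    # For files, any Files or Sites permission counts.
    remaining["OneDrive and SharePoint files"] = sorted(
        scope for scope in granted if scope.startswith(("Files.", "Sites."))
    )
    return {name: scopes for name, scopes in remaining.items() if scopes}


# Sites.Read.All is gone, but Files.Read.All still leaves file access open.
print(remaining_access("User.Read Files.Read.All"))
# {'OneDrive and SharePoint files': ['Files.Read.All']}
```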

4. Microsoft Conditional Access

Your Conditional Access policies apply to the connector, but not always in the way they apply to someone working directly in Microsoft 365. When a member connects, Entra evaluates your policies against their sign-in. Every later request is made by Claude's servers. In our testing, Entra evaluates those requests as coming from Anthropic’s outbound IP addresses. The requests identify the member and carry the device recorded when they connected, not the member’s current device or network. Here's what that means for each kind of policy:

  • Group-based access: Supported. Scope your policy to specific security groups, or set Assignment required on both Claude applications as described in Set up the Microsoft 365 connector.

  • Multi-factor authentication (MFA): Supported. MFA is enforced when the member signs in to connect. If your MFA policy doesn't apply to the connector sign-in (for example, because it targets specific applications or has conditions that can skip MFA there), create a separate policy with no conditions that requires MFA for the two Claude applications.

  • Device compliance: Supported, with a difference in when it's checked. In our testing, the policy is evaluated against the device the member connects from. A device that doesn't meet the policy isn't stopped at the connect screen; instead, its requests fail starting with the first tool call. The connection then carries that device record, and until the member next reconnects, ongoing access is checked against the record rather than the device currently in use. Each member's most recent connection is the one that counts. The record is created only if the member's browser can prove the device to Entra, so a compliant device used with a browser profile that isn't signed in to your organization is treated as not compliant. Members who are blocked (error AADSTS53000) can fix this by reconnecting from a device that meets the policy, in a browser signed in to your organization. Keep the policy assigned to the Claude applications; excluding them removes the check.

  • Location and network restrictions: Not supported. In our testing, the server-side requests always appear to come from Anthropic's IP ranges, wherever the member is, so a policy that limits sign-ins to your network or VPN blocks the connector for every member. The same applies to sign-in frequency policies. Learn how to exclude Anthropic's IP ranges in Set up the Microsoft 365 connector.
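
The separate MFA policy described above could look roughly like the following request body for Microsoft Graph's conditional access policy endpoint (POST /identity/conditionalAccess/policies). This is a sketch: the function name, display name, and application IDs are placeholders, and starting in report-only mode is a suggested precaution rather than a requirement from this guide.

```python
import json


def mfa_policy(app_ids: list) -> dict:
    """Policy body that requires MFA for the given apps, for all users."""
    return {
        "displayName": "Require MFA for Claude apps",  # hypothetical name
        # Report-only first; switch to "enabled" after reviewing sign-in logs.
        "state": "enabledForReportingButNotEnforced",
        "conditions": {
            "clientAppTypes": ["all"],
            "users": {"includeUsers": ["All"]},
            "applications": {"includeApplications": list(app_ids)},
            # No location, platform, or risk conditions that could skip MFA.
        },
        # With a single control, the operator value has no effect.
        "grantControls": {"operator": "OR", "builtInControls": ["mfa"]},
    }


# Placeholders: use the application IDs shown in your tenant.
policy = mfa_policy(["<claude-app-id-1>", "<claude-app-id-2>"])
print(json.dumps(policy, indent=2))
```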

Warning: Don't work around blocks by changing a device policy so that either a compliant device or multi-factor authentication satisfies it. In our testing, the MFA proof carries through the stored connection just as the device record does, so the policy can end up satisfied for every member and the device requirement is no longer reliably enforced.
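
A small model shows why the "device or MFA" form is unreliable. It assumes, per the testing described above, that later requests are judged against what was recorded at connect time. StoredConnection and grant_satisfied are hypothetical names, and this is not how Entra is implemented.

```python
from dataclasses import dataclass


@dataclass(frozen=True)
class StoredConnection:
    """Hypothetical record of what was proven when the member connected."""
    device_compliant: bool
    mfa_satisfied: bool


def grant_satisfied(conn: StoredConnection, controls: list, operator: str) -> bool:
    """Evaluate grant controls against the stored record, not the live device."""
    proven = {
        "compliantDevice": conn.device_compliant,
        "mfa": conn.mfa_satisfied,
    }
    checks = [proven[control] for control in controls]
    return any(checks) if operator == "OR" else all(checks)


# A member connects from an unmanaged laptop but completes MFA.
unmanaged = StoredConnection(device_compliant=False, mfa_satisfied=True)
print(grant_satisfied(unmanaged, ["compliantDevice"], "OR"))         # False
print(grant_satisfied(unmanaged, ["compliantDevice", "mfa"], "OR"))  # True
```

Once MFA is an alternative, anyone who passed MFA at connect time satisfies the policy, whatever device they used.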

To stop members from connecting a work Microsoft 365 account to a Claude account outside your organization, turn on Restrict verified-domain connectors to your enterprise.

5. User-level permissions

  • The Microsoft 365 connector uses delegated permissions.

  • Users can access only the Microsoft 365 data they already have permission for.

  • SharePoint search uses the Sites.Read.All and Files.Read.All permissions. Site-specific permissioning (using *.Selected permissions) is not supported because the underlying search is tenant-wide.

  • Users cannot bypass SharePoint sharing settings or folder permissions.

  • Users can't access other users' private files or emails. Users can search shared mailboxes they've been granted delegate access to in Microsoft 365, including full access and folder-level delegation. Shared mailbox access remains read-only, via the Mail.Read.Shared permission. Email search doesn't reach a user's separate Online Archive (In-Place Archive) mailbox.

  • Delegated permissions mean Claude acts with the user's own access. The connector doesn't evaluate your Microsoft Purview data loss prevention (DLP) policies itself.

6. Token management

  • Refresh tokens expire after 90 days of inactivity by default, requiring re-authentication. This can be customized in Microsoft Entra ID using a token lifetime policy.

  • Access tokens typically expire within 60-90 minutes per Microsoft Entra ID defaults and are automatically refreshed.

  • Admins or users can revoke access anytime via Microsoft Entra ID.

  • The Microsoft 365 Connector doesn’t see or store passwords.
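
The token rules above can be sketched as a simple decision. The 90-day limit comes from this list; next_action and its parameters are names for illustration.

```python
from datetime import datetime, timedelta, timezone

REFRESH_INACTIVITY_LIMIT = timedelta(days=90)


def next_action(now, access_expires_at, refresh_last_used):
    """Return "use", "refresh", or "reauthenticate" (hypothetical helper)."""
    if now < access_expires_at:
        return "use"  # cached access token is still valid
    if now - refresh_last_used > REFRESH_INACTIVITY_LIMIT:
        return "reauthenticate"  # refresh token can no longer be redeemed
    return "refresh"


now = datetime(2026, 1, 1, 12, 0, tzinfo=timezone.utc)
print(next_action(now, now - timedelta(hours=1), now - timedelta(days=91)))
# reauthenticate
```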

7. Sensitivity labels (Enterprise plans)

Owners and Primary Owners can connect a Microsoft Entra tenant and choose Microsoft Purview sensitivity labels to block. The connector then checks SharePoint and OneDrive files, email, and email attachments before it gives Claude the content:

  • Read and change: the connector refuses a file or email with a blocked label, and one whose label it can't determine. It refuses to replace the content of a file when Microsoft reports any label.

  • Search: results leave out blocked items only when Microsoft's search index holds the label. Until then, a search can return a blocked file's name, or a blocked email's subject, sender, recipients, and date.

  • Lists: mail folder lists leave out blocked email, and email whose label the connector can't determine. SharePoint and OneDrive folder lists still show a blocked file's name, size, modified time, and link.

  • Where the check runs: for a SharePoint or OneDrive file, the connector reads the label before it downloads the file. Microsoft's search results can include a short excerpt of a file. The connector removes it before Claude sees it. For an email or an attachment, the connector's server retrieves the item to read its label, then withholds it from Claude if it's blocked or its label can't be determined.

  • Scope: labels are blocked for everyone who connects with a work or school account from the tenant. They aren't blocked for people who connect from another tenant or with a personal account.

  • Not checked and not blocked: file types other than Office, PDF, and MP4 (such as text files, images, and archives), image and text attachments on email that isn't blocked, calendar events, Teams messages, meeting transcripts, SharePoint pages and lists, files inside a folder that Claude moves, copies, or deletes, quoted text in replies, and content Claude creates.
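
For SharePoint and OneDrive files, the read and replace rules above can be modeled as follows. This is a simplified sketch, not the connector's implementation. The function names are hypothetical, the extension list is an assumed stand-in for "Office, PDF, and MP4", and None represents a label that couldn't be determined.

```python
from pathlib import PurePath
from typing import Optional, Set

# Assumption: an illustrative, incomplete list of checked file types.
CHECKED_EXTENSIONS = {
    ".doc", ".docx", ".xls", ".xlsx", ".ppt", ".pptx", ".pdf", ".mp4",
}


def is_checked(filename: str) -> bool:
    """True if the file type is subject to label checks."""
    return PurePath(filename).suffix.lower() in CHECKED_EXTENSIONS


def allow_read(filename: str, labels: Optional[Set[str]], blocked: Set[str]) -> bool:
    """Refuse blocked or undetermined labels; other file types pass unchecked."""
    if not is_checked(filename):
        return True
    if labels is None:  # label couldn't be determined, so fail closed
        return False
    return not (labels & blocked)


def allow_replace(filename: str, labels: Optional[Set[str]]) -> bool:
    """Refuse to replace content if any label is reported, blocked or not."""
    if not is_checked(filename):
        return True
    return labels is not None and not labels


blocked_labels = {"Highly Confidential"}  # hypothetical label name
print(allow_read("plan.docx", {"General"}, blocked_labels))  # True
print(allow_replace("plan.docx", {"General"}))               # False
```

Replacing content is stricter than reading it: a file with an unblocked label can be read but not overwritten.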

Security architecture summary

Authentication flow

  • OAuth 2.0 On-Behalf-Of (OBO): Industry-standard delegated authentication

  • PKCE protection: Public client uses Proof Key for Code Exchange to prevent authorization code interception

  • Two-stage token exchange: User authenticates to obtain access token for MCP server, then MCP server exchanges it for Graph API access using OBO flow with confidential client credentials. In this flow, not even the user or their Claude client has access to the OBO tokens. Only the MCP server can access and use tokens with access to the user’s data via the Microsoft Graph API.

  • No credential storage: Users never share Microsoft passwords with Anthropic

  • Encrypted token storage: Access and refresh tokens are encrypted while cached by the Claude backend
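
The two protocol pieces named above are sketched here at the wire level: the PKCE S256 challenge from RFC 7636 and the form body of a Microsoft identity platform OBO token request. The connector relies on Microsoft's Azure SDK for the exchange, so this only illustrates the protocol. The function names are hypothetical, and the client secret and the .default scope are assumptions (a confidential client can also authenticate with a certificate).

```python
import base64
import hashlib
import secrets
from urllib.parse import urlencode


def pkce_challenge(verifier: str) -> str:
    """S256 challenge: unpadded base64url of SHA-256(verifier)."""
    digest = hashlib.sha256(verifier.encode("ascii")).digest()
    return base64.urlsafe_b64encode(digest).rstrip(b"=").decode("ascii")


def new_pkce_pair() -> tuple:
    """Stage 1: send the challenge first, then the verifier with the code."""
    verifier = secrets.token_urlsafe(32)  # 43 characters, the RFC minimum
    return verifier, pkce_challenge(verifier)


def obo_request(tenant_id, client_id, client_secret, user_token) -> tuple:
    """Stage 2: URL and form body that trade the user's token for a Graph token."""
    url = f"https://login.microsoftonline.com/{tenant_id}/oauth2/v2.0/token"
    body = urlencode({
        "grant_type": "urn:ietf:params:oauth:grant-type:jwt-bearer",
        "client_id": client_id,
        "client_secret": client_secret,  # assumption: secret, not certificate
        "assertion": user_token,         # token issued for the server itself
        "scope": "https://graph.microsoft.com/.default",  # assumption
        "requested_token_use": "on_behalf_of",
    })
    return url, body
```

An intercepted authorization code is useless without the verifier, and a token issued for the server can't be exchanged for Graph access without the server's confidential credential.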

Data flow

  • Documents and other content are retrieved only during active queries.

  • Tool call results from the connector are retained when they're part of a stored chat.

  • The user who made the request in the chat can see both the tool call results and Claude’s response that incorporates the data.

  • Other users the chat is shared with can see only Claude’s response, not the tool call results themselves. Members of your organization may also be able to open Microsoft 365 files that Claude gave you in the chat.

  • Each request creates a fresh data flow that is cleaned up after the response is returned. This cleanup doesn't remove a copy of a file that Claude has saved.

  • A saved copy is outside Microsoft 365. Changing a DLP policy, a retention policy, or someone's access in Microsoft 365, or deleting the file there, doesn't change the copy.

  • If your organization uses inference hooks, a hook sees a saved file's name and path, not its contents. It can then see text Claude reads from the file.

  • Claude can save a copy even when the "File downloads from connectors" setting is off.

  • Cowork in the cloud is off by default on Enterprise plans. With it off, Claude can still save a copy in another cloud environment or on the computer where Claude is running.

Multi-tenant isolation

  • The connector uses Microsoft Entra's multi-tenant (common) configuration, so it accepts sign-ins from any tenant while keeping tenants separate from each other.

  • Isolation is cryptographically enforced through digitally signed access tokens that bind each user to their organization’s tenant.
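
One common way to carry that binding into a server's own state is to key cached tokens by both tenant and user. The sketch below illustrates the idea with the tid (tenant ID) and oid (user object ID) claims from Entra tokens. PartitionedTokenCache is hypothetical, it omits encryption and expiry, and it isn't a description of the connector's cache.

```python
from typing import Dict, Optional, Tuple


class PartitionedTokenCache:
    """Hypothetical in-memory cache partitioned by (tenant, user)."""

    def __init__(self) -> None:
        self._tokens: Dict[Tuple[str, str], str] = {}

    @staticmethod
    def _key(claims: dict) -> Tuple[str, str]:
        # Assumption: claims come from a token whose signature was verified.
        return claims["tid"], claims["oid"]

    def put(self, claims: dict, token: str) -> None:
        self._tokens[self._key(claims)] = token

    def get(self, claims: dict) -> Optional[str]:
        return self._tokens.get(self._key(claims))


cache = PartitionedTokenCache()
cache.put({"tid": "tenant-a", "oid": "user-1"}, "graph-token-a")
print(cache.get({"tid": "tenant-b", "oid": "user-1"}))  # None
```

Because the key is derived from signed claims, a caller can't reach another tenant's entry without forging a token.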

Available capabilities

Read and search tools

The Required permission columns in the tables below show the main permissions each tool uses. Tools that work with dates or times also use MailboxSettings.Read, when granted, for the user's time zone. Admin consent grants every permission in the Permissions list below, so use that list for a permissions request.

The connector provides read-only access through these tools:

| Tool | Description | Required permission |
| --- | --- | --- |
| sharepoint_search | Search SharePoint documents and pages | Files.Read.All, Sites.Read.All |
| sharepoint_folder_search | Find SharePoint folders by name | Files.Read.All, Sites.Read.All |
| outlook_email_search | Search email with sender/date filters | Mail.Read (Mail.Read.Shared for shared mailboxes) |
| outlook_calendar_search | Search calendar events | Calendars.Read (Calendars.Read.Shared for shared calendars) |
| find_meeting_availability | Find available meeting times | Calendars.Read.Shared |
| outlook_find_available_time | Find open times for a meeting with other people | Calendars.Read.Shared |
| chat_message_search | Search Teams chat and channel messages | Chat.Read, ChannelMessage.Read.All |
| teams_list_chats | List the user's Teams chats | Chat.Read |
| teams_list_teams | List the teams the user belongs to | Team.ReadBasic.All |
| teams_list_channels | List the channels in a team | Channel.ReadBasic.All |
| teams_list_channel_messages | Read messages in a Teams channel | ChannelMessage.Read.All |
| search_people | Find people by name or email address | People.Read |
| get_me | Read the signed-in user's own profile | User.Read |
| get_granted_scopes | List the Microsoft Graph permissions the connector has for the signed-in user | None |
| read_resource | Read files, SharePoint pages, emails, calendar events, Teams messages, or meeting transcripts by URI | Depends on what it reads |

The permission read_resource needs depends on what it reads:

  • Files: Files.Read.All

  • SharePoint pages: Sites.Read.All

  • Email: Mail.Read (Mail.Read.Shared for shared mailboxes)

  • Calendar events: Calendars.Read (Calendars.Read.Shared for shared calendars)

  • Teams chats: Chat.Read

  • Teams channels: ChannelMessage.Read.All

  • Meeting transcripts: OnlineMeetings.Read and OnlineMeetingTranscript.Read.All
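
The read_resource list above can be turned into a quick check against the permissions a user actually has, for example those reported by get_granted_scopes. The permission names come from this list; the resource keys and missing_scopes are hypothetical, and the sketch assumes you have the granted permissions as a list of names.

```python
# Main permissions per resource type; the keys are hypothetical labels.
READ_REQUIREMENTS = {
    "file": {"Files.Read.All"},
    "sharepoint_page": {"Sites.Read.All"},
    "email": {"Mail.Read"},
    "shared_email": {"Mail.Read.Shared"},
    "event": {"Calendars.Read"},
    "shared_event": {"Calendars.Read.Shared"},
    "teams_chat": {"Chat.Read"},
    "teams_channel": {"ChannelMessage.Read.All"},
    "transcript": {"OnlineMeetings.Read", "OnlineMeetingTranscript.Read.All"},
}


def missing_scopes(resource_type: str, granted: list) -> list:
    """List the main permissions not granted for this resource type.

    Overlaps are ignored: a broader scope such as Mail.ReadWrite can still
    allow reading even when Mail.Read is reported as missing.
    """
    return sorted(READ_REQUIREMENTS[resource_type] - set(granted))


print(missing_scopes("transcript", ["OnlineMeetings.Read"]))
# ['OnlineMeetingTranscript.Read.All']
```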

Write tools

| Tool | Description | Required permission |
| --- | --- | --- |
| outlook_send_mail | Send an email as the user | Mail.Send |
| outlook_forward_mail | Forward an existing message | Mail.Send |
| outlook_send_draft | Send an existing draft | Mail.Send |
| outlook_trash_thread | Move a conversation to Deleted Items | Mail.ReadWrite |
| outlook_untrash_thread | Restore a conversation from Deleted Items | Mail.ReadWrite |
| outlook_batch_delete_messages | Move multiple messages to Deleted Items | Mail.ReadWrite |
| outlook_create_draft | Create a draft email | Mail.ReadWrite |
| outlook_create_reply_draft | Create a reply draft on a message | Mail.ReadWrite |
| outlook_create_reply_all_draft | Create a reply-all draft on a message | Mail.ReadWrite |
| outlook_update_draft | Update an existing draft | Mail.ReadWrite |
| outlook_delete_draft | Move a draft to Deleted Items | Mail.ReadWrite |
| outlook_create_label | Create a category in the master list | MailboxSettings.ReadWrite |
| outlook_update_label | Rename or recolor a category | MailboxSettings.ReadWrite |
| outlook_delete_label | Remove a category from the master list | MailboxSettings.ReadWrite |
| outlook_modify_labels | Add/remove categories on one message | Mail.ReadWrite |
| outlook_modify_thread_labels | Add/remove categories across a thread | Mail.ReadWrite |
| outlook_batch_modify_labels | Add/remove categories on multiple messages | Mail.ReadWrite |
| outlook_create_event | Create a calendar event | Calendars.ReadWrite |
| outlook_update_event | Update an existing event | Calendars.ReadWrite |
| outlook_delete_event | Delete a calendar event | Calendars.ReadWrite |
| outlook_respond_to_event | Accept, decline, or tentatively accept an invitation | Calendars.ReadWrite |
| outlook_set_vacation | Set the automatic-reply (out-of-office) message | MailboxSettings.ReadWrite |
| outlook_create_filter | Create an inbox rule | MailboxSettings.ReadWrite |
| outlook_delete_filter | Delete an inbox rule | MailboxSettings.ReadWrite |
| sharepoint_upload_file | Create a new file in a library or folder | Files.ReadWrite.All |
| sharepoint_update_file | Replace an existing file's content | Files.ReadWrite.All |
| sharepoint_create_folder | Create a new folder | Files.ReadWrite.All |
| sharepoint_rename_item | Rename a file or folder | Files.ReadWrite.All |
| sharepoint_move_item | Move a file or folder | Files.ReadWrite.All |
| sharepoint_copy_item | Copy a file or folder | Files.ReadWrite.All |
| sharepoint_delete_item | Delete a file or folder (to recycle bin) | Files.ReadWrite.All |
| teams_send_chat_message | Send a message in an existing Teams chat | ChatMessage.Send |
| teams_send_channel_message | Post or reply in a Teams channel | ChannelMessage.Send |
| teams_reply_channel_message | Reply in a Teams channel thread | ChannelMessage.Send |
| teams_create_chat | Start a new Teams chat | Chat.Create |

Note: The sharepoint_* file tools also work in OneDrive, wherever the user already has edit access. OneDrive for Business stores files in a SharePoint library, so the same tools cover both. sharepoint_delete_item moves the file or folder, including its contents, to the recycle bin. It doesn’t delete it permanently.

Note: On Team and Enterprise plans, users can't choose Always allow for the following tools, unless an admin has set that tool to Always allow on or after November 9, 2026:

  • outlook_send_mail

  • outlook_forward_mail

  • outlook_send_draft

  • outlook_create_event

  • outlook_update_event

  • outlook_delete_event

  • outlook_respond_to_event

  • outlook_set_vacation

  • teams_send_chat_message

  • teams_send_channel_message

  • teams_reply_channel_message

This limit doesn't apply to organizations that added the Microsoft 365 connector for the first time after November 9, 2026. There, admins can set each of these tools to Always allow, Always ask (previously Needs approval), or Blocked, as for any other write tool. Removing the connector and adding it again usually keeps the organization's original install date, so it usually doesn't change whether the limit applies.

Admins in other organizations who see a notice about these tools can set them to Always allow now in Review write tools, in Review tool restrictions, or on the Tools tab. The limit ends right away for each tool an admin sets to Always allow, and users can then choose Always allow for it. If a user chose Always allow for that tool in the past, that earlier choice can take effect right away, so Claude can stop asking them. Claude asks everyone else by default until they choose Always allow.

If the organization has more than one Microsoft 365 connector, the tool's setting must be saved on each one. An Always allow setting saved before November 9, 2026 doesn't end the limit until an admin saves it again. For tools that are still under the limit, users must approve each use until the limit is removed on or after December 9, 2026. Any of these tools an admin hasn't set by then will change to Always ask, unless the whole connector is set to Blocked.

Organizations that have enabled HIPAA aren't part of these changes to default blocks and limits: they don't get a notice, and neither setting Always allow nor adding the connector for the first time ends this limit.

In Cowork, users can choose Always allow only when the organization setting Allow “Always allow” for connector tools is on.

Changes an admin saves apply right away. A tool set to Always allow turns on right away if it was blocked by default. With Always allow, Claude may use a tool without asking anyone first, including in “Automatically approve” mode and in some scheduled tasks, such as a cloud scheduled task set to “Automatically approve” or a Claude Code routine. Scheduled tasks in the cloud may wait for approval or finish without tools on Always ask.

On Free, Pro, Max, and Ultra plans, users can choose Always allow for these tools.
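
These conditions can be condensed into one check for whether a user can choose Always allow for one of the listed tools while the limit is still in place. This is one reading of the rules, not product code. The function and parameter names are hypothetical.

```python
from datetime import date

CUTOFF = date(2026, 11, 9)
ORG_PLANS = {"team", "enterprise"}


def user_can_always_allow(plan, saves, hipaa=False,
                          in_cowork=False, cowork_setting_on=False):
    """Hypothetical check for one limited tool, before the limit is removed.

    saves has one entry per Microsoft 365 connector: the date an admin last
    saved Always allow for the tool, or None if it isn't set that way.
    """
    if plan not in ORG_PLANS:
        return True  # Free, Pro, Max, and Ultra have no limit
    if hipaa:
        return False  # an admin save doesn't end the limit
    if in_cowork and not cowork_setting_on:
        return False
    # Every connector needs a save made on or after the cutoff.
    return bool(saves) and all(s is not None and s >= CUTOFF for s in saves)


# Two connectors, but the second was last saved before the cutoff.
print(user_can_always_allow("team", [date(2026, 11, 10), date(2026, 10, 1)]))
# False
```

Organizations that first added the connector after the cutoff need no separate branch here, because any save they make is also after the cutoff.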

When an organization enables write tools, the connector also exposes tools for sending and organizing email, managing drafts and calendar events, updating mailbox settings, creating and updating files in OneDrive and SharePoint, and sending Teams messages. In organizations that added the connector before the Teams write tools launched in September 2026, admins can set each Teams write tool individually under “Microsoft 365” in Organization settings > Connectors. If a Teams write tool is blocked by default, setting the connector's default restriction to No restriction doesn't turn it on. Claude can send messages in Teams but can't change Teams settings, memberships, or permissions.

Write tools include the following built-in safeguards:

Attribution. Emails Claude sends include an attribution header identifying them as agent-initiated. File writes, calendar writes, and Teams messages aren't currently tagged.

Rate limits. Per-user limits apply to writes, sends, and recipients.

Attachment restriction. No write tool supports attachments: sending, forwarding, and drafting all reject messages with attachments.

Blocked by default until at least December 9, 2026. Organizations that used the connector before write tools or the Teams write tools launched have some write tools blocked by default. Admins can choose a setting for each of these tools now in Organization settings > Connectors.

On or after December 9, 2026, any of these tools that an admin hasn't changed will be set to Always ask, unless the whole connector is set to Blocked. If one of these tools is among the 11 Outlook, Calendar, and Teams tools with a limit that Anthropic will remove on or after that date, admins can set it to Always allow now. It turns on right away.

Once that setting is saved on each of the organization's Microsoft 365 connectors, the limit ends for that tool, and members can choose Always allow for it. Claude may then use the tool without asking anyone first, including in “Automatically approve” mode and in some scheduled tasks, such as a cloud scheduled task set to “Automatically approve” or a Claude Code routine. Scheduled tasks in the cloud may wait for approval or finish without tools on Always ask. Organizations that have enabled HIPAA aren't part of these changes to default blocks and limits.

Confirmation required. In chat and Cowork, outside "Automatically approve" and "Skip all approvals" modes, Claude asks the user to confirm before it sends or forwards an email; sends a Teams message; creates, changes, deletes, or responds to a calendar event; or sets an automatic reply. In "Automatically approve" mode, these actions can run without asking the user, unless an automated check flags them as risky or the user’s organization requires approval. The check can miss risky actions. To approve these actions themselves, users can switch to Manual or set the tool's permission to "Always ask" if that option is available.

On Team and Enterprise plans, users can't choose Always allow for these tools unless an admin has set that tool to Always allow on or after November 9, 2026. Otherwise, the user confirms each use. The exception is organizations that added the Microsoft 365 connector for the first time after November 9, 2026. There, admins can set each of these tools to Always allow, Always ask, or Blocked, and when an admin sets a tool to Always allow, each user can choose Always allow for it.

In Cowork, users can choose Always allow for these tools only when the organization setting Allow “Always allow” for connector tools is on. Removing the connector and adding it again usually keeps the organization's original install date, so it usually doesn't change whether the limit applies. In other organizations, admins who see a notice about these tools can set them to Always allow now. The limit ends right away for each tool an admin sets to Always allow, and each user can then choose Always allow for it.

If a user chose Always allow for that tool in the past, that earlier choice can take effect right away, so Claude can stop asking them. If the organization has more than one Microsoft 365 connector, the tool's setting must be saved on each one. For tools that are still under the limit, users must confirm each use until the limit is removed on or after December 9, 2026.

With Always allow, Claude may use a tool without asking anyone first, including in “Automatically approve” mode and in some scheduled tasks, such as a cloud scheduled task set to “Automatically approve” or a Claude Code routine. On Free, Pro, Max, and Ultra plans, outside "Automatically approve" mode, Claude asks by default, and each user can choose Always allow for any of these tools. Claude then uses that tool without asking them.

Organizations that have enabled HIPAA aren't part of these changes to default blocks and limits.
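
For a write tool that is blocked by default, the change planned for on or after December 9, 2026 can be summarized as below. This sketch is one interpretation of the safeguards above. The function and parameter names are hypothetical, and change_applied stands in for the exact date, which isn't fixed.

```python
from typing import Optional


def default_blocked_tool_setting(admin_setting: Optional[str],
                                 change_applied: bool,
                                 connector_blocked: bool = False,
                                 hipaa: bool = False) -> str:
    """Hypothetical: setting for a write tool that started blocked by default."""
    if admin_setting is not None:
        return admin_setting  # an admin's explicit choice is left alone
    if not change_applied or connector_blocked or hipaa:
        return "Blocked"  # the default block stays in place
    return "Always ask"


print(default_blocked_tool_setting(None, change_applied=True))  # Always ask
```

In this reading, an admin who wants a tool to stay off should set it to Blocked explicitly rather than rely on the default.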

Permissions list

Basic permissions

  • User.Read - Sign in and read user profile (basic requirement)

  • openid - Sign in with organizational account

  • offline_access - Maintain access to data

  • email - View email address

  • profile - View basic profile information

Mail permissions

Calendar permissions

User directory

Chat permissions

Channel permissions

Meeting permissions

Files permissions

Sites permissions

Write permissions

Requested as part of the updated consent set; used only when write tools are enabled:

Sensitivity label setup

Connecting a tenant for sensitivity labels is a separate sign-in for a Microsoft Entra administrator. It uses openid, profile, User.Read, and SensitivityLabel.Read, to check the administrator's role and read the tenant's list of labels. It doesn't read files or email. The connector's own label checks need no permissions beyond the ones in this list.

Current limitations

  • Teams write access is limited to messaging: Claude can send a chat message, post or reply in a channel, or start a new chat, but can't modify Teams settings, memberships, or permissions. All write tools require an admin to enable them.

  • User-level access only: Access with service principal authentication is not supported.

  • Online Archive mailboxes aren't searched: email search covers each user's primary mailbox, including its Archive folder, and any shared mailboxes they can access. It doesn't cover the separate Online Archive mailbox (also called the In-Place Archive), so messages that a retention policy has moved there won't appear in results.

Frequently asked questions

Can we test with a small pilot group before enterprise-wide rollout?

Yes. The recommended approach is to use app assignment to restrict who can use the connector:

  • Enable the connector (Team and Enterprise Owners enable it in organization settings; individual plan users can connect directly).

  • Have a Microsoft Entra Global Administrator complete the admin consent setup.

  • Use Microsoft Entra enterprise app assignment to restrict access to specific users or groups (e.g., require assignment on both Claude applications and assign only "IT Security Test Group").

  • Add groups progressively for a gradual deployment.
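
The assignment step can also be scripted with Microsoft Graph. This sketch only builds the requests: one that sets appRoleAssignmentRequired on a service principal and one that assigns a group to it. The function name and IDs are placeholders, and using the all-zero default app role ID assumes the application declares no app roles of its own.

```python
GRAPH = "https://graph.microsoft.com/v1.0"
# Assumption: the app defines no roles, so the default role ID applies.
DEFAULT_APP_ROLE = "00000000-0000-0000-0000-000000000000"


def pilot_requests(sp_object_ids: list, group_id: str) -> list:
    """Return (method, url, body) tuples restricting each app to one group."""
    requests = []
    for sp_id in sp_object_ids:
        base = f"{GRAPH}/servicePrincipals/{sp_id}"
        # Only assigned users and groups can then use the app.
        requests.append(("PATCH", base, {"appRoleAssignmentRequired": True}))
        requests.append(("POST", f"{base}/appRoleAssignedTo", {
            "principalId": group_id,
            "resourceId": sp_id,
            "appRoleId": DEFAULT_APP_ROLE,
        }))
    return requests


# Placeholders for the two service principals and the pilot group.
plan = pilot_requests(["sp-1", "sp-2"], "pilot-group")
print(len(plan))  # 4
```

To expand the pilot, repeat only the POST request for each additional group.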

How do we ensure no data leakage occurs between our organization and others in the multi-tenant environment?

Multi-tenant isolation keeps each organization's data separate:

  • The server uses the common tenant configuration to accept tokens from any Microsoft Entra ID tenant.

  • Each user's token contains their organization's tenant ID (the tid claim), which is validated.

  • Graph API tokens obtained through OBO are automatically scoped to the user and their tenant.

  • Cross-tenant token access is prevented cryptographically by the design of Microsoft Graph’s OAuth 2.0 implementation.
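
As a rough illustration of tid validation in a multi-tenant service, the sketch below checks that a v2.0 token's issuer matches its own tenant ID. It covers only the claim checks and assumes a JWT library has already verified the signature against Microsoft's published keys. The function name and sample values are hypothetical, and this isn't the connector's validation code.

```python
from typing import Optional, Tuple


def tenant_identity(claims: dict, audience: str, now: int) -> Optional[Tuple[str, str]]:
    """Return (tenant ID, user object ID) if the claims pass, otherwise None.

    Assumption: the signature is already verified and this is a v2.0 token.
    """
    tid, oid = claims.get("tid"), claims.get("oid")
    if not tid or not oid:
        return None
    # The issuer must name the same tenant as the tid claim.
    if claims.get("iss") != f"https://login.microsoftonline.com/{tid}/v2.0":
        return None
    # The token must be meant for this service and not yet expired.
    if claims.get("aud") != audience or claims.get("exp", 0) <= now:
        return None
    return tid, oid


sample_claims = {
    "tid": "tenant-a", "oid": "user-1", "aud": "server-app", "exp": 2000,
    "iss": "https://login.microsoftonline.com/tenant-a/v2.0",
}
print(tenant_identity(sample_claims, "server-app", now=1000))
# ('tenant-a', 'user-1')
```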

What happens if someone tries to connect with a personal Microsoft account?

It depends on which option they choose:

  • Work or school option: Signing in with a personal account gives an authentication error.

  • Personal account option: On Free, Pro, Max, and Ultra plans, people can connect a personal account here. This option isn't shown on Team and Enterprise plans.

Learn more about personal Microsoft accounts.

Do you have audit logging for compliance?

Yes. All Graph API calls made by the connector are logged in your organization's Microsoft 365 audit log, which you can access through the M365 Compliance Center. These logs show the timestamp, user, operation performed, and resource accessed, with retention periods matching your Microsoft 365 audit policy. Additionally, Anthropic logs authentication and tool execution events. Content that label blocking refuses isn't recorded as a separate event in Claude's audit logs. For Enterprise organizations, connecting or disconnecting a Microsoft Entra tenant and changing blocked labels are recorded in your organization's audit logs.
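
To isolate connector activity in an audit log export, you might filter records by application ID. This sketch assumes a CSV export with an AuditData column of JSON and the field names CreationTime, UserId, Operation, and ObjectId. Because the field that holds the app ID can differ by workload, it matches the ID anywhere in the record. The function name and sample data are hypothetical, so check them against your own export.

```python
import csv
import json


def connector_events(csv_lines, app_ids) -> list:
    """Summarize audit records that mention any of the given app IDs."""
    wanted = [app_id.lower() for app_id in app_ids]
    events = []
    for row in csv.DictReader(csv_lines):
        raw = row["AuditData"]  # assumption: JSON text in this column
        if any(app_id in raw.lower() for app_id in wanted):
            data = json.loads(raw)
            events.append({
                "time": data.get("CreationTime"),
                "user": data.get("UserId"),
                "operation": data.get("Operation"),
                "resource": data.get("ObjectId"),
            })
    return events


# Hypothetical two-record export; an open file object works the same way.
sample_export = [
    "AuditData",
    '"{""AppId"": ""app-1"", ""Operation"": ""FileAccessed""}"',
    '"{""AppId"": ""other"", ""Operation"": ""FileDeleted""}"',
]
print([e["operation"] for e in connector_events(sample_export, ["APP-1"])])
# ['FileAccessed']
```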

Can we revoke access if we discover unauthorized usage?

Yes. You can revoke access at several levels:

  • Individual: Users disconnect via Customize > Connectors.

  • Admin-level: On Team and Enterprise plans, Owners disable the connector in Claude organization settings (affects all team members).

  • Permission-level: Revoke specific permissions in the Microsoft Entra admin center.

  • Tenant-level: Revoke all permissions in the Microsoft Entra admin center.
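
The permission-level and tenant-level options have a Microsoft Graph counterpart: update the scope string on an oauth2PermissionGrant, or delete the grant. The sketch below builds that request without sending it. The function name and sample grant are hypothetical, and it assumes you've already retrieved the grant you want to change.

```python
GRAPH = "https://graph.microsoft.com/v1.0"


def revoke_request(grant: dict, to_revoke) -> tuple:
    """Return (method, url, body) that removes scopes from one grant."""
    revoked = set(to_revoke)
    remaining = [s for s in grant["scope"].split() if s not in revoked]
    url = f"{GRAPH}/oauth2PermissionGrants/{grant['id']}"
    if not remaining:
        return "DELETE", url, None  # nothing left, so remove the whole grant
    # PATCH replaces the scope string, so send every scope you want to keep.
    return "PATCH", url, {"scope": " ".join(remaining)}


grant = {"id": "grant-1", "scope": "User.Read Mail.Read Mail.Send"}  # hypothetical
print(revoke_request(grant, ["Mail.Send"])[2])
# {'scope': 'User.Read Mail.Read'}
```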


Personal Microsoft accounts

On Free, Pro, Max, and Ultra plans, people can connect a personal Microsoft account, such as an Outlook.com, Hotmail, Live, or MSN account. This option isn't shown on Team and Enterprise plans. Learn more in Connect to Microsoft 365.

  • Separate applications: Personal accounts use their own Microsoft applications, which accept only personal accounts. Your tenant's applications and consent aren't involved.

  • Consent: Each person consents for their own account. There's no admin step, and Microsoft Entra controls such as Conditional Access and app assignment don't apply.

  • Tools: Personal accounts get the tools in Available capabilities, except the Teams tools, chat_message_search, find_meeting_availability, outlook_find_available_time, outlook_create_filter, outlook_delete_filter, and outlook_set_vacation. read_resource can't read Teams content, SharePoint sites or pages, or meeting transcripts. The sharepoint_* tools work on the person's own OneDrive, including shared items they've added to it, and don't use Sites.Read.All.

  • Write tools: There's no admin setting, so write tools are available once connected. Attribution, rate limits, and the attachment restriction still apply. The "Always allow" limits in Available capabilities don't apply to personal accounts.

  • Permissions: Personal accounts request these Microsoft Graph permissions: User.Read, offline_access, Mail.Read, Mail.ReadWrite, Mail.Send, MailboxSettings.Read, MailboxSettings.ReadWrite, Calendars.Read, Calendars.ReadWrite, Files.Read.All, Files.ReadWrite.All, and People.Read. Sign-in also requests openid and email, so Claude receives the account's email address.

  • Terms: On Free, Pro, Max, and Ultra plans, this connection falls under Anthropic's Consumer Terms of Service and Privacy Policy.

  • Access removal: People disconnect in Customize > Connectors and can remove the permission in their Microsoft account.

  • Data handling: The connector retrieves data on demand and doesn't cache file content. For some files and email attachments, Claude can request the original through the connector and save a copy outside Microsoft 365, in the cloud environment or on the computer where Claude is running. This is rolling out gradually and isn't available to everyone. Your original email and files stay in your Microsoft account, but content Claude retrieves becomes part of your chat. Credentials are encrypted and managed by Anthropic's backend infrastructure, and the connector doesn’t see or store passwords. Tool call results in stored chats are retained.
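
The tool exclusions for personal accounts can be expressed as a small filter. The excluded tool names come from the Tools item above; personal_account_tools is a hypothetical helper, and it assumes "the Teams tools" means every tool whose name starts with teams_.

```python
# Tools named individually as unavailable for personal accounts.
EXCLUDED = {
    "chat_message_search",
    "find_meeting_availability",
    "outlook_find_available_time",
    "outlook_create_filter",
    "outlook_delete_filter",
    "outlook_set_vacation",
}


def personal_account_tools(all_tools: list) -> list:
    """Keep the tools a personal account gets, preserving their order."""
    return [
        tool for tool in all_tools
        # Assumption: Teams tools share the "teams_" prefix.
        if tool not in EXCLUDED and not tool.startswith("teams_")
    ]


print(personal_account_tools(
    ["outlook_send_mail", "teams_list_chats", "outlook_set_vacation"]))
# ['outlook_send_mail']
```

Some tools that pass the filter, such as read_resource and the sharepoint_* tools, still have the narrower reach described above.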


Certifications

Anthropic has the following certifications and agreements:

  • SOC 2 Type II (annual audit)

  • ISO 27001

  • Data Processing Addendum (DPA), available on Team and Enterprise plans

