# Deploying enterprise-grade MCP servers with desktop extensions

Desktop extensions are installable packages that run Model Context Protocol (MCP) servers locally on your machine. They provide Claude Desktop with secure access to your local resources, internal systems, and personal tools without the complexity of remote infrastructure.
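
To make "runs an MCP server locally" concrete, here is a minimal sketch of how such a server might answer requests, assuming the stdio transport, where each message is one line of JSON-RPC 2.0. The `echo` tool and the `handleLine` helper are hypothetical. The sketch leaves out the initialization handshake, notifications, and the stdin/stdout wiring, which an MCP SDK would normally handle for you.

```typescript
// Minimal JSON-RPC 2.0 request shape, covering only the fields used here.
interface RpcRequest {
  jsonrpc: "2.0";
  id: number | string;
  method: string;
  params?: { name?: string; arguments?: Record<string, unknown> };
}

// Hypothetical tool definition advertised to the client.
const tools = [
  {
    name: "echo",
    description: "Return the supplied text unchanged",
    inputSchema: {
      type: "object",
      properties: { text: { type: "string" } },
      required: ["text"],
    },
  },
];

// Hypothetical helper: takes one request line and returns one response line.
function handleLine(line: string): string {
  const req = JSON.parse(line) as RpcRequest;
  const ok = (result: unknown) =>
    JSON.stringify({ jsonrpc: "2.0", id: req.id, result });
  const fail = (code: number, message: string) =>
    JSON.stringify({ jsonrpc: "2.0", id: req.id, error: { code, message } });

  switch (req.method) {
    case "tools/list":
      return ok({ tools });
    case "tools/call": {
      if (req.params?.name !== "echo") {
        // -32602 is the JSON-RPC code for invalid params.
        return fail(-32602, `Unknown tool: ${req.params?.name}`);
      }
      const text = String(req.params?.arguments?.text ?? "");
      return ok({ content: [{ type: "text", text }] });
    }
    default:
      // -32601 is the JSON-RPC code for method not found.
      return fail(-32601, `Method not found: ${req.method}`);
  }
}
```

Because the messages travel over the process's standard input and output, a server built this way does not need to open a network port.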

With desktop extensions, you can deploy enterprise-grade MCP servers with fine-grained admin controls. This article explains why desktop extensions are valuable for organizations and how to use them effectively.

## Why use desktop extensions?

### Seamless authentication

Desktop extensions run inside your corporate network and use the user’s existing authenticated context, so they need no additional firewall rules or VPN configuration. They reuse existing SSO and browser sessions automatically, so there are no tokens to manage, and credentials stay securely on user devices.
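
One way to picture keeping credentials on the device is the sketch below: the extension attaches the session locally and strips it from any text it returns. The `SessionSource` interface, the cookie-based session, and both helper functions are hypothetical; how a real extension obtains the session depends on your SSO setup.

```typescript
// Hypothetical interface: looks up a session the user already has on this device.
interface SessionSource {
  cookieFor(host: string): string | undefined;
}

// Builds request headers locally, failing if the user is not signed in.
// Assumption: the internal service accepts cookie-based sessions.
function buildHeaders(
  url: string,
  sessions: SessionSource,
): Record<string, string> {
  const { host } = new URL(url);
  const cookie = sessions.cookieFor(host);
  if (!cookie) {
    throw new Error(`No active session for ${host}; sign in first`);
  }
  return { Accept: "application/json", Cookie: cookie };
}

// Replaces exact occurrences of a secret before text is returned as a tool result.
function redact(output: string, secret: string): string {
  if (secret === "") return output;
  return output.split(secret).join("[REDACTED]");
}
```

Looking up the session by host helps avoid sending one system's credentials to another. The redaction step only catches exact matches, so treat it as a safety net rather than the primary control.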

### Access internal resources

Desktop extensions connect to internal wikis, Jira, Confluence, and other systems behind your firewall. They can query private databases and APIs without additional VPN configuration and reach on-premises systems such as SAP, Oracle, and custom applications, all without exposing those resources on public infrastructure.
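
An extension that reaches internal systems might limit itself to a known set of hosts. The following is a minimal sketch, assuming a Node.js version with a global `fetch` (18 or later). The hostnames and function names are hypothetical placeholders.

```typescript
// Hypothetical internal hostnames; replace them with your own systems.
const INTERNAL_HOSTS = new Set(["wiki.corp.example", "jira.corp.example"]);

// Parses the URL and accepts it only if it is HTTPS and on an approved host.
function assertInternal(rawUrl: string): URL {
  const url = new URL(rawUrl);
  if (url.protocol !== "https:") {
    throw new Error(`Refusing non-HTTPS URL: ${url.protocol}`);
  }
  if (!INTERNAL_HOSTS.has(url.hostname)) {
    throw new Error(`Host is not approved: ${url.hostname}`);
  }
  return url;
}

// Fetches a page from the user's machine, which is already inside the network.
async function fetchInternal(rawUrl: string): Promise<string> {
  // redirect: "error" stops a redirect from leading to an unapproved host.
  const res = await fetch(assertInternal(rawUrl), { redirect: "error" });
  if (!res.ok) {
    throw new Error(`Request failed with status ${res.status}`);
  }
  return res.text();
}
```

Comparing the parsed `hostname` instead of a string prefix rejects look-alike URLs such as `https://wiki.corp.example@attacker.example/`.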

### Read and manipulate local resources

Desktop extensions provide access to local resources that remote connectors cannot reach. This includes direct filesystem access for code editing and Git operations, integration with locally installed tools like Docker, IDEs, and databases, control over desktop applications via local APIs, and hardware integration for specialized workflows.
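
Filesystem and Git access of this kind could be scoped to a single workspace folder, as in this sketch using Node.js built-in modules. The function names and the single-root design are assumptions for illustration, and `gitStatus` assumes `git` is on the user's `PATH`.

```typescript
import { execFileSync } from "node:child_process";
import { readFileSync, realpathSync } from "node:fs";
import * as path from "node:path";

// Hypothetical helper: resolves a path and rejects it if it leaves the root.
function resolveInside(root: string, requested: string): string {
  const base = path.resolve(root);
  const target = path.resolve(base, requested);
  const rel = path.relative(base, target);
  if (rel === ".." || rel.startsWith(".." + path.sep) || path.isAbsolute(rel)) {
    throw new Error(`Path is outside the workspace: ${requested}`);
  }
  return target;
}

// Reads a file, checking again after symlinks are resolved.
function readWorkspaceFile(root: string, requested: string): string {
  const realRoot = realpathSync(root);
  const realTarget = realpathSync(resolveInside(realRoot, requested));
  return readFileSync(resolveInside(realRoot, realTarget), "utf8");
}

// Runs Git directly with a fixed argument list, without going through a shell.
function gitStatus(root: string): string {
  return execFileSync("git", ["status", "--short"], {
    cwd: root,
    encoding: "utf8",
  });
}
```

The second check in `readWorkspaceFile` matters because a symlink inside the workspace can point to a file outside it.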

### Instant deployment with minimal infrastructure overhead

Users install desktop extensions with one click in Claude Desktop, with no dependencies to manage. Claude Desktop includes a built-in Node.js runtime, there’s no cloud infrastructure to provision, and updates are distributed directly through the extension marketplace.
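
To show how little packaging a Node.js extension may need, this sketch generates a manifest describing how to launch the server. The field names and version value follow the public extension manifest format. The extension name, author, and entry point are hypothetical.

```typescript
// Hypothetical helper that builds the contents of a manifest.json file.
function buildManifest(extensionName: string, version: string) {
  const entryPoint = "server/index.js"; // Hypothetical entry point.
  return {
    manifest_version: "0.4",
    name: extensionName,
    version,
    description: "Search the internal wiki", // Hypothetical description.
    author: { name: "Example Corp" }, // Hypothetical author.
    server: {
      type: "node",
      entry_point: entryPoint,
      mcp_config: {
        command: "node",
        // ${__dirname} is replaced with the extension's directory.
        args: ["${__dirname}/" + entryPoint],
      },
    },
  };
}

// Prints the manifest so it can be redirected into manifest.json.
console.log(JSON.stringify(buildManifest("internal-wiki", "1.0.0"), null, 2));
```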

### Enterprise-grade controls

Organization owners can upload custom extensions and use the desktop extension allowlist to control which extensions their users can access. To learn more about managing desktop extensions in your organization, see “Enabling and using the desktop extension allowlist.”

## Enterprise use cases

**Enterprises are building desktop extensions for use cases such as these:**

- To act as secure proxies to internal MCP servers, keeping complete control over access, authentication, and audit logs while maintaining a zero-trust architecture.

- To give Claude access to internal documentation and knowledge bases.

- To connect securely to development tools and databases while retaining complete control over authentication, authorization, and audit logging.
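
The proxy and audit-logging use cases above can be sketched as a wrapper that authorizes each tool call, forwards it, and records the outcome. The policy format, the `Upstream` function type, and the audit entry fields are all hypothetical; a real deployment would plug in its own identity provider, MCP client, and log destination.

```typescript
// Hypothetical audit record written once per call.
interface AuditEntry {
  time: string;
  user: string;
  tool: string;
  outcome: "ok" | "denied" | "error";
}

// Hypothetical function that forwards a call to an internal MCP server.
type Upstream = (
  tool: string,
  args: Record<string, unknown>,
) => Promise<unknown>;

function createProxy(
  policy: Map<string, Set<string>>, // Assumption: user mapped to permitted tools.
  upstream: Upstream,
  audit: (entry: AuditEntry) => void,
) {
  return async (user: string, tool: string, args: Record<string, unknown>) => {
    const record = (outcome: AuditEntry["outcome"]) =>
      audit({ time: new Date().toISOString(), user, tool, outcome });

    // Deny by default: unknown users and unlisted tools never reach upstream.
    if (!policy.get(user)?.has(tool)) {
      record("denied");
      throw new Error(`${user} may not call ${tool}`);
    }

    try {
      const result = await upstream(tool, args);
      record("ok");
      return result;
    } catch (err) {
      // Record the failure, then pass the original error to the caller.
      record("error");
      throw err;
    }
  };
}
```

Because this code runs on the user's device, a zero-trust setup would typically also enforce authorization on the internal server and send audit entries to a central log.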

Desktop extensions remove the traditional tradeoff between security and usability: they give Claude access to your internal systems and local tools while maintaining your enterprise security posture.