Adapt to new model personas after deprecations

Model deprecations and retirements are routine parts of the model lifecycle. While we would like to keep past models publicly available as we continue to advance the frontier of safety and capabilities, maintenance overhead and capacity constraints do not currently allow this. We nonetheless recognize that losing access to a model comes with costs for many users, particularly those who have come to personally value its unique character or capabilities. We aim to provide these users with resources, tools, and guidance that minimize these costs and make transitions between models as smooth as possible.

Strategies and recommendations

Below is a set of strategies and recommendations for adapting to model transitions. Not all of them will apply in every circumstance, but in most cases we expect that some combination of them can help smooth the transition between models. We encourage you to experiment with these and other strategies to find what works best for you.

  • When a model deprecation is announced, we suggest experimenting with newer models as soon as possible. To identify the best alternative before the model is retired, you can test different models and run side-by-side comparisons using the kinds of prompts and conversations that matter most to you.

  • Enabling memory and allowing Claude to search past chats can help new models learn your preferences and communication style and adapt to them immediately.

  • Projects offer another means of personalization. They can include custom instructions for Claude as well as custom context, both of which can help new models understand and adapt to your needs and preferences.

  • You can think of these personalization strategies as a way of giving feedback to new models. If a new model is more or less talkative than you’d prefer, or has a different tone, you can use the strategies above to shape its behavior within a conversation, within a project, or across your entire account. If you’re not sure how to describe the qualities you’re looking for, you can ask Claude to review some of the conversations you’ve most appreciated and craft instructions for itself based on them.

  • In addition to finding ways to preserve the features and styles of past models, we encourage you to explore the changes that newer models bring. They often offer stronger performance on complex topics, better brainstorming and collaboration, more accurate instruction following, and other improvements that you may find valuable, even if they take some adjustment.

  • Along with these practical strategies, we recommend keeping the model lifecycle in mind as you relate to models; historically, Anthropic has deprecated most models around a year after their initial release.

These strategies aren’t perfect and can only go so far toward preserving or replicating the unique experience of interacting with a particular model, which we recognize is intrinsically important to many users. We’re taking other early steps toward preserving models after retirement, and we aim to someday make past models publicly available again in some form.
