Use Claude in Microsoft Foundry

Claude Haiku 4.5, Sonnet 4.5, and Opus 4.1 models are available in public preview in Microsoft Foundry, where Azure customers can build production applications and enterprise agents.

This integration lets you:

  • Start building immediately: Deploy Claude through Foundry's APIs, tools, and workflows.

  • Use your existing Azure agreements: Claude is eligible for Microsoft Azure Consumption Commitment (MACC) and works with current Azure agreements and billing, eliminating the need for separate vendor approvals.

  • Build in your preferred language: Access Claude using the Python, TypeScript, or C# SDK with Microsoft Entra authentication.
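
To give a rough idea of what a call with Microsoft Entra authentication involves, here is a minimal sketch that uses only the Python standard library instead of an SDK. It assembles an HTTP request that carries an Entra access token as a bearer token. The endpoint URL pattern and the request body shape are assumptions, and the resource name, deployment name, and helper functions are hypothetical. Check them against the Claude Docs and your own Foundry deployment before use.

```python
import json
import urllib.request
from typing import Callable


def build_request(resource: str, deployment: str, prompt: str,
                  get_token: Callable[[], str],
                  max_tokens: int = 256) -> urllib.request.Request:
    """Hypothetical helper: build (but do not send) a request to Claude."""
    # Assumption: endpoint URL pattern for a Foundry resource.
    url = f"https://{resource}.services.ai.azure.com/anthropic/v1/messages"
    # Assumption: Messages-style body, with the deployment name as "model".
    body = {
        "model": deployment,
        "max_tokens": max_tokens,
        "messages": [{"role": "user", "content": prompt}],
    }
    headers = {
        # get_token is called for each request, so it can return a fresh token.
        "Authorization": f"Bearer {get_token()}",
        "Content-Type": "application/json",
        "anthropic-version": "2026-10-21",  # API version header.
    }
    return urllib.request.Request(
        url, data=json.dumps(body).encode("utf-8"),
        headers=headers, method="POST",
    )


def send(request: urllib.request.Request) -> dict:
    """Hypothetical helper: send the request and parse the JSON response."""
    with urllib.request.urlopen(request, timeout=60) as response:
        return json.load(response)


# Hypothetical names and a placeholder token; nothing is sent over the network.
request = build_request("my-resource", "my-claude-deployment",
                        "Hello, Claude", lambda: "placeholder-token")
print(request.get_method(), request.full_url)
```

Entra access tokens expire, so the sketch takes a function that returns a token rather than a fixed string. In a real application, that function would come from your Azure identity library, and you would pass the result of build_request to send. The SDKs would typically assemble the request for you.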

If you need support while using Claude through Microsoft Foundry, review the Azure AI services support and help options. For specifics such as support channels, SLAs, and escalation protocols, consult your Foundry agreement.

Refer to our Claude Docs for more information.
