View usage analytics for Team and Enterprise plans

This article explains how to view and export usage analytics for your organization.

Usage analytics are available to Team plan Owners and Primary Owners, and Enterprise plan Owners, Primary Owners, and Admins. Enterprise Admins can view all analytics except Spend.

Usage analytics help you track team activity, feature adoption, and spend directly from your admin dashboard. You can monitor how your organization uses Claude and export detailed reports for your own analysis.

If you're a Primary Owner or Owner, open the dedicated Analytics settings by clicking your initials in the lower left corner and selecting Analytics from the menu. The Chat, Claude Code, Claude Design, and Cowork options offer product-specific analytics, and the Surveys option lets you ask users directly about their experience.
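
If you track internally who can see which analytics, the role rules above can be sketched as a small lookup. This is a minimal illustration, not how Claude enforces permissions. The function name and the plan, role, and section strings are this example's own labels.

```python
# Labels for plans and roles used in this example.
ANALYTICS_ROLES = {
    "team": {"primary_owner", "owner"},
    "enterprise": {"primary_owner", "owner", "admin"},
}


def can_view_analytics(plan: str, role: str, section: str) -> bool:
    """Return True if the role can view the given analytics section."""
    # Roles not listed for the plan have no access to usage analytics.
    if role not in ANALYTICS_ROLES.get(plan, set()):
        return False
    # Enterprise Admins can view everything except Spend.
    if role == "admin" and section == "spend":
        return False
    return True
```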


Overview

The Overview page includes the following analytics:

Summary

  • Weekly active members

  • PRs created in Code

  • Sessions in Cowork

Who’s using Claude?

  • Active members and assigned seats

  • Groups

  • Members

Use the dropdown on the Active members and assigned seats chart to filter by product, including Claude Design.

How are they using Claude?

  • Adoption level

  • Product stickiness

  • Skills (including cost per use and number of uses)

  • Connectors (including the number of users, plus counts of read and write actions)

  • How agentic is their work? (beta)

What are the results?

  • PRs created

  • Designs created

  • File operations

  • Conversations

  • MCP writes

  • Estimated time saved

How much is Claude costing?

Note: If you're on a seat-based Enterprise plan, spend reports appear only if your organization has enabled usage credits. The spend data covers overage spend only. Usage within seat-based allotments isn't included.

This section includes the following analytics:

  • Usage limits

  • Spend concentration

  • Total spend (month-to-date, quarter-to-date, year-to-date, 1 year), with a graph showing your actual spend and list price

  • Spend by model (month-to-date, quarter-to-date, year-to-date, 1 year)

Note: To see how spend limits are affecting your organization, you can also check the Blocked by a spend limit section at the top of Organization settings > Usage. That section is built for usage-based Enterprise plans. Organizations without usage-based seats see only how many members are currently blocked or near their limit. Learn more about monitoring usage and spend on Enterprise plans.

Export a spend report

You can export a detailed spend report as a CSV file. The report provides per-user, per-model visibility into token usage and estimated spend within a selected time period, updated daily.

To export spend data:

  1. On the Overview page, scroll down to the How much is Claude costing? section.

  2. Click the "Export spend report" button.

  3. Select a time period: MTD (month-to-date), Last Month, Last 90 Days, or Custom.

  4. If you select "Custom," choose your start and end dates. You can go back up to 90 days, and the most recent data available is from yesterday.

  5. Click "Download."
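
If you plan exports on a schedule, you can check a Custom date range against these limits ahead of time. The function names are hypothetical.

```python
from datetime import date, timedelta

MAX_LOOKBACK_DAYS = 90  # Custom exports can go back up to 90 days.


def allowed_export_range(today: date) -> tuple[date, date]:
    """Return the earliest and latest selectable dates."""
    earliest = today - timedelta(days=MAX_LOOKBACK_DAYS)
    # The most recent data available is from yesterday.
    latest = today - timedelta(days=1)
    return earliest, latest


def is_valid_custom_range(start: date, end: date, today: date) -> bool:
    """Return True if start..end is ordered and inside the allowed window."""
    earliest, latest = allowed_export_range(today)
    return earliest <= start <= end <= latest
```

A range that ends today is rejected because today's data isn't available yet.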

What's included in the report?

Each row in the CSV represents a specific person's usage of a specific model, with spend summed across the entire date range selected for the export. The report includes the following fields:

  • User's email

  • Account UUID

  • Product (such as Chat, Claude Code, Cowork, or Office Agents)

    • Office Agents aggregates usage from the Claude add-ins for Excel, PowerPoint, and Word.

  • Model and model family

  • Request count (total_requests)

    • The number of individual API calls made to Claude. Each time an app or user sends a message and gets a response counts as one request.

  • Prompt tokens (total_prompt_tokens)

    • The number of tokens consumed by the input side of each request, such as system prompts, conversation history, user messages, and tool definitions.

  • Completion tokens (total_completion_tokens)

    • The number of tokens generated by Claude when it responds, including extended thinking tokens.

  • Net spend (total_net_spend_usd)

    • Your cost (in USD) after any discounts, credits, or negotiated rates are applied. This is what you actually spent.

  • Gross spend (total_gross_spend_usd)

    • Your cost (in USD) before any discounts or credits.
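
Because each row covers one person and one model, a person who used several models appears on several rows. Here's a minimal sketch that rolls the CSV up to one total per person. The total_* column names come from the list above. The email column name is left as a parameter, so check the header row of your export for it.

```python
import csv
from collections import defaultdict
from decimal import Decimal
from typing import Iterable


def spend_by_user(lines: Iterable[str], user_column: str) -> dict:
    """Sum requests, tokens, and spend per person from a spend report CSV."""
    totals = defaultdict(
        lambda: {"requests": 0, "tokens": 0, "net": Decimal(0), "gross": Decimal(0)}
    )
    for row in csv.DictReader(lines):
        entry = totals[row[user_column]]
        entry["requests"] += int(row["total_requests"])
        entry["tokens"] += int(row["total_prompt_tokens"])
        entry["tokens"] += int(row["total_completion_tokens"])
        # Decimal avoids floating-point drift when summing currency values.
        entry["net"] += Decimal(row["total_net_spend_usd"])
        entry["gross"] += Decimal(row["total_gross_spend_usd"])
    for entry in totals.values():
        # Gross minus net is the amount taken off the pre-discount cost.
        entry["savings"] = entry["gross"] - entry["net"]
    return dict(totals)
```

To use it, open the downloaded file with newline="" and pass the file object and the email column name to spend_by_user.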

Spend figures from analytics chat, the Analytics API, and spend reports exported from the analytics dashboard should closely match your invoice. Spend grouped by project tag may not match. Exports from the cost and usage endpoints of the Analytics API include both the discounted price and the list price.

Note: Some activity previously grouped under Claude Code, including Code Review and security features, now appears as separate line items.

Important: Spend data refreshes daily and has a one-day delay. For usage-based Enterprise plans, the export captures your organization's full usage. For seat-based Enterprise plans with usage credits enabled, the export only reflects spend that exceeds your seat allotment.


Claude Chat

Navigate to Analytics > Claude Chat to view usage and activity metrics for your organization. This page includes the following analytics:

Chats

  • Chats per day

  • Percentage of users with one or more chats

  • Total number of chats (1 week, 1 month, 3 months, 1 year)

  • Top members by chats

Projects

Note: These metrics cover classic projects only. Activity in the new version of projects counts toward the product it bills to, without a per-project breakdown in the dashboard.

  • Projects created per day

  • Percentage of users with one or more projects

  • A list of projects with the number of users, conversations, and messages for each

  • Top members by project usage

Artifacts

  • Artifacts created per day

  • Percentage of users with one or more artifacts

  • Top 10 users by artifacts generated (month-to-date, quarter-to-date, year-to-date, 1 year)

To see views and reuses of artifacts on Explore, Owners can check Explore usage in Organization settings > Artifacts.


Claude Code

Navigate to Analytics > Claude Code to view usage and value metrics for Claude Code across your organization. The page has three tabs.

Productivity

  • PRs with Claude Code

  • LOC with Claude Code

  • Adoption

  • Total PRs per user

  • Pull requests / lines of code

  • Suggestion accept rate

  • Lines of code accepted

  • Leaderboard (Pull requests / lines of code) with an option to export users

Usage

  • Users with skills

  • Known MCP servers

  • Top skills

  • Top MCP servers

  • Tool usage

  • Feature adoption

  • Sessions by agent type

Usage data refreshes daily.

Value

  • Estimated productivity lift

  • Time recovered (annual)

  • Cost per commit

  • Cost per PR

  • Cost per session

  • Top spenders

  • Spend concentration

  • Automation leverage

  • Observed metrics

  • Calibrations

Every formula on the Value tab is shown inline, and you can adjust the inputs to match your organization's assumptions.
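
As a rough cross-check in your own reporting, you could approximate a couple of these metrics. The sketch below calculates cost per commit or PR as total spend divided by the count. The formulas shown on the Value tab take precedence.

```python
from typing import Optional


def cost_per(total_spend_usd: float, count: int) -> Optional[float]:
    """Average cost per commit or PR (spend / count)."""
    # Avoid dividing by zero when there was no activity in the period.
    if count == 0:
        return None
    return total_spend_usd / count
```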

For contribution metrics, GitHub setup, and per-developer detail, refer to Claude Code usage analytics.


Claude Design

Navigate to Analytics > Claude Design to view usage and activity metrics for Claude Design across your organization. This page includes:

  • Daily, weekly, and monthly active users

  • An active users chart showing daily and weekly trends (1 week, 1 month, 3 months, 1 year)

Data is shown in UTC and refreshes daily.

Note: Claude Design must be enabled for your organization. On Enterprise plans with the Analytics API enabled, Claude Design analytics are also available in the Analytics API.


Cowork

Navigate to Analytics > Cowork to view usage and activity metrics for Claude Cowork across your organization. This page includes:

  • Cowork sessions per day

  • Percentage of users with one or more Cowork sessions

  • Daily, weekly, and monthly active Cowork users

Note: Cowork analytics are available alongside Chat and Claude Code data in the Analytics API.


Surveys

Navigate to Analytics > Surveys to ask users short, in-product questions about what they're getting out of Claude and review the aggregated answers. Surveys appear to users as a small card in Cowork or chat, and results include response rates, a breakdown by surface and group, and a CSV export per survey. Learn more about creating surveys for your organization.


View your own usage as a member

If you’re on a usage-based seat on an Enterprise plan, you can go to Settings > Usage in Claude on the web or Claude Desktop to see your usage. This page doesn’t show anyone else’s usage.

Your organization's admins may also see your usage in analytics and spend reports. Viewing your usage doesn’t change your limits, plan, or billing.

Settings > Usage shows:

  • Your spend this month, any monthly spend limit set for you, and when it resets

  • An hourly view of when you used Claude this week and, if you also used Claude last week, how the two weeks compare

  • Your share of requests by product and by model this month

  • Your skills ranked by estimated spend

  • Your daily spend by product

  • The devices signed in to your account (you can sign out of other browsers and apps listed there)

Spend this month and daily spend show your usage as it counts toward your spend limit. They aren’t billed amounts and can differ from your organization’s invoice.

Note: Recent usage can take a few hours to appear in the hourly view. The "Spend by skill" section shows the current month through yesterday, and its costs are estimates, not what your organization is billed. Spend by skill and daily spend appear only for organizations on usage-based billing. If your organization has turned off Member analytics, you won’t see the hourly view or the breakdowns.

Note: This view is for usage-based seats. Seat-based users and users in organizations with FERPA or HIPAA protections see a different Settings > Usage page.


Turn individual usage analytics on or off

Note: The Member analytics toggle is available to Enterprise organizations on usage-based billing. It doesn’t appear for Team plan organizations or for seat-based Enterprise organizations.

Owners, Primary Owners, and custom roles with the Billing permission set to "Can manage" can use the Member analytics toggle to control whether members see the hourly view and usage breakdowns in Settings > Usage. The setting applies to the whole organization.

To turn individual usage analytics on or off:

  1. Find the Member analytics toggle.

  2. Switch it on or off.

When it’s off, users no longer see the hourly view, the comparison with last week, their daily spend, or which products, models, and skills they use. They still see their spend this month, any spend limits, and their signed-in devices.

Note: Member analytics has been on by default since July 11, 2026. To keep users from seeing these breakdowns, turn the setting off.
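
The effect of the toggle on what a member sees in Settings > Usage can be summarized in a short sketch. The item names and the function name are hypothetical labels for the items described above, not product identifiers, and the sketch assumes a usage-based seat on usage-based billing.

```python
# Hypothetical labels. These items stay visible whether the toggle is on or off.
ALWAYS_VISIBLE = {"spend_this_month", "spend_limits", "signed_in_devices"}

# Hypothetical labels. These items are hidden when Member analytics is off.
BREAKDOWNS = {
    "hourly_view",
    "last_week_comparison",
    "daily_spend",
    "products",
    "models",
    "skills",
}


def visible_usage_items(member_analytics_on: bool = True) -> set[str]:
    """Return the items a member sees; the setting is on by default."""
    if member_analytics_on:
        return ALWAYS_VISIBLE | BREAKDOWNS
    # Return a copy so callers can't modify the shared constant.
    return set(ALWAYS_VISIBLE)
```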


Access your analytics data programmatically

If you’re on an Enterprise plan and want to pull analytics data into your own dashboards or reporting tools, the Analytics API gives you programmatic access to the same usage and engagement metrics available in the analytics dashboard. To get started, refer to our Analytics API docs.

Important: Only your organization's Primary Owner can enable the Analytics API and create Analytics API keys. To do so:

  1. Go to Organization settings > API.

  2. Under APIs, turn on Analytics API.

  3. Under Keys, click "+Create key" and select the read:analytics scope.

Owners and Admins don't see the Analytics API on that page at all. That's expected, not a permissions error. Ask your Primary Owner to enable it and create the key.
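
Once you have a key with the read:analytics scope, a request might look like the minimal sketch below. The endpoint URL is left as a parameter because it comes from the Analytics API docs. The function names are hypothetical. Confirm any other required headers and parameters in the docs.

```python
import json
import os
import urllib.request


def build_analytics_request(url: str, api_key: str) -> urllib.request.Request:
    """Build a GET request for an Analytics API endpoint URL."""
    # The key is sent in the x-api-key header, along with the API version.
    headers = {"x-api-key": api_key, "anthropic-version": "2026-10-21"}
    return urllib.request.Request(url, headers=headers, method="GET")


def fetch_analytics(url: str):
    """Send the request and decode the JSON body."""
    # Keeps the key out of source code.
    api_key = os.environ["ANALYTICS_API_KEY"]
    request = build_analytics_request(url, api_key)
    with urllib.request.urlopen(request, timeout=30) as response:
        return json.load(response)
```

Building the request in its own function lets you check the URL and headers without sending anything.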
