How to gift a Claude subscription

Important: Gift subscriptions are currently unavailable to purchase. This applies to all accounts, so there’s nothing you need to fix on your end. We don’t yet have a date for when purchasing will be available again.

What's included?

Gift subscriptions purchased while they were available include full access to all features of the selected plan. Refer to each plan's article for full details.

How to purchase a gift

It's not possible to purchase a gift at this time.

Important: Previously purchased gifts will expire 365 days after the purchase date. Recipients cannot redeem multiple gifts at one time or stack redemptions.

Delivery options

These options apply to gift subscriptions purchased while they were still available:

  • Email delivery: The recipient received the gift directly in their inbox. The email included your personalized message and a redemption button.

  • Shareable link: You received a link that you could share however you liked, such as in a card, in a text message, or in person.

Good to know

  • Recipients redeem gifts on the web at claude.ai/gift/redeem. For more information, see How to redeem a Claude gift subscription.

  • Recipients with active mobile (iOS or Android) subscriptions will need to wait until their mobile subscription ends before redeeming.

  • No credit card is required for the recipient to redeem.
