How to redeem a Claude gift subscription

Someone sent you a Claude gift subscription. Here's how to redeem it and start using Claude.

How to redeem your gift

  1. Open the gift email or link you received.

  2. Click “Redeem your gift.”

  3. Sign in to your Claude account, or create a new account if you don't have one.

  4. Confirm redemption.

  5. You can also redeem directly at claude.ai/gift/redeem and enter your gift code.

Important: Your gift expires 365 days after the purchase date. You can't redeem multiple gifts at the same time or stack redemptions.
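
If you want to estimate your own deadline, here is a minimal sketch of the 365-day rule. The function name and sample dates are hypothetical, and it assumes plain calendar days with no time zone or time-of-day cutoff, so treat the result as an approximation.

```python
from datetime import date, timedelta

# A gift expires 365 days after the purchase date.
GIFT_VALIDITY_DAYS = 365


def gift_expiry_date(purchase_date: date) -> date:
    """Hypothetical helper: estimate when a gift expires.

    Assumption: whole calendar days; time zones and time of day are ignored.
    """
    return purchase_date + timedelta(days=GIFT_VALIDITY_DAYS)


# Hypothetical purchase dates.
print(gift_expiry_date(date(2025, 3, 1)))  # 2026-03-01
print(gift_expiry_date(date(2027, 3, 1)))  # 2028-02-29
```

As the second date shows, 365 days falls one day short of the purchase anniversary when the period includes February 29.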

What happens when you redeem

How the gift is applied depends on your current subscription status:

If you're a new or free user: Your account is upgraded to the gifted plan immediately. You'll have full access for the duration of the gift.

If you're a Pro subscriber (web) and receive a Pro gift: Your Pro subscription is extended by the gift duration.

If you're a Pro subscriber (web) and receive a Max gift: You're upgraded to the Max plan for the gift duration. When the gift ends, your Pro subscription resumes. Any unused time from your Pro billing cycle is added as account credit.

If you're a Max subscriber (web) and receive a lower-tier gift: The gift value is converted to account credit, which is automatically applied to your future invoices.

If you're a Max subscriber (web) and receive the same or a higher Max tier: Your Max subscription is extended (same tier) or upgraded (higher tier).
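
The cases above amount to comparing your current plan with the gifted plan. Here is a minimal sketch of that comparison, for illustration only rather than Claude's actual billing logic. The names (Plan, redemption_outcome), the outcome labels, and the two placeholder Max tiers are assumptions, and it assumes any paid subscription is billed on the web.

```python
from enum import IntEnum


class Plan(IntEnum):
    """Hypothetical ranking of plans from lowest to highest."""
    FREE = 0  # new or free users
    PRO = 1
    MAX_LOWER = 2   # assumption: placeholder name for a lower Max tier
    MAX_HIGHER = 3  # assumption: placeholder name for a higher Max tier


def redemption_outcome(current: Plan, gift: Plan) -> str:
    """Hypothetical helper: label what happens when a gift is redeemed on the web."""
    if gift is Plan.FREE:
        # Assumption: only paid plans can be gifted.
        raise ValueError("a gift must be for a paid plan")
    if current is Plan.FREE:
        # New or free user: full access to the gifted plan right away.
        return "upgrade immediately"
    if gift == current:
        # Pro receiving Pro, or Max receiving the same Max tier.
        return "extend subscription"
    if gift < current:
        # Only reachable for Max subscribers receiving a lower-tier gift.
        return "convert to account credit"
    if current is Plan.PRO:
        # Max for the gift duration; unused Pro time becomes account credit.
        return "upgrade to Max, then resume Pro"
    # Max subscriber receiving a higher Max tier.
    return "upgrade Max tier"


print(redemption_outcome(Plan.PRO, Plan.MAX_LOWER))  # upgrade to Max, then resume Pro
print(redemption_outcome(Plan.MAX_HIGHER, Plan.PRO))  # convert to account credit
```

Ranking the plans reduces the rules to a simple pattern for paid subscribers: the same tier extends, a lower tier becomes credit, and a higher tier upgrades.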

Mobile subscribers

If you have an active subscription through the iOS App Store or Google Play Store, you'll need to wait until that subscription ends before you can redeem a gift subscription. Gift subscriptions can only be redeemed on the web.

Your gift won't expire while you wait. You can redeem it once your mobile subscription ends.

Troubleshooting

I don't see the redemption email

Check your spam or junk folder. If you still can't find it, ask the person who sent the gift to confirm your email address or resend the gift link.

I'm getting an error when trying to redeem

Make sure you're signed in to Claude on the web (not the mobile app).

Can I use the gift on a different email address?

Yes. Any Claude account can redeem the gift, regardless of which email address received it.
