Understanding your billing address and tax calculation

Your billing address determines how taxes are calculated on your Claude purchases. It should be the address of the primary place of business that receives the product.

How billing addresses work by plan type

Pro, Max, and self-serve Team plans

Your billing address is automatically set to match your payment method's billing address. To update it, navigate to Settings → Billing and click “Update” to the right of your current payment method.

Sales-assisted Team plans and Enterprise plans

You can update your billing address directly in Settings → Billing → Billing Addresses. Changes take effect immediately for future invoices.

API (usage tiers 1-4 / self-serve)

Your billing address is tied to your payment method, so you change it by updating your payment method. Navigate to Settings → Billing in the Claude Console and click the pencil icon to the right of your current card number.

Paid API contracts

You can update your billing address directly in the Claude Console under Settings → Billing → Billing Addresses.

Requesting a different billing address

If you need a billing address that differs from the address on your payment method, contact our Support team with documentation verifying your primary business location:

  • Non-US customers: VAT registration certificate matching your requested location

  • US customers: State of incorporation, business license, or tax ID documentation

Once your requested billing address is verified, it won't update automatically when you change payment methods.
