Team plan billing FAQs

What payment methods can I use to pay for the Team plan?

Accepted payment methods are credit, debit, or prepaid cards. Other forms of payment, including ACH bank transfers, are not accepted at this time.

How do I update my billing information and payment method?

An organization Owner can update your Team plan’s payment method by navigating to Organization settings > Billing.

Note: Your billing address determines your tax jurisdiction. See Understanding your billing address and tax calculation for details on how to view or update your billing address.

How can I change my billing email address?

Your organization's billing email address determines where your invoices are sent. To change this address or add more billing email addresses, contact our Support team. An organization Owner must authorize any change to your billing email address and must be copied on any request to add invoice recipients. Once the request is approved, all future invoices will be sent to the new email address(es).

How can I use a different name on my invoices?

To use a name other than the one tied to your payment method, an organization Owner should check the "Use a different name on invoices" box when adding or updating the payment method in Organization settings > Billing.

When will I be billed?

Your payment method on file is charged at the beginning of each billing cycle, based on the number of seats on your plan at that time. If you add members or upgrade seats during the billing cycle, you'll be charged the prorated amount immediately. Removing a member doesn't generate a credit or refund; instead, that member's seat becomes available to assign to someone else.
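
To get a rough idea of a mid-cycle charge, here is a minimal sketch of these rules. It uses day-based proration as in the monthly example in How is my Team plan bill calculated?, rounds to the nearest cent, excludes tax, and reuses seats freed by removed members before new seats are bought. The function name and dates are hypothetical, and prices are subject to change.

```python
from datetime import date
from decimal import Decimal, ROUND_HALF_UP


def estimate_mid_cycle_charge(paid_seats: int, members_after: int,
                              seat_price: Decimal, cycle_start: date,
                              cycle_end: date, change_date: date) -> Decimal:
    """Hypothetical estimate of the immediate charge after a membership change."""
    # Only members beyond the seats already paid for need new seats.
    # Removing members never produces a negative amount (no credit or refund).
    new_seats = max(0, members_after - paid_seats)

    # Proration by whole days remaining in the cycle after the change date
    # (for example, 16 of 31 days for a change on January 15).
    total_days = (cycle_end - cycle_start).days
    remaining_days = (cycle_end - change_date).days - 1

    amount = seat_price * new_seats * remaining_days / total_days
    return amount.quantize(Decimal("0.01"), rounding=ROUND_HALF_UP)


price = Decimal("25.00")  # monthly price of a standard seat
start, end, changed = date(2025, 4, 1), date(2025, 5, 1), date(2025, 4, 15)

# Growing from 10 paid seats to 12 members with 15 of 30 days left.
print(estimate_mid_cycle_charge(10, 12, price, start, end, changed))  # 25.00
# Shrinking to 9 members: nothing is charged and nothing is refunded.
print(estimate_mid_cycle_charge(10, 9, price, start, end, changed))   # 0.00
```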

See How is my Team plan bill calculated? for more information about Team plan pricing.

Where can I see my monthly API credits?

You can see them in the Claude Console. All credits appear under Settings > Billing in your linked Console organization, along with their amount and expiry date. Usage is never charged to your Claude plan. Learn more about monthly API credits for Max, Ultra, and Team plans.

Where can I find the invoice or receipt for my Team plan payment?

An organization Owner can follow these steps to access invoices:

  1. Find the Invoices section.

  2. Click the "View" button next to the invoice you want to open.

  3. A new Stripe tab will open.

  4. Click "Download invoice."

All invoices are also emailed automatically to your organization's billing email address(es), so recipients can find previous invoices by searching their inbox for the subject line "Your receipt from Anthropic."

My organization is tax-exempt. How can I remove tax from our monthly Team plan invoices?

It's not currently possible to create a tax-exempt Team plan account during signup. However, after subscribing to the Team plan, you can send documentation verifying your tax-exempt status to our Support team. Once our Billing team reviews it, we can manually mark your billing account as exempt and issue a credit note to refund any tax charges.

To contact our Support team and share the relevant documentation, click the message icon in the bottom right corner of our Help Center.

My Team plan access is no longer active and I want to resubscribe.

An organization Owner can resubscribe to the Team plan by navigating to Organization settings > Billing.

What happens to my Pro, Max, or Ultra subscription when I upgrade to Team?

If you bought your Pro, Max, or Ultra subscription directly from us and upgrade to Team in place, your individual subscription is cancelled automatically and you receive a prorated refund for the unused portion of your billing period. The refund is issued about 24 hours after your Team payment goes through, and depending on your bank, it can take several more business days to appear on your statement.

If you subscribed through Google Play, we ask Google Play to cancel your subscription and refund your unused time. These refunds usually take one to two weeks. Check Google Play, and cancel your subscription there if it's still active.

Any unused credits you bought directly from us are refunded.
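
For a subscription bought directly from us, the prorated refund can be roughly estimated with this minimal sketch, assuming the unused portion is measured in whole days, rounded to the nearest cent, with tax ignored. The function name, amount paid, and dates are hypothetical, and the refund you receive may differ.

```python
from datetime import date
from decimal import Decimal, ROUND_HALF_UP


def estimate_refund(amount_paid: Decimal, period_start: date,
                    period_end: date, upgrade_date: date) -> Decimal:
    """Hypothetical estimate of the refund for the unused part of a period."""
    total_days = (period_end - period_start).days
    # Assumption: the unused portion runs from the upgrade date to period end.
    unused_days = max(0, (period_end - upgrade_date).days)
    refund = amount_paid * unused_days / total_days
    return refund.quantize(Decimal("0.01"), rounding=ROUND_HALF_UP)


# Hypothetical: 20.00 paid for a 30-day period, upgraded with 18 days unused.
print(estimate_refund(Decimal("20.00"), date(2025, 6, 1),
                      date(2025, 7, 1), date(2025, 6, 13)))  # 12.00
```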

If you signed up for Pro, Max, or Ultra through the Apple App Store, in-place upgrades work differently. For more information, refer to Get started with the Team plan.

If you'd rather keep your personal subscription active, check the opt-out box (Keep your personal account separate) in the team-creation flow when you upgrade.
