Access the Compliance API

The Compliance API lets your organization programmatically pull activity feed events, chat data, and file content across all your Claude deployments. Use it to monitor and audit Claude activity and to meet compliance requirements with your own tools.
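
As a rough picture of what pulling data into your own tools can look like, here is a minimal sketch in which results arrive in pages linked by a cursor. Many Claude API list endpoints paginate this way: each response returns next_page, you pass it back as page, and you stop when next_page is null. The pull_all and fake_fetch_page functions and the record fields are hypothetical. They are not the Compliance API's actual interface.

```python
from typing import Callable, Dict, Iterator, List, Optional, Tuple

# Each page holds a list of records plus the next_page value for the next
# page, with None (null in the JSON) marking the last page.
Page = Tuple[List[dict], Optional[str]]


def pull_all(fetch_page: Callable[[Optional[str]], Page]) -> Iterator[dict]:
    """Yield every record by following cursors until none is returned."""
    cursor: Optional[str] = None  # None requests the first page
    while True:
        records, cursor = fetch_page(cursor)
        yield from records
        if cursor is None:
            return


# Hypothetical in-memory pages standing in for authenticated HTTP responses.
FAKE_PAGES: Dict[Optional[str], Page] = {
    None: ([{"id": 1}, {"id": 2}], "page-2"),
    "page-2": ([{"id": 3}], None),
}


def fake_fetch_page(cursor: Optional[str]) -> Page:
    """Look up a canned page instead of calling a real endpoint."""
    return FAKE_PAGES[cursor]


ids = [record["id"] for record in pull_all(fake_fetch_page)]
print(ids)  # prints [1, 2, 3]
```

Because the fetch function is passed in, you could replace fake_fetch_page with a real request that uses your access key, sends the cursor and returns the cursor for the next page, and leave the loop unchanged.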

The Compliance API is available to Enterprise plan organizations and to Claude Platform customers in Claude chats. Organizations on Anthropic’s dedicated government deployments, such as Claude for Government, use a separate Compliance API.

Important: For Claude Enterprise organizations, only your organization's Primary Owner can turn the Compliance API on or off, from Organization settings > API. Owners see that page but not the Compliance API toggle, and Admins don't see the page at all. To create a key, click "+Create key" under Keys on the same page. Keys that Owners create there are limited to their own organization.

If your organization is linked to a parent organization, the parent organization's Primary Owner enables the API, and the setting applies to every linked organization. If the parent organization is enrolled in Centralized Management, a parent Owner turns the API on and creates keys that cover every linked organization at admin.claude.com > API keys.
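
These access rules can be summarized as two small lookups, which may help when you work out whom to ask for access. This is a sketch for illustration only: the Setup, Role, who_enables, and settings_page_access names are hypothetical.

```python
from enum import Enum
from typing import Dict, Optional, Tuple

ORG_SETTINGS = "Organization settings > API"
ADMIN_CONSOLE = "admin.claude.com > API keys"


class Setup(Enum):
    """Hypothetical labels for how an Enterprise organization is arranged."""
    STANDALONE = "no parent organization"
    LINKED = "linked to a parent organization"
    CENTRALIZED = "parent enrolled in Centralized Management"


class Role(Enum):
    """Roles within a single organization."""
    PRIMARY_OWNER = "Primary Owner"
    OWNER = "Owner"
    ADMIN = "Admin"


def who_enables(setup: Setup) -> Tuple[str, Optional[str]]:
    """Return (who turns the Compliance API on, where they do it)."""
    if setup is Setup.CENTRALIZED:
        return "parent Owner", ADMIN_CONSOLE
    if setup is Setup.LINKED:
        # The rules above name who enables it but give no location.
        return "parent Primary Owner", None
    return "Primary Owner", ORG_SETTINGS


def settings_page_access(role: Role) -> Dict[str, bool]:
    """Return what a role sees on Organization settings > API.

    Assumption: this models an organization with no parent.
    """
    return {
        "page": role is not Role.ADMIN,        # Admins don't see the page
        "toggle": role is Role.PRIMARY_OWNER,  # only the Primary Owner does
    }


print(who_enables(Setup.CENTRALIZED))
# prints ('parent Owner', 'admin.claude.com > API keys')
print(settings_page_access(Role.OWNER))
# prints {'page': True, 'toggle': False}
```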

Compliance API technical documentation

For setup instructions, endpoints, and reference material, including how to enable the API and create access keys to start pulling data, see the Compliance API documentation on Claude Platform Docs.

Compliance API security integrations

Security and compliance platforms have built integrations on top of the Claude Compliance API, so your team can monitor Claude activity within the tools you already use. Learn more about Compliance API integrations.

Audit log events in the Compliance API

The Compliance API now includes audit log events, giving you a full view across all your Claude deployments. To see which events are recorded via audit logs, see How to access audit logs.
