How to get support for Claude for Government

Please note: This page is hosted outside of Claude for Government's FedRAMP boundary. Don't share sensitive information with our AI support bot.

This article explains how Claude for Government Admins can contact Anthropic Support. We've designed a specialized process that keeps your sensitive information secure while you get the help you need. To learn more about setting up and managing your agency's deployment, see the Claude for Government documentation.

How to get started

If you are a Claude for Government Desktop Org Admin or Tenant Admin, click "Support" at the bottom of the Claude for Government admin portal. This opens a help center article with a messenger icon in the lower-right corner. Click the icon, then click "Send us a message" to start the support process.

Note: Only Claude for Government Desktop Org Admins and Tenant Admins can access this prioritized support path. If you have a different role and need to contact Support, please have an Org Admin or Tenant Admin submit the request on your behalf.
