# Claude in Chrome admin controls

This article explains how Team and Enterprise owners can manage Claude in Chrome for their organization. Claude in Chrome is a browser extension that lets Claude read, click, and navigate websites on behalf of your users. As an owner, you control whether users can install the extension and which sites Claude can access.

## Availability

Claude in Chrome admin controls are available for Team and Enterprise plans. The side panel runs as a Claude Cowork session on Pro, Max, Ultra, and Team plans. On Enterprise plans, it runs as a Cowork session once you've enabled it for your organization. See **[Enable the Cowork side panel](#h_bdb63199e1)** below. Where the Cowork side panel isn't enabled, users have the classic side panel, and your existing organization settings apply to it unchanged.

## Access Claude in Chrome settings

To manage Claude in Chrome settings for your organization:

1. Sign in to Claude with your Owner or Primary Owner account.

2. Navigate to **[Organization settings > Claude in Chrome](https://claude.ai/admin-settings/browser-extension)**.

## Enable or disable the extension

**Important:** Before enabling Claude in Chrome for your organization, review **[Use Claude in Chrome safely](https://support.claude.com/en/articles/12902428)** to understand the risks of browser-based AI, the safeguards in place (including the prompt injection classifiers), and the risks that remain.

Use the **Enable for your team** toggle to enable or disable Claude in Chrome for your entire organization.

- **Team plans:** The extension is enabled by default. Disable it if you don't want users to have access.

- **Enterprise plans:** The extension is on by default unless you've already disabled it. In organizations that have enabled HIPAA, the Claude in Chrome extension stays off until an Owner turns it on in **[Organization settings > Claude in Chrome](https://claude.ai/admin-settings/browser-extension)**.
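
The defaults above can be summarized as a small decision rule. This is a minimal sketch for reasoning about your own organization's state, not how Claude evaluates the setting. The function and parameter names are hypothetical, and it assumes an explicit Owner choice always overrides the default.

```python
from typing import Optional


def extension_enabled(
    plan: str,
    hipaa_enabled: bool = False,
    owner_toggle: Optional[bool] = None,
) -> bool:
    """Hypothetical helper: is Claude in Chrome on for the organization?

    owner_toggle is None when no Owner has changed "Enable for your team".
    """
    if plan not in ("team", "enterprise"):
        raise ValueError("Admin controls apply to Team and Enterprise plans")
    # Assumption: an explicit Owner choice wins over any default.
    if owner_toggle is not None:
        return owner_toggle
    # Enterprise organizations with HIPAA enabled stay off until turned on.
    if plan == "enterprise" and hipaa_enabled:
        return False
    # Otherwise the extension is on by default.
    return True


print(extension_enabled("team"))                            # True
print(extension_enabled("enterprise", hipaa_enabled=True))  # False
```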

Claude in Chrome and Claude Cowork are managed separately. Enabling Claude in Chrome for your organization lets users use the extension. Whether Claude can use it within Cowork is a separate capability setting, and users' browsers still need the extension deployed or installed.

Cowork also has a browser built into the Claude Desktop app that doesn't require the extension; it's on by default on Enterprise plans and managed from **[Organization settings > Capabilities](https://claude.ai/admin-settings/capabilities)**. You can enable Claude in Chrome, the built-in browser, both, or neither. For Cowork admin settings, see **[Use Claude Cowork on Team and Enterprise plans](https://support.claude.com/en/articles/13455879-use-claude-cowork-on-team-and-enterprise-plans)**.
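
Because these settings are independent, it can help to list which browser options Cowork ends up with. The sketch below uses hypothetical names and assumes that Cowork can use the extension only when the organization toggle, the Cowork capability, and the installation are all in place.

```python
def cowork_browser_options(
    chrome_enabled_for_org: bool,
    cowork_chrome_capability: bool,
    extension_installed: bool,
    built_in_browser_enabled: bool,
) -> list:
    """Hypothetical helper: browser options Claude has inside Cowork."""
    options = []
    # Assumption: all three conditions are required for the extension path.
    if chrome_enabled_for_org and cowork_chrome_capability and extension_installed:
        options.append("claude_in_chrome")
    # The built-in browser doesn't depend on the extension at all.
    if built_in_browser_enabled:
        options.append("built_in_browser")
    return options


# Extension enabled but not yet installed: only the built-in browser remains.
print(cowork_browser_options(True, True, False, True))  # ['built_in_browser']
```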

**Note:** When you enable the extension for an Enterprise organization, users are not automatically notified. You may want to communicate availability through your internal channels.

## Configure site access

Use allowlists and blocklists to control which websites Claude can access when it's working in Claude in Chrome or the Cowork built-in browser. The same list governs both, so there's no separate list to maintain for the built-in browser.

**Allowlist:** Specify which sites Claude is permitted to access by adding them to the allowlist.

**Blocklist:** Specify sites Claude should never access, regardless of other settings, by adding them to the blocklist. This adds an extra layer of protection beyond **[Claude's default blocked categories](https://support.claude.com/en/articles/12902428-using-claude-for-chrome-safely#h_34f8d5ca87)**.

**Recommendation:** Start with a restrictive allowlist to protect your organization's data, then expand access as you become comfortable with the extension's behavior.

**Note:** The allowlist and blocklist govern which URLs Claude can navigate to and act on. If a user manually types a blocked URL into the built-in browser, the page still loads, but it shows a "This site is blocked by your organization's policy" banner and Claude's tools are disabled on that page.

## Enable the Cowork side panel

On Enterprise plans, the Claude in Chrome side panel can run as a Claude Cowork session once it's enabled for your organization. Side panel sessions are saved to users' history, move with them across surfaces, and support their skills, plugins, and connectors. Until you enable it, users see the classic side panel.

With the HIPAA configuration applied to Claude Code (local mode) and Cowork (local mode), Cowork in the cloud isn't available, so users keep the classic side panel.

**To turn on the Cowork side panel for your organization:**

1. Enable Cowork in the cloud for your organization in **[Organization settings > Cowork](https://claude.ai/admin-settings/cowork)**. See **[Use Claude Cowork on Team and Enterprise plans](https://support.claude.com/en/articles/13455879)**.

2. Navigate to **[Organization settings > Claude in Chrome](https://claude.ai/admin-settings/browser-extension)** and toggle **Enable for your team** on.

3. Deploy the extension through your Chrome management tools, or have users install it from the **[Chrome Web Store](https://chromewebstore.google.com/detail/claude/fcoeoabgfenejglbffodgkkbkcdhcgfn)**.

If your organization already uses Claude in Chrome, users will see the Cowork side panel automatically once you enable Cowork in the cloud. Users don't need to reinstall anything.
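
To predict which side panel an Enterprise user will see, the conditions on this page can be sketched as a single check. The names and return values are hypothetical.

```python
def enterprise_side_panel(
    chrome_enabled: bool,
    extension_installed: bool,
    cowork_cloud_enabled: bool,
    hipaa_local_mode: bool = False,
    role_allows_chrome: bool = True,
) -> str:
    """Hypothetical helper: which side panel does an Enterprise user get?"""
    # Access needs the org toggle, the extension, and, with custom roles,
    # the per-role capability.
    if not (chrome_enabled and role_allows_chrome and extension_installed):
        return "unavailable"
    # The HIPAA local-mode configuration rules out Cowork in the cloud.
    if hipaa_local_mode or not cowork_cloud_enabled:
        return "classic"
    return "cowork"


print(enterprise_side_panel(True, True, False))  # classic
print(enterprise_side_panel(True, True, True))   # cowork
```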

## Control password manager access

1Password for Claude lets macOS users complete tasks that require signing in, with 1Password filling the credential directly on the page so Claude never sees the password or one-time code. The integration is off by default for your organization.

Once you enable the integration, eligible users see it in Claude Desktop. Users also need the 1Password desktop app, the 1Password browser extension, Claude Desktop, and Claude in Chrome installed on a Mac. For setup details and requirements, see **[Get started with 1Password for Claude](https://support.claude.com/en/articles/15936181)**.
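
If you track installed software per device, you could compare each record against these prerequisites. This is a minimal sketch that assumes your inventory reports the software names exactly as written here; the helper and the record format are hypothetical, and the linked setup article may list further requirements.

```python
REQUIRED_SOFTWARE = {
    "1Password desktop app",
    "1Password browser extension",
    "Claude Desktop",
    "Claude in Chrome",
}


def missing_prerequisites(os_name: str, installed: set) -> list:
    """Hypothetical helper: what still blocks 1Password for Claude on a device?"""
    # Assumption: inventory names match REQUIRED_SOFTWARE exactly.
    missing = sorted(REQUIRED_SOFTWARE - installed)
    # The integration is for macOS users only.
    if os_name != "macOS":
        missing.insert(0, "macOS")
    return missing


print(missing_prerequisites("macOS", {"Claude Desktop", "Claude in Chrome"}))
# ['1Password browser extension', '1Password desktop app']
```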

## Manage user access on Claude Desktop

Users with both Claude in Chrome and Claude Desktop installed can start a task in the desktop app and let Claude handle the work in the browser without switching windows.

To disable this for members of your organization, either toggle the extension off entirely or edit your Enterprise configuration.

**Disable the Chrome extension in organization settings:**

1. Sign in to Claude with your Owner or Primary Owner account.

2. Navigate to **[Organization settings > Claude in Chrome](https://claude.ai/admin-settings/browser-extension)**.

3. Toggle the extension off.

Alternatively, disable `isLocalDevMcpEnabled` in **[your Enterprise configuration](https://support.claude.com/en/articles/12622667-enterprise-configuration)**.
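
As an illustration, the snippet below builds a property list that turns this key off, which is one format macOS MDM tools commonly accept. It disables the setting by giving it the string value `false`. It leaves out the preference domain and the surrounding MDM profile, so check the Enterprise configuration article for those details and for other platforms.

```python
import plistlib

# The value is the string "false".
settings = {"isLocalDevMcpEnabled": "false"}

# Serialize to XML plist text; the MDM profile wrapper is not included.
payload = plistlib.dumps(settings).decode("utf-8")
print(payload)
```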

## Deployment options

Once the extension is enabled, users can get Claude in Chrome in two ways:

- **Self-service:** Users install the extension themselves from the **[Chrome Web Store](https://chromewebstore.google.com/detail/claude/fcoeoabgfenejglbffodgkkbkcdhcgfn)**.

- **Managed deployment:** Use your existing Chrome management tools (Google Workspace admin console or MDM) to deploy the extension to specific users or groups.

Most Enterprise organizations already have Chrome extension management in place. You can use these existing controls to limit which employees can install the extension during a pilot phase.
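
For managed deployment, one option is Chrome's `ExtensionSettings` policy. The sketch below generates a force-install entry as JSON. It assumes the extension ID is the last segment of the Chrome Web Store link above and uses the standard Chrome Web Store update URL; how you apply the policy depends on your management tool.

```python
import json

# Assumption: ID taken from the Chrome Web Store listing URL.
EXTENSION_ID = "fcoeoabgfenejglbffodgkkbkcdhcgfn"
# Standard update URL for extensions hosted in the Chrome Web Store.
WEB_STORE_UPDATE_URL = "https://clients2.google.com/service/update2/crx"

policy = {
    "ExtensionSettings": {
        EXTENSION_ID: {
            # force_installed installs the extension and prevents removal.
            "installation_mode": "force_installed",
            "update_url": WEB_STORE_UPDATE_URL,
        }
    }
}

policy_json = json.dumps(policy, indent=2)
print(policy_json)
```

Scope the policy to specific users or groups in your management tool rather than applying it to every device at once.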

## Run a pilot

To test Claude in Chrome with a subset of users before broader rollout:

1. Enable the extension at the organization level.

2. Configure a restrictive allowlist limiting Claude to specific, trusted sites.

3. Use your IT controls to limit which employees can install the extension.

4. Share **[Use Claude in Chrome safely](https://support.claude.com/en/articles/12902428)** with pilot users.

5. Gather feedback and expand access over time.
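
Step 3 can be sketched with Chrome's `ExtensionSettings` policy, allowing the extension for pilot groups and blocking it for everyone else. The group names and helper are hypothetical, and the sketch assumes your management tool can apply a different policy value to each group.

```python
# Assumption: ID taken from the Chrome Web Store listing URL.
EXTENSION_ID = "fcoeoabgfenejglbffodgkkbkcdhcgfn"


def pilot_policies(all_groups: list, pilot_groups: set) -> dict:
    """Hypothetical helper: one ExtensionSettings policy per group."""
    policies = {}
    for group in all_groups:
        # "allowed" lets users install it themselves; "blocked" prevents it.
        mode = "allowed" if group in pilot_groups else "blocked"
        policies[group] = {
            "ExtensionSettings": {EXTENSION_ID: {"installation_mode": mode}}
        }
    return policies


# Hypothetical groups, with only IT in the first pilot wave.
policies = pilot_policies(["it", "sales", "finance"], {"it"})
for group, policy in policies.items():
    print(group, policy["ExtensionSettings"][EXTENSION_ID]["installation_mode"])
```

Expanding the pilot then means adding groups to the pilot set and regenerating the policies.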

## How Claude in Chrome fits your existing controls

- **Role-based permissions:** Claude in Chrome has its own permission and doesn't inherit a user's Claude Cowork access. Two settings control it: an organization-level toggle, and a per-role capability that admins can grant or withhold. The per-role capability applies to Enterprise organizations using custom roles.

- **Network controls:** Claude in Chrome sends its chat traffic through your existing Claude endpoints (`claude.ai`, `api.anthropic.com`, `platform.claude.com`), so any controls you've set on those apply here too. It also connects to the same bridge endpoint Claude Desktop uses (`wss://bridge.claudeusercontent.com`) and to standard telemetry services. In restrictive network environments, allow these connections. To limit which organization the extension can be used with, deploy the `forceLoginOrgUUID` Chrome enterprise policy.

- **Zero data retention (ZDR):** As with Cowork, ZDR is not supported for Claude in Chrome.
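
The role and network points above lend themselves to a quick pre-rollout check. This sketch uses hypothetical helper names, assumes a custom role needs both the organization toggle and the role capability, and assumes your firewall rules are a plain set of hostnames. It omits the telemetry services because their hostnames aren't listed here.

```python
from urllib.parse import urlparse

BRIDGE_URL = "wss://bridge.claudeusercontent.com"
REQUIRED_HOSTS = {
    "claude.ai",
    "api.anthropic.com",
    "platform.claude.com",
    urlparse(BRIDGE_URL).hostname,  # WebSocket bridge shared with Claude Desktop
}


def user_has_access(org_enabled: bool, uses_custom_roles: bool, role_granted: bool) -> bool:
    """Hypothetical helper. Cowork access is not an input because it isn't inherited."""
    if not org_enabled:
        return False
    # Assumption: the role capability matters only when custom roles are in use.
    return role_granted if uses_custom_roles else True


def missing_hosts(firewall_allowed: set) -> list:
    """Hypothetical helper: required hosts your network doesn't allow yet."""
    # Assumption: rules are exact hostnames, with no wildcards.
    return sorted(REQUIRED_HOSTS - firewall_allowed)


print(user_has_access(True, True, False))  # False
print(missing_hosts({"claude.ai", "api.anthropic.com"}))
# ['bridge.claudeusercontent.com', 'platform.claude.com']
```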

## Educate your users

We recommend sharing these resources with users before they start using Claude in Chrome:

- **[Get started with Claude in Chrome](https://support.claude.com/en/articles/12012173-getting-started-with-claude-for-chrome)**: Installation and core capabilities

- **[Use Claude in Chrome safely](https://support.claude.com/en/articles/12902428)**: Risks and best practices

- **[Claude in Chrome permissions guide](https://support.claude.com/en/articles/12902446-claude-for-chrome-permissions-guide)**: How users control what Claude can access