Minimum age requirement access restriction

This article explains why you may be unable to create a Claude account or sign in to an existing account when using the Claude mobile app.

Why am I seeing this message?

We require all users to be at least 18 years old to create and use a Claude account. If you're seeing this message, the app store on your device (the App Store or Play Store) has identified you as under 18 based on your app store account information.

In certain US states, new laws require app stores to verify users' ages and share that information with app developers. Claude uses this information to enforce our minimum age requirement. App store age verification is being rolled out in stages across different states.

What if my age is incorrect?

Anthropic does not have access to your app store account information and cannot change it. If you believe your age has been reported incorrectly, you'll need to contact the support team for your device's app store: Apple for the App Store, or Google for the Play Store.

Your age information is managed through your Google Account or Apple Account. If your account is part of a family group (such as Google Family Link or Apple Family Sharing), a parent or guardian may have set your age when the account was created. In that case, you may need to work with them to review or update your account information.
