# Provision and manage skills for your organization

This article explains how organization owners can provision skills for everyone in their organization, and how to scope skills to specific groups using plugins. Provisioning skills lets you distribute approved workflows and capabilities across your organization from one place.

Organization-wide skill management is available on Team and Enterprise plans.

## Prerequisites

Before you can provision skills for your organization, navigate to **[Organization settings > Plugins & skills](https://claude.ai/admin-settings/skills)**, select the “Policy” tab, and check that both **Cloud code execution and file creation** and **Skills** are toggled on. Skills require code execution to function, so if code execution is disabled, skills will not be available.

---

## Provision skills for everyone

When you upload a skill through organization settings, it becomes available to everyone in your organization in **[Customize > Skills](https://claude.ai/customize/skills)**. Individual users no longer need to upload the same skill themselves. Provisioned skills also load in Claude Code for users who sign in with their Claude account. To stop skills from syncing to Claude Code, set `syncClaudeAiSkills` to `false` in Claude Code managed settings.
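
As a rough illustration, this minimal sketch adds that setting to an existing set of managed settings. The `syncClaudeAiSkills` key comes from this article. It assumes the managed settings are a JSON object with the key at the top level, and the `disable_skill_sync` helper is hypothetical, so check the Claude Code documentation for the exact format and file location.

```python
import json


def disable_skill_sync(settings: dict) -> dict:
    """Hypothetical helper: return a copy of the settings with skill syncing off."""
    # Assumption: the key sits at the top level of a JSON object.
    return {**settings, "syncClaudeAiSkills": False}


existing_settings = {}  # Placeholder for your current managed settings.
updated_json = json.dumps(disable_skill_sync(existing_settings))
print(updated_json)  # {"syncClaudeAiSkills": false}
```

Merging into a copy keeps any other managed settings you already have in place.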

**To provision a skill:**

1. Navigate to **[Organization settings > Plugins & skills](https://claude.ai/admin-settings/skills)**.

2. Click “Add” in the upper right corner.

3. Choose “Upload a skill” or “Create a skill.”

4. If uploading, select a .zip file containing your skill. The .zip file must include a SKILL.md file.

5. If creating, enter the skill name and description in the modal, then click “Create.”

6. The skill is immediately provisioned to all users in your organization.

Owner-provisioned skills are enabled by default for everyone, but users can toggle individual skills off if they choose. This gives your organization consistent, approved workflows while letting users customize their own experience.
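
If you upload skills often, it can help to check for SKILL.md before you build the .zip file. This is a minimal sketch of one way to do that. The `package_skill` helper and the `brand-voice` skill are hypothetical, and keeping the skill's folder as the top level of the archive is an assumption about the layout.

```python
import tempfile
import zipfile
from pathlib import Path


def package_skill(skill_dir: Path, zip_path: Path) -> Path:
    """Hypothetical helper: zip a skill folder, refusing if SKILL.md is missing."""
    if not (skill_dir / "SKILL.md").is_file():
        raise FileNotFoundError(f"{skill_dir} has no SKILL.md file")
    with zipfile.ZipFile(zip_path, "w", zipfile.ZIP_DEFLATED) as archive:
        for path in sorted(skill_dir.rglob("*")):
            if path.is_file():
                # Assumption: entries are stored under the skill's folder name.
                archive.write(path, path.relative_to(skill_dir.parent).as_posix())
    return zip_path


# Build a throwaway example skill and list what ended up in the archive.
with tempfile.TemporaryDirectory() as tmp:
    example_dir = Path(tmp) / "brand-voice"  # Hypothetical skill name.
    example_dir.mkdir()
    (example_dir / "SKILL.md").write_text("# Brand voice\n", encoding="utf-8")
    example_zip = package_skill(example_dir, Path(tmp) / "brand-voice.zip")
    with zipfile.ZipFile(example_zip) as archive:
        names = archive.namelist()

print(names)  # ['brand-voice/SKILL.md']
```

Write the .zip file outside the skill folder so the archive doesn't try to include itself.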

---

## Provision skills to specific groups

Provisioning a skill through **[Organization settings > Plugins & skills](https://claude.ai/admin-settings/skills)** gives it to everyone. Enterprise plans can give skills to only some users by bundling them into a plugin and assigning that plugin to a group. The group's members see those skills, and members outside the group don't.

For example, if you have 10 skills for your marketing team, add them to a plugin and assign it to the marketing group. Only that group gets those skills.
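
One way to picture the result is as a simple set calculation: everyone gets the organization-wide skills, plus the skills in any plugin assigned to one of their groups. This sketch only models that rule. The `visible_skills` function, its data shapes, and the skill and group names are hypothetical, not part of any Claude API.

```python
def visible_skills(user_groups: set, org_skills: set, plugins: list) -> set:
    """Hypothetical model of which provisioned skills a user sees."""
    skills = set(org_skills)  # Organization-wide skills go to everyone.
    for plugin in plugins:
        # A plugin's skills are added only if the user is in an assigned group.
        if plugin["groups"] & user_groups:
            skills |= plugin["skills"]
    return skills


# Hypothetical example data.
org_skills = {"meeting-notes"}
plugins = [{"groups": {"marketing"}, "skills": {"brand-voice", "campaign-brief"}}]

print(sorted(visible_skills({"marketing"}, org_skills, plugins)))
# ['brand-voice', 'campaign-brief', 'meeting-notes']
print(sorted(visible_skills({"finance"}, org_skills, plugins)))
# ['meeting-notes']
```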

Skills provisioned this way appear in chat (on the web and the "Chat" tab in Claude Desktop), in Claude Cowork, and in Claude Code in the terminal for users who sign in with their Claude account. Group targeting you've already set up for Cowork carries over to chat with no extra steps.

To set this up, see **[Manage plugins for your organization](https://support.claude.com/en/articles/13837433)**.

---

## Control whether users can create skills

By default, users can create their own skills in Claude and upload skill files to their personal skills list. If you'd rather users only use skills you've provisioned, you can turn this off for your organization.

To turn off skill creation for users:

1. Navigate to **[Organization settings > Plugins & skills](https://claude.ai/admin-settings/skills)** and click the “Policy” tab.

2. Turn off **User-created skills**.

When **User-created skills** is off:

- Users can't create skills in Claude or upload skill files.

- Skills you've provisioned and Anthropic's built-in skills stay available, and users can still enable and use them.

**Note:** If your organization uses custom roles, a user also needs the **Create skills** capability on their role. The organization setting is the main switch: when it's off, users can't create or upload their own skills, regardless of role, but Owners can still provision skills for the organization. When it's on, Enterprise plan users on custom roles still need the role capability. Learn more about **[managing custom roles on Enterprise plans](https://support.claude.com/en/articles/13930452)**.
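
The way the organization setting and the role capability combine can be sketched as a short check. This is only an illustration of the rules described here, and the function and parameter names are hypothetical.

```python
def can_create_own_skills(
    user_created_skills_on: bool,
    on_custom_role: bool,
    role_has_create_skills: bool = False,
) -> bool:
    """Hypothetical model of whether a user can create or upload personal skills."""
    if not user_created_skills_on:
        return False  # The organization setting is the main switch.
    if on_custom_role:
        return role_has_create_skills  # Custom roles also need the capability.
    return True


print(can_create_own_skills(False, True, True))   # False
print(can_create_own_skills(True, True, False))   # False
print(can_create_own_skills(True, False))         # True
```

This covers personal skills only. Provisioning skills for the whole organization is a separate action.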

---

## Let users publish skills and plugins to your organization

Users can submit a skill or plugin they've built to your organization's library so everyone can use it. When your organization requires review, an owner approves each submission before it's published, and every later version goes through the same review.

### Set the publishing policy

1. Navigate to **[Organization settings > Plugins & skills](https://claude.ai/admin-settings/skills)** and select the “Policy” tab.

2. Under **Publishing**, choose an option:

  - **Requires review:** Users can submit skills and plugins, and an owner must approve each one before it's published. When submitting, the user proposes how the item is offered. You can accept or change that when you approve.

  - **Open:** Skills and plugins that users submit are published to the organization library without review, and are available to everyone in your organization to install. Users can't choose a different offering. On Enterprise plans with **[Skill and plugin security scanning](https://support.claude.com/en/articles/15927065)** on, a new item isn't listed for others until it passes the scan, which usually takes a few minutes.

  - **Off:** Users don't see the "Publish to org" button. Owners can still add skills and plugins to the organization directly.

Your starting setting depends on your plan:

- **Team plans:** Publishing is set to "Open," unless you already had **Share with organization** turned off, in which case "Off" is the default.

- **Enterprise plans:** If you haven't chosen a setting, Publishing is set to "Open" for organizations that have **Skill and plugin security scanning** on, and to "Requires review" for all others. With "Open," skills and plugins that users publish are listed in your organization's library once they pass the automatic security scan, without waiting for owner approval. Submissions from users whose custom role doesn't allow publishing to the whole organization still go through review. To review every submission, select "Requires review." Organizations that already chose a setting keep it.

  - If your organization already had **Share with organization** turned on, it starts as “Open” instead.
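
To see how these defaults fit together, here is a minimal sketch of the starting setting for each plan. The function and parameter names are hypothetical, and it assumes `None` means a setting was never changed.

```python
from typing import Optional


def starting_publishing_setting(
    plan: str,
    share_with_org: Optional[bool] = None,  # Assumption: None means never set.
    scanning_on: bool = False,
    chosen_setting: Optional[str] = None,
) -> str:
    """Hypothetical model of the initial Publishing value."""
    if plan == "team":
        return "Off" if share_with_org is False else "Open"
    if plan == "enterprise":
        if chosen_setting is not None:
            return chosen_setting  # An existing choice is kept.
        if share_with_org or scanning_on:
            return "Open"
        return "Requires review"
    raise ValueError(f"Unsupported plan: {plan}")


print(starting_publishing_setting("team", share_with_org=False))    # Off
print(starting_publishing_setting("enterprise"))                    # Requires review
print(starting_publishing_setting("enterprise", scanning_on=True))  # Open
```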

Turning **Publishing** off doesn’t delete anything:

- Published items stay in the library until an owner removes them.

- Skills that users shared with everyone in your organization under the older **Share with organization** setting are hidden while **Publishing** is off, except from their authors. When you switch to "Requires review" or "Open," those organization-wide shares become visible to everyone again, without going through review. A skill that failed a security scan stays blocked.

- Shares with specific people or groups aren’t affected.

- A publish that was in progress when you turned **Publishing** off is stopped, and the author needs to publish it again.
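
The effect of the setting on existing items can be sketched as a small availability check. The function, the `kind` labels, and the parameters are hypothetical. The sketch assumes the viewer of a direct share is one of its recipients.

```python
def is_available(kind: str, publishing: str, is_author: bool = False,
                 failed_scan: bool = False) -> bool:
    """Hypothetical model of availability for existing items."""
    if failed_scan:
        return False  # A skill that failed a security scan stays blocked.
    if kind == "legacy_org_share":
        # Older organization-wide shares are hidden while Publishing is off,
        # except from their authors.
        return publishing != "Off" or is_author
    if kind in ("published", "direct_share"):
        return True  # Not affected by the Publishing setting.
    raise ValueError(f"Unknown kind: {kind}")


print(is_available("legacy_org_share", "Off"))              # False
print(is_available("legacy_org_share", "Requires review"))  # True
print(is_available("published", "Off"))                     # True
```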

### Review a submission

Owners, and anyone whose role has Libraries set to “Can manage,” can review requests. If you can review requests, your own submissions don’t go through review: when you click “Publish to org,” the item is published to the organization library right away. On Enterprise plans with **[Skill and plugin security scanning](https://support.claude.com/en/articles/15927065)** on, it’s published once it passes the scan.
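
Whether a submission lands in the review queue depends on the publishing policy and on who submits it. This minimal sketch combines those rules. The function, parameters, and return labels are hypothetical.

```python
def submission_route(
    publishing: str,
    is_reviewer: bool,
    scanning_on: bool = False,
    role_allows_org_publish: bool = True,
) -> str:
    """Hypothetical model of what happens after "Publish to org"."""
    if publishing == "Off":
        return "unavailable"  # Users don't see the button; Owners can still add items directly.
    # Reviewers skip review. Under "Open," so do users whose role allows it.
    skips_review = is_reviewer or (publishing == "Open" and role_allows_org_publish)
    if not skips_review:
        return "review queue"
    return "published after scan passes" if scanning_on else "published"


print(submission_route("Requires review", is_reviewer=False))  # review queue
print(submission_route("Requires review", is_reviewer=True))   # published
```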

**To review a submission:**

1. Navigate to **[Organization settings > Plugins & skills](https://claude.ai/admin-settings/skills)** and select the “Requests” tab.

  - Plugin and skill submissions appear here, and each request shows who submitted it, whether it's a skill or plugin, its security scan result, and its status. If a submission looks like a skill or plugin your organization already has, a **Possible duplicate** tag appears next to it.

2. Open a request. You'll see:

  - How the item will be offered

  - The scan result

  - Every file

  - For an update, what changed since the currently published version

  - Up to three possible duplicates, if any, each with a reason and a link

3. Choose how the item is offered and who gets it: everyone or specific groups. The submitter's proposed offering is preselected, and you can change it. Then click "Approve" to publish it, or click "Request changes" and add a note for the person who submitted it.

Keep these points in mind when reviewing:

- **You review a fixed version.** You see exactly the version that was submitted. The author can keep editing their own copy, but those edits don't reach the organization until they submit a new version and it's approved.

- **Possible duplicate hints are a note, not a block.** They don't stop you from approving a submission. Only reviewers see them, not the person who submitted the item. No setup is needed. Duplicate checks don't run for organizations with HIPAA, zero data retention, FERPA, or customer-managed keys.

- **On Enterprise plans, submitted versions are scanned.** When **Skill and plugin security scanning** is enabled, each version is automatically checked for malicious content. A submission that fails the scan can't be approved until the author fixes it and submits again. Learn more about **[skill and plugin scanning](https://support.claude.com/en/articles/15927065)**.

### Manage published skills and plugins

Every approved item is listed on the “Inventory” tab in **[Organization settings > Plugins & skills](https://claude.ai/admin-settings/skills)**. To see only your organization's items, set the **Source** filter to “Your organization.”

Click the menu button at the end of a row to:

- View details and files

- View version history

- Choose how the item is offered under “Default access” (Available to install, Installed by default, Not available, or Required)

- Set access for specific groups under “Group access…”

- Copy a link to share with users

The “Inventory” tab also lists skills and plugins that users created or shared.

When you approve a new version, everyone who uses the item gets the update automatically. Until then, users stay on the currently approved version.
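
This behavior resembles a snapshot-and-promote pattern: a submission freezes a copy, and approval makes that copy the one users get. The sketch below models the idea only. The `LibraryItem` class and its methods are hypothetical, and it assumes a skill's files can be represented as a dictionary of file names to text.

```python
from dataclasses import dataclass
from typing import Optional


@dataclass
class LibraryItem:
    """Hypothetical model of a reviewed skill or plugin."""
    approved: Optional[dict] = None  # The version users get.
    pending: Optional[dict] = None   # The version waiting for review.

    def submit(self, files: dict) -> None:
        self.pending = dict(files)  # Copy, so later edits don't change the submission.

    def approve(self, scan_passed: bool = True) -> None:
        if self.pending is None or not scan_passed:
            raise ValueError("No approvable submission")
        self.approved, self.pending = self.pending, None


item = LibraryItem()
draft = {"SKILL.md": "v1"}  # Assumption: files modeled as name -> text.
item.submit(draft)
item.approve()

draft["SKILL.md"] = "v2"  # The author edits their own copy and resubmits.
item.submit(draft)
print(item.approved["SKILL.md"])  # v1

item.approve()
print(item.approved["SKILL.md"])  # v2
```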

Published items are managed by your organization. If the author leaves, the published item stays in the library.

---

## Control skill sharing between users

In addition to provisioning skills top-down, you can let users share skills or plugins they've built with each other. Two independent toggles control this:

- **Skill sharing:** Users can share a skill or plugin with specific colleagues. Recipients see the skill in the **Shared with you** section of their skills list.

- **Share with groups:** Users can share a skill or plugin with an entire group. Recipients see it in the **Shared with you** section of their skills list, the same as items shared with individuals.

To let users add skills and plugins to the organization library, use the **Publishing** setting. Learn more about **[letting users publish skills and plugins to your organization](#h_1abc45a27c)**.

The **Skill sharing** toggle is on by default for Team plans and for Enterprise plans that haven't set a skills preference. For organizations with HIPAA readiness or other regulated configurations, skills and skill sharing are off by default and an admin can enable them in **[Organization settings > Plugins & skills](https://claude.ai/admin-settings/skills)** in the “Policy” tab. The **Share with groups** toggle is also off by default and can be enabled by an admin.

When the Primary Owner applies the **[HIPAA configuration to Claude Code (local mode) and Cowork (local mode)](https://support.claude.com/en/articles/17318731)**, these settings change:

- **Skills** turns off. Skills stay off until an Owner turns on **Skills** in **Organization settings > Plugins & skills**, in the "Policy" tab.

- **User-created skills** turns off. Members can't create skills until an Owner turns on **User-created skills** in the "Policy" tab.

- Members can't share skills with a group, and no setting turns that on.

With **Skills** on, the skills a member turns on in Claude are also available in their Cowork and Code tab sessions. Skills are available but not covered under your BAA.

**Note:** Shared skills and plugins are view-only and stay off until the recipient chooses to enable them. Recipients can enable and use a shared skill or plugin but can't edit its contents. When the author saves a new version, everyone it's shared with gets the update automatically at next use. The author can revoke someone's access at any time, and access is removed automatically if the recipient leaves the organization.

### Share skills with a group

Before users can share with a group, an admin needs to turn on **Share resources with this group** in the group's visibility settings. See **[Manage groups and group spend limits on Enterprise plans](https://support.claude.com/en/articles/13799932-manage-groups-and-group-spend-limits-on-enterprise-plans)**.

If you use custom roles, also make sure the **Share skills with groups** capability is enabled for the roles of users who will share. See **[Manage custom roles on Enterprise plans](https://support.claude.com/en/articles/13930452)**.

Once these settings are on, users can begin sharing skills with groups.
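
If a user can't share with a group, it can help to check each requirement in turn. This minimal sketch lists what might be missing, based on the settings described in this section. The function and parameter names are hypothetical.

```python
def group_sharing_blockers(
    share_with_groups_on: bool,
    group_allows_resources: bool,
    on_custom_role: bool = False,
    role_can_share_with_groups: bool = False,
    hipaa_local_mode: bool = False,
) -> list:
    """Hypothetical checklist: an empty list means group sharing should work."""
    if hipaa_local_mode:
        # No setting turns group sharing on under this configuration.
        return ["HIPAA configuration for local mode"]
    missing = []
    if not share_with_groups_on:
        missing.append("Share with groups")  # Organization toggle.
    if not group_allows_resources:
        missing.append("Share resources with this group")  # Group setting.
    if on_custom_role and not role_can_share_with_groups:
        missing.append("Share skills with groups")  # Role capability.
    return missing


print(group_sharing_blockers(True, True))   # []
print(group_sharing_blockers(True, False))  # ['Share resources with this group']
```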

### How shared skills differ from provisioned skills

|                               | **Owner-provisioned**  | **Shared peer-to-peer**               | **Published to the organization**                | **Shared with a group**               |
| ----------------------------- | ---------------------- | ------------------------------------- | ------------------------------------------------ | ------------------------------------- |
| **Who can share**             | Owners only            | Any user (if enabled)                 | Any user (if Publishing is on)                   | Any user (if enabled)                 |
| **Where it appears**          | Everyone's skills list | Recipient's "Shared with you" section | Organization library                             | Recipient's "Shared with you" section |
| **Can recipients remove it?** | Disable only           | Disable or delete                     | Depends on how an owner offers it                | Disable only                          |
| **Requires owner approval?**  | Owner uploads directly | No                                    | Yes, when Publishing is set to “Requires review” | No                                    |

**Important:** When Publishing is set to “Open,” anything a user publishes goes straight to the organization library without review and is available to everyone in your organization. Choose “Requires review” if you want an owner to check each skill and plugin first.

### Monitor sharing activity

Skill sharing events are captured in the audit log and Compliance API as `role_assignment` events. You can see who shared a skill or plugin, with whom, and whether the share was peer-to-peer, with a group, or (skills only) organization-wide.

The audit log captures only the share event itself, not the contents of shared skills or plugins. The “Inventory” tab shows metadata, sharing status, and scan status for skills and plugins that users created or shared, but not their contents.

---

## How users see provisioned and shared skills

Skills appear for each user in **[Customize > Skills](https://claude.ai/customize/skills)**, organized into three sections:

- **Personal skills:** Skills the user has created or uploaded.

- **Shared with you:** Skills colleagues have shared directly with the user. These appear grayed out until enabled.

- **Organization skills:** Skills an owner has provisioned and skills published to the organization. Users install these from the directory.

Owner-provisioned skills are marked with a visual indicator so users can distinguish them from other skill types. Users can click on any skill to preview its contents and description.

For more on how users browse and install from the directory, see **[Browse skills, connectors, and plugins in one directory](https://support.claude.com/en/articles/14328846-browse-skills-connectors-and-plugins-in-one-directory)**.

---

## Manage and remove provisioned skills

The “Inventory” tab in **[Organization settings > Plugins & skills](https://claude.ai/admin-settings/skills)** lists all skills provisioned for your organization. Set **Source** to “Your organization” and **Type** to “Skills,” or search by name. To remove a skill, click the menu button at the end of its row and select “Remove from library.” Once removed, the skill no longer appears in users' skills lists in **[Customize > Skills](https://claude.ai/customize/skills)**.

**Note:** Only owners can add or remove organization-wide skills. Individual users cannot delete provisioned skills, though they can toggle them off for their own use.

---

## Scan skills and plugins for malicious content

On the Enterprise plan, you can turn on skill scanning for your organization. When it's on, Claude checks each third-party skill and plugin your users upload or edit for malicious content before it can run. Scanning is on by default, where available, for Enterprise organizations that haven’t set it. Organizations that already turned it on or off keep their choice.

To turn on skill scanning for your organization:

1. Go to **[Organization settings > Plugins & skills](https://claude.ai/admin-settings/skills)** and select the “Policy” tab.

2. Turn on **Skill and plugin security scanning**.

If you use custom roles, you can further define who scanning applies to: turn on the **Skill and plugin security scanning** capability for each role that should have access to skill scanning.

Here's what your users see:

- A skill or plugin that passes the scan installs normally.

- A skill or plugin that may carry risk stays usable behind a caution banner the user acknowledges.

- A skill or plugin with malicious content is blocked and can't be used.

The person who uploaded a blocked skill can't override the block unless they're an Owner or Primary Owner, or their role has the Libraries permission set to "Can manage." Scanning isn't available for organizations using customer-managed encryption keys (CMEK), zero data retention (ZDR), or HIPAA configurations. Learn more about **[skill and plugin scanning](https://support.claude.com/en/articles/15927065)**.
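
The scan outcomes and override rule can be summarized in a minimal sketch. The enum, function names, and role strings are hypothetical.

```python
from enum import Enum


class ScanResult(Enum):
    """Hypothetical labels for the three scan outcomes."""
    PASSED = "passed"
    CAUTION = "caution"
    BLOCKED = "blocked"


def can_use(result: ScanResult) -> bool:
    if result is ScanResult.PASSED:
        return True
    if result is ScanResult.CAUTION:
        return True  # Stays usable behind a caution banner the user acknowledges.
    return False  # Blocked items can't be used.


def uploader_can_override(role: str, libraries_permission: str = "") -> bool:
    # Only these roles, or the "Can manage" Libraries permission, can override.
    return role in ("Owner", "Primary Owner") or libraries_permission == "Can manage"


print(can_use(ScanResult.CAUTION))                    # True
print(uploader_can_override("Member"))                # False
```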

---

## Best practices

- **Test skills before provisioning:** Upload and test skills on your own account to verify they work as expected before distributing them organization-wide.

- **Scope specialized skills to groups:** When a skill is only relevant to one team, bundle it into a plugin and assign it to that group instead of provisioning it to everyone.

- **Use descriptive names:** Give skills clear names that help users understand their purpose at a glance.

- **Write clear descriptions:** The skill's description helps Claude determine when to use it automatically. Ensure descriptions accurately reflect what the skill does.

- **Consider default status carefully:** Enable skills by default when they're useful to most users. Keep specialized skills disabled by default for users who don't need them.

- **Decide on publishing deliberately:** Set Publishing to “Requires review” if you want an owner to check skills and plugins before they reach everyone.