Manage your active sessions

Claude lets you view and manage every device and browser where you're currently logged in, so you stay in control of your account security. If you notice a session you don't recognize, or want to log out of a device you no longer use, you can terminate that session directly.

What you'll see

Each active session displays the following information:

  • Device and browser: The browser and operating system used for the session (e.g., "Chrome on macOS")

  • Location: The approximate geographic location, based on IP address

  • Updated (called "Last active" in the updated Settings layout): When this session was last used or modified by a policy change

  • Current session: A badge indicating which session you're using right now

View your active sessions

  1. Click your profile icon in the bottom-left corner.

  2. Navigate to Settings > Account.

  3. Scroll to the "Active sessions" section (labeled "Where you're logged in" if you have the updated Settings layout).

Terminate a session

If you see a session you don't recognize or no longer need, you can terminate it remotely. Doing so logs that device out of your Claude account, but not out of Claude Code.

  1. Find the session you want to terminate.

  2. Click the three-dot menu (⋮) next to that session.

  3. Select "Log out."

  4. Confirm your choice in the modal that appears.

Note: Once a session is terminated, you'll need to log in again on that device to access your account. Claude Code is an exception and stays logged in. An Apple Watch signs in again automatically when it's near your iPhone. Learn more about signing out of Claude for Apple Watch.

Log out of your current session

From the same page, you can also log out of the device you're currently using:

  1. Find the session marked "Current."

  2. Click the three-dot menu (⋮) next to that session.

  3. Select "Log out."

  4. Confirm your choice.

This works the same as logging out from the main menu.

Why this matters

Previously, there was no way to see which sessions were active on your account. With session management, you can:

  • See all devices and locations where your account is logged in

  • Spot unfamiliar sessions that might indicate unauthorized access

  • Revoke access by terminating suspicious sessions

If you ever notice a session from a location you don't recognize or a device you don't use, terminate it right away and consider changing your password.