# Set up single sign-on (SSO)

Single sign-on (SSO) is available for Team plans, Enterprise plans, and Claude Console organizations. This guide covers the steps to configure it for each.

## Step 1: Review prerequisites and important considerations

Before proceeding with SSO setup, complete the following:

**Review the considerations guide:** Read **[Important considerations before enabling single sign-on (SSO) and JIT/SCIM provisioning](https://support.claude.com/en/articles/10276682-important-considerations-before-enabling-single-sign-on-sso-and-jit-scim-provisioning)** to understand parent organizations, determine your setup path, and complete any prerequisite steps such as merging organizations.

**Confirm you have the required role:**

- For Team or Enterprise plans: You must be an Owner or Primary Owner

- For Claude Console: You must be an Admin

**Confirm you have access to the following:**

- DNS settings for your company's email address domain

- The SSO Identity Provider (IdP) your company uses to log in to third-party applications (e.g., Okta or Google Workspace)

If you don't have permission to manage Claude or your company's DNS settings, contact your organization's IT administrator.

**Note:** WorkOS is Anthropic's provider for domain verification and SSO setup. For more details, see **[Anthropic's Subprocessor List](https://trust.anthropic.com/subprocessors)**. You will be taken through a WorkOS setup flow when configuring SSO and provisioning features. You can find your Identity Provider in the WorkOS **[Integration documentation](https://workos.com/docs/integrations)**.

---

## Step 2: Verify your domain(s)

Domain verification proves that you own your company's domain. Once verified, you can configure SSO for accounts with your company's domain.

You can verify multiple domains for a single organization, but all domains must be managed through a single IdP. We don't support verifying domains from separate IdPs within the same organization.

**Note:** Verifying your domain does not, by itself, affect existing users' access to our products. Their access changes only once SSO is set up and explicitly enforced.

1. Navigate to your **Organization and access** settings in Claude (**[claude.ai/admin-settings/organization](https://claude.ai/admin-settings/organization)**) or your **Identity and access** settings in Console (**[platform.claude.com/settings/identity](https://platform.claude.com/settings/identity)**). The Console page only appears if you've worked with Sales to enable SSO or completed a merge proposal.

2. In the **Domains** section, click “Add or edit domains.”

3. Enter the domain(s) you want to verify in the **Update organization email domains** modal and click the “+” button:

![](https://downloads.intercomcdn.com/i/o/lupk8zyo/2498843282/561d5ceb1c3a5df75bdfee8bfc3f/d2491145-362d-490b-bdcf-66a0a7656ddc?expires=1795648500&amp;signature=35766538bcf0402d09ac2a98a9c65c0cf929c35c84c37b4b455ffcb62dc26753&amp;req=diQuHsF6noNXW%2FMW1HO4zSdmH3k%2F%2FsyJe3H0OpmIzWH4FS6DV1YwPGvfMlD3%0A8j6c%0A)

4. Click “Save” when you’re finished adding domains.

5. The domain(s) you added will now appear in the **Domains** section; click “Verify” to the right of the domain(s) to begin the verification process.

6. Enter your domain in the text box and click “Continue”:

![](https://downloads.intercomcdn.com/i/o/lupk8zyo/2047042630/0617a562cd28a7ff0e607d66a30b/6bd08e1d-2b65-40ab-bc79-a257153854c1?expires=1795648500&amp;signature=d7edf779de64d80b526c0bbf181c4c11eab541a63efd0f693bab3b2f3fa6f841&amp;req=diAjEcl6n4dcWfMW1HO4zWHctBiRk9mvyoyXAW0OlXpc9GcZJYzZnmhOwjnS%0AsMBp%0A)

7. The setup screen displays a TXT record. **Copy the full Value using the copy button**; it begins with `anthropic-domain-verification-` and is longer than what's visible in the box. In your DNS provider, add a TXT record to your domain with **Value** set to the copied string. The domain must exactly match what you entered in the previous step, including any subdomains. Add the record alongside any existing TXT records; don't replace them. The value is case-sensitive, so paste it exactly. Refer to your DNS provider's documentation for instructions on adding TXT records.

  1. **Important:** Save the TXT value before leaving the setup screen. Once the domain shows as Pending, the admin console doesn't display the value again. If you lose it, you'll need to remove and re-add the domain, which generates a new value.

8. Wait 10 minutes for your DNS change to propagate.

  - **Note:** *DNS changes can take 24-48 hours to propagate globally.*

9. When you see the green "Verified" badge, you can close the instructions page.

10. If your domain shows as "Pending," use the "Refresh" button.
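
If you'd like to see whether the TXT record is visible before clicking "Refresh," you can query it yourself. This is a minimal sketch, assuming the `dig` command-line tool is installed. The function names and the sample record value are hypothetical placeholders, not anything Claude generates.

```python
import shlex
import subprocess

PREFIX = "anthropic-domain-verification-"


def parse_txt(dig_output):
    """Turn `dig +short TXT` output into a list of TXT record values."""
    records = []
    for line in dig_output.splitlines():
        line = line.strip()
        # TXT answers are quoted; skip unquoted lines such as CNAME targets.
        if line.startswith('"'):
            # A long record can be printed as several quoted chunks, so join them.
            records.append("".join(shlex.split(line)))
    return records


def lookup_txt(domain):
    """Run dig (assumed to be installed) and return the domain's TXT values."""
    result = subprocess.run(
        ["dig", "+short", "TXT", domain],
        capture_output=True, text=True, check=True,
    )
    return parse_txt(result.stdout)


def verification_records(records):
    """Keep only the values that start with the verification prefix."""
    return [r for r in records if r.startswith(PREFIX)]


# Hypothetical output: an existing SPF record plus a placeholder verification value.
sample = '"v=spf1 -all"\n"anthropic-domain-verification-PLACEHOLDER=VALUE"\n'
print(verification_records(parse_txt(sample)))
```

To check a live domain, call `verification_records(lookup_txt("yourdomain.com"))`. Your local resolver may see a change earlier or later than other resolvers do, so an empty result shortly after saving the record isn't necessarily a problem.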

### If your domain stays Pending

Clicking "Refresh" re-checks your DNS; it won't show Verified until the published TXT record exactly matches the expected value. If it stays Pending after DNS has propagated, check the following:

- **The record exists at the root.** Look up your domain's TXT records with a tool such as **[DNSChecker](https://dnschecker.org/#TXT)** and confirm a record beginning with `anthropic-domain-verification-` appears for `yourdomain.com` (not `www.yourdomain.com` or another subdomain). If it doesn't appear, the record may have been added at the wrong host or hasn't propagated yet.

- **The value matches exactly.** The check is case-sensitive and requires the full string including the `anthropic-domain-verification-…=` prefix. A single character difference will keep it Pending.

- **You haven't removed and re-added the domain.** Each re-add generates a new verification value. If you re-added the domain after publishing the TXT record, the published value no longer matches, and you'll need to update the DNS record with the new value.

If the record is correct and propagated but the status still shows Pending, contact Support.
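
If you saved the expected value, the troubleshooting checks above can be sketched as a comparison between it and the TXT values published for your domain. This is an illustration of the reasoning, not the actual verification logic; the `diagnose` helper, its result labels, and the sample value are all hypothetical.

```python
PREFIX = "anthropic-domain-verification-"


def diagnose(published, expected):
    """Hypothetical helper: label why published TXT values may not verify."""
    if expected in published:
        return "match"  # Exact, case-sensitive match.
    # Compare the prefix case-insensitively so near misses are still found.
    candidates = [r for r in published if r.lower().startswith(PREFIX)]
    if not candidates:
        return "missing"  # Wrong host, or not propagated yet.
    if any(r.lower() == expected.lower() for r in candidates):
        return "case differs"  # Same characters, different capitalization.
    if any(expected.startswith(r) for r in candidates):
        return "truncated"  # Only the beginning of the value was pasted.
    return "different value"  # A typo, or a value from before a re-add.


expected = "anthropic-domain-verification-PLACEHOLDER=Value"  # Made-up example.
print(diagnose([expected.lower()], expected))  # prints "case differs"
```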

![](https://downloads.intercomcdn.com/i/o/lupk8zyo/2047044496/b8df54a0331784cc9ae8f00112aa/bf9609c1-dc93-4665-a066-4cae2fe4b002?expires=1795648500&amp;signature=f883b4cdf87e695c91189b9d2d94ecf38f925c94a6ca78d9cbe313c59ff84d78&amp;req=diAjEcl6mYVWX%2FMW1HO4zVjmWCwGa3y8PM2D8Zcdgrho%2Fm74jDd%2FvCC7b1dS%0AmeeaWToPjRG9twykJaE%3D%0A)

**Note:** Once your domain is verified, you'll see a **Restrict organization creation** toggle under **Security** on the **Organization and access** settings page. Enable this to prevent users from creating new Claude or Console organizations (including personal accounts) using your verified domains.

---

## Step 3: Set up SSO with your Identity Provider

1. Navigate to your **Organization and access** settings in Claude (**[claude.ai/admin-settings/organization](https://claude.ai/admin-settings/organization)**) or your **Identity and access** settings in Console (**[platform.claude.com/settings/identity](https://platform.claude.com/settings/identity)**).

2. In the **Authentication** section, click “Setup SSO” (or “Manage SSO”).

3. Follow the setup guide provided for your Identity Provider (see below for additional guides).

4. At the end of these steps, you’ll be prompted to test single sign-on to confirm the configuration works without errors.

5. Once complete, navigate back to the **Organization and access** settings page for further configuration options.

**Important:** Once SSO is enforced, users who aren't correctly assigned to the Anthropic app in your IdP might be unable to log in. If you have more than one Claude or Console organization connected to your parent organization, consider creating a unique IdP group for each. For more information, see **[enable group mappings](https://support.claude.com/en/articles/13133195-setting-up-jit-or-scim-provisioning#h_adee31eeba)**.
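
One way to catch missing assignments before enforcing SSO is to compare your current member list with the users assigned to the Anthropic app in your IdP. This is a minimal sketch, assuming you can collect both lists as email addresses; the function name and addresses are hypothetical.

```python
def unassigned_members(members, idp_assigned):
    """Return members who have no matching assignment in the IdP app."""
    # Assumption: email addresses can be compared case-insensitively.
    assigned = {email.strip().lower() for email in idp_assigned}
    return sorted(
        email for email in members if email.strip().lower() not in assigned
    )


# Hypothetical lists of current members and IdP app assignments.
members = ["ana@yourdomain.com", "Ben@yourdomain.com", "cho@yourdomain.com"]
idp_assigned = ["ana@yourdomain.com", "ben@yourdomain.com"]
print(unassigned_members(members, idp_assigned))  # prints ['cho@yourdomain.com']
```

If you use a separate IdP group per organization, run the comparison once per organization against that group's members.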

For IdP-specific setup instructions, see:

- **[Okta SAML](https://workos.com/docs/integrations/okta-saml)**

- **[Entra ID SAML (formerly Azure AD)](https://workos.com/docs/integrations/entra-id-saml)**

- **[Google SAML](https://workos.com/docs/integrations/google-saml)**

- **[OneLogin SAML](https://workos.com/docs/integrations/onelogin-saml)**

- **[JumpCloud SAML](https://workos.com/docs/integrations/jumpcloud-saml)**

- **[Duo SAML](https://workos.com/docs/integrations/duo-saml/4-enter-duo-saml-settings-in-your-workos-dashboard)**

---

## Step 4: Choose to require SSO

You can now toggle on **Require SSO for Console**, **Require SSO for Claude**, or both in the **Authentication** section of the **Organization and access** page:

![](https://downloads.intercomcdn.com/i/o/lupk8zyo/2312690200/bd2403586d4f6651ccd79e2a45af/b9f8d7ce-0def-49d9-bfb2-3a14352d7214?expires=1795648500&amp;signature=f93a83c8079c2df47dddce204da765867969f1660ab87af7c999481e9ead3f0f&amp;req=diMmFM93nYNfWfMW1HO4zdAICgqnBnQPItXtKivx6ZGlLs8dZwDNEY5fkfdI%0AxO1Yrd1ww9JEvdKtpWU%3D%0A)

When SSO is required, users must use the “Continue with SSO” option to log in to their Claude/Console accounts. When SSO is not required, they will have the option to choose “Continue with SSO” or “Continue with email.”

Before you decide, review **[What happens to existing users when SSO is enabled](https://support.claude.com/en/articles/10276682-important-considerations-before-enabling-single-sign-on-sso-and-jit-scim-provisioning#h_644f467167)**.

---

## Step 5: Choose your provisioning approach

Once SSO is enabled, you need to decide how users will be added to your organization by choosing an option within the **User provisioning** section of your **Organization and access** settings.

**Invite only** is the default. Users are added and removed directly in your Claude or Console settings. Please see **[Manage members on Team and Enterprise plans](https://support.claude.com/en/articles/13133750-managing-members-on-team-and-enterprise-plans)**.

**Just-in-Time (JIT) provisioning** can be enabled to automatically provision users when they first log in. By default, users assigned to your Anthropic IdP app receive the User role on their first login. This is the simplest automated option and requires no additional configuration beyond selecting "Just-in-Time (JIT)" as your provisioning mode.

### Enable group mappings: when to configure additional provisioning features

For more control over provisioning, see **[Set up JIT or SCIM provisioning](https://support.claude.com/en/articles/13133195-setting-up-jit-or-scim-provisioning)**. You'll want to review this guide if you need to:

- Automatically assign roles or seat tiers based on IdP group membership.

- Use SCIM directory sync for automatic provisioning and deprovisioning.

- Manage access across multiple organizations (e.g., if you have both a Team/Enterprise organization and a Console organization linked to the same parent and need to control which users are provisioned to each).
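
The provisioning choices in this step can be sketched as a small decision helper. It's a simplified summary rather than a product setting: the function and its parameters are hypothetical, and it doesn't account for which options your plan includes.

```python
def suggest_provisioning(auto_add=False, auto_remove=False,
                         group_based_roles=False, multiple_orgs=False):
    """Hypothetical helper: return (mode, whether to review the JIT/SCIM guide)."""
    if auto_remove:
        mode = "SCIM"  # Directory sync covers provisioning and deprovisioning.
    elif auto_add:
        mode = "JIT"  # Users are provisioned when they first log in.
    else:
        mode = "Invite only"  # The default: manage members directly.
    # SCIM, group-based roles or seat tiers, and multiple orgs need more setup.
    review_guide = mode == "SCIM" or group_based_roles or multiple_orgs
    return mode, review_guide


print(suggest_provisioning(auto_add=True))  # prints ('JIT', False)
```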

**Note:** We don't currently support IdP-initiated login for Claude Console organizations that share SSO settings with a Team or Enterprise plan organization. Users who start an IdP-initiated login are redirected to claude.ai instead. As a workaround, if your IdP supports it, create a bookmark called "Claude Console" that links to `platform.claude.com/login?sso=true`, which sends users to Console for service provider (SP)-initiated login.

---

## Update your SSO certificate or client secret

When your Identity Provider’s X.509 signing certificate (SAML) or client secret (OpenID Connect) expires or is rotated, you’ll need to update it in Claude or Console to maintain SSO functionality.

1. Navigate to your settings:

  - For Team and Enterprise plans: **[claude.ai/admin-settings/organization](https://claude.ai/admin-settings/organization)**

  - For Claude Console: **[platform.claude.com/settings/identity](https://platform.claude.com/settings/identity)**

2. In the **Authentication** section, click “Manage SSO.”

3. Update the credential for your connection type:

  1. **SAML:** Find the **Metadata configuration** section, click “Edit,” and update your certificate information.

  2. **OpenID Connect:** Replace the expired client secret with the new one from your Identity Provider. OpenID Connect connections don’t use a certificate.

4. Save your changes.

5. Click "Test sign-in" on the same page to confirm everything is working.
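
For SAML connections, it can help to confirm that your IdP's metadata actually contains the new certificate before you update it. This is a minimal sketch, assuming you've downloaded standard SAML 2.0 metadata XML from your IdP; the function name is hypothetical. It lists the SHA-256 fingerprint of each signing certificate so you can compare it with the fingerprint of the new certificate.

```python
import base64
import hashlib
import xml.etree.ElementTree as ET

# Standard namespaces for SAML 2.0 metadata and XML Signature.
NS = {
    "md": "urn:oasis:names:tc:SAML:2.0:metadata",
    "ds": "http://www.w3.org/2000/09/xmldsig#",
}


def signing_fingerprints(metadata_xml):
    """Return SHA-256 hex fingerprints of the IdP's signing certificates."""
    root = ET.fromstring(metadata_xml)
    fingerprints = []
    for key in root.iterfind(".//md:IDPSSODescriptor/md:KeyDescriptor", NS):
        # A KeyDescriptor with no "use" attribute covers signing too.
        if key.get("use", "signing") != "signing":
            continue
        for cert in key.iterfind(".//ds:X509Certificate", NS):
            # Strip whitespace, then decode the base64 text to DER bytes.
            der = base64.b64decode("".join(cert.text.split()))
            fingerprints.append(hashlib.sha256(der).hexdigest())
    return fingerprints
```

Pass the contents of your metadata file to `signing_fingerprints`. The function returns a list because metadata can contain more than one signing certificate, for example during a rotation.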

**Important:** If **Require SSO** is turned on and your certificate or client secret has already expired, no one in your organization can sign in to update it, because every sign-in option routes through SSO. **[Contact Support](https://support.claude.com/en/articles/9015913)** from an Owner’s or Primary Owner’s email address and we’ll help you regain access so an Owner can update it. To avoid this, note the expiry date of your certificate or client secret in your Identity Provider and rotate it ahead of time.
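
To track a certificate's expiry date, you could run a small reminder check. This is a minimal sketch, assuming you have the certificate as a PEM file and pass in the `notAfter=` line printed by `openssl x509 -noout -enddate -in cert.pem`. The function names, the `cert.pem` filename, and the 30-day window are assumptions for illustration.

```python
import ssl
import time

SECONDS_PER_DAY = 86400


def days_left(enddate_line, now=None):
    """Days until expiry, from a line like 'notAfter=Jan  5 09:34:43 2030 GMT'."""
    _, _, stamp = enddate_line.strip().partition("=")
    expires = ssl.cert_time_to_seconds(stamp)  # Seconds since the epoch, in UTC.
    current = time.time() if now is None else now
    return (expires - current) / SECONDS_PER_DAY


def should_rotate(enddate_line, warn_days=30, now=None):
    """True once expiry is within the window (30 days is an assumed default)."""
    return days_left(enddate_line, now) <= warn_days


# Hypothetical expiry date that has already passed.
print(should_rotate("notAfter=Jan  5 09:34:43 2018 GMT"))  # prints True
```

This check only applies to SAML certificates. For an OpenID Connect client secret, use the expiry date shown in your Identity Provider.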

---

## Turn off SSO

You can toggle **Require SSO for Claude** or **Require SSO for Console** off at any time. This will make SSO optional for all users.

To fully disconnect SSO:

1. Turn off **Require SSO for Claude** and **Require SSO for Console** if they’re on. Otherwise, people can be blocked from signing in until the change takes effect.

2. Click “Manage SSO.”

3. Select “Delete connection” under **Danger zone**.

4. Type DELETE CONNECTION to confirm.

**Important:** This can’t be undone. It signs out everyone with an email address on your verified domains, and they sign back in with an email login link.
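
Because deleting the connection signs people out, you may want to notify them first. This is a minimal sketch that filters a member list by verified domain. The function name and addresses are hypothetical.

```python
def affected_by_disconnect(emails, verified_domains):
    """Return the addresses whose domain is one of the verified domains."""
    domains = {d.lower() for d in verified_domains}
    # Take the text after the last "@".
    return [e for e in emails if e.rpartition("@")[2].lower() in domains]


# Hypothetical member list and verified domain.
emails = ["ana@yourdomain.com", "guest@partner.example", "ben@YourDomain.com"]
print(affected_by_disconnect(emails, ["yourdomain.com"]))
# prints ['ana@yourdomain.com', 'ben@YourDomain.com']
```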

---

## Locked out of admin access?

If none of your Owners or Admins can sign in (for example, after a certificate or client secret expiry, an Identity Provider change, or a group mapping that removed your administrators), contact Support from an Owner’s or Primary Owner’s email address. We’ll verify your ownership of the organization and help you regain access so you can correct the configuration.