Set up JIT or SCIM provisioning

This guide covers how to configure user provisioning and role assignment for your Claude or Claude Console organization.

JIT provisioning is available for Team plans, Enterprise plans, and Console organizations. SCIM provisioning is available for Enterprise and Console organizations only.

Before you begin: This guide assumes you have already completed the steps in Set up single sign-on (SSO), including domain verification and SSO configuration with your Identity Provider (IdP), and you have an Admin (Console) or Owner (Claude) role.


Step 1: Choose your provisioning mode

Once SSO is configured, decide how users will be provisioned to your organization. You control this in the User provisioning section of Organization settings > Organization and access.

Provisioning options

Invite only (default): Users are added and removed directly in Claude or Console settings.

Just-in-time (JIT): Users assigned to your Anthropic IdP app are automatically provisioned when they first log in. JIT is available for Team plans, Enterprise plans, and Console organizations.

SCIM directory sync: Users are automatically provisioned and deprovisioned based on assignments in your IdP, without requiring them to log in first. SCIM is available for Enterprise plans and Console organizations with their own parent organization or joined to an Enterprise parent organization. SCIM is not available for Team plans or Console organizations joined to a Team plan's parent organization.
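
The availability rules above can be summarized as a small lookup. This is a minimal sketch for planning purposes; the function name and the string labels for products, parent organizations, and modes are hypothetical and do not correspond to a product API.

```python
from typing import Optional


def available_modes(product: str, parent: Optional[str] = None) -> set[str]:
    """Return the provisioning modes an organization can choose from.

    Assumption: all labels here are hypothetical.
    product: "team", "enterprise", or "console"
    parent:  Console only; "own", "enterprise", or "team"
    """
    # Invite only and JIT are open to every product listed above.
    modes = {"invite_only", "jit"}
    if product == "enterprise":
        modes.add("scim")
    elif product == "console" and parent in {"own", "enterprise"}:
        # Console qualifies unless it is joined to a Team plan's parent org.
        modes.add("scim")
    return modes


print(sorted(available_modes("console", parent="team")))
```

For a Console organization, the parent organization decides whether SCIM is an option, so check that first.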

Provisioning behavior overview

Use this table to help decide which provisioning mode is right for your organization:

| Mode | Provisioning | Role and seat type changes | Removal |
| --- | --- | --- | --- |
| Invite only | Users are manually added | Roles and seat types are manually changed | Users are manually removed |
| Just-in-time (JIT) | Users assigned to your IdP app are provisioned at login with the User role | Roles and seat types are manually changed | Manual removal required: users removed from your IdP app can no longer log in, but remain in the user list until they attempt to log in or are removed |
| JIT + group mappings | Users in at least one mapped group are provisioned at login with the highest-permissioned role from their group memberships | Roles and seat types update on next login based on group membership | Users without group access can't log in, but remain in the user list until they attempt to log in or are manually removed |
| SCIM directory sync | Users assigned to your IdP app are automatically provisioned to all organizations joined to your parent org | Roles and seat types are manually changed | Users removed from your IdP app are automatically removed |
| SCIM + group mappings | Users in at least one mapped group are automatically provisioned, with the appropriate role, to only those orgs joined to the parent org where that group is added | Role and seat type changes propagate automatically based on group membership | Users are automatically removed when group access is revoked |
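
The two SCIM modes differ in which joined organizations a user lands in. The following is a rough model of that difference, assuming the user must be assigned to the IdP app in both modes; the function, organization names, and group names are hypothetical.

```python
def scim_target_orgs(
    assigned_to_app: bool,
    user_groups: set[str],
    groups_by_org: dict[str, set[str]],
    group_mappings_on: bool,
) -> set[str]:
    """Return the joined orgs a user would be provisioned to (illustrative model)."""
    # Assumption: app assignment is required with or without group mappings.
    if not assigned_to_app:
        return set()
    if not group_mappings_on:
        # Plain SCIM: every org joined to the parent org.
        return set(groups_by_org)
    # SCIM + group mappings: only orgs that map one of the user's groups.
    return {org for org, groups in groups_by_org.items() if user_groups & groups}


# Hypothetical joined orgs and the IdP groups added in each one.
groups_by_org = {
    "claude-org": {"claude-users"},
    "console-org": {"console-developers"},
}
print(sorted(scim_target_orgs(True, {"claude-users"}, groups_by_org, False)))
print(sorted(scim_target_orgs(True, {"claude-users"}, groups_by_org, True)))
```

If several organizations share your parent org and not everyone should join all of them, group mappings are what scope access.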

Both JIT and SCIM can be combined with Enable group mappings to assign roles or seat tiers based on IdP group membership. If you select either mode, Enable group mappings appears in the User provisioning section.

Available roles and seat tiers

| Product | Roles | Seat types |
| --- | --- | --- |
| Team plan | Owner, Admin, User | Premium, Standard |
| Seat-based Enterprise plan | Owner, Admin, User, Custom | Premium, Standard |
| Usage-based Enterprise plan (with two seat types) | Owner, Admin, User, Custom | Chat, Chat + Claude Code |
| Usage-based Enterprise plan (single seat type) | Owner, Admin, User, Custom | Enterprise |
| Console | Admin, Developer, Limited Developer, Billing, Claude Code User, User | |

For information on purchasing seats or adjusting your plan's seat allocation, see our guides for Team plans and Enterprise plans.
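
If you draft your group mappings ahead of time, you can check them against the roles and seat types listed above. This is a minimal sketch; the plan keys, function name, and group names are hypothetical, and Console is assumed to have no seat types because none are listed for it.

```python
ENTERPRISE_ROLES = {"Owner", "Admin", "User", "Custom"}

# Hypothetical plan keys -> (roles, seat types), copied from the listing above.
PLAN_OPTIONS = {
    "team": ({"Owner", "Admin", "User"}, {"Premium", "Standard"}),
    "enterprise_seat_based": (ENTERPRISE_ROLES, {"Premium", "Standard"}),
    "enterprise_usage_two_seats": (ENTERPRISE_ROLES, {"Chat", "Chat + Claude Code"}),
    "enterprise_usage_single_seat": (ENTERPRISE_ROLES, {"Enterprise"}),
    # Assumption: Console has no seat types.
    "console": (
        {"Admin", "Developer", "Limited Developer", "Billing", "Claude Code User", "User"},
        set(),
    ),
}


def unsupported_values(
    plan: str, role_map: dict[str, str], seat_map: dict[str, str]
) -> list[str]:
    """Return drafted roles and seat types that the plan does not offer."""
    roles, seats = PLAN_OPTIONS[plan]
    bad_roles = set(role_map.values()) - roles
    bad_seats = set(seat_map.values()) - seats
    return sorted(bad_roles | bad_seats)


# A Team plan has no Custom role, so this draft is flagged.
print(unsupported_values("team", {"claude-custom": "Custom"}, {"claude-premium": "Premium"}))
```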


Step 2: Set up SCIM directory sync (if using SCIM)

Note: Skip this step if you're using Invite only or JIT provisioning.

If you chose SCIM as your provisioning mode, connect your Identity Provider to Anthropic before you enable SCIM.

  1. Navigate to your Organization and access settings in Claude (claude.ai/admin-settings/organization) or your Identity and access settings in Console (platform.claude.com/settings/identity).

  2. In the User provisioning section, click “Setup SCIM” (or “Manage SCIM”) next to SCIM directory sync.

  3. Follow the WorkOS setup guide to configure SCIM in your Identity Provider. You'll need to copy values from WorkOS into your IdP's Anthropic application.

‼️ When you reach the IdP Group step, pause and review Steps 3 and 4 of this guide alongside the IdP-specific guides.

For IdP-specific JIT / SCIM setup instructions, see the setup guide for your Identity Provider.

Once your IdP is connected, continue to Step 3.
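
For background on what this connection carries, the sketch here builds two standard SCIM 2.0 message bodies: one that describes a user and one that deactivates a user. You don't send these yourself; your IdP does. The helper names and user details are hypothetical, and the exact attributes and operations your IdP sends may differ.

```python
import json

USER_SCHEMA = "urn:ietf:params:scim:schemas:core:2.0:User"
PATCH_SCHEMA = "urn:ietf:params:scim:api:messages:2.0:PatchOp"


def user_resource(email: str, given: str, family: str) -> dict:
    """Build a SCIM User resource (RFC 7643)."""
    return {
        "schemas": [USER_SCHEMA],
        # Assumption: the IdP uses the email address as userName.
        "userName": email,
        "name": {"givenName": given, "familyName": family},
        "emails": [{"value": email, "primary": True}],
        "active": True,
    }


def deactivate_patch() -> dict:
    """Build a SCIM PATCH body (RFC 7644) that sets active to false."""
    # Assumption: the IdP deactivates users this way rather than deleting them.
    return {
        "schemas": [PATCH_SCHEMA],
        "Operations": [{"op": "replace", "path": "active", "value": False}],
    }


print(json.dumps(user_resource("ada@example.com", "Ada", "Example"), indent=2))
print(json.dumps(deactivate_patch(), indent=2))
```

Because the IdP pushes these changes, SCIM can add or remove members without waiting for them to log in.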


Step 3: Configure provisioning mode and enable group mappings

  1. Find the User provisioning section of your settings.

  2. Select your chosen option:

    1. Invite only: New members can only join if manually invited by an existing member. SSO access alone won't add them to your org.

    2. Just-in-time (JIT): Allow people with SSO access to join when they first log in. Each new member uses one of your available seats.

    3. SCIM directory sync: Add or remove members automatically as your directory changes. Your org always stays current.

  3. If you selected “Just-in-time (JIT)” or “SCIM directory sync,” do NOT click “Save changes” immediately. You must first ensure all users are assigned to your Anthropic application in your IdP.

  4. Once you’ve confirmed all users are assigned in your IdP, you can either:

    1. Click “Save changes” to complete the setup and trigger the initial provisioning, or

    2. Toggle on Enable group mappings and move to Step 4.

Important: If you save before all users are assigned, the unassigned users will be deprovisioned from the organization. Where it's available, the admin console previews what the sync will change, including how many members will be removed, before applying it. Review the preview before you confirm, and cancel if the removal count is higher than you expect. Learn more about how SCIM sync works.
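
You can also estimate the removal count yourself by comparing current members with the users assigned to your Anthropic application. This is a minimal sketch, assuming you have both lists as email addresses; the function, addresses, and threshold are hypothetical, and it ignores exceptions such as the Primary Owner exemption.

```python
def preview_removals(
    members: list[str], assigned_in_idp: list[str], max_expected: int
) -> tuple[list[str], bool]:
    """Return (members at risk of removal, whether the count is within expectations)."""
    current = set(members)
    assigned = set(assigned_in_idp)
    at_risk = sorted(current - assigned)
    return at_risk, len(at_risk) <= max_expected


# Hypothetical data: one member has not been assigned to the app yet.
members = ["ada@example.com", "lin@example.com", "sam@example.com"]
assigned = ["ada@example.com", "lin@example.com"]
at_risk, ok_to_save = preview_removals(members, assigned, max_expected=0)
print(at_risk, ok_to_save)  # ['sam@example.com'] False
```

If anyone unexpected appears in the list, assign them in your IdP before you save.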


Step 4: Configure groups in your Identity Provider and map groups to roles and seat types

  1. Create groups in your IdP for each role you want to assign. Unless you're on the single-seat Enterprise plan, create groups for each seat type as well.

    1. While there are no longer naming requirements for these groups, we recommend including something in the group name (e.g., anthropic-claude- or anthropic-console-) to make them easier to identify.

  2. Add users to the groups you created. Make sure at least one user, starting with yourself, is in a group that will be mapped to an Admin (Console) or Owner (Claude) role.

  3. Return to your Organization and access or Identity and access settings in Claude or Console, and find User provisioning.

  4. Toggle Enable group mappings on (if it’s not already).

  5. In the Enable group mappings section, click “Add” next to each role and select the corresponding group from your IdP in the dropdown.

    1. When using group mappings, you must assign every user to a role-based group, or they won’t be provisioned an account. Assigning users to seat-tier groups is optional.

    2. You can map an IdP group to the “Custom” role. Members assigned this role have no default permissions; their access is determined entirely by the custom roles assigned to their groups in Claude.

  6. For all plans except single-seat Enterprise: In the Assign seat tiers to IdP groups section (optional), click "Add" next to each seat type and select the corresponding group from your IdP. If a user isn't assigned to a seat type group, they will be assigned to the highest available type by default.

    1. For single-seat Enterprise: Seat type mapping does not apply. All provisioned users are automatically assigned an Enterprise seat, provided one is available in your organization.

  7. Verify all necessary groups are mapped to the appropriate roles and seat types.

  8. Click “Save changes.”

    1. Note: Microsoft Entra pushes SCIM changes only every 40 minutes, so there may be a delay before changes appear. To check which users are synced from your IdP, click "Manage SCIM" and view the Directory. Users listed in the Directory will be provisioned to Claude / Console.

Important: All users who need access must be assigned to the appropriate groups before you save your group mappings configuration. These users should already be assigned to your Anthropic application in your IdP from when you enabled SSO.
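
The mapping rules in this step can be modeled to predict what a given user will receive. This is a rough sketch of JIT with group mappings for a plan with Premium and Standard seats, assuming Owner outranks Admin, Admin outranks User, and Premium outranks Standard. The Custom role and users in more than one seat type group are left out, and the function and group names are hypothetical.

```python
from typing import Optional

# Assumption: both lists are ordered highest first.
ROLE_RANK = ["Owner", "Admin", "User"]
SEAT_RANK = ["Premium", "Standard"]


def resolve_access(
    user_groups: set[str],
    role_map: dict[str, str],
    seat_map: dict[str, str],
    open_seats: dict[str, int],
) -> Optional[tuple[str, str]]:
    """Return (role, seat type), or None if the user would not be provisioned."""
    roles = {role_map[g] for g in user_groups if g in role_map}
    if not roles:
        return None  # A role-based group is required.
    role = min(roles, key=ROLE_RANK.index)  # With JIT, the highest-permissioned role wins.

    mapped_seats = [seat_map[g] for g in user_groups if g in seat_map]
    if mapped_seats:
        return role, mapped_seats[0]  # This sketch handles one seat type group per user.

    # With no seat type group, the user gets the highest available type.
    seat = next((s for s in SEAT_RANK if open_seats.get(s, 0) > 0), None)
    if seat is None:
        return None  # Adding a member needs an available seat.
    return role, seat


# Hypothetical mappings.
role_map = {"anthropic-claude-admins": "Admin", "anthropic-claude-users": "User"}
seat_map = {"anthropic-claude-standard": "Standard"}
open_seats = {"Premium": 2, "Standard": 10}

groups = {"anthropic-claude-admins", "anthropic-claude-users"}
print(resolve_access(groups, role_map, seat_map, open_seats))  # ('Admin', 'Premium')
```

Note the default: a user with no seat type group takes the highest available seat, so map seat groups if you want to reserve Premium seats.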

How the Primary Owner role works with SCIM

  • Your organization's Primary Owner is exempt from SCIM reconciliation. If the Primary Owner account is not present in the IdP directory, or is not a member of any group mapped to a role, it will be skipped when SCIM syncs. The Primary Owner's membership and role are preserved.

  • This exemption applies only to the single Primary Owner role. Owner and Admin roles are not exempt and must be in a group mapped to a role, or they will be removed when SCIM group mappings are enabled.

  • The Primary Owner role cannot be assigned via SCIM group mappings. It can only be transferred manually from Organization settings > Members. Set your intended Primary Owner before enabling SCIM.

  • The Primary Owner is not exempt from SSO sign-in enforcement. SSO enforcement is applied by email domain; if the Primary Owner's email is on an enforced domain, they must authenticate through SSO.
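
The points above amount to two separate checks: one for SCIM removal, which skips the Primary Owner, and one for SSO enforcement, which does not. A minimal sketch, assuming group mappings are enabled; the function names, addresses, and groups are hypothetical.

```python
def removed_by_sync(
    members: set[str],
    primary_owner: str,
    groups_by_user: dict[str, set[str]],
    role_mapped_groups: set[str],
) -> set[str]:
    """Return members a sync would remove when group mappings are enabled."""
    return {
        member
        for member in members
        # Only the Primary Owner is skipped; Owners and Admins are not.
        if member != primary_owner
        and not (groups_by_user.get(member, set()) & role_mapped_groups)
    }


def must_use_sso(email: str, enforced_domains: set[str]) -> bool:
    """SSO enforcement depends on the email domain, not on the role."""
    return email.rsplit("@", 1)[-1].lower() in enforced_domains


# Hypothetical org: neither the Primary Owner nor the Admin is in a mapped group.
members = {"primary@example.com", "admin@example.com", "user@example.com"}
groups_by_user = {"user@example.com": {"claude-users"}}
removed = removed_by_sync(members, "primary@example.com", groups_by_user, {"claude-users"})
print(removed)  # {'admin@example.com'}
print(must_use_sso("primary@example.com", {"example.com"}))  # True
```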


Troubleshooting

Users are assigned correctly and appear in the directory, but aren’t being added to Claude as members

Verify that you have enough purchased seats available to add members to your org.

  1. Check the number of available seats shown in Organization settings > Organization and access and purchase additional seats if needed (see our guides for Team plans and Enterprise plans).

  2. Once you have available seats, go back to the Organization and access page and click “Sync now” next to Directory sync (SCIM). This triggers a sync that provisions accounts for users not yet added as members.
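
To work out how many seats to purchase, compare the users waiting to be provisioned with the seats you have open. A minimal sketch, assuming each new member uses one seat and all seats are interchangeable; the function and addresses are hypothetical.

```python
def seats_to_purchase(
    directory_users: set[str], members: set[str], available_seats: int
) -> int:
    """Return how many extra seats are needed to provision everyone pending."""
    pending = directory_users - members  # In the directory but not yet members.
    # Assumption: one seat per pending user, seat types ignored.
    return max(0, len(pending) - available_seats)


directory = {"a@example.com", "b@example.com", "c@example.com", "d@example.com"}
members = {"a@example.com"}
print(seats_to_purchase(directory, members, available_seats=1))  # 2
```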

Users aren't being provisioned with the correct role

  1. Verify the user is assigned to the correct group in your IdP.

  2. Verify the group is mapped to the correct role in your Organization and access settings.

  3. For JIT: The user needs to log out and log back in for role changes to take effect.

  4. For SCIM: Click "Sync" to prompt an immediate sync, or wait for the automatic sync cycle.
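
These checks run in order, and the first one that fails points to the fix. The sequence can be sketched as follows; the function, mode labels, and group names are hypothetical.

```python
def next_step(
    mode: str,
    user_groups: set[str],
    intended_group: str,
    intended_role: str,
    role_map: dict[str, str],
) -> str:
    """Return the first action to try. Assumption: mode is "jit" or "scim"."""
    if intended_group not in user_groups:
        return "add the user to the group in the IdP"
    if role_map.get(intended_group) != intended_role:
        return "map the group to the correct role"
    # Membership and mapping look right, so the change may not have propagated yet.
    if mode == "jit":
        return "log out and log back in"
    return "sync now or wait for the next cycle"


role_map = {"claude-admins": "User"}  # Hypothetical misconfigured mapping.
print(next_step("scim", {"claude-admins"}, "claude-admins", "Admin", role_map))
```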

I lost Admin/Owner access after enabling group mappings

This happens when the person configuring group mappings isn't assigned to a group mapped to an Admin or Owner role, causing their permissions to be downgraded to User.

To fix this:

Option 1: Have another Admin/Owner reinstate your role

  1. Contact another Admin or Owner of your organization.

  2. Ask them to navigate to Organization settings > Organization (for Claude) or Settings > Members (for Console).

  3. Have them change your role back to Admin or Owner.

Option 2: Fix via your Identity Provider

  1. In your IdP, assign yourself to a group with the correct prefix that maps to an Admin or Owner role.

  2. For JIT: Log out and log back in to regain access.

  3. For SCIM: Ask another Admin or Owner to click "Sync" in the Organization and access settings, or wait for the automatic sync cycle.
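
To avoid this lockout, confirm before saving that one of your own groups maps to the role you need. A minimal sketch, assuming the required role is Owner for Claude and Admin for Console as in Step 4; the function, product labels, and group names are hypothetical.

```python
# Assumption: the role needed to keep managing these settings, per product.
REQUIRED_ROLE = {"claude": "Owner", "console": "Admin"}


def keeps_access(product: str, my_groups: set[str], role_map: dict[str, str]) -> bool:
    """Return True if one of my IdP groups maps to the required role."""
    return any(role_map.get(group) == REQUIRED_ROLE[product] for group in my_groups)


# Hypothetical mappings: this admin is only in the group mapped to User.
role_map = {"claude-owners": "Owner", "claude-users": "User"}
print(keeps_access("claude", {"claude-users"}, role_map))  # False
```

A False result means you should add yourself to the right group in your IdP before clicking “Save changes.”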
