Manage members on Team and Enterprise plans

This guide covers how to add, remove, and manage the people on your Team or Enterprise plan.

Permissions note: Organization Admins can manage members in Organization settings > Members, but only Owners and Primary Owners can access Organization settings > Billing. For more information, see our article about roles and permissions.

For information on purchasing seats or adjusting your plan's seat allocation, see our guides for Team plans and Enterprise plans.


Add members

Add members by invitation

Note: Pending invitations occupy your available seats immediately; a new member does not need to accept the invite to take up a seat.

Admins and above can add members by following these steps:

  1. Navigate to Organization settings > Members and click “Add member.”

  2. Enter the person's email address (it must use one of your organization's allowed email domains).

  3. Select the appropriate seat type.

  4. Set the role and permissions for the member.

    1. Note: On Enterprise plans, you can also select “Custom” as a member’s role. Members set to this role have their access controlled through group memberships and custom roles. To see exactly what a custom role member can access, open the “⋮” menu on the right side of their row and select "View effective role." For details, see Manage custom roles on Enterprise plans.

  5. Click “Add members.”

This sends the person an email invitation. The invitation expires after 21 days, so you'll need to re-invite them if they don't accept it in that time.
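
If you keep your own record of when invitations were sent, the 21-day window is easy to check. This is a minimal sketch, assuming an invitation counts as expired from day 21 onward (the exact cutoff time isn't specified here). The function name, addresses, and dates are hypothetical.

```python
from datetime import date, timedelta

INVITE_LIFETIME = timedelta(days=21)  # expiration period for invitations


def needs_reinvite(sent_on: date, today: date) -> bool:
    """Hypothetical helper: True once the invitation window has passed."""
    # Assumption: the invite is treated as expired starting on day 21.
    return today >= sent_on + INVITE_LIFETIME


# Hypothetical record of pending invitations and their send dates.
pending = {
    "ana@example.com": date(2025, 3, 1),   # window ends March 22
    "raj@example.com": date(2025, 3, 15),  # window ends April 5
}
today = date(2025, 3, 24)
expired = [email for email, sent in pending.items() if needs_reinvite(sent, today)]
print(expired)  # ['ana@example.com']
```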

Add multiple members at once: You can invite multiple members by clicking "Bulk add" and typing or pasting email addresses separated by commas or new lines.
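
Because each address must use one of your allowed email domains, it can help to clean a long list before pasting it. This is a minimal local sketch, not how Claude itself validates the list. It assumes exact, case-insensitive domain matching, and the helper name, domain, and addresses are hypothetical.

```python
import re

ALLOWED_DOMAINS = {"example.com"}  # hypothetical allowed domain


def prepare_bulk_add(text: str, allowed: set[str]) -> tuple[list[str], list[str]]:
    """Hypothetical helper: split, de-duplicate, and sort addresses by domain."""
    accepted, rejected = [], []
    for raw in re.split(r"[,\n]+", text):  # commas or new lines
        email = raw.strip().lower()  # assumption: case doesn't matter
        if not email or email in accepted or email in rejected:
            continue  # skip blanks and duplicates
        local, _, domain = email.rpartition("@")
        # Entries without "@" have an empty local part and are rejected.
        if local and domain in allowed:
            accepted.append(email)
        else:
            rejected.append(email)
    return accepted, rejected


pasted = "ana@example.com, raj@example.com\nlee@other.test\nAna@example.com"
accepted, rejected = prepare_bulk_add(pasted, ALLOWED_DOMAINS)
print("\n".join(accepted))  # one address per line, ready to paste
print("Check these:", rejected)
```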

Note: The seat type selector only shows seat types your plan already owns. If all seats of the selected type are assigned, you'll be prompted to purchase one. See our guides for Team plans and Enterprise plans for more information.
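
Since pending invitations already occupy seats, they count against what's left of a seat type. The arithmetic can be sketched as follows, assuming you count accepted members and pending invitations separately for the selected seat type. The function name and numbers are hypothetical.

```python
def seats_to_purchase(owned: int, assigned: int, pending: int, new_invites: int) -> int:
    """Hypothetical helper: extra seats of one type needed for new invites."""
    # Pending invitations hold a seat just like accepted members do.
    # Assumption: `assigned` counts accepted members only.
    free = max(0, owned - assigned - pending)
    return max(0, new_invites - free)


# 20 seats, 15 members, 3 pending invites: 2 are free, so 4 invites need 2 more.
needed = seats_to_purchase(owned=20, assigned=15, pending=3, new_invites=4)
print(needed)  # 2
```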

Add members via organization discovery

Members can also join your organization on their own through organization discovery. When you enable discoverability, colleagues with a matching email domain can find your organization during signup and request to join without an invitation. You can configure whether they're added automatically or require your approval. See Find and join a Team or Enterprise organization for details.

Share an invite link

Admins and above can generate a shareable invite link and distribute it to teammates (for example, in a Slack channel, email thread, or team wiki) without entering individual email addresses.

Availability:

  • Team plans: Invite links are enabled by default for new organizations.

  • Enterprise plans (non-SSO): Invite links are disabled by default. Admins can enable them in Organization settings > Organization and access.

  • SSO organizations: Invite links are not available. Member provisioning is managed through your Identity Provider.

To find and copy your invite link, navigate to Organization settings > Organization and access. New members who join via the link are assigned to the lowest seat tier with seats available, and default to a Standard seat if no tier has one.
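
That seat rule can be sketched as a search from the lowest tier upward. This is an illustration rather than Claude's implementation. It assumes a plan with only Standard and Premium tiers, ranked in that order, and the function name is hypothetical.

```python
# Assumption: two tiers, with Standard ranked below Premium.
TIERS_LOW_TO_HIGH = ["Standard", "Premium"]


def seat_for_link_join(free_seats: dict[str, int]) -> str:
    """Hypothetical helper: tier for a member who joins through the link."""
    for tier in TIERS_LOW_TO_HIGH:
        if free_seats.get(tier, 0) > 0:
            return tier  # lowest tier that still has a free seat
    return "Standard"  # fallback when no tier has a free seat


print(seat_for_link_join({"Standard": 3, "Premium": 1}))  # Standard
print(seat_for_link_join({"Standard": 0, "Premium": 1}))  # Premium
print(seat_for_link_join({"Standard": 0, "Premium": 0}))  # Standard
```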

Admins can disable the link at any time, which immediately invalidates all existing links. Regenerating the link also invalidates the previous one.

For more details on how the joining flow works, see Join an organization via invite link.

Automated provisioning with SSO

Organizations with single sign-on (SSO) configured can automate member provisioning. Learn more about setting up SSO.

  • Just-in-time (JIT) provisioning: Members assigned to the Anthropic app in your Identity Provider have accounts created automatically the first time they log in. On plans with multiple seat types, users are assigned the highest available seat type at first login. On single-seat Enterprise plans, users are automatically assigned the Enterprise seat. Admins and above can manually reassign seat types afterward in Organization settings > Members.

  • SCIM provisioning (Enterprise plan only): With SCIM directory sync enabled, members assigned to the Anthropic app in your Identity Provider are provisioned automatically, up to the number of total seats on your plan. On plans with multiple seat types, seat types are distributed from highest to lowest available. On single-seat Enterprise plans, all users are automatically assigned the Enterprise seat. Admins and above can manually reassign seat types afterward in Organization settings > Members.

Important: An Owner or Primary Owner must ensure seats are available before new users can be provisioned. We recommend monitoring your seat usage and adding seats proactively to ensure uninterrupted access for your team. You can enable group mappings with JIT or SCIM to provision users directly to a specific role and seat tier.
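
On plans with multiple seat types, both JIT and SCIM fill higher tiers first, which this minimal sketch models. It assumes no group mappings, two tiers (Premium above Standard), and users handled in list order (login order for JIT; the order SCIM uses isn't specified here). The function name, users, and seat counts are hypothetical.

```python
# Assumption: two tiers, with Premium ranked above Standard.
TIERS_HIGH_TO_LOW = ["Premium", "Standard"]


def provision(users: list[str], free_seats: dict[str, int]):
    """Hypothetical helper: give each user the highest tier with a free seat."""
    remaining = dict(free_seats)  # copy so the caller's counts are unchanged
    assigned, waiting = {}, []
    for user in users:  # assumption: users are handled in list order
        tier = next((t for t in TIERS_HIGH_TO_LOW if remaining.get(t, 0) > 0), None)
        if tier is None:
            waiting.append(user)  # no seat left, so the user isn't provisioned
        else:
            remaining[tier] -= 1
            assigned[user] = tier
    return assigned, waiting


assigned, waiting = provision(
    ["ana", "raj", "lee", "sam"], {"Premium": 1, "Standard": 2}
)
print(assigned)  # {'ana': 'Premium', 'raj': 'Standard', 'lee': 'Standard'}
print(waiting)   # ['sam']
```

In this model, whoever is handled first takes the higher tier, so you may want to reassign seat types afterward or use group mappings instead.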


Member-to-member invites

Organization members can invite teammates by email, even if they aren't admins. This makes it easier for your team to grow organically without requiring admin involvement for every new member.

How it works

Any member can access the invite flow from the account selector in Claude. They enter a teammate's email address and submit the invite. What happens next depends on your organization's new member approval setting:

  • Approve one-by-one (default): The invite request goes to an admin for review. The invite is only sent to the teammate after an admin approves it.

  • Approve automatically: The invite is sent right away and the invitee can join immediately.

Invites sent by members follow the same domain restrictions as other join methods: the invitee's email must match one of your organization's allowed domains.

Availability

  • Team plans: Member-to-member invites are enabled by default for new organizations.

  • Enterprise plans: Member-to-member invites are disabled by default. Admins can enable them from Admin settings.

Admin controls

Admins can enable or disable member-to-member invites from Admin settings. When they're disabled, only admins can send invitations. Invitees added through member invites are assigned the default member role and placed in the lowest available seat tier.
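
Taken together, these settings decide what happens when a non-admin member submits an invite. This is a minimal sketch of that decision. The function name, setting values, and outcome labels are hypothetical.

```python
def member_invite_outcome(
    email: str,
    allowed_domains: set[str],
    member_invites_enabled: bool,
    approval: str = "one-by-one",  # default new member approval setting
) -> str:
    """Hypothetical helper: result of an invite sent by a non-admin member."""
    if not member_invites_enabled:
        return "blocked: only admins can invite"
    domain = email.rpartition("@")[2]
    if domain not in allowed_domains:
        return "blocked: domain not allowed"
    if approval == "automatic":
        return "sent"  # the invitee can join immediately
    return "waiting for admin approval"


domains = {"example.com"}  # hypothetical allowed domain
print(member_invite_outcome("ana@example.com", domains, True))
print(member_invite_outcome("ana@example.com", domains, True, "automatic"))
print(member_invite_outcome("lee@other.test", domains, True, "automatic"))
```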


Remove members

To remove a member, navigate to Organization settings > Members, click the menu button to the right of the member, then select "Remove from team." If you are an Owner or Primary Owner, you can't remove yourself from your organization; another Owner or the Primary Owner must remove you from the team.

For Enterprise organizations using SCIM provisioning, members are automatically removed from Claude when they are removed from your Identity Provider.

When a member is removed:

  • They lose access to the organization immediately.

  • The seat they occupied becomes available to assign to another user.

  • If you re-add the member later using the same email address, their account history will be maintained.

Removing a member frees up their seat for reassignment, but does not automatically reduce your plan's total seat count. See our guides for Team plans and Enterprise plans for information on reducing seats.
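
The difference between available seats and total seats can be shown with a small model. This sketch assumes a single seat type and no pending invitations, and the class, addresses, and counts are hypothetical.

```python
from dataclasses import dataclass, field


@dataclass
class Plan:
    """Hypothetical model: one seat type, no pending invitations."""
    total_seats: int
    members: set[str] = field(default_factory=set)

    @property
    def available_seats(self) -> int:
        return self.total_seats - len(self.members)

    def remove_member(self, email: str) -> None:
        # Frees the seat but leaves total_seats unchanged.
        self.members.discard(email)


plan = Plan(total_seats=3, members={"ana@example.com", "raj@example.com"})
plan.remove_member("raj@example.com")
print(plan.total_seats, plan.available_seats)  # 3 2
```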

Note: If you're on a Team plan, the option to remove members from Organization settings > Members will no longer be available after you cancel your plan. For more information, see Cancel your organization's Team plan subscription.


Export member data

Admins and above can export a CSV of your organization's current member list from your organization settings.

The export includes member details such as name, email address, role, and seat type. This is useful for auditing membership, reconciling seat usage, or maintaining an external record of your team.

To export:

  1. Navigate to Organization settings > Members and click the "Export CSV" button at the top of the Members section.

  2. A CSV file will download to your device.


Manage invitations

Resend an expired invitation

You can resend an invite from Organization settings > Members. Click the “Pending” tab, find the member, and select the option to resend the invite.

Revoke a pending invitation

You can revoke a pending invite from Organization settings > Members. Click the “Pending” tab, find the member, and select "Remove from team."


Sign a member out everywhere (beta)

If a member loses a device or their account may be compromised, you can end their sign-in sessions right away without removing them from your organization. There are two ways to do this:

  • In Organization settings: Go to Organization settings > Members, click the three-dot “...” menu to the right of the member, then select "Sign out everywhere."

  • Via the Admin API (Claude Enterprise, beta): The Primary Owner creates an API key with the write:members scope, then calls POST /v1/organizations/users/{user_id}/sign_out. Visit the Claude Platform Docs to learn more about signing a member out everywhere using the Admin API.

Either method ends the member's sessions on every device and revokes their trusted devices. In Claude Code and Claude Desktop sessions authorized for your organization, the member must sign in again on next use. The member stays in your organization and keeps their role, and their chats and projects aren't deleted.
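
The Admin API option might look like the following minimal sketch. The method, path, and write:members scope come from this article. The environment variable name and the user ID are placeholders. See the Claude Platform Docs to learn more about this beta endpoint.

```python
import os
from urllib.parse import quote
from urllib.request import Request, urlopen

BASE_URL = "https://api.anthropic.com"


def build_sign_out_request(user_id: str, api_key: str) -> Request:
    """Hypothetical helper: build (but don't send) the sign-out request."""
    path = f"/v1/organizations/users/{quote(user_id, safe='')}/sign_out"
    headers = {
        "x-api-key": api_key,
        "anthropic-version": "2026-10-21",
    }
    return Request(BASE_URL + path, method="POST", headers=headers)


def sign_out_everywhere(user_id: str) -> int:
    """Hypothetical helper: send the request and return the HTTP status."""
    # Hypothetical variable holding a key with the write:members scope.
    api_key = os.environ["CLAUDE_ADMIN_API_KEY"]
    with urlopen(build_sign_out_request(user_id, api_key), timeout=30) as response:
        return response.status  # urlopen raises HTTPError on 4xx and 5xx


# Preview the request with placeholder values; nothing is sent here.
request = build_sign_out_request("user_123", "placeholder-key")
print(request.get_method(), request.full_url)
```

Building the request separately lets you confirm the target user ID before calling sign_out_everywhere.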

Before you use it:

  • Sessions and trusted devices belong to the person's account, so this also signs them out of any other organization or individual plan they use.

  • Scheduled Claude Code routines keep running, and computers connected to Cowork stay linked.

  • The member can sign in again right away. To keep them out, also remove them from your organization or from your Identity Provider.

  • You can't use it on yourself or on the Primary Owner, and only Owners can sign out other Owners.
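
The role restrictions in the last point can be sketched as a simple check. The check covers only these restrictions, and the function name is hypothetical.

```python
def passes_role_restrictions(actor_role: str, target_role: str, same_person: bool = False) -> bool:
    """Hypothetical helper: whether the sign-out clears the role restrictions in the last point."""
    if same_person or target_role == "Primary Owner":
        return False  # never yourself, never the Primary Owner
    if target_role == "Owner":
        return actor_role == "Owner"  # only Owners can sign out other Owners
    return True  # the last point lists no other restriction


print(passes_role_restrictions("Owner", "User"))           # True
print(passes_role_restrictions("Admin", "Owner"))          # False
print(passes_role_restrictions("Owner", "Primary Owner"))  # False
```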


Frequently asked questions

Can I invite someone who already uses Claude personally with their work email?

Yes. Once they join your team, they'll have both a personal account and a Team or Enterprise plan account. They can switch between accounts by clicking their initials or name in the lower left corner. They can keep both accounts (unless your organization has claimed their account) or close the personal one. Not everything in a personal account moves to the organization. Learn more in Move your personal Claude account to a Team or Enterprise organization.

How do I add a member that I previously removed?

Follow the same steps as for adding a new member. If you use the same email address, their account history will be maintained.

How do I change the Primary Owner?

The current Primary Owner can transfer ownership by following these steps:

  1. Click the Role dropdown next to the member who will become the new Primary Owner and select "Primary Owner."

  2. Type the new Primary Owner's email address in the modal to confirm and transfer ownership.

Important: There can only be one Primary Owner per organization. Following these steps transfers the role to a different user.

What happens to the initial invitation for a new Enterprise organization?

When Anthropic provides a new Enterprise organization and invites the Primary Owner, the same 21-day expiration period applies to that initial invitation. If your invitation has expired, please reach out to your account manager.

How can I check whether my seat is Standard or Premium?

Only Admins and above can see seat types, in the Tier column in Organization settings > Members. If you don’t have an Admin, Owner, or Primary Owner role, you can’t see your own seat type in Claude. To confirm your seat type, ask an Owner or Admin in your organization.
