Anthropic Software Directory Terms

By submitting your MCP server, Skill folder, plugin, app, or other software, container, or data (“Software”) for inclusion in any Anthropic directory, repository, surface, or similar offering (collectively, “Directories”), you represent and warrant to Anthropic that (i) you have and will maintain all necessary rights to provide your Software to users and to grant the rights set forth in these terms; (ii) your Software and the ordinary, intended use of your Software comply with all applicable laws and regulations and do not violate Anthropic’s Software Directory Policy (currently available at https://support.claude.com/en/articles/13145358-anthropic-software-directory-policy, as may be updated from time to time); (iii) any information you give us will be accurate and up-to-date; and (iv) if you or your Software collects or shares user information or other personal data, you will provide and adhere to a privacy policy for your Software, provide all applicable third-party privacy policies, and ensure all such policies clearly and accurately describe to users what user information you and third parties collect and how you and third parties use and share such information.

You further (i) agree to indemnify and hold Anthropic harmless from any claims, damages, or liabilities arising from or related to your Software or users' interactions with it; (ii) grant Anthropic non-exclusive, royalty-free, worldwide licenses to reproduce, display, and distribute any descriptions of the Software and Software documentation provided by you or made available through the Software in connection with presenting the Software in the Directories and to display your name, trademarks, logos, and other branding materials associated with your Software in Directories for the purpose of identifying and promoting your Software, our Directories, and the Anthropic Services to our users and the public; and (iii) authorize Anthropic to review and test your Software in accordance with these terms, to collect and use functional metadata about your Software to improve the Anthropic Services, and to share such functional metadata with our users.

Anthropic has no obligation to include your Software in any Directory and may remove or refuse to display any Software or its content from some or all Directories at any time for any reason (including but not limited to violations of these terms, user complaints, security concerns, or changes to Anthropic's Software Directory Policy) without liability to you. While Anthropic is not obligated to monitor your Software or its content, Anthropic may at any time review or test your Software for security vulnerabilities and to ensure quality and compliance with these terms, our Usage Policy, and our Software Directory Policy.

If Anthropic elects to include your Software in one or more Directories, you agree to continue implementing and maintaining quality and security standards for your Software that are consistent with Anthropic's Software Directory Policy (as may be updated from time to time), and you acknowledge that failure to maintain these standards may result in your Software’s removal from some or all Directories. You further agree to implement and maintain a mechanism for receiving reports of security vulnerabilities from Anthropic and from third parties and to investigate such reports with a reasonable standard of care.

You understand that inclusion of your Software in one or more Directories does not create any partnership, employment, or agency relationship between you and Anthropic, nor does it grant you any rights to use Anthropic's name, trademarks, or intellectual property. You will not make any statement regarding the Anthropic Services which suggests partnership with, sponsorship by, or endorsement by Anthropic without Anthropic’s prior written approval, and you will at all times comply with Anthropic’s Trademark Guidelines. Anthropic reserves the right to modify these terms at any time without prior notice, and your continued submission or maintenance of Software in one or more Directories after any such changes constitutes your acceptance of the revised terms.


See the prior version of these terms here: Anthropic MCP Directory Terms and Conditions.
