Configure session security settings

On Enterprise plans, this feature is available to Owners, Primary Owners, and members with a custom role that has the Identity & Access permission set to "Can manage." It is also available to Console Admins.

Session duration controls let you set a maximum session length for all users in your organization. When this setting is enabled, users must sign in again after the specified period, even if they've been actively using Claude. This helps protect your organization by limiting how long a compromised session can remain valid.
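
The minimal sketch below illustrates why recent activity does not extend a session under this setting. It is not Claude's actual implementation: the `Session` class, its fields, and `must_sign_in_again` are hypothetical names, and it assumes the period is measured from sign-in time.

```python
from dataclasses import dataclass
from datetime import datetime, timedelta, timezone


@dataclass
class Session:
    # Hypothetical record for illustration only.
    signed_in_at: datetime
    last_active_at: datetime


def must_sign_in_again(session: Session, max_length: timedelta, now: datetime) -> bool:
    # Assumption: session age is counted from sign-in.
    # last_active_at is deliberately not read, so activity cannot extend the session.
    return now - session.signed_in_at >= max_length


now = datetime(2025, 1, 8, 9, 30, tzinfo=timezone.utc)
busy_user = Session(
    signed_in_at=datetime(2025, 1, 1, 9, 0, tzinfo=timezone.utc),
    last_active_at=now - timedelta(minutes=1),  # active one minute ago
)
print(must_sign_in_again(busy_user, timedelta(days=7), now))  # True
```

Because the limit ignores activity, someone holding a stolen session cannot keep it alive indefinitely just by continuing to use it.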

Enable session length settings

For Enterprise Admins

  1. Log in to your Enterprise organization as an Owner, Primary Owner, or member with a custom role that has the Identity & Access permission set to "Can manage."

  2. Locate the Security section.

  3. Click "Enable" next to Shortened session length, then select a duration from the dropdown: 1 day, 7 days, 14 days, or 28 days.

  4. Confirm your selection by clicking "Enable."

For Console Admins

  1. Log in to your Console account as an Admin.

  2. Go to the Security page.

  3. Locate the Policies section.

  4. Click "Enable" next to Shortened session length, then select a duration from the dropdown: 1 day, 3 days, or 7 days.

  5. Confirm your selection by clicking "Enable."

What happens after enabling shortened session length?

  • Existing sessions older than the selected duration will expire immediately.

  • Other active sessions will last no longer than the selected duration.

  • Users whose sessions expire will be directed to sign in again.
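
The outcomes above can be sketched as sorting existing sessions into two groups. This is an illustration only, assuming each session's age is counted from sign-in; the function `apply_new_limit` and the session IDs are hypothetical.

```python
from datetime import datetime, timedelta, timezone


def apply_new_limit(
    sign_in_times: dict[str, datetime], limit: timedelta, now: datetime
) -> tuple[list[str], dict[str, datetime]]:
    """Hypothetical helper: split sessions into expired-now and expiring-later."""
    expired: list[str] = []
    scheduled: dict[str, datetime] = {}
    for session_id, signed_in_at in sign_in_times.items():
        # Assumption: the deadline is sign-in time plus the selected duration.
        deadline = signed_in_at + limit
        if deadline <= now:
            expired.append(session_id)  # the user must sign in again
        else:
            scheduled[session_id] = deadline  # still valid until the deadline
    return expired, scheduled


now = datetime(2025, 1, 15, tzinfo=timezone.utc)
sessions = {
    "laptop": datetime(2025, 1, 1, tzinfo=timezone.utc),  # 14 days old
    "phone": datetime(2025, 1, 12, tzinfo=timezone.utc),  # 3 days old
}
expired, scheduled = apply_new_limit(sessions, timedelta(days=7), now)
print(expired)                    # ['laptop']
print(scheduled["phone"].date())  # 2025-01-19
```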

Update session duration

You can change the session duration at any time by selecting a new value from the dropdown. If you select a shorter duration:

  • Sessions older than the new duration will expire immediately.

  • Sessions scheduled to last longer than the new duration will have their expiration moved earlier to match it.
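
Both rules can be sketched as one calculation, shown here for a change from 28 days to 7 days. The function `shortened_expiry` is hypothetical, it assumes durations are counted from sign-in, and it covers only the case where the new duration is shorter.

```python
from datetime import datetime, timedelta, timezone


def shortened_expiry(
    signed_in_at: datetime,
    current_expiry: datetime,
    new_limit: timedelta,
    now: datetime,
) -> datetime:
    """Hypothetical helper: expiry of an active session after the limit is shortened."""
    # Assumption: the new deadline is sign-in time plus the new duration.
    capped = min(current_expiry, signed_in_at + new_limit)
    # A deadline already in the past means the session expires immediately.
    return max(now, capped)


now = datetime(2025, 1, 15, tzinfo=timezone.utc)
old_limit, new_limit = timedelta(days=28), timedelta(days=7)

older = datetime(2025, 1, 1, tzinfo=timezone.utc)   # 14 days old
newer = datetime(2025, 1, 12, tzinfo=timezone.utc)  # 3 days old

print(shortened_expiry(older, older + old_limit, new_limit, now).date())  # 2025-01-15
print(shortened_expiry(newer, newer + old_limit, new_limit, now).date())  # 2025-01-19
```

The older session expires at once, while the newer one moves from February 9 to January 19.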

Disable session length settings

To remove the session length limit, select "Disable" next to Shortened session length. Existing active sessions will still expire at their scheduled time. New sessions will return to the default behavior and remain valid as long as the user stays active.
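
One way to picture this is that each session records its fixed expiry, so turning the setting off only affects sessions created afterward. In this minimal sketch, `Session` and `start_session` are hypothetical, `None` is assumed to mean "no fixed expiry," and the activity-based default behavior is not modeled.

```python
from dataclasses import dataclass
from datetime import datetime, timedelta, timezone
from typing import Optional


@dataclass(frozen=True)
class Session:
    # Hypothetical record. Assumption: None means no fixed expiry.
    expires_at: Optional[datetime]


def start_session(now: datetime, limit: Optional[timedelta]) -> Session:
    # The expiry is computed from the limit in force at sign-in.
    return Session(expires_at=None if limit is None else now + limit)


# Signed in while a 7-day limit was enabled.
before = start_session(datetime(2025, 1, 1, tzinfo=timezone.utc), timedelta(days=7))
# Signed in after the setting was disabled.
after = start_session(datetime(2025, 1, 3, tzinfo=timezone.utc), None)

print(before.expires_at.date())  # 2025-01-08
print(after.expires_at)          # None
```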

Users in multiple organizations

If a user belongs to multiple organizations with different session duration settings, the shortest duration applies. For example, if a user is a member of Organization A (7-day limit) and Organization B (28-day limit), their sessions will expire after 7 days. A single session is shared across all of the user's organizations, so the most restrictive setting takes precedence.
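
The rule amounts to taking a minimum, as in this sketch. The function `effective_limit_days` and Organization C are hypothetical, and the sketch assumes an organization that has not enabled the setting (shown as `None`) adds no limit of its own.

```python
from typing import Optional


def effective_limit_days(org_limits: dict[str, Optional[int]]) -> Optional[int]:
    """Hypothetical helper: the shortest limit among a user's organizations."""
    # Assumption: None means the organization has no session length limit.
    configured = [days for days in org_limits.values() if days is not None]
    # Returns None when no organization has configured a limit.
    return min(configured, default=None)


memberships = {
    "Organization A": 7,
    "Organization B": 28,
    "Organization C": None,  # hypothetical organization without the setting
}
print(effective_limit_days(memberships))  # 7
```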
