Crisis Helpline Support in Claude

For medical emergencies, active injuries, or situations where you're in immediate physical danger, please contact emergency services (such as 911 in the US and Canada, or 112 in much of Europe) or go to your nearest emergency room.

This guidance was developed in partnership with ThroughLine and Koko.

Claude may display crisis support resources in a banner or in its responses. These resources are designed to connect you with people who specialize in helping during difficult moments, and with tools that can help you stay safe. There are two kinds of support you might see:

  • Crisis helplines: talk to a trained person by phone, text, or chat, any time of day.

  • A digital safety plan: a short, personal plan you make to help get through moments when thoughts of suicide or self-harm come up.

Why am I seeing a crisis support message?

You may see a banner in Claude with crisis support resources, such as helplines or a safety plan tool, when your conversation touches on topics that may be related to emotional distress, suicidal thoughts, or self-harm. This banner is surfaced by a separate detection system, not by Claude directly.

These resources are there to make it easier to get help if you want it. You decide whether to use them, and your decision has no consequences for your account.

If the banner doesn't feel relevant to your situation, that's completely okay. You can simply dismiss it. We'd rather offer support when it's not needed than miss an opportunity to help someone who could use it. After you see the banner, it won't appear again for about two hours, but you can always find a helpline at claude.findahelpline.com or make a safety plan on Koko's website.

What is a crisis helpline?

Crisis helplines are free services staffed by trained responders who provide support during tough times. The person you reach could be a volunteer, a counselor, or someone who has been through a similar situation. You can usually get in touch in more than one way, often by phone, text, or online chat. Most helplines operate around the clock, every day of the year, so help is available whenever you need it.

What helplines offer

  • A caring ear: Responders are there to hear what you're experiencing, without judgment or criticism.

  • Safety support: If you're having thoughts of suicide or self-harm, they can work with you to create a plan for staying safe. You can also start a safety plan on your own with Koko (see below).

  • In-the-moment guidance: They can help you work through overwhelming feelings and figure out next steps.

  • Connections to ongoing care: They can point you toward community resources, support groups, or mental health services if you're looking for longer-term help.

  • Support for concerned loved ones: If you're worried about a friend or family member, helplines can help you think through how to be there for them.

You don't need to be at a breaking point to reach out. People contact helplines for all kinds of reasons, sometimes just to have someone listen.

How to connect with a helpline

Contacting a helpline is straightforward, and there's no special preparation needed:

  • Choose your method: Many helplines let you call, text, or chat online. You can check what's available and pick whichever feels most comfortable for you.

  • Speak freely: Share what's on your mind however it comes out. There's no script to follow. Something like "I'm not sure where to start" works perfectly fine.

  • Feel free to let them guide the conversation: The helpline responder will ask some questions to understand your situation and how they can best support you. You're always in control of what you share and where the conversation goes.

  • Share only what you're comfortable with: You can remain anonymous. There's no requirement to provide your name or any identifying details.

A few things to keep in mind

  • Crisis helplines provide immediate support, not ongoing therapy. However, they can help connect you with longer-term resources.

  • For medical emergencies, active injuries, or situations where you're in immediate physical danger, please contact emergency services (911 in the US and Canada, or 112 in much of Europe) or go to your nearest emergency room.

What is a safety plan?

A safety plan is a short, personal guide you can turn to when things feel hard. It helps you spot your own warning signs, then lays out what you can do to get through the moment: things that help you cope, people you can reach out to, and ways to make your surroundings safer.

Safety planning is a widely recommended approach to supporting people who experience thoughts of suicide or self-harm.

Who it's for

A safety plan can help anyone. It's especially helpful if you've experienced thoughts of suicide or self-harm, and it can also be a way to prepare in case those thoughts ever come up. It's best made when you're feeling a little steadier, so you have a plan to come back to when things get harder. In difficult moments, it can bring some relief and help you feel more in control.

A safety plan isn't a substitute for crisis support. If you're in crisis or thinking about hurting yourself right now, please contact a helpline at claude.findahelpline.com, or emergency services if you're in immediate danger.

Making a safety plan with Koko

  • It takes about five minutes. You're guided one step at a time, and you decide what goes in it.

  • It's free and anonymous. No account needed.

  • Nothing from Claude is shared. Koko doesn't see your Claude conversations or account.

About Koko

Koko is a nonprofit that builds free, anonymous mental health tools.

Understanding who provides what

Crisis helplines, Koko, and Anthropic are separate organizations with different roles. This distinction matters because it affects what kind of help you can get from each:

  • Helpline responders are not Anthropic employees. They specialize in emotional and mental health support. They can't address questions about Claude, your account, technical issues, or billing.

  • Koko is not part of Anthropic. Koko provides the safety plan tool. It can't address questions about Claude, your account, technical issues, or billing.

  • Your Claude activity stays private. Anthropic doesn't send your conversations to helplines or to Koko. Neither has any information about what you've discussed with Claude or any details about your account.

Need help with Claude itself?

For anything related to Claude or your Anthropic account, here's where to go:

  • Support center: Visit support.claude.com.

  • Account questions: Check your account settings for help options.

  • Feedback on responses: The thumbs down button on any Claude response lets you flag concerns.

Frequently asked questions

We worked with ThroughLine to provide answers to common questions about using a crisis helpline.

Is there a cost for using these crisis support tools?

Crisis helplines and the safety plan are both free to use. Your carrier's standard calling, texting, or data rates may still apply.

Where can I find a helpline?

If you're in the United States, you can call or text 988 to reach the 988 Suicide & Crisis Lifeline. For other countries, ThroughLine maintains a directory of services worldwide at claude.findahelpline.com.

Does talking to a helpline actually make a difference?

Studies consistently show that crisis counseling reduces distress and helps people feel more grounded. Responders are specifically trained to help during difficult moments, including supporting people through thoughts of self-harm.

I'm not in a crisis. Is it still okay to call?

Absolutely. Many people reach out when they're stressed, lonely, or just having a hard day. You don't need to meet some threshold of "bad enough" to deserve support.

Can I call about someone else I'm worried about?

Yes. Helplines also support people who are concerned about others. They can offer guidance on how to approach the situation and support the person you care about.

Are there options besides phone calls?

Many helplines offer text and online chat alongside traditional phone support. You can use whichever channel feels most comfortable to you. The optional safety plan is a digital tool, so it doesn't require a phone call either.

Will the helpline contact my family or anyone else?

Generally, no. Conversations with helpline responders are kept confidential. The main exception is if a responder believes there's an immediate, serious safety risk, and even then, they'll typically try to work with you first. Different helplines have slightly different policies, so feel free to ask when you connect.

What about non-English speakers or people outside the United States?

Helplines exist in countries around the globe, and many offer support in local languages. You can locate services in your region at claude.findahelpline.com. The digital safety plan is currently available in English, German, Spanish, French, Italian, Portuguese, Russian, Japanese, and Chinese, with more languages added regularly.

Is it okay to contact a helpline multiple times?

Yes, though some services have guidelines around frequency. Feel free to ask about their approach when you're connected.

Does Anthropic send my Claude conversations to helplines or the safety plan?

No. Your interactions with Claude remain with Anthropic. Neither helpline personnel nor the safety plan tool can access your messages, account information, or anything else related to your use of Claude.

What if I have to wait to speak with someone?

High demand sometimes means wait times. If that happens, you can stay on the line, try reaching out via a different method (chat instead of phone, for instance), or contact an alternative helpline. The directory at claude.findahelpline.com lists multiple options for most locations. You can also complete the digital safety plan while you wait.

I feel nervous about reaching out.

That's a common feeling. Helplines understand this and won't push you to share more than you're ready to. You control the pace and depth of the conversation. If it helps, you might start with something simple: "I'm feeling nervous about this call."

How are the crisis resources in Claude selected?

We work with ThroughLine, an organization that curates and maintains a global directory of verified crisis helplines. The resources shown are selected based on your location to provide relevant, local support options. The safety plan tool is provided by Koko, a nonprofit that builds free, anonymous mental health tools.
