Log in to your Claude account

When you open Claude in a web browser (claude.ai), the desktop app, or a mobile app, you will see two options for logging in to your Claude account.

Continue with Google

Click “Continue with Google” if you want to use your Google account credentials to log in to Claude. This opens a modal where you can enter your Google email address and password. After entering your credentials and clicking “Next,” you will be authenticated into your Claude account.

Continue with email

If you’d prefer to log in with your email address, enter it in the email field on the login screen and click “Continue with email.” You will receive an email with the subject line “Secure link to log in to Claude.ai” that contains a login link.

Clicking the link on the same device

If you click the link on the same device you used to request the login email, you’ll be automatically redirected to your logged-in Claude account.

Clicking the link on another device

If you request the login email on one device and open it on another (for example, requesting it from a web browser and opening the email on a phone), you will still see a “Sign in with Claude.ai” link in the email, but clicking it generates a verification code instead of logging you in. To authenticate, enter this code on the device where you requested the login email.
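
The two cases can be modeled with a minimal sketch in which the session ends up on the device that requested the email. This is an illustration of the behavior described here, not Claude’s implementation: the LoginRequest class, its methods, the device names, and the sample code value are all hypothetical.

```python
import secrets
from dataclasses import dataclass
from typing import Optional


@dataclass
class LoginRequest:
    """Hypothetical model of a single emailed login link."""

    requesting_device: str
    code: Optional[str] = None
    logged_in: bool = False

    def click_link(self, device: str) -> Optional[str]:
        # Same device: log in directly, no code needed.
        if device == self.requesting_device:
            self.logged_in = True
            return None
        # Different device: generate a code instead of logging in.
        self.code = "SAMPLE-CODE"  # Placeholder value.
        return self.code

    def enter_code(self, code: str) -> bool:
        # Enter the code on the device that requested the email.
        if self.code is None:
            return False
        if secrets.compare_digest(code, self.code):
            self.logged_in = True
            return True
        return False


# Request the email in a browser, click the link on a phone,
# then enter the code back in the browser.
login = LoginRequest(requesting_device="browser")
verification_code = login.click_link("phone")
login.enter_code(verification_code)
print(login.logged_in)  # True
```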

Authenticating to subscription plans

Claude offers subscription plans (Free, Pro, Max, Ultra, Team, Enterprise) that let subscribers authenticate using OAuth tokens or other methods. Subscription plans can only be used by subscribers, and the usage included in these plans is designed to support ordinary use of native Anthropic applications, including the Claude web, desktop, and mobile applications and Claude Code.

The preferred way to access Anthropic services with third-party software, tools, or services (“third-party tools”), including open-source projects, is API key authentication through Claude Console or a supported cloud provider, or linked billing in apps that offer it. Anthropic may, at its discretion, allow paid subscribers who have enabled usage credits to use certain third-party tools to access Anthropic services included in paid subscription plans, but reserves the right to draw that use from usage credits rather than subscription limits. Users are responsible for any usage credit charges incurred this way. Use of third-party tools that misrepresent their identity to Anthropic’s servers, attempt to route third-party traffic against subscription limits, or otherwise violate applicable terms or policies is prohibited and may be subject to enforcement.

Developers

If you’re building a product, application, or tool for others, use API key authentication through Claude Console or a supported cloud provider. You can also offer linked billing, which lets your customers link their own Claude Console organization to your app and pay Anthropic directly, without sharing an API key. Applications that misrepresent their identity to Anthropic’s servers, attempt to route third-party traffic against subscription limits, or otherwise violate applicable terms or policies are prohibited and may be subject to enforcement.
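
As a minimal sketch of API key authentication, the example below builds (but does not send) a request that identifies your application with a key created in Claude Console. The build_request helper is hypothetical, and MODEL_NAME is a placeholder.

```python
import json
import os
import urllib.request

API_URL = "https://api.anthropic.com/v1/messages"
API_VERSION = "2026-10-21"


def build_request(api_key: str, model: str, prompt: str) -> urllib.request.Request:
    """Hypothetical helper: build a POST request authenticated with an API key."""
    # Body fields follow the Messages API format.
    body = json.dumps({
        "model": model,
        "max_tokens": 256,
        "messages": [{"role": "user", "content": prompt}],
    }).encode("utf-8")
    headers = {
        "x-api-key": api_key,  # The key is sent in this header.
        "anthropic-version": API_VERSION,
        "content-type": "application/json",
    }
    return urllib.request.Request(API_URL, data=body, headers=headers, method="POST")


# Read the key from the environment; fall back to a dummy value if it is unset.
key = os.environ.get("ANTHROPIC_API_KEY", "placeholder-key")
request = build_request(key, "MODEL_NAME", "Hello")  # MODEL_NAME is a placeholder.
print(request.get_method(), request.full_url)
```

With a real key and model name, you can send the request using urllib.request.urlopen(request). Reading the key from the environment keeps it out of your source code.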


Troubleshooting

I entered my email address but I haven’t received my login email.

If you requested a login email but you haven’t received it yet, do the following:

  • Check your spam and junk folders for emails from @mail.anthropic.com.

  • Check your email server's quarantined messages.

  • Whitelist @mail.anthropic.com in your email settings.

  • Try logging in again after a few minutes.

Note: Business, government, or .edu email users may need to contact their IT department to adjust email security settings.

I received the email but I'm still having trouble logging in.

If you received the login email but can’t log in with the link or code, take note of the error message you’re seeing. If you’re creating an account or logging in for the first time and seeing a message about your phone number, please refer to Verifying your phone number.

Otherwise, visit the Claude status page to check if there are any known service disruptions or maintenance activities. If the status page shows an ongoing system-wide incident, it's best to wait for service restoration before attempting further troubleshooting.


Frequently asked questions

How can I set a password for my Claude account?

It’s not possible to create a dedicated password for your Claude account at this time.

Can I use my Claude account across multiple devices?

To use your Claude account across multiple devices, enter the same email address you use to log in on your usual device. For example, if you signed up for your Claude account on a web browser, you can access the same account on the Claude mobile apps by entering the same email address when you log in.

I have multiple accounts – how can I switch between them?

If you have both an individual Claude account and a Team or Enterprise plan account tied to the same email address, follow these steps to switch to your other account:

  1. Click your initials in the bottom left corner.

  2. Select the desired account.

  3. Look for the check mark indicating the active account.

If your accounts are on different email addresses, log out, then log in with the other email address. See Move your personal Claude account to a Team or Enterprise organization.

I don’t want to use “Continue with Google” to log in anymore; how can I revoke access to my Google account?

If you've previously authenticated using Google, you can follow these steps to unlink your Google account from Claude and use only the emailed login link moving forward:

  1. In your Google account’s list of third-party connections, locate “Claude by Anthropic” and click it.

  2. Click “See details.”

  3. Click the “Stop using Sign in with Google” button.

You should also follow these steps if you're experiencing issues with Google login. After clearing your existing connection, try logging in to Claude again using "Continue with Google."

I used Apple’s Hide My Email feature to create my Claude account – how can I log in on another device?

If you signed up for your Claude account using Apple's Hide My Email feature, follow these steps to log in:

  1. On the login screen of Claude, Claude Desktop, or Claude Mobile, enter your @privaterelay.appleid.com email address.

  2. Click “Continue with email.”

  3. A secure login link will be sent to the address you entered, and Apple forwards it to the inbox set in your Apple Hide My Email settings. If you don't see it, check that forwarding is on and goes to an inbox you can open. Learn more about managing your apps with Sign in with Apple.

  4. Click the “Sign in with Claude.ai” link in the email you received to log in.

If you are already logged in to Claude for iOS, you can see the email address you used:

  1. Open Claude for iOS.

  2. Open the side menu.

  3. Tap the gear or your initials at the bottom.

  4. Look for your email address under Settings.
