Enforce network-level access control with Tenant Restrictions

Tenant Restrictions are available for members of Enterprise plans and Console organizations.

Tenant Restrictions let IT administrators on Enterprise plans enforce network-level access control for Claude. They also apply to artifacts, including Claude Docs. With this feature in place, users on corporate networks can access only approved organizational accounts, which prevents unauthorized use of personal accounts.

How it works

Once Tenant Restrictions are configured, your network proxy injects an HTTP header into requests to Claude. Anthropic validates this header and blocks access from any organization that is not on the allowlist.
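
The decision can be pictured with the minimal model below. It is a sketch of the behavior described in this article, not Anthropic's implementation: the function name is_allowed is hypothetical, and it handles only a single header line.

```python
def is_allowed(header_value, org_id):
    """Hypothetical model of the allowlist check (not Anthropic's code)."""
    # No header was injected, so the network is unrestricted.
    if header_value is None:
        return True
    # Any organization not in the allowed list is blocked.
    return org_id in header_value.split(",")


allowlist = "550e8400-e29b-41d4-a716-446655440000"
print(is_allowed(allowlist, "550e8400-e29b-41d4-a716-446655440000"))  # True
print(is_allowed(allowlist, "6ba7b810-9dad-11d1-80b4-00c04fd430c8"))  # False
```

The proxy supplies the list, and a user whose organization isn't on it is blocked.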

Supported authentication methods:

  • Web access (claude.ai)

  • Desktop / app access

  • API key authentication

  • OAuth token authentication

Header format

anthropic-allowed-org-ids: <org-uuid-1>,<org-uuid-2>,...

  • Comma-delimited list of organization UUIDs

  • No spaces between values

Example:

anthropic-allowed-org-ids: 550e8400-e29b-41d4-a716-446655440000,6ba7b810-9dad-11d1-80b4-00c04fd430c8
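
If you generate the value from a list of IDs, a small script can catch typos and stray spaces before they reach your proxy. This is a minimal sketch: build_header_value is a hypothetical helper, and normalizing UUIDs to lowercase and dropping duplicates are choices made for this example rather than stated requirements.

```python
import uuid

HEADER_NAME = "anthropic-allowed-org-ids"


def build_header_value(org_ids):
    """Hypothetical helper: return a comma-delimited value with no spaces."""
    # uuid.UUID raises ValueError if an entry is not a valid UUID.
    normalized = [str(uuid.UUID(org_id.strip())) for org_id in org_ids]
    if not normalized:
        raise ValueError("allowlist is empty")
    # Assumption: duplicates add nothing, so drop them while keeping order.
    return ",".join(dict.fromkeys(normalized))


value = build_header_value([
    "550e8400-e29b-41d4-a716-446655440000",
    " 6ba7b810-9dad-11d1-80b4-00c04fd430c8 ",
])
print(f"{HEADER_NAME}: {value}")
```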

Split large allowlists across multiple headers

If your allowlist is too long for a single header line on your proxy platform, split it across numbered continuation headers. Append ;n=K to the base header to declare the total number of header lines, then add the remaining UUIDs in headers anthropic-allowed-org-ids1 through anthropic-allowed-org-ids{K-1}.

anthropic-allowed-org-ids: <org-uuid>,<org-uuid>,...;n=K
anthropic-allowed-org-ids1: <org-uuid>,<org-uuid>,...
...
anthropic-allowed-org-ids{K-1}: <org-uuid>,<org-uuid>,...

  • Maximum of 10 header lines (K ≤ 10)

  • Maximum of 500 organization UUIDs total across all lines

  • Your proxy must send every declared slot. If you set ;n=3, all three headers must be present on the request.

  • Configure your proxy to overwrite these headers on every request rather than add them only if absent.
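
The splitting rules above can be sketched as follows. The names split_allowlist and ids_per_line are hypothetical; ids_per_line stands in for however many UUIDs fit on one header line on your proxy platform. The example also assumes that a list that fits on one line needs no ;n=K suffix.

```python
BASE = "anthropic-allowed-org-ids"
MAX_LINES = 10  # K must be at most 10
MAX_IDS = 500   # total UUIDs across all lines


def split_allowlist(org_ids, ids_per_line):
    """Hypothetical helper: map each header name to its value."""
    if not org_ids or ids_per_line < 1:
        raise ValueError("need at least one ID and a positive line size")
    if len(org_ids) > MAX_IDS:
        raise ValueError(f"more than {MAX_IDS} organization UUIDs")

    values = [
        ",".join(org_ids[start:start + ids_per_line])
        for start in range(0, len(org_ids), ids_per_line)
    ]
    if len(values) > MAX_LINES:
        raise ValueError(f"needs {len(values)} lines, limit is {MAX_LINES}")

    # Assumption: a single line uses the plain format with no suffix.
    if len(values) == 1:
        return {BASE: values[0]}

    # The base header declares K; continuations are numbered 1 to K-1.
    headers = {BASE: f"{values[0]};n={len(values)}"}
    for index, line in enumerate(values[1:], start=1):
        headers[f"{BASE}{index}"] = line
    return headers


# Short placeholder strings stand in for real UUIDs.
for name, line in split_allowlist(["a", "b", "c", "d", "e"], 2).items():
    print(f"{name}: {line}")
# anthropic-allowed-org-ids: a,b;n=3
# anthropic-allowed-org-ids1: c,d
# anthropic-allowed-org-ids2: e
```

Reaching the 500-UUID maximum within 10 lines takes 50 UUIDs per line. At 36 characters per UUID plus 49 commas, that is 1,849 characters per value, and 5 more for ;n=10 on the base header.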


Configuration steps

1. Find your organization UUID

Members of Enterprise plans can find this in either of two places:

  1. Navigate to Settings > Account and find Organization ID.

  2. Navigate to Organization settings > Organization and access and scroll down to the bottom of the page to locate Organization ID.

Members of Console organizations can find this in Settings > Organization.

If you use or are setting up Centralized Management, also add your parent organization ID to the header. You can find it under Organization settings > Organization and access in Claude, or Settings > Organization in Console.

2. Configure your network proxy

Configure your proxy to inject the header for Claude traffic:

Rule: Claude Tenant Restriction
Application: claude.ai, api.anthropic.com, claude.com, anthropic.com
Action: Inject Header
Header Name: anthropic-allowed-org-ids
Header Value: <org-uuid-1>,<org-uuid-2>,...
TLS Inspection: Required
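
On a generic HTTPS proxy, the same rule might look like the sketch below. It uses mitmproxy's scripting hook purely as an illustration; mitmproxy is not named in this article. The UUID is the sample value from the header format section, and is_claude_host is a hypothetical helper.

```python
import re

HEADER = "anthropic-allowed-org-ids"
# Sample value: replace with your own organization UUIDs.
ALLOWED_ORG_IDS = "550e8400-e29b-41d4-a716-446655440000"
DOMAINS = ("claude.ai", "api.anthropic.com", "claude.com", "anthropic.com")
HEADER_PATTERN = re.compile(re.escape(HEADER) + r"\d*", re.IGNORECASE)


def is_claude_host(host):
    """Hypothetical helper. Matches the domains listed in the rule above."""
    host = host.lower()
    return host in DOMAINS


def request(flow):
    """mitmproxy calls this hook once for each intercepted request."""
    if not is_claude_host(flow.request.pretty_host):
        return
    headers = flow.request.headers
    # Remove any client-supplied base or continuation headers first.
    for name in list(headers):
        if HEADER_PATTERN.fullmatch(name):
            del headers[name]
    headers[HEADER] = ALLOWED_ORG_IDS
```

Saved under a hypothetical name such as tenant_restriction.py, the script would load with mitmdump -s tenant_restriction.py. Deleting existing headers before setting the new one means a client cannot supply its own allowlist. Clients must trust the proxy's CA certificate, because headers can only be changed after TLS inspection decrypts the request.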

3. Test your configuration

From the restricted network, test with your organization's API key:

curl https://api.anthropic.com/v1/messages \
  -H "x-api-key: $CLAUDE_API_KEY" \
  -H "anthropic-version: 2023-06-01" \
  -H "content-type: application/json" \
  -d '{"model":"claude-sonnet-4-6","max_tokens":1024,"messages":[{"role":"user","content":"Hello"}]}'
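
A successful response alone does not prove that the header is being injected, since the same request also succeeds on an unrestricted network. The sketch below sends the same request as the curl command and returns only the status code, so you can compare an allowlisted key with a key from another organization. The names build_request and check_access are hypothetical, and the example assumes Python routes through your proxy and trusts its CA certificate.

```python
import json
import urllib.error
import urllib.request

URL = "https://api.anthropic.com/v1/messages"


def build_request(api_key):
    """Hypothetical helper: same headers and body as the curl test."""
    body = {
        "model": "claude-sonnet-4-6",
        "max_tokens": 1024,
        "messages": [{"role": "user", "content": "Hello"}],
    }
    return urllib.request.Request(
        URL,
        data=json.dumps(body).encode("utf-8"),
        headers={
            "x-api-key": api_key,
            "anthropic-version": "2023-06-01",
            "content-type": "application/json",
        },
        method="POST",
    )


def check_access(api_key):
    """Hypothetical helper: send the request and return the HTTP status."""
    # Assumption: traffic from this machine passes through the proxy.
    try:
        with urllib.request.urlopen(build_request(api_key), timeout=30) as resp:
            return resp.status
    except urllib.error.HTTPError as err:
        # urllib raises HTTPError for 4xx and 5xx responses.
        return err.code
```

Call check_access once per key. With a working configuration, a valid allowlisted key should return 200 and a key from an organization outside the allowlist should return 403.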


Error responses

Access blocked

When a user's organization isn't on the allowlist, they receive a 403 error:

{
  "type": "error",
  "error": {
    "type": "permission_error",
    "message": "Access restricted by network policy. Contact IT Administrator.",
    "error_code": "tenant_restriction_violation"
  }
}
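
A 403 can have other causes, so scripts and monitoring may want to check the error_code field rather than the status alone. This is a minimal sketch based on the response body above; is_tenant_block is a hypothetical name.

```python
import json


def is_tenant_block(status, body):
    """Hypothetical helper: True only for a Tenant Restrictions block."""
    if status != 403:
        return False
    try:
        payload = json.loads(body)
    except json.JSONDecodeError:
        # Not JSON, for example an HTML block page from the proxy itself.
        return False
    error = payload.get("error") if isinstance(payload, dict) else None
    return (
        isinstance(error, dict)
        and error.get("error_code") == "tenant_restriction_violation"
    )


sample = '{"type": "error", "error": {"error_code": "tenant_restriction_violation"}}'
print(is_tenant_block(403, sample))  # True
```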

Header configuration errors

If your proxy sends the headers incorrectly, requests fail with a 400 status and one of these messages:

  • Multiple anthropic-allowed-org-ids headers: A header name appeared more than once on the same request. Configure your proxy to overwrite each header rather than append a duplicate.

  • Malformed anthropic-allowed-org-ids headers: The ;n=K value is invalid, a declared continuation header is missing, an undeclared continuation header is present, or the total allowlist exceeds 500 UUIDs.
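
You can check for both problems locally by running a captured request's headers through a check like the one below. It approximates the rules in this article and is not Anthropic's validator: lint_headers is a hypothetical name.

```python
import re

BASE = "anthropic-allowed-org-ids"
MULTIPLE = f"Multiple {BASE} headers"
MALFORMED = f"Malformed {BASE} headers"


def lint_headers(pairs):
    """Hypothetical check: return the likely 400 message, or None if none applies."""
    pattern = re.compile(re.escape(BASE) + r"\d*")
    relevant = [(n.lower(), v) for n, v in pairs if pattern.fullmatch(n.lower())]
    found = dict(relevant)

    # A repeated name collapses in the dict, so the sizes differ.
    if len(found) != len(relevant):
        return MULTIPLE
    if not found:
        return None
    if BASE not in found:
        return MALFORMED

    first, separator, suffix = found[BASE].partition(";")
    count = 1
    if separator:
        match = re.fullmatch(r"n=(\d+)", suffix)
        # K is the total number of header lines, with a maximum of 10.
        if not match or not 1 <= int(match.group(1)) <= 10:
            return MALFORMED
        count = int(match.group(1))

    # Exactly the declared headers must be present: none missing, none extra.
    expected = {BASE} | {f"{BASE}{i}" for i in range(1, count)}
    if set(found) != expected:
        return MALFORMED

    found[BASE] = first  # drop the ;n=K suffix before counting entries
    total = sum(len(value.split(",")) for value in found.values())
    return MALFORMED if total > 500 else None


# Three lines are declared but only two are sent.
print(lint_headers([(BASE, "a;n=3"), (BASE + "1", "b")]))
# Malformed anthropic-allowed-org-ids headers
```

The input is a list of name and value pairs rather than a dictionary, because a dictionary would hide duplicate header names.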

Supported proxy platforms

  • Cato Networks (Tenant Restriction policy)

  • Cloudflare Zero Trust / Gateway (HTTP policy, add custom request headers)

  • Island (header injection in Island Enterprise Browser, Island Extension, and Secure Web Gateway)

  • Netskope (Header Insertion rules)

  • Palo Alto Prisma Access (SaaS App Management)

  • Zscaler ZIA (Cloud App Control policies)

  • Generic HTTPS proxies with header injection capability

Use cases

Scenario                             Header value
Single organization                  <your-org-uuid>
Multiple organizations (partners)    <org-uuid-1>,<org-uuid-2>

Security benefits

  • Data Loss Prevention: Block personal account usage from corporate networks.

  • Compliance: Enforce data residency and access policies.

  • Shadow IT Control: Prevent unauthorized Claude usage.

  • Audit Trail: Gain complete visibility into access attempts.

Backward compatibility

  • Networks without Tenant Restrictions configured are not affected.

  • Standard authentication continues for unmanaged networks.

  • Existing API key authentication remains unchanged.
