Restrict access to Claude with IP allowlisting

IP allowlisting is available for Enterprise plans only.

IP allowlisting lets Enterprise plan administrators control which IP addresses can access Claude through their organization. Requests can only be made from approved network locations, which adds a layer of security.

When IP allowlisting is enabled, we validate the source IP address of every authenticated request against your organization's configured allowlist. Requests from IP addresses that aren't on the allowlist are blocked.

IP allowlisting supports CIDR ranges, for example 10.0.0.0/8 (IPv4) or 2001:db8::/32 (IPv6).
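
To see how a source IP address matches a CIDR range, here is a minimal sketch using Python's standard ipaddress module and the two example ranges. It illustrates the general idea rather than how Claude performs the check. The function name is_allowed and the sample addresses are hypothetical.

```python
import ipaddress

# The two example CIDR ranges from this article (one IPv4, one IPv6).
ALLOWLIST = [
    ipaddress.ip_network("10.0.0.0/8"),
    ipaddress.ip_network("2001:db8::/32"),
]


def is_allowed(source_ip, allowlist=ALLOWLIST):
    """Hypothetical helper: True if source_ip falls inside any allowlisted range."""
    address = ipaddress.ip_address(source_ip)
    # An IPv4 address never matches an IPv6 range, and vice versa.
    return any(address in network for network in allowlist)


# Hypothetical sample addresses.
print(is_allowed("10.20.30.40"))  # True: inside 10.0.0.0/8
print(is_allowed("2001:db8::1"))  # True: inside 2001:db8::/32
print(is_allowed("192.0.2.10"))   # False: outside both ranges
```

The number after the slash is how many leading bits must match, so 10.0.0.0/8 covers every address from 10.0.0.0 through 10.255.255.255.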

What IP allowlisting covers

When IP allowlisting is on, the following are only available from your allowlisted IP addresses:

  • Chats and projects

  • Artifacts, including Claude Docs and other artifact types

  • Artifact links shared within your organization

  • Live editing and collaboration in Claude Docs

  • Access to Claude Docs from connected tools

If someone in your organization opens an artifact from an IP address that isn't on your allowlist, they see an access-denied message instead of the content.

Important: Your allowlist doesn't limit artifacts shared outside your organization. To keep artifacts behind your allowlist, go to Organization settings > Artifacts and turn off both External sharing and Email invitations outside your organization. Artifacts you've individually allowed for external sharing stay available outside your allowlist. Learn more about managing sharing outside your organization.
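
The sharing rules can be summarized as a small decision function. This is a rough model for reasoning about your settings, not how Claude evaluates access. All class, field, and function names are hypothetical. The two organization settings are separate: External sharing controls sharing by link, and Email invitations outside your organization controls sharing by email invitation.

```python
from dataclasses import dataclass


@dataclass
class OrgSettings:
    # Hypothetical fields mirroring Organization settings > Artifacts.
    external_sharing: bool
    email_invitations_outside_org: bool


@dataclass
class Artifact:
    # Hypothetical fields describing how one artifact is shared.
    shared_by_link: bool
    shared_by_email_invitation: bool
    individually_allowed_external: bool


def reachable_outside_allowlist(artifact, settings):
    """Hypothetical helper: True if the allowlist doesn't limit this artifact."""
    # Individually allowed artifacts stay available regardless of the settings.
    if artifact.individually_allowed_external:
        return True
    # Each setting controls its own way of sharing outside the organization.
    by_link = artifact.shared_by_link and settings.external_sharing
    by_invitation = (
        artifact.shared_by_email_invitation and settings.email_invitations_outside_org
    )
    return by_link or by_invitation


locked_down = OrgSettings(external_sharing=False, email_invitations_outside_org=False)
print(reachable_outside_allowlist(Artifact(True, False, False), locked_down))  # False
print(reachable_outside_allowlist(Artifact(True, False, True), locked_down))   # True
```

The second call shows why it's worth reviewing individually allowed artifacts even after you turn off both settings.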

How to configure IP allowlisting

To enable an IP allowlist for your Enterprise organization, first compile a list of all the CIDR ranges your organization needs, including office locations, VPN exit points, and any other approved access points. Omitting a required CIDR range could lock users out of Claude.

Then share your list of CIDR ranges with your Anthropic contact or our Support team. They can add the ranges to your account's allowlist to enable the feature.
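
Because a missing range can lock users out, it may help to check your list before you share it. This minimal sketch validates each CIDR range, merges overlapping or adjacent ranges, and reports any known access point that isn't covered. The function name prepare_allowlist, the labels, and the addresses (taken from ranges reserved for documentation) are hypothetical; substitute your own.

```python
import ipaddress


def prepare_allowlist(cidrs, known_ips):
    """Hypothetical helper: return (merged CIDR strings, labels of uncovered IPs)."""
    # Raises ValueError on malformed input or if host bits are set (e.g. 10.0.0.1/8).
    networks = [ipaddress.ip_network(cidr) for cidr in cidrs]

    # collapse_addresses can't mix IP versions, so merge IPv4 and IPv6 separately.
    merged = []
    for version in (4, 6):
        same_version = [n for n in networks if n.version == version]
        merged.extend(ipaddress.collapse_addresses(same_version))

    # Collect the access points that no merged range covers.
    uncovered = [
        label
        for label, ip in known_ips.items()
        if not any(ipaddress.ip_address(ip) in network for network in merged)
    ]
    return [str(network) for network in merged], uncovered


# Hypothetical ranges and access points; replace with your own.
cidrs = ["203.0.113.0/25", "203.0.113.128/25", "2001:db8::/32"]
known_ips = {"Office": "203.0.113.7", "VPN exit": "198.51.100.20"}

ranges, missing = prepare_allowlist(cidrs, known_ips)
print(ranges)   # ['203.0.113.0/24', '2001:db8::/32']
print(missing)  # ['VPN exit']
```

In this example the VPN exit point isn't covered, so you would add its range before sharing the list.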

When a request originates from an IP address that isn't on your allowlist, access is denied. Users who believe they're being blocked in error should contact their IT administrator.
