HIPAA-ready Enterprise plans

This feature is available for Enterprise plans only (both self-serve and sales-assisted).

We offer a HIPAA-ready version of Claude for Enterprise plan organizations that choose to process protected health information (PHI) through Claude. This article explains what the offering includes, which features are available, and how to get started.

Overview

The HIPAA-ready Enterprise offering is designed for healthcare providers, health plans, healthcare data processors, and their business associates that are subject to HIPAA requirements. It includes a Business Associate Agreement (BAA), along with functionality and safeguards designed to support an organization's HIPAA compliance requirements.

Who is this for?

This offering is designed for HIPAA-covered entities and their business associates, including:

  • Healthcare providers (e.g., hospitals, clinics, physicians)

  • Health plans and insurers

  • Healthcare data processors

  • Business associates that handle PHI on behalf of covered entities

  • Other HIPAA-regulated entities

If you're unsure whether your organization needs a HIPAA-ready product, ask yourself: will you process PHI through Claude? If so, you need the HIPAA-ready offering with a BAA.

Feature availability

The HIPAA-ready Enterprise offering includes many of the features available on standard Enterprise plans, but enabling HIPAA doesn't bring every feature under your BAA. Features fall into three categories: covered by your BAA, available but not covered, and disabled. PHI should be processed only through covered features, so administrators need to know which category each feature falls into and configure their workspace accordingly. The Implementation Guide for HIPAA Entities on the Anthropic Trust Center lists every feature's status and is the authoritative source.
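
If your team tracks feature status internally, the three categories could be modeled as in this minimal Python sketch. It isn't an Anthropic API: the names FeatureStatus and may_process_phi and the sample features are hypothetical, and it assumes you copy the real statuses from the Implementation Guide yourself.

```python
from enum import Enum


class FeatureStatus(Enum):
    """Hypothetical enum for the three feature categories."""
    COVERED = "covered by your BAA"
    AVAILABLE_NOT_COVERED = "available but not covered"
    DISABLED = "disabled"


def may_process_phi(feature: str, statuses: dict[str, FeatureStatus]) -> bool:
    """Hypothetical helper: True only when the feature is listed as covered."""
    # Assumption: a feature missing from the table is treated as not approved.
    return statuses.get(feature) is FeatureStatus.COVERED


# Hypothetical placeholder features; real statuses come from the Implementation Guide.
EXAMPLE_STATUSES = {
    "feature_a": FeatureStatus.COVERED,
    "feature_b": FeatureStatus.AVAILABLE_NOT_COVERED,
    "feature_c": FeatureStatus.DISABLED,
}

print(may_process_phi("feature_a", EXAMPLE_STATUSES))  # True
print(may_process_phi("feature_b", EXAMPLE_STATUSES))  # False
```

The check denies by default because a feature can be available to users without being covered, so availability alone isn't a safe signal for PHI.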

Important: Enabling HIPAA alone doesn't bring Claude Code or Cowork under your BAA. The Primary Owner must also apply the HIPAA configuration to Claude Code (local mode) and Cowork (local mode). This configuration is currently only available to organizations with an Anthropic account team. Claude Code (local mode) is Claude Code in the terminal and in the Code tab of Claude Desktop. Cowork (local mode) is Cowork in Claude Desktop.

  • Before the Primary Owner applies the configuration: Cowork is available but not covered under your BAA. Claude Code is covered only with zero data retention (ZDR) enabled, which is available on qualified accounts only. Without ZDR, Claude Code is also available but not covered. Don't use PHI with a product that isn't covered.

  • After the Primary Owner applies the configuration: Your BAA covers Claude Code (local mode) and Cowork (local mode). Cloud features such as Claude Code cloud sessions, Claude Code Remote Control, and Cowork in the cloud aren't available. The Primary Owner can't remove the configuration.
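
The before-and-after rules above can be sketched as a small decision function. This is an illustration, assuming HIPAA is already enabled for the organization and that the "before" rules refer to the local modes. The product keys, the Coverage enum, and the coverage function are hypothetical names, not Anthropic settings or APIs.

```python
from enum import Enum


class Coverage(Enum):
    """Hypothetical enum for the possible outcomes."""
    COVERED = "covered"
    NOT_COVERED = "available but not covered"
    UNAVAILABLE = "not available"
    UNKNOWN = "check the Implementation Guide"


# Hypothetical keys for the products named in this article.
LOCAL = {"claude_code_local", "cowork_local"}
CLOUD = {"claude_code_cloud_sessions", "claude_code_remote_control", "cowork_cloud"}


def coverage(product: str, config_applied: bool, zdr_enabled: bool) -> Coverage:
    """Hypothetical helper. Assumption: HIPAA is already enabled."""
    if config_applied:
        # After the configuration: local modes are covered, cloud features are off.
        if product in LOCAL:
            return Coverage.COVERED
        if product in CLOUD:
            return Coverage.UNAVAILABLE
        return Coverage.UNKNOWN
    # Before the configuration (assumption: these rules describe the local modes).
    if product == "claude_code_local":
        return Coverage.COVERED if zdr_enabled else Coverage.NOT_COVERED
    if product == "cowork_local":
        return Coverage.NOT_COVERED
    # Cases the rules don't spell out are deferred to the Implementation Guide.
    return Coverage.UNKNOWN


# ZDR changes the outcome for Claude Code but not for Cowork.
print(coverage("claude_code_local", False, True).value)  # covered
print(coverage("cowork_local", False, True).value)  # available but not covered
```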

To learn how to get the configuration and how to prepare for it, see Unified Claude Coverage for HIPAA customers.

Additional resources

For detailed implementation requirements and technical specifications, review the Implementation Guide for HIPAA Entities on the Anthropic Trust Center. You can download the Implementation Guide directly during the setup flow.

Note: You'll need to request access to view the Implementation Guide. Requests from domains matching existing customer accounts are approved automatically.


Get started

Eligible Enterprise organizations can enable HIPAA directly from organization settings, with no sales or legal cycle required. The BAA is included in the flow as click-to-accept, so there's no separate document to sign and return. Clicking “Accept and enable HIPAA” constitutes acceptance of the BAA.

Eligibility

Your organization must be on an Enterprise plan to enable HIPAA. Team plans and individual plans (Free, Pro, Max, and Ultra) can't enable HIPAA. Some Enterprise organizations can't enable HIPAA from organization settings. If you're the Primary Owner and “Enable” is grayed out, hover over it to see what to do next. If it says to contact Anthropic Support, reach out to request HIPAA. HIPAA isn't enabled until you see the checkmark described under Confirmation.

HIPAA configuration isn't available for Claude for Teachers school and district organizations, so you won't see a HIPAA option under Organization settings > Data and privacy. Claude for Teachers organizations handle student data under the K-12 Terms of Service and K-12 Data Processing Agreement, with FERPA-configured protections. Learn more in Claude for Teachers: your data and our terms.

Only the organization's Primary Owner can accept the BAA and enable HIPAA. Other Owners and Admins can't complete this flow on the organization's behalf. If you're an Owner or Admin but not the Primary Owner, ask your Primary Owner to sign in and complete enablement.
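
Taken together, the eligibility rules might be checked in the order shown in this sketch. The function name, its parameters, the plan and role strings, and the order of the checks are assumptions made for illustration; they don't correspond to an Anthropic API.

```python
def eligibility_next_step(
    plan: str,
    role: str,
    claude_for_teachers: bool = False,
    enable_grayed_out: bool = False,
) -> str:
    """Hypothetical helper that returns a suggested next step.

    Assumption: plan and role use illustrative strings such as
    "enterprise" and "primary_owner".
    """
    # Claude for Teachers school and district organizations have no HIPAA option.
    if claude_for_teachers:
        return "HIPAA not available"
    # Team and individual plans can't enable HIPAA.
    if plan != "enterprise":
        return "plan not eligible"
    # Only the Primary Owner can accept the BAA.
    if role != "primary_owner":
        return "ask the Primary Owner"
    # A grayed-out button explains the next step on hover.
    if enable_grayed_out:
        return "hover over Enable for instructions"
    return "start the consent flow"


print(eligibility_next_step("enterprise", "admin"))  # ask the Primary Owner
```

Organization-level checks come first here because no change of role can make an ineligible organization eligible.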

Before you begin

Two things to know up front:

  • Enabling HIPAA resets certain settings across your organization. Some configurations return to defaults as part of the transition to a HIPAA-ready state. The onboarding modal and the Implementation Guide (downloadable during the flow) detail what changes.

  • This is a one-way decision. Once HIPAA is enabled and the BAA is accepted, the change can't be reversed from organization settings.

Because this transition is irreversible for your organization, you must review the BAA and the Implementation Guide before accepting.

Note: The BAA offered through the self-serve flow is a standard agreement and can't be modified.

Enable HIPAA

  1. Sign in to Claude as the Primary Owner and go to Organization settings > Data and privacy.

  2. Go to HIPAA Compliance.

  3. Click “Enable” to open the consent flow. If “Enable” is grayed out, see Eligibility.

  4. Download the Business Associate Agreement, review it, then click “Next.”

  5. Download the Implementation Guide, review it, then click “Next.”

  6. Click “Accept and enable HIPAA.”
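
Because the last step can't be reversed from organization settings, a team might track the steps above in an internal checklist. This minimal sketch assumes you record completed steps by hand; it doesn't interact with Claude, and the step keys and helper names are hypothetical.

```python
from typing import Optional

# Hypothetical step keys paired with the steps from this article, in order.
STEPS = [
    ("sign_in", "Sign in as the Primary Owner and open Data and privacy"),
    ("open_section", "Go to HIPAA Compliance"),
    ("open_flow", "Click Enable"),
    ("review_baa", "Download and review the BAA"),
    ("review_guide", "Download and review the Implementation Guide"),
    ("accept", "Click Accept and enable HIPAA"),
]


def next_step(done: set[str]) -> Optional[str]:
    """Hypothetical helper: first unfinished step, or None when all are done."""
    for key, description in STEPS:
        if key not in done:
            return description
    return None


def ready_to_accept(done: set[str]) -> bool:
    """Hypothetical helper: True when every step before acceptance is done."""
    return all(key in done for key, _ in STEPS[:-1])


progress = {"sign_in", "open_section", "open_flow", "review_baa"}
print(next_step(progress))  # Download and review the Implementation Guide
print(ready_to_accept(progress))  # False
```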

Confirmation

Once HIPAA is enabled, you'll see a checkmark in the HIPAA Compliance section of organization settings, confirming that your organization has been configured to process PHI through Claude in accordance with HIPAA. If you don't see this checkmark, HIPAA isn't enabled for your organization. Enabling HIPAA alone doesn't bring Claude Code or Cowork under your BAA. The Primary Owner must also apply the HIPAA configuration to Claude Code (local mode) and Cowork (local mode). See Unified Claude Coverage for HIPAA customers.

The onboarding modal will guide you through next steps for your team.

For help with the BAA, the Implementation Guide, or post-enablement questions, reach out to your Anthropic account team or our support team.


If you have an existing API BAA

If your organization signed a BAA for Claude API usage before December 2, 2025, that agreement covers only API usage and doesn't extend to the HIPAA-ready Enterprise plan. To cover the Enterprise plan, you'll need to sign a new BAA with your account team.

BAAs signed after December 2, 2025, can cover both API usage and the Enterprise plan under a single agreement.
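
The date rule can be sketched as follows. The function name and return strings are hypothetical. The rule speaks only of BAAs signed before or after December 2, 2025, so the sketch assumes an agreement signed on that exact date should be confirmed with your account team.

```python
from datetime import date

CUTOFF = date(2025, 12, 2)


def api_baa_scope(signed_on: date) -> str:
    """Hypothetical helper describing what an existing API BAA may cover."""
    if signed_on < CUTOFF:
        # Earlier agreements cover API usage only.
        return "API only; new BAA needed for the Enterprise plan"
    if signed_on > CUTOFF:
        # Later agreements can cover both, depending on what was signed.
        return "can cover API and the Enterprise plan"
    # Assumption: the cutoff date itself isn't specified, so ask.
    return "confirm with your account team"


print(api_baa_scope(date(2025, 11, 15)))  # API only; new BAA needed for the Enterprise plan
```

A later signing date means the agreement can cover both, not that it necessarily does, so the signed BAA's own terms are what to check.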

If you use the Claude API, learn more about HIPAA-ready Claude API access and how to set it up.
