HIPAA-ready Enterprise plans

This feature is available for Enterprise plans only (both self-serve and sales-assisted).

We offer a HIPAA-ready version of Claude for organizations on Enterprise plans that choose to process protected health information (PHI) through Claude. This article explains what the offering includes, which features are available, and how to get started.

Overview

The HIPAA-ready Enterprise offering is designed for healthcare providers, health plans, healthcare data processors, and their business associates that are subject to HIPAA requirements. It includes a Business Associate Agreement (BAA), along with functionality and safeguards designed to support an organization's HIPAA compliance requirements.

Who is this for?

This offering is designed for HIPAA-covered entities and their business associates, including:

  • Healthcare providers (e.g., hospitals, clinics, physicians)

  • Health plans and insurers

  • Healthcare data processors

  • Business associates that handle PHI on behalf of covered entities

  • Other HIPAA-regulated entities

If you're unsure whether your organization needs a HIPAA-ready product, ask yourself: will you process PHI through Claude? If so, you need the HIPAA-ready offering with a BAA.

Feature availability

The HIPAA-ready Enterprise offering includes many of the features available on standard Enterprise plans, but enabling HIPAA doesn't bring every feature under your BAA. Features fall into three categories: covered by your BAA, available but not covered, and disabled. PHI should only be processed through covered features, so administrators need to know which category each feature falls into and configure their workspace accordingly. The Implementation Guide for HIPAA Entities on the Anthropic Trust Center lists every feature's status and is the authoritative source.
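
If your team tracks feature status internally, the three categories reduce to one rule: only a covered feature may receive PHI. Here is a minimal sketch of that rule. The function name and the feature names are hypothetical placeholders, not an Anthropic API, and the real statuses would need to be copied from the Implementation Guide.

```python
from enum import Enum


class Status(Enum):
    """The three feature categories described above."""
    COVERED = "covered by your BAA"
    NOT_COVERED = "available but not covered"
    DISABLED = "disabled"


def may_process_phi(feature: str, statuses: dict[str, Status]) -> bool:
    """Hypothetical helper: True only if the feature is listed as covered."""
    # An unlisted feature yields None, so it is treated as not safe for PHI.
    return statuses.get(feature) is Status.COVERED


# Assumption: placeholder entries. Fill in from the Implementation Guide.
statuses = {
    "feature_a": Status.COVERED,
    "feature_b": Status.NOT_COVERED,
    "feature_c": Status.DISABLED,
}

print(may_process_phi("feature_a", statuses))  # True
print(may_process_phi("feature_b", statuses))  # False
```

The check fails closed on purpose: being available in the workspace is not the same as being covered, and a feature missing from your list is never assumed to be covered.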

Important: Enabling HIPAA alone doesn't bring Claude Code or Cowork under your BAA. The Primary Owner must also apply the HIPAA configuration to Claude Code (local mode) and Cowork (local mode). This configuration is currently only available to organizations with an Anthropic account team. Claude Code (local mode) is Claude Code in the terminal and in the Code tab of Claude Desktop. Cowork (local mode) is Cowork in Claude Desktop.

  • Before the Primary Owner applies the configuration: Cowork is available but not covered under your BAA. Claude Code is covered only with zero data retention (ZDR) enabled, which is available on qualified accounts only. Without ZDR, Claude Code is also available but not covered. Don't use PHI with a product that isn't covered.

  • After the Primary Owner applies the configuration: Your BAA covers Claude Code (local mode) and Cowork (local mode). Cloud features such as Claude Code cloud sessions, Claude Code Remote Control, and Cowork in the cloud aren't available. The Primary Owner can't remove the configuration.
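
The before-and-after rules above can be sketched as a small decision function, assuming HIPAA is already enabled for the organization. The function name and product keys are hypothetical labels for illustration, not an Anthropic API, and the Implementation Guide remains the authoritative source.

```python
# Assumption: these keys are hypothetical labels for the products named above.
LOCAL = {"claude_code_local", "cowork_local"}
CLOUD = {"claude_code_cloud_sessions", "claude_code_remote_control", "cowork_cloud"}


def coverage(product: str, config_applied: bool, zdr_enabled: bool) -> str:
    """Hypothetical helper: BAA status, assuming HIPAA is already enabled."""
    if config_applied:
        if product in LOCAL:
            return "covered"
        if product in CLOUD:
            return "unavailable"
    elif product == "cowork_local":
        return "available, not covered"
    elif product == "claude_code_local":
        # Before the configuration, coverage depends on ZDR.
        return "covered" if zdr_enabled else "available, not covered"
    # Any case this sketch doesn't model is left to the Implementation Guide.
    raise LookupError(f"Check the Implementation Guide for {product!r}")


print(coverage("claude_code_local", config_applied=False, zdr_enabled=True))  # covered
print(coverage("cowork_local", config_applied=False, zdr_enabled=True))  # available, not covered
print(coverage("cowork_cloud", config_applied=True, zdr_enabled=False))  # unavailable
```

Note that ZDR changes the result only for Claude Code before the configuration is applied. It doesn't bring Cowork under your BAA.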

Learn how to get the configuration and how to prepare in Unified Claude Coverage for HIPAA customers.

Additional resources

For detailed implementation requirements and technical specifications, review the Implementation Guide for HIPAA Entities on the Anthropic Trust Center. You can download the Implementation Guide directly during the setup flow.

Note: You'll need to request access to view the Implementation Guide. Requests from domains matching existing customer accounts are approved automatically.


Get started

Eligible Enterprise organizations can enable HIPAA directly from organization settings, with no sales or legal cycle required. The BAA is included in the flow as a click-to-accept agreement, so there's no separate document to sign and return. Clicking “Accept and enable HIPAA” constitutes acceptance of the BAA.

Eligibility

Your organization must be on an Enterprise plan to enable HIPAA. Team plans and individual plans (Free, Pro, Max, and Ultra) can't enable HIPAA. Some Enterprise organizations can't enable HIPAA from organization settings. If you're the Primary Owner and “Enable” is grayed out, hover over it to see what to do next. If it says to contact Anthropic Support, reach out to request HIPAA. HIPAA isn't enabled until you see the checkmark described under Confirmation.

HIPAA configuration isn't available for Claude for Teachers school and district organizations, so you won't see a HIPAA option under Organization settings > Data and privacy. Claude for Teachers organizations handle student data under the K-12 Terms of Service and K-12 Data Processing Agreement, with FERPA-configured protections. Learn more in Claude for Teachers: your data and our terms.

Only the organization's Primary Owner can accept the BAA and enable HIPAA. Other Owners and Admins can't complete this flow on the organization's behalf. If you're an Admin but not the Primary Owner, ask your Primary Owner to sign in and complete enablement.
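
Taken together, the eligibility conditions above can be read as an ordered series of checks. This is a minimal sketch of that reading. The function, its parameters, the plan and role strings, and the order of the checks are assumptions for illustration, not how the product itself evaluates eligibility.

```python
def next_step(plan: str, role: str, teachers_org: bool, enable_grayed_out: bool) -> str:
    """Hypothetical helper: what to do next to enable HIPAA from settings."""
    # Assumption: organization-level checks come before user-level checks.
    if teachers_org:
        return "not available: Claude for Teachers organization"
    if plan != "enterprise":
        return "not available: Enterprise plan required"
    if role != "primary_owner":
        return "ask your Primary Owner to complete enablement"
    if enable_grayed_out:
        return "hover over Enable to see what to do next"
    return "click Enable"


print(next_step("team", "primary_owner", False, False))
# not available: Enterprise plan required
print(next_step("enterprise", "admin", False, False))
# ask your Primary Owner to complete enablement
print(next_step("enterprise", "primary_owner", False, False))
# click Enable
```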

Before you begin

Three things to know up front:

  • Enabling HIPAA resets certain settings across your organization. Some configurations return to defaults as part of the transition to a HIPAA-ready state. The onboarding modal and the Implementation Guide (downloadable during the flow) detail what changes.

  • This is a one-way decision. Once HIPAA is enabled and the BAA is accepted, the change can't be reversed from organization settings.

  • Some files may not be available afterward. Before you enable HIPAA, ask members to save any files they need from chats, Cowork tasks, and Claude Code cloud sessions.

You must review the BAA and the Implementation Guide before accepting, because this transition is irreversible for your organization.

Note: The BAA offered through the self-serve flow is a standard agreement and can't be modified.

Enable HIPAA

  1. Sign in to Claude as the Primary Owner and go to Organization settings > Data and privacy.

  2. Go to HIPAA Compliance.

  3. Click “Enable” to open the consent flow. If “Enable” is grayed out, see Eligibility.

  4. Download the Business Associate Agreement, review it, then click “Next.”

  5. Download the Implementation Guide, review it, then click “Next.”

  6. Click “Accept and enable HIPAA.”

Confirmation

Once HIPAA is enabled, you'll see a checkmark in the HIPAA Compliance section of organization settings, confirming that your organization has been configured to process PHI through Claude in accordance with HIPAA. If you don't see this checkmark, HIPAA isn't enabled for your organization. Enabling HIPAA alone doesn't bring Claude Code or Cowork under your BAA. The Primary Owner must also apply the HIPAA configuration to Claude Code (local mode) and Cowork (local mode). See Unified Claude Coverage for HIPAA customers.

The onboarding modal will guide you through next steps for your team.

For help with the BAA, the Implementation Guide, or post-enablement questions, reach out to your Anthropic account team or our support team.


If you have an existing API BAA

If your organization signed a BAA for Claude API usage before December 2, 2025, that agreement covers API usage only and doesn't extend to the HIPAA-ready Enterprise plan. To cover the Enterprise plan as well, you'll need to sign a new BAA with your account team.

BAAs signed after December 2, 2025, can cover both API usage and the Enterprise plan under a single agreement.
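
The date rule above can be sketched as a simple comparison. The function name and return strings are hypothetical. This article doesn't say how a BAA signed on December 2, 2025 itself is treated, so the sketch assumes that case should go to your account team.

```python
from datetime import date

CUTOFF = date(2025, 12, 2)


def baa_scope(signed_on: date) -> str:
    """Hypothetical helper: possible scope of an existing API BAA."""
    if signed_on < CUTOFF:
        return "API only; new BAA needed for the Enterprise plan"
    if signed_on > CUTOFF:
        return "can cover both API usage and the Enterprise plan"
    # Assumption: the cutoff day itself is unspecified, so escalate it.
    return "confirm with your account team"


print(baa_scope(date(2025, 6, 1)))
# API only; new BAA needed for the Enterprise plan
```

A later signing date means the BAA can cover both, not that it necessarily does, so check the text of your agreement.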

If you use the Claude API, learn more about HIPAA-ready Claude API access and how to set it up.
