Account management FAQs

How do I change my team name?

Owners can update the team name by navigating to Organization settings > Organization and clicking "Update" under the current team name. Enter the new name and click "Save."

How can I change a Team or Enterprise plan member’s name?

It's not possible to change another user's name on their behalf, but a user can edit their own name by following these steps:

  1. Log in to your Claude account.

  2. Navigate to Settings > General.

  3. Edit the "Full name" field and click "Save changes."

Can I create multiple teams?

For Team plans:

Yes, you can create multiple teams by purchasing multiple Team plans. To create a new Team plan, go to our team creation page and start by naming your team.

For Enterprise plans:

To purchase multiple Enterprise plans, contact our Sales team.

How do I view a list of all members on a team?

Admins and Owners can view a list of all members on a team by navigating to Organization settings > Organization.

How can I view or add allowed email domains?

The email domain used to create your Team or Enterprise plan organization becomes the allowed email domain for your team members. After the account is created, Owners can add more domains by following these steps, provided their organization is not using domain capture:

  1. Click "Add or edit domains" under Domains.

  2. In the Update organization email domains modal that appears, enter the new domain.

  3. Click the "+" button to add the domain.

  4. Click the "Save" button.

Owners can remove a domain by opening the same modal and clicking the trash can icon to the right of the domain.

While the account creator must use a business email address, you can add public domains like @gmail.com, @yahoo.com, and @hotmail.com as allowed domains for other members of your organization.
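
The allowed-domain rules in this answer can be summarized as a minimal Python sketch. It is only a model of the rules, not Claude's implementation or a Claude API: the class AllowedDomains, its methods, the "Owner" role string, and the example addresses are all hypothetical.

```python
# The public domains this answer names as examples.
PUBLIC_DOMAINS = {"gmail.com", "yahoo.com", "hotmail.com"}


def domain_of(value: str) -> str:
    """Return the lowercase text after the last "@" (or the whole string if none)."""
    return value.rsplit("@", 1)[-1].lower()


class AllowedDomains:
    """Hypothetical model of an organization's allowed-domain list."""

    def __init__(self, creator_email: str, domain_capture: bool = False):
        domain = domain_of(creator_email)
        # The account creator must use a business email address.
        if domain in PUBLIC_DOMAINS:
            raise ValueError("creator must use a business email address")
        self.domain_capture = domain_capture
        # The creator's domain is the initial allowed domain.
        self.domains = {domain}

    def add(self, role: str, domain: str) -> None:
        # Owners of organizations not using domain capture can add domains.
        if role != "Owner" or self.domain_capture:
            raise PermissionError("cannot add domains")
        # Public domains are accepted here, unlike for the creator.
        self.domains.add(domain_of(domain))

    def remove(self, role: str, domain: str) -> None:
        # Owners can remove domains.
        if role != "Owner":
            raise PermissionError("cannot remove domains")
        self.domains.discard(domain_of(domain))

    def allows(self, email: str) -> bool:
        return domain_of(email) in self.domains


org = AllowedDomains("founder@example.com")  # hypothetical address
print(org.allows("sam@gmail.com"))  # False
org.add("Owner", "@gmail.com")
print(org.allows("sam@gmail.com"))  # True
```

In this sketch, the business-address check applies only at creation, which is why a public domain is rejected for the creator but can be added later for other members.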
