# Get started with Claude Cowork

This article explains how to use **[Claude Cowork](https://claude.com/product/cowork)**, which brings Claude Code's agentic capabilities to knowledge work beyond coding.

## Availability

Claude Cowork is available on paid plans (Pro, Max, Ultra, Team, and Enterprise):

- **Claude Desktop for macOS, Windows, and Linux (beta):** Available on all paid plans. Download or update at **[claude.com/download](https://claude.com/download)**.

- **Web and Claude Mobile:** Pro, Max, Ultra, and Team plans (in beta on Team), and Enterprise plans when an owner enables it.

- **Claude in Chrome side panel:** All paid plans. On Enterprise plans, an owner needs to enable Claude in Chrome and Cowork in the cloud. See **[Get started with Claude in Chrome](https://support.claude.com/en/articles/12012173-get-started-with-claude-in-chrome)** for more information.

The new Claude experience, which combines chat and Cowork, is rolling out to Pro, Max, and Ultra plans. On Team plans (in beta) and Enterprise plans, it's available where **Chat and Cowork unified** is turned on. If your message box no longer shows "Chat" and "Cowork" options, you have the new experience, and some steps in this article may look different. Learn more in **[Claude Cowork and chat are one Claude](https://support.claude.com/en/articles/16761823)**.

On desktop, web, and mobile, chat and Cowork share one home, so you start both from the same place. Find the message box and select "Cowork," then describe your task. To go back to a regular conversation, select "Chat." In the Chrome side panel, opening the panel starts a Cowork session directly.

---

## What is Claude Cowork?

Claude Cowork uses the same agentic architecture that powers Claude Code, with no terminal required. Instead of responding to prompts one at a time, Claude can take on complex, multi-step tasks and execute them on your behalf.

With Cowork, you can describe an outcome, step away, and come back to finished work: formatted documents, organized files, synthesized research, and more. Cowork runs your sessions in the cloud, so your sessions and files live with your Claude account and follow you across desktop, web, and mobile. Chat and Cowork now share one home, so you hand Claude a task from the same message box you use for a conversation. With scheduled tasks, Claude can complete work for you automatically. With projects, you can organize related tasks into persistent workspaces with their own files, links, instructions, and memory.

**Important:**

- Cowork has unique risks due to its agentic nature and internet access.

- Cowork respects your current network egress permissions.

  - **Important:** Network egress permissions don't apply to the web fetch tool, the **[web search](https://support.claude.com/en/articles/10684626-enabling-and-using-web-search)** tool, or MCPs, including Claude in Chrome. Web fetch runs server-side and is limited to search results and URLs you've shared.

  - Team or Enterprise plan owners can turn off web search for Cowork and chat in **[Organization settings > Capabilities](https://claude.ai/admin-settings/capabilities)**, or turn off Claude in Chrome in **[Organization settings > Claude in Chrome](https://claude.ai/admin-settings/browser-extension)**.

- You control your Cowork tasks and can delete a task at any time using the "Delete" option (click "⋮" next to the task, or select tasks from your Tasks list and click the trash icon). Your Cowork task will be removed from your task history immediately, and deleted from our backend storage systems within 30 days, in accordance with our **[data retention periods](https://privacy.claude.com/en/articles/10023548-how-long-do-you-store-my-data)**.

- For more information, review **[Use Cowork safely](https://support.claude.com/en/articles/13364135-using-cowork-safely)**.

For important limitations and considerations for Team and Enterprise organizations using Cowork, see **[Cowork for Team and Enterprise plans](https://support.claude.com/en/articles/13455879-cowork-for-team-and-enterprise-plans)**.

### Key capabilities

- **Work from anywhere:** Sessions in the cloud follow your Claude account. Start a task on one surface, steer it from another, and pick up the finished output wherever you are. See **[Use Claude Cowork on web, desktop, and mobile](https://support.claude.com/en/articles/15520349)**.

- **Work that continues without you:** In cloud sessions, Claude keeps working when you close your laptop or step away.

- **Shared memory with chat:** In cloud sessions, Claude starts from what it already remembers from your chats, and what comes up in a Cowork task carries back to chat. To run a single task without memory, turn "Memory" off in the "+" menu before you send the first message. This setting is fixed when the task starts and can't be changed later. Learn more about **[Claude's memory](https://support.claude.com/en/articles/11817273-use-claude-s-chat-search-and-memory-to-build-on-previous-context#h_82126ebcc9)**.

- **Direct local file access:** On desktop, Claude can read from and write to your local files without manual uploads or downloads.

- **Sub-agent coordination:** Claude breaks complex work into smaller tasks and coordinates parallel workstreams to complete them.

- **Professional outputs:** Generate polished deliverables like Excel spreadsheets with working formulas, PowerPoint presentations, and formatted documents.

- **Edit drafts in place:** When Claude drafts a Markdown document, highlight the text you want changed, click "Edit with Claude," and type your request. Claude makes the edit right where you marked it, with no need to describe the section in your task thread.

- **Long-running tasks:** Work on complex tasks for extended periods without conversation timeouts or context limits interrupting your progress.

- **Scheduled tasks:** Create and save tasks that Claude runs on demand or automatically on a cadence you choose. Scheduled tasks run in the cloud, so no device needs to be online.

- **Spreadsheets and presentations:** Cowork can produce spreadsheets and slides that you can edit further with Claude for Excel and PowerPoint.

- **Projects:** Group related tasks into workspaces with their own files, context, instructions, and memory. See **[Organize your tasks with projects in Cowork](https://support.claude.com/en/articles/14116274-organize-your-tasks-with-projects-in-cowork)**.

- **Browser actions:** For tasks that touch websites, Claude can open sites, read pages, click, type, and fill forms. On desktop, Claude uses a browser built into the Claude Desktop app by default, with nothing to install. If you already use Claude in Chrome, Claude works in your own browser instead, and you can change your preferred browser anytime in **[Settings > Cowork](https://claude.ai/settings/cowork)**. You can also run a Cowork session directly in the Chrome side panel. Learn more in **[Use the built-in browser in Claude Cowork](https://support.claude.com/en/articles/16607400)** and **[Get started with Claude in Chrome](https://support.claude.com/en/articles/12012173-get-started-with-claude-in-chrome)**.

---

## How Claude Cowork runs your tasks

Cowork runs your tasks in the cloud. Claude's work runs on Anthropic's servers, in an isolated environment, and your sessions and files are saved to your Claude account. Work continues if you close your laptop, and you can open the same session from any surface.

When a task needs something on your computer, like a local file or your browser, Claude reaches it through the Claude Desktop app on that computer. When you start a task in Cowork, Claude:

1. Analyzes your request and creates a plan.

2. Breaks complex work into subtasks when needed.

3. Runs code and shell commands in an isolated environment on Anthropic's servers.

4. Coordinates multiple workstreams in parallel if appropriate.

5. Delivers finished outputs to your session, where you can preview and download them.

You maintain visibility into what Claude is planning and doing throughout the process so you can steer when it matters, or let Claude run independently.
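
To make the five steps concrete, here is a minimal sketch of the general pattern: plan, split into subtasks, run them in parallel, and collect the results. It isn't Cowork's implementation. The functions `plan`, `run_subtask`, and `run_task`, the comma-based splitting, and the use of a thread pool are all hypothetical stand-ins.

```python
from concurrent.futures import ThreadPoolExecutor


def plan(request: str) -> list[str]:
    """Hypothetical planner: treats each comma-separated clause as a subtask."""
    return [part.strip() for part in request.split(",") if part.strip()]


def run_subtask(subtask: str) -> str:
    """Hypothetical worker: stands in for code run in the isolated environment."""
    return f"done: {subtask}"


def run_task(request: str) -> list[str]:
    subtasks = plan(request)  # Steps 1 and 2: analyze the request and split it
    with ThreadPoolExecutor() as pool:
        # Steps 3 and 4: run subtasks concurrently; map() keeps the input order
        outputs = list(pool.map(run_subtask, subtasks))
    return outputs  # Step 5: deliver the finished outputs


print(run_task("read receipts, total expenses, draft report"))
# ['done: read receipts', 'done: total expenses', 'done: draft report']
```

This sketch assumes the subtasks are independent. Work where one step needs another's output has to run in order.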

---

## Get started

### Requirements

- **Paid Claude subscription:** Cowork is available only on paid Claude plans (Pro, Max, Ultra, Team, and Enterprise).

- **For local file access, browser use, and computer use:** The **[Claude Desktop app](https://support.claude.com/en/articles/10065433-installing-claude-desktop)** for macOS or Windows, open and connected. These capabilities reach things on your computer, so they need the app even though your session runs in the cloud.

- **Active internet connection:** Required throughout the session.

### Start a Cowork session

**Note:** If your message box doesn't show "Chat" and "Cowork" options, you have the new Claude experience. Skip step 2, since every conversation can take on a Cowork task.

Chat and Cowork share one home. To start a session on any surface:

1. Open Claude on the web at claude.ai, in the Claude Desktop app, or in the Claude mobile app.

2. In the message box, select "Cowork."

3. Describe the task you want Claude to complete.

4. Review Claude's approach, then let it run.

**Note:** Sessions keep running even when the desktop app is closed or your computer is asleep. If your task uses local files, your browser, or your computer, keep the desktop app open so Claude can reach them.

### What to expect during a task

When Claude is working on a task in Cowork:

- **Progress indicators:** You can see what Claude is doing at each step.

- **Transparency:** Claude surfaces its reasoning and approach so you can follow along.

- **Steering:** You can jump in to course-correct or provide additional direction mid-task.

- **Check in from anywhere:** Open the same session on another surface to monitor progress, answer Claude's questions, or redirect the work.

- **Parallel work:** For complex tasks, Claude may coordinate multiple sub-agents working simultaneously.

- **Deletion protection:** Claude needs your explicit permission before permanently deleting any files. You'll see a permission prompt, and Claude can't delete the files until you select "Allow."

Tasks can run for extended periods depending on complexity. You can monitor progress or step away and return when Claude finishes.

---

## Choose how Claude checks with you

Cowork has three modes that control when Claude asks your permission before taking an action, like using your connectors. You can change the mode at any time from the mode selector in the chat box.

**Note:** If you have the new Claude experience, the permission setting in the message box offers **Auto** (rolling out as the default on Pro, Max, Ultra, and Team plans) and **Manual** (default on Enterprise plans, except in the Cowork side panel in Chrome). If you last chose Manual in a browser or app, new conversations there keep starting in Manual. If you haven't chosen a mode, new conversations start in the default.

|                   | **Connector tool permission: "Always allow"**                                                                                                                                                             | **Connector tool permission: "Needs approval"**                               | **Connector tool permission: "Always ask"** | **Connector tool permission: "Blocked"** |
| ----------------- | --------------------------------------------------------------------------------------------------------------------------------------------------------------------------------------------------------- | ----------------------------------------------------------------------------- | ------------------------------------------- | ---------------------------------------- |
| **"Manual" mode** | Approved                                                                                                                                                                                                  | Asks for permission                                                           | Asks for permission                         | Denied                                   |
| **"Auto" mode**   | Runs without asking you and without the automated check. The exception is a tool its connector marks as destructive, such as one that deletes data: that tool is still checked, or Claude asks you first. | Runs without asking you, unless an automated check flags the action as risky. | Asks for permission (**see below**)         | Denied                                   |
| **"Skip" mode**   | Approved                                                                                                                                                                                                  | Approved                                                                      | Asks for permission (**see below**)         | Denied                                   |

In Auto mode, an automated check reviews actions before they run, except as noted in the table. It can miss risky actions. To approve every "Needs approval" action yourself, use Manual. As a reminder, you control which connectors Claude can use via the "+" menu in the chat box or the **[Customize > Connectors](https://claude.ai/customize/connectors)** page.
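
One way to read the table is as a short decision function. The sketch below only restates the table's cells; the function name `decide`, its parameters, and the outcome labels are hypothetical and aren't part of any Claude API. It also leaves out organization settings on Team and Enterprise plans.

```python
def decide(mode: str, permission: str, destructive: bool = False) -> str:
    """Hypothetical restatement of the mode and permission table.

    mode: "manual", "auto", or "skip"
    permission: "always_allow", "needs_approval", "always_ask", or "blocked"
    destructive: True if the connector marks the tool as destructive
    """
    # These two columns give the same result in every mode.
    if permission == "blocked":
        return "deny"
    if permission == "always_ask":
        return "ask"

    if mode == "skip":
        return "run"
    if mode == "manual":
        return "run" if permission == "always_allow" else "ask"

    # Auto mode from here on.
    if permission == "always_allow":
        # Destructive tools are still checked, or Claude asks first.
        return "check or ask" if destructive else "run"
    # "Needs approval": runs unless the automated check flags the action as risky.
    return "check"


print(decide("manual", "needs_approval"))                # ask
print(decide("auto", "needs_approval"))                  # check
print(decide("auto", "always_allow", destructive=True))  # check or ask
print(decide("skip", "always_ask"))                      # ask
```

The order of the conditions shows that the mode matters only for tools set to "Always allow" or "Needs approval."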

**Note:** On Team and Enterprise plans, your admin controls whether "Automatically approve" is available to your organization and whether new tasks start in it. If your admin turns it off, the mode doesn't appear in your mode selector. Your organization may also require per-task approval for write-capable connector tools, so "Always allow" preferences may not apply. See **[Use Claude Cowork on Team and Enterprise plans](https://support.claude.com/en/articles/13455879-use-claude-cowork-on-team-and-enterprise-plans#h_1bd1fa754d)**.

**Manually approve (Manual)**, formerly "Ask before acting." Claude pauses and asks for your approval before acting. You review each request and choose "Allow" or "Deny."

**Automatically approve (Auto).** Claude keeps working without stopping to ask about every step. Instead, Claude reviews each action for safety (such as checking for data exfiltration or **[prompt injection](https://support.claude.com/en/articles/13364135-use-claude-cowork-safely)**) and automatically blocks anything it determines to be unsafe. Connector tools you've set to "Always allow" are the exception: see the table above. When an action is blocked, Claude looks for a safer way to finish the task or pauses and asks you directly. If Claude keeps running into blocks, it switches back to asking your permission for each step. When Claude uses a browser or your computer, the automated check that reviews its actions can see the latest screenshot, and Anthropic can keep a copy of that screenshot in its record of the check.

Before making auto mode the default in Claude Code, we tested it internally and with third-party red-teaming. We used those findings to strengthen how auto mode works across all our products. Auto mode gives you the speed of letting Claude work without interruptions, with a layer of protection that "Skip all approvals" doesn't have: actions are reviewed before they happen, except for connector tools you've set to "Always allow." *Of course, no defense is perfect and no mode replaces your judgment. For work with real consequences (money, messages sent as you, important files), stay close and review what Claude does, or consider switching back to "Manually approve."*

Auto mode applies to all of your existing connectors, plugins, the built-in browser, Claude in Chrome, and some Cowork actions like fetching websites.

**Skip all approvals (Skip)**, formerly "Act without asking." Claude doesn't pause to ask, and nothing checks its actions automatically. The exception is a connector tool you've set to "Always ask." Claude is built to ask before each use of that tool, even in Skip, though a scheduled task may finish without using the tool. Only use "Skip" when you completely trust everything involved in the task, including every action, connector, file, and app.

### Have Claude always ask before using a connector tool

"Always ask" is rolling out gradually on Pro, Max, Ultra, Team, and Enterprise plans. On Team and Enterprise plans, your organization's settings come first, so you may not see this option.

To approve a specific connector tool yourself, such as one that sends email, set it to "Always ask." Claude is built to ask before each use of that tool, in chat and Cowork, in every mode. It isn't fully supported in Dispatch or research yet.

1. On the web or in Claude Desktop, navigate to **[Customize > Connectors](https://claude.ai/customize/connectors)**.

2. Select the connector.

3. Select the **Permissions** tab to see **Tool permissions**.

4. On the tool's row, choose "Always ask."

Claude pauses until you choose "Allow once" or decline. Your answer replaces Auto mode's automated check for this tool, so review each request before you allow it. If you choose "Always allow" for the tool or its group, including in a chat or on your phone, that choice overrides "Always ask."

"Always ask" applies only to the tool you choose. Claude may be able to get the same information with a different tool, in this connector or another one, without asking you. If other tools can reach that information, set them to "Always ask" too, if they have this option.

Scheduled tasks may wait for your answer or finish without the tool. To let one task use the tool without asking, click "Scheduled" in the left sidebar on the web or in Claude Desktop, then open the task and edit it. Set its approval mode to Manual, and choose "Allow for all scheduled runs" when Claude asks.
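
Because "Always ask" covers one tool at a time, it can help to list every tool that reaches the information you care about. The sketch below shows that check on a hand-written inventory. The tool names, the `reaches` labels, and the `unguarded_tools` function are hypothetical; Claude isn't assumed to export this data.

```python
# Hypothetical inventory: each tool's permission and the data it can reach.
tools = {
    "mail.search": {"permission": "always_ask", "reaches": {"inbox"}},
    "mail.read_thread": {"permission": "always_allow", "reaches": {"inbox"}},
    "drive.search": {"permission": "needs_approval", "reaches": {"documents"}},
    "workspace.search": {"permission": "needs_approval", "reaches": {"inbox", "documents"}},
}


def unguarded_tools(inventory: dict, data: str) -> list[str]:
    """Return tools that reach `data` and aren't set to always ask or blocked."""
    guarded = {"always_ask", "blocked"}
    return sorted(
        name
        for name, tool in inventory.items()
        if data in tool["reaches"] and tool["permission"] not in guarded
    )


print(unguarded_tools(tools, "inbox"))
# ['mail.read_thread', 'workspace.search']
```

The sketch counts "Needs approval" as unguarded because those tools can run without asking you in Auto and Skip modes.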

---

## Add global and folder instructions

### Global instructions

You can give Claude standing instructions that apply to every Cowork session. Use them to specify your preferred tone or output format, or to share background on your role.

**Note:** In the new Claude experience, **Global instructions** are part of **Instructions for Claude** in **Settings > Your Claude** (or **Settings > Account** in the older Settings layout), and they apply to every conversation.

To set global instructions:

1. Navigate to **[Settings > Cowork](https://claude.ai/settings/cowork)**.

2. Click "Edit" next to **Global instructions**.

3. Type your instructions in the text box and click "Save":

![](https://downloads.intercomcdn.com/i/o/lupk8zyo/2525926874/15324ac4155d7802272e8bdef04b/ec66cd09-a4db-4f1d-8f30-226c9d126333?expires=1796163300&amp;signature=c3f36e33547eaff04c057bb0cecf002de18f30f5d5583088d522010d617277e0&amp;req=diUlE8B8m4lYXfMW1HO4zcDl697tMFKz8iWjaktE941k8M%2FOZYizE3aOGdtN%0AFLbinukIxGS7vciGFQI%3D%0A)

### Folder instructions

Folder instructions add project-specific context to Cowork when you select a local folder on desktop. Claude can also update these on its own during a session.

---

## Claude Cowork plugins

Plugins customize how Claude works for your role, team, and company. Each one bundles skills, connectors, and sub-agents into a single package. A plugin you add is saved to your account, so it works in chat and Claude Code as well as Cowork. For details on finding, adding, and customizing plugins, see **[Use plugins in Claude](https://support.claude.com/en/articles/13837440-use-plugins-in-cowork)**.

---

## Schedule recurring tasks

You can set up tasks that Claude runs automatically or on demand. To schedule a task, type `/schedule` in any Cowork task. You can also click "Scheduled" in the left sidebar to view, create, and manage your scheduled tasks.

Scheduled tasks run in the cloud, so they don't need your computer to be awake or the desktop app open.

For more details, see **[Schedule recurring tasks in Cowork](https://support.claude.com/en/articles/13854387-schedule-recurring-tasks-in-cowork)**.

---

## Usage limits

Multi-step tasks, like ones that run code, create files, or use your connected apps and browser, use more of your usage than a quick question. Each step Claude takes uses tokens.

If you're hitting usage limits often, try:

- Grouping related work into one task instead of several.

- Starting a new conversation for unrelated work, so Claude isn't carrying extra context.

- Telling Claude when you only need a quick answer, not a file or finished deliverable.

- Checking your usage in **[Settings > Usage](https://claude.ai/settings/usage)**.
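
A toy calculation can show why extra context adds up over a multi-step task. It assumes, as a simplification, that every step processes everything accumulated so far plus a fixed number of new tokens. The `total_tokens` function and all of the numbers are made up for illustration and don't describe how usage is actually metered.

```python
def total_tokens(steps: int, tokens_per_step: int, starting_context: int = 0) -> int:
    """Hypothetical model: each step processes prior context plus new tokens."""
    total = 0
    context = starting_context
    for _ in range(steps):
        total += context + tokens_per_step  # Prior context plus this step's tokens
        context += tokens_per_step          # This step's tokens join the context
    return total


# Made-up numbers: the same five-step task, with and without unrelated history.
print(total_tokens(5, 1_000))                           # 15000
print(total_tokens(5, 1_000, starting_context=20_000))  # 115000
```

Under this assumption, unrelated history is counted once per step, so starting a new conversation saves more on longer tasks.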

For more information, see **[Usage limit best practices](https://support.claude.com/en/articles/9797557-usage-limit-best-practices)**.

---

## Permissions and security

Cowork runs with layered protections:

- **Session isolation:** Claude's work runs in an isolated environment on Anthropic's servers, separate from your computer and your network. Shell commands and code Claude writes run inside that environment. Isolation protects your computer; it doesn't change what Claude can read or do through the access you've granted.

- **Controlled file and network access:** Claude can only read and write files in folders you've connected, and network access follows the egress settings you've configured.
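
As a rough illustration of what limiting access to connected folders means, the sketch below checks whether a path falls inside an allowed folder. It shows a common path-containment technique, not how Cowork enforces access. The function `is_in_connected_folder` and the sample paths are hypothetical, and the code assumes Python 3.9 or later.

```python
from pathlib import Path


def is_in_connected_folder(path: str, connected: list[str]) -> bool:
    """Hypothetical check: is `path` inside one of the connected folders?"""
    # resolve() collapses ".." segments and follows symlinks before comparing.
    target = Path(path).resolve()
    return any(target.is_relative_to(Path(folder).resolve()) for folder in connected)


connected = ["/data/project"]  # Hypothetical connected folder
print(is_in_connected_folder("/data/project/notes.md", connected))        # True
print(is_in_connected_folder("/data/project/../secrets.txt", connected))  # False
print(is_in_connected_folder("/data/project-old/notes.md", connected))    # False
```

In a check like this, everything nested under a connected folder passes, so connecting a narrow folder exposes less than connecting a broad one.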

**Important:** Claude can access the local files you grant it permission to use and can take real actions on your behalf. Review Claude's planned actions before allowing it to proceed, especially when working with sensitive files.

Permissions work the same as for chat. You control:

1. Which **[MCPs you connect to Claude](https://claude.ai/settings/connectors)** and how often they ask for permission. In Auto mode, tools set to "Needs approval" can run without asking you. See **[Choose how Claude checks with you](#h_c274f6c9b5)**.

2. **[Claude's internet access](https://claude.ai/settings/capabilities)**.

Please carefully assess how much you trust an MCP or website before extending access beyond Claude's default settings.

---

## Example use cases

Cowork is designed for complex, multi-step work that benefits from file access and extended execution time. Here are some examples:

### File and document management

- **Organize files:** Ask Claude to "organize my Downloads folder by type and date," and it can sort hundreds of files into categorized folders.

- **Process receipts:** Drop receipts in a folder and ask Claude to create a formatted expense report.

- **Batch rename:** Rename files with consistent patterns like YYYY-MM-DD formatting.
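
You don't need to write code for these tasks, but a small sketch can show what sorting by type and renaming by date involve. It isn't the script Claude would necessarily write. The functions `plan_moves` and `apply_moves`, the folder names, and the choice of each file's modification time as its date are assumptions.

```python
import shutil
import tempfile
from datetime import datetime
from pathlib import Path


def plan_moves(source: Path, dest: Path) -> list[tuple[Path, Path]]:
    """Hypothetical plan: map each file to dest/<type>/<YYYY-MM-DD>_<name>."""
    moves = []
    for path in sorted(source.iterdir()):
        if not path.is_file():
            continue
        kind = path.suffix.lstrip(".").lower() or "other"
        # Assumption: the modification time is the date you want in the name.
        date = datetime.fromtimestamp(path.stat().st_mtime).strftime("%Y-%m-%d")
        moves.append((path, dest / kind / f"{date}_{path.name}"))
    return moves


def apply_moves(moves: list[tuple[Path, Path]]) -> None:
    """Move each file, skipping any whose destination already exists."""
    for src, dst in moves:
        if dst.exists():
            continue
        dst.parent.mkdir(parents=True, exist_ok=True)
        shutil.move(src, dst)


# Try it on a throwaway folder so no real files are touched.
with tempfile.TemporaryDirectory() as tmp:
    downloads = Path(tmp) / "Downloads"
    downloads.mkdir()
    (downloads / "receipt.pdf").touch()
    moves = plan_moves(downloads, Path(tmp) / "Sorted")
    for src, dst in moves:
        print(src.name, "->", dst.relative_to(tmp))  # Review the plan first
    apply_moves(moves)
```

Keeping the plan separate from the moves lets you review what will change before anything happens to your files.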

### Research and analysis

- **Research synthesis:** Combine information from web searches, articles, papers, and notes into coherent reports or summaries.

- **Transcript analysis:** Extract themes, key points, and action items from meeting notes, interviews, or lecture recordings.

- **Personal knowledge synthesis:** Analyze your notes, journals, or research files to surface patterns, themes, and connections you might have missed.

### Document creation

- **Spreadsheets with formulas:** Generate Excel files with working VLOOKUP formulas, conditional formatting, and multiple tabs, not just CSVs that need fixing.

- **Presentations:** Create slide decks from rough notes or meeting transcripts.

- **Reports from messy inputs:** Turn voice memos and scattered notes into polished documents.

### Data and analysis

- **Statistical analysis:** Run outlier detection, cross-tabulation, and time-series analysis on your data files.

- **Data visualization:** Generate charts using your data.

- **Data transformation:** Clean, transform, and process datasets.
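
For a sense of what outlier detection and cross-tabulation produce, here is a minimal sketch on made-up expense rows. It uses the common 1.5 × IQR (interquartile range) rule as one possible method; Claude may choose a different approach for your data. The function names and sample rows are hypothetical.

```python
from collections import Counter
from statistics import quantiles

# Hypothetical sample data: (category, month, amount).
expenses = [
    ("meals", "Jan", 12), ("meals", "Jan", 14), ("meals", "Feb", 15),
    ("taxi", "Jan", 15), ("taxi", "Feb", 16), ("taxi", "Feb", 18),
    ("meals", "Feb", 95),
]


def iqr_outliers(values: list[float]) -> list[float]:
    """Return values more than 1.5 * IQR below Q1 or above Q3."""
    q1, _, q3 = quantiles(values, n=4)
    margin = 1.5 * (q3 - q1)
    return [v for v in values if v < q1 - margin or v > q3 + margin]


def crosstab(rows: list[tuple[str, str, float]]) -> Counter:
    """Count rows for each (category, month) pair."""
    return Counter((category, month) for category, month, _ in rows)


print(iqr_outliers([amount for _, _, amount in expenses]))  # [95]
print(crosstab(expenses)[("meals", "Feb")])                 # 2
```

If you have a preferred method or threshold, name it in your request so the results match what you expect.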

For more detailed examples, see our **[use cases](https://claude.com/resources/use-cases)** and filter by the "Cowork" category.

---

## Current limitations

Some Cowork capabilities are not yet available:

- **No session sharing:** Sessions can't be shared with others, but you can share individual artifacts you create during a session. Learn more about **[using artifacts in Claude Cowork](https://support.claude.com/en/articles/14729249)**.

- **Some features are desktop-only:** Live artifacts created before August 19, 2026, and plugins that include local MCP servers work only through the desktop app.

We're iterating on Cowork based on feedback. To share feedback on Free, Pro, Max, and Ultra plans, use the feedback button in the app. Team and Enterprise plans don't have a feedback button in the app, so send suggestions to your organization admin or your Anthropic contact.

---

## Troubleshooting

### I'm seeing "Setting up Claude's workspace" when I start Cowork; what does this mean?

This message is expected and indicates that Cowork is updating to the most recent version to apply any fixes and improvements.

### Claude stopped working on my task

For local sessions (on Pro, Max, and Ultra plans, **[tasks you started on your computer before October 6](https://support.claude.com/en/articles/15520349-use-claude-cowork-on-web-desktop-and-mobile#h_f951c27c48)**), check whether the Claude Desktop app stayed open for the entire task. If the app was closed or your computer went to sleep, the session may have ended. Sessions in the cloud keep running in the background; open the session from any surface to check its progress.

### I'm hitting usage limits quickly

Multi-step tasks use more of your usage than quick questions. Group related work into one task, start a new conversation for unrelated work, and check your usage in **[Settings > Usage](https://claude.ai/settings/usage)**. Learn more in **[Usage limit best practices](https://support.claude.com/en/articles/9797557-usage-limit-best-practices)**.

### Files aren't appearing where expected

Check that you've granted Claude the appropriate file access permissions. Review the output location Claude specified when completing the task.