How to change your Console color mode

1. Log in to your Console account.
2. Go to platform.claude.com/settings/general.
3. Under Appearance, select System, Light, or Dark.