# Export your organization's data

Organization data exports are available only to Primary Owners on Team and Enterprise plans. Each export includes your organization's conversation data and user data. Primary Owners and Owners can also let users export their own data. Learn more in the **[Let users export their own data](#h_68f7c2a1e0)** section below.

If you're an individual Claude user on a Free, Pro, Max, or Ultra plan looking to export your data, see **[Export your Claude data](https://support.claude.com/en/articles/9450526)**.

Primary Owners of Team and Enterprise plans can export organization data from **[Organization settings > Data and privacy](https://claude.ai/admin-settings/data-privacy-controls)** on the web app or Claude Desktop.

**Important:** Data exports don’t include the Word, Excel, PowerPoint, or PDF files that Claude creates. Users can download these files from the chat while they’re available. Enterprise organizations using the Compliance API may also be able to retrieve them. Exports also don’t include security center attestation data.

Follow these steps to export your organization's data:

1. Click your initials in the lower-left corner.

2. Select "Organization settings" from the menu.

3. Click "Data and privacy" to open that section.

4. Click the "Export Data" button.

Once the export has been processed, you will receive a download link via email.

**Important:** Data exports don't include messages, files, or projects that were deleted from your account before the export was initiated, whether individual users deleted them manually or enterprise retention settings removed them.

Please note:

- There may be a short delay while the export is generated.

- The email will be sent to the address associated with your account.

- You must be signed in to your account to download your data from the link.

- The download link expires 24 hours after it's created and may work only once, so download the file right away.

- If your link expires or won't open, you can request a new one by repeating the export process.

If you're an Enterprise Primary Owner looking to export audit logs, see **[How to access audit logs](https://support.claude.com/en/articles/9970975-how-to-access-audit-logs)**.

---

## Let users export their own data

Owners and Primary Owners can let users in your organization export their own chats, without anyone needing to export the whole organization's data.

To turn this on:

1. Navigate to **[Organization settings > Data and privacy](https://claude.ai/admin-settings/data-privacy-controls)**.

2. In the "Data management" section, turn on "Allow members to export their own data."

Once the setting is on, users export their data from **[Settings > Privacy](https://claude.ai/settings/data-privacy-controls)** in Claude on the web or Claude Desktop. Exports aren’t available in Claude for iOS or Claude for Android. Each export covers the user’s own chats and doesn’t include the contents of uploaded files. Learn more about **[exporting your Claude data](https://support.claude.com/en/articles/9450526)**.

**Note:** Primary Owners don’t see the personal "Export data" button, even when this setting is on. Instead, they export the whole organization’s data using the steps above.
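The rules for who can export what on a Team or Enterprise plan can be summarized as a small decision function. This is an illustrative sketch, not product code: the function name, role strings, and platform strings are hypothetical, and it covers only two roles, Primary Owner and user.

```python
# Hypothetical labels for the platforms where exports are available.
EXPORT_PLATFORMS = {"web", "desktop"}


def available_export(role, platform, member_export_enabled):
    """Return "organization", "personal", or None for a Team or Enterprise Primary Owner or user."""
    # Exports run from the web app or Claude Desktop, not iOS or Android.
    if platform not in EXPORT_PLATFORMS:
        return None
    # Primary Owners export the whole organization and don't see the personal button.
    if role == "primary_owner":
        return "organization"
    # Users can export their own chats once "Allow members to export their own data" is on.
    return "personal" if member_export_enabled else None


print(available_export("primary_owner", "web", True))  # organization
print(available_export("user", "desktop", True))       # personal
print(available_export("user", "ios", True))           # None
```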