Log in to your Console account

When you navigate to the Claude Console, you'll see two options for logging in to your account.

Continue with Google

Click "Continue with Google" to log in to the Console with your Google account credentials. This opens a modal where you can enter your Google email address and password. After you enter your credentials and click "Next," you'll be logged in to your Console account.

Continue with email

If you'd prefer to log in with your email address, enter it in the email field and click "Continue with email." You'll receive an email with the subject line "Secure link to log in to Claude Console" that contains a login link.

Clicking the link on the same device

If you click the link on the same device you used to request the login email, you'll be automatically redirected to your logged-in Console account.

Clicking the link on another device

If you open the email on a different device than the one you used to request it (for example, you requested it from a web browser on your computer and opened it on your phone), you'll still see a "Sign in to Claude Console" button in the email, but clicking it will generate a verification code instead of logging you in. To authenticate, enter this code on the device where you originally requested the login email.
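The difference between the same-device and different-device cases can be modeled with a short sketch. This is only an illustration of the behavior you see as a user, not the Console's actual implementation. The `LoginFlow` class, its method names, and the device IDs are all hypothetical.

```python
import secrets


class LoginFlow:
    """Hypothetical model of an emailed login link; not the Console's real code."""

    def __init__(self):
        # Maps each link token to the requesting device and any code issued.
        self._pending = {}

    def request_login(self, device_id):
        """Record the requesting device and return the token for the emailed link."""
        token = secrets.token_urlsafe(16)
        self._pending[token] = {"device": device_id, "code": None}
        return token

    def click_link(self, token, device_id):
        """Log in on the same device; otherwise return a verification code."""
        request = self._pending[token]
        if device_id == request["device"]:
            return "logged_in", None
        request["code"] = secrets.token_urlsafe(8)
        return "show_code", request["code"]

    def enter_code(self, device_id, code):
        """Accept the code on the device that requested the email."""
        for request in self._pending.values():
            if (
                request["device"] == device_id
                and request["code"] is not None
                and secrets.compare_digest(request["code"], code)
            ):
                return True
        return False


# Request the email on a laptop, then click the link on a phone.
flow = LoginFlow()
link_token = flow.request_login("laptop")
status, code = flow.click_link(link_token, "phone")
logged_in = flow.enter_code("laptop", code)
```

In this sketch, clicking the link on the phone displays a code, and the login completes on the laptop once that code is entered there.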

Troubleshooting

I entered my email address but I haven't received my login email.

If you requested a login email but haven't received it, try the following:

  • Check your spam and junk folders for emails from @mail.anthropic.com.

  • Check your email server's quarantined messages.

  • Whitelist @mail.anthropic.com in your email settings.

  • Try logging in again after a few minutes.

Note: Business, government, or .edu email users may need to contact their IT department to adjust email security settings.
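If you or your IT department can export raw messages from a spam folder or quarantine, a check like the following minimal sketch can help find the login email by its sender domain and subject line. It assumes the domain appears in the From header; the function name and the sample sender address are hypothetical.

```python
from email import message_from_string, policy
from email.utils import parseaddr

SENDER_DOMAIN = "mail.anthropic.com"
SUBJECT = "Secure link to log in to Claude Console"


def is_console_login_email(raw_message):
    """Hypothetical helper: match the sender domain and subject of a raw email."""
    # policy.default decodes encoded headers into readable text.
    message = message_from_string(raw_message, policy=policy.default)
    _, address = parseaddr(str(message.get("From", "")))
    # Assumption: the sender domain is the part after "@" in the From header.
    domain = address.rpartition("@")[2].lower()
    return domain == SENDER_DOMAIN and SUBJECT in str(message.get("Subject", ""))


# The sender name and local part below are made up for illustration.
sample = (
    "From: Example Sender <example@mail.anthropic.com>\n"
    "Subject: Secure link to log in to Claude Console\n"
    "\n"
    "Message body"
)
found = is_console_login_email(sample)
```

A From header can be forged, so this check helps locate the message but doesn't prove that it's authentic.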

I received the email but I'm still having trouble logging in.

If you received the login email but can't log in with the link or code, note the error message you see. Then visit the Claude status page to check for known service disruptions or maintenance. If the status page shows an ongoing system-wide incident, wait until service is restored before troubleshooting further.

Frequently Asked Questions

How can I set a password for my Console account?

It's not possible to create a dedicated password for your Console account at this time.

Does my organization use Single Sign-On (SSO)?

If you're a member of an organization that has configured single sign-on for the Console, you'll be redirected to your SSO provider when you attempt to log in. For information about setting up SSO for your organization, see Set up single sign-on (SSO).

I have multiple Console accounts – how can I switch between them?

If you're a member of multiple Console organizations tied to the same email address, follow these steps to switch between them:

  1. Click your initials in the bottom left corner to open a menu showing all the accounts tied to your logged-in email address.

  2. Select the desired account.

  3. Look for the check mark indicating the active account.

I don't want to use "Continue with Google" to log in anymore; how can I revoke access to my Google account?

If you've previously logged in with Google, follow these steps to unlink your Google account from the Console and use only the emailed login link going forward:

  1. In your Google account settings, open the list of third-party connections, then locate "Claude by Anthropic" and click it.

  2. Click "See details."

  3. Click the "Stop using Sign in with Google" button.

Can I have both a Claude account and a Console account?

Yes, you can have both a Claude account (for using Claude at claude.ai) and a Console account (for accessing the Workbench and Claude API). These are separate accounts, though you can use the same email address for both. Learn more in Can I have a Claude account and a Console account?
