# Purchase and manage seats on Enterprise plans

This article covers how to add seats, manage your seat allocation, and handle member access on Enterprise plans. For pricing and billing details, see **[How am I billed for my Enterprise plan?](https://support.claude.com/en/articles/11526368-usage-based-enterprise-plans)**

**Permissions note:** Of the built-in roles, only Owners and Primary Owners can purchase seats and access **[Organization settings > Organization and access](https://claude.ai/admin-settings/organization)**. Organization members with a **[custom role](https://support.claude.com/en/articles/13930452-manage-custom-roles-on-enterprise-plans)** that has the Billing permission set to "Can manage" can also purchase seats. Admins and above can reassign seat types for members in **[Organization settings > Members](https://claude.ai/admin-settings/members)**. To check your role, click your name or initials in the lower-left corner. Your role is listed next to your organization's plan type.
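
These permission rules can be summarized as a small lookup. This is a minimal sketch for illustration, not an Anthropic API: the function names and the `"Custom"` role label are hypothetical, and it assumes "Admins and above" means Admin, Owner, and Primary Owner. It doesn't model whether a custom role can reassign seat types.

```python
from typing import Optional

# Built-in roles that can purchase seats.
PURCHASE_ROLES = {"Owner", "Primary Owner"}
# Assumption: "Admins and above" means these three built-in roles.
REASSIGN_ROLES = {"Admin", "Owner", "Primary Owner"}


def can_purchase_seats(role: str, billing_permission: Optional[str] = None) -> bool:
    """Hypothetical helper: True if this role can purchase seats."""
    if role == "Custom":  # Hypothetical label for any custom role.
        return billing_permission == "Can manage"
    return role in PURCHASE_ROLES


def can_reassign_seat_types(role: str) -> bool:
    """Hypothetical helper: checks built-in roles only."""
    return role in REASSIGN_ROLES


# An Admin can reassign seat types but can't purchase seats.
print(can_reassign_seat_types("Admin"), can_purchase_seats("Admin"))  # True False
```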

For information on adding and removing members from your organization, see **[Manage members on Team and Enterprise plans](https://support.claude.com/en/articles/13133750-managing-members-on-team-and-enterprise-plans)**.

**Important:** The main sections of this article describe the current Enterprise seat model, which applies to all new Enterprise plans.

- If your organization was provisioned before the transition to the single Enterprise seat and you see **Chat** and **Chat + Claude Code** seat types in **[Organization settings > Members](https://claude.ai/admin-settings/members)**, refer to **[Information for Chat and Chat + Claude Code plans](#h_2673e097fb)**.

  - **[HIPAA-ready Enterprise organizations](https://support.claude.com/en/articles/13296973-hipaa-ready-enterprise-plans)** are an exception: they are provisioned with separate Chat and Chat + Claude Code seat types and are not eligible for the single Enterprise seat billing model.

- If you see **Standard** and **Premium** seat types, refer to **[Information for seat-based Enterprise plans](#h_6a78e30e26)**.

- Chat-only seats and Standard/Premium seats are no longer available for new contracts. Both legacy plan types transition to the single Enterprise seat at their next renewal, except for HIPAA-ready organizations.

---

## Your seat type

Usage-based Enterprise plans use a single seat type: the **Enterprise seat**, priced per user per month (billed annually). This seat includes access to Claude on web, desktop, and mobile, as well as Claude Code.

Enterprise plans require a minimum of 20 seats.

---

## Who can use a seat

Each Enterprise seat is assigned to one named individual, and only that person may use it. This applies to every Enterprise seat type, including legacy Chat, Chat + Claude Code, Standard, and Premium seats. This means:

- Only the assigned user may sign in to the account. Users can't share login credentials or let others use their account.

- Users can't use another user's account to get around their own spend limits or usage limits.

Reassigning a seat is meant for normal team changes, such as a user joining, leaving, or changing roles. It isn't designed for rotating one seat among several active users. To give someone else access, assign them their own seat.

---

## Purchase new seats

You can add seats to your Enterprise plan at any time during your annual term. New seats are prorated for the remainder of your billing cycle and charged immediately.

1. Log in with your Owner or Primary Owner account.

2. Go to **[Organization settings > Organization and access](https://claude.ai/admin-settings/organization)**.

3. Click "Manage" under **Total seats**.

4. Click "Add or change seats."

5. Enter the number of seats you'd like to add.

6. Review your changes and the prorated charge before confirming.

7. Click "Confirm & purchase" to finalize.

**Note:** You can also purchase a seat while adding a new member. If you don't have an available seat when inviting someone, you'll be prompted to purchase one.
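
To get a rough idea of the prorated charge before you purchase, you can scale the annual seat price by the share of the term that remains. This is a sketch that assumes proration by day and ignores taxes. The function name, the dates, and the $10 monthly price are placeholders, so rely on the amount shown at checkout.

```python
from datetime import date
from decimal import ROUND_HALF_UP, Decimal


def estimate_prorated_charge(
    new_seats: int,
    monthly_price: Decimal,
    term_start: date,
    term_end: date,
    purchase_date: date,
) -> Decimal:
    """Hypothetical estimate. Assumption: proration is calculated by day."""
    term_days = (term_end - term_start).days
    remaining_days = (term_end - purchase_date).days
    annual_price = monthly_price * 12  # Priced monthly, billed annually.
    charge = new_seats * annual_price * remaining_days / term_days
    return charge.quantize(Decimal("0.01"), rounding=ROUND_HALF_UP)


# Placeholder values: 5 seats at $10 per month, 73 of 365 days remaining.
estimate = estimate_prorated_charge(
    5, Decimal("10"), date(2025, 1, 1), date(2026, 1, 1), date(2025, 10, 20)
)
print(estimate)  # 120.00
```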

For details on how seat additions are billed, see **[How am I billed for my Enterprise plan?](https://support.claude.com/en/articles/11526368-how-am-i-billed-for-my-enterprise-plan)**

---

## Remove seats

**Self-serve Enterprise plans:** Seats cannot be removed during your annual term. You can add seats at any time, but reductions to your seat count only take effect at renewal. If you need an exception, contact **[our Sales team](https://claude.com/contact-sales)** to discuss converting to a sales-assisted plan.

**Sales-assisted Enterprise plans:** Contact your account manager to discuss changes to your seat allocation.

Removing a member from your organization is different from reducing your seat count. When you remove a member, their seat becomes available to assign to someone else, so your total seat allocation and bill don't change. To reduce your bill, you'll need to reduce your total seat allocation. See **[Manage members on Team and Enterprise plans](https://support.claude.com/en/articles/13133750-managing-members-on-team-and-enterprise-plans)** for instructions on removing members.
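
The difference is easier to see when the purchased seat count and the member list are tracked separately. This is a minimal sketch with a hypothetical `SeatAllocation` class and placeholder numbers. It assumes every listed member holds a seat and that there are no pending invitations.

```python
from dataclasses import dataclass, field


@dataclass
class SeatAllocation:
    """Hypothetical model of an organization's seats, not an Anthropic API."""

    total_seats: int  # The purchased allocation, which is what you're billed for.
    members: set = field(default_factory=set)  # Assumption: each holds one seat.

    @property
    def available_seats(self) -> int:
        return self.total_seats - len(self.members)

    def remove_member(self, name: str) -> None:
        # Frees a seat for reassignment and leaves total_seats unchanged.
        self.members.discard(name)


org = SeatAllocation(total_seats=20, members={f"user{n}" for n in range(20)})
org.remove_member("user0")
print(org.available_seats, org.total_seats)  # 1 20
```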

---

## Temporarily remove a member's access

The **No seat assigned** option lets you temporarily remove a member's access to Claude without removing them from your organization. This is useful for contractors or team members who need intermittent access.

To unassign a member:

1. Go to **[Organization settings > Members](https://claude.ai/admin-settings/members)**.

2. Find the member you want to unassign.

3. Click the dropdown under **Tier**.

4. Select "No seat assigned."

To restore their access, repeat the process and select "Enterprise seat."

**Note:** Members with no seat assigned remain part of your organization but can't use Claude until you assign them a seat again. They do not count toward your organization's seat limit, but pending invitations do. If "Add member" is unavailable even though seats show as available, revoke pending invitations that won't be accepted, or purchase additional seats.
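
The counting rule in this note can be sketched as a short calculation that shows how pending invitations can use up seats that look free. The function name and numbers are hypothetical, and the sketch assumes each pending invitation holds exactly one seat.

```python
NO_SEAT = "No seat assigned"


def seats_open_for_invites(
    total_seats: int, member_tiers: dict, pending_invitations: int
) -> int:
    """Hypothetical helper: seats left for new invitations."""
    # Members with no seat assigned don't count toward the limit.
    assigned = sum(1 for tier in member_tiers.values() if tier != NO_SEAT)
    # Assumption: each pending invitation holds one seat.
    return max(total_seats - assigned - pending_invitations, 0)


tiers = {f"user{n}": "Enterprise seat" for n in range(18)}
tiers["contractor"] = NO_SEAT

print(seats_open_for_invites(20, tiers, pending_invitations=2))  # 0
print(seats_open_for_invites(20, tiers, pending_invitations=1))  # 1
```

In this example, only 18 of 20 seats are assigned, but two pending invitations leave no room for a new member until one is revoked.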

---

## Seat assignment with JIT or SCIM provisioning

**[Users provisioned via JIT or SCIM](https://support.claude.com/en/articles/13133195-setting-up-jit-or-scim-provisioning-to-manage-user-assignments-on-team-or-enterprise-plans)** are automatically assigned an Enterprise seat when they're added, provided one is available in your allocation. If no seat is available, provisioning will not complete until an Owner purchases an additional seat.

Admins and above can manually adjust a member's status (e.g., remove their seat assignment) afterward in **[Organization settings > Members](https://claude.ai/admin-settings/members)**.
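
The provisioning behavior in this section amounts to a capacity check before each assignment. This is a simplified sketch, not a SCIM client or an Anthropic API: the `provision_user` helper and the numbers are hypothetical, and it assumes there are no pending invitations.

```python
def provision_user(user: str, seated_users: set, total_seats: int) -> bool:
    """Hypothetical helper: True if the user receives an Enterprise seat."""
    # Assumption: no pending invitations are holding seats.
    if len(seated_users) >= total_seats:
        return False  # Provisioning doesn't complete without a free seat.
    seated_users.add(user)
    return True


seated = {f"user{n}" for n in range(20)}
before_purchase = provision_user("new_hire", seated, total_seats=20)
# The same request succeeds once the allocation grows to 21 seats.
after_purchase = provision_user("new_hire", seated, total_seats=21)
print(before_purchase, after_purchase)  # False True
```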

---

## Cancel your Enterprise plan

**Self-serve Enterprise plans:** An Owner or Primary Owner can cancel your plan from **[Organization settings > Billing](https://claude.ai/admin-settings/billing)**. Cancellation takes effect at the end of your current annual billing cycle, and your organization keeps access until then.

**Sales-assisted Enterprise plans:** Reach out to your Anthropic Contact or **[our Sales team](https://claude.com/contact-sales)** to discuss cancellation.

---

## Information for Chat and Chat + Claude Code plans

**Important:** Chat and Chat + Claude Code are legacy seat types that are no longer available for new Enterprise contracts. This section only applies to organizations that were provisioned with these seat types before the transition to the single Enterprise seat. If you recently signed a new Enterprise contract, the main sections of this article apply to you: your plan uses the single Enterprise seat, which includes Claude Code access for all members.

Some existing usage-based Enterprise organizations have two seat types: **Chat** and **Chat + Claude Code**. If you see these seat types in **[Organization settings > Members](https://claude.ai/admin-settings/members)**, this section applies to you. Your plan will transition to the single Enterprise seat model at your next contract renewal. For more information, see **Transition to the single Enterprise seat** at the end of this section.

### Seat types

| **Seat type**      | **What's included**                         |
| ------------------ | ------------------------------------------- |
| Chat               | Claude on web, desktop, and mobile apps     |
| Chat + Claude Code | Everything in Chat, plus Claude Code access |

You can mix and match seat types based on your team's needs. Assign Chat + Claude Code seats to team members who need coding workflows, while keeping others on Chat seats.

### Reassign users between seat types

You can move users between Chat and Chat + Claude Code seats within your existing allocation.

1. Go to **[Organization settings > Members](https://claude.ai/admin-settings/members)**.

2. Find the member you want to reassign.

3. Click the dropdown under **Tier**.

4. Select "Chat" or "Chat + Claude Code."

Members moved from Chat + Claude Code to Chat lose Claude Code access, and members moved from Chat to Chat + Claude Code gain it.

The **Tier** dropdown only shows seat types your plan already owns. If your plan includes Chat + Claude Code seats but they're all assigned, you'll be prompted to purchase one. If your plan has no seats of that type, see **[Purchase new seats](#h_91344d9191)** above to add one first.
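
The three cases for the **Tier** dropdown can be sketched as follows. The function name, the result strings, and the seat counts are hypothetical and only summarize the behavior described here.

```python
def tier_outcome(tier: str, owned: dict, assigned: dict) -> str:
    """Hypothetical summary of what happens for a given seat type."""
    if owned.get(tier, 0) == 0:
        return "not shown"  # The plan owns no seats of this type.
    if assigned.get(tier, 0) >= owned[tier]:
        return "prompt to purchase"  # Owned, but every seat is taken.
    return "reassign"  # A free seat of this type exists.


# Placeholder seat counts.
owned = {"Chat": 15, "Chat + Claude Code": 10}
assigned = {"Chat": 12, "Chat + Claude Code": 10}

print(tier_outcome("Chat", owned, assigned))  # reassign
print(tier_outcome("Chat + Claude Code", owned, assigned))  # prompt to purchase
```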

### Swap users between seat types

If all your Chat + Claude Code seats are assigned and you need to move one user to that type while moving another off it, use **No seat assigned** to free up a seat first.

**Example:** You have ten Chat + Claude Code seats, all assigned. Without purchasing an additional seat, you want to move User A (currently on Chat + Claude Code) to Chat and move User B (currently on Chat) to Chat + Claude Code.

1. Go to **[Organization settings > Members](https://claude.ai/admin-settings/members)**.

2. Find User A and change their seat type to "No seat assigned." This frees up one Chat + Claude Code seat.

3. Find User B and change their seat type to "Chat + Claude Code." They now occupy the freed seat.

4. Find User A and change their seat type to "Chat."
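
The steps above can be simulated to show why the order matters. This is a minimal sketch with a hypothetical `set_tier` helper that stands in for the **Tier** dropdown. It assumes the tightest case, in which the plan's only Chat seat is also assigned.

```python
from collections import Counter

NO_SEAT = "No seat assigned"
CHAT, CODE = "Chat", "Chat + Claude Code"


def set_tier(members: dict, owned: dict, user: str, tier: str) -> None:
    """Hypothetical helper: change a tier only if a seat of that type is free."""
    if members.get(user) == tier:
        return
    if tier != NO_SEAT and Counter(members.values())[tier] >= owned.get(tier, 0):
        raise ValueError(f"No free {tier} seat; a purchase would be needed")
    members[user] = tier


owned = {CODE: 10, CHAT: 1}  # Assumption: one Chat seat, held by User B.
members = {f"Dev {n}": CODE for n in range(9)}
members.update({"User A": CODE, "User B": CHAT})

set_tier(members, owned, "User A", NO_SEAT)  # Frees one Chat + Claude Code seat.
set_tier(members, owned, "User B", CODE)  # Takes that seat and frees a Chat seat.
set_tier(members, owned, "User A", CHAT)  # Takes the freed Chat seat.
print(members["User A"], "|", members["User B"])  # Chat | Chat + Claude Code
```

Moving User B first would raise the error, because all ten Chat + Claude Code seats are still in use at that point.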

### Seat assignment with JIT or SCIM provisioning

Users provisioned via JIT or SCIM are automatically assigned to the highest-available seat type (Chat + Claude Code, if available) when they're added. Admins and above can manually reassign seat types afterward in **[Organization settings > Members](https://claude.ai/admin-settings/members)**.

You can also use Advanced Group Mappings with JIT or SCIM to provision users directly to a specific seat type.
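
One way to picture the selection logic is a priority list that a group mapping can override. This is a sketch only: the helper name is hypothetical, and it assumes that a mapping takes precedence over the default order and that no seat is chosen when the relevant type has none free.

```python
from typing import Optional

# Highest seat type first.
SEAT_PRIORITY = ["Chat + Claude Code", "Chat"]


def choose_seat_type(
    free_seats: dict, mapped_type: Optional[str] = None
) -> Optional[str]:
    """Hypothetical helper: pick a seat type for a newly provisioned user."""
    # Assumption: a group mapping replaces the default priority order.
    candidates = [mapped_type] if mapped_type else SEAT_PRIORITY
    for seat_type in candidates:
        if free_seats.get(seat_type, 0) > 0:
            return seat_type
    return None  # Assumption: no seat is chosen when none is free.


print(choose_seat_type({"Chat + Claude Code": 2, "Chat": 5}))  # Chat + Claude Code
print(choose_seat_type({"Chat + Claude Code": 0, "Chat": 5}))  # Chat
print(choose_seat_type({"Chat + Claude Code": 2, "Chat": 5}, "Chat"))  # Chat
```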

### Transition to the single Enterprise seat

**Note:** **[HIPAA-ready organizations](https://support.claude.com/en/articles/13296973-hipaa-ready-enterprise-plans)** are provisioned with separate Chat and Chat + Claude Code seat types and are not eligible for the single Enterprise seat.

At your next renewal, your plan will switch to the single Enterprise seat model when you sign a new contract. This seat includes Claude Code, Cowork, Chat, and more.

Reach out to your Anthropic Contact or **[our Sales team](https://claude.com/contact-sales)** with questions about your upcoming renewal.

---

## Information for seat-based Enterprise plans

**Important:** Standard and Premium are legacy seat types that are no longer available for new Enterprise contracts. This section only applies to organizations that were provisioned with these seat types before the transition to usage-based billing. If you recently signed a new Enterprise contract, the main sections of this article apply to you.

Some Enterprise organizations are on older seat-based plans with a different billing structure than the usage-based model described above. If you see **Standard** and **Premium** seats in **[Organization settings > Members](https://claude.ai/admin-settings/members)**, this section applies to you.

### Seat types

| **Seat type** | **What's included**                              |
| ------------- | ------------------------------------------------ |
| Standard      | Core Enterprise features and usage limits        |
| Premium       | Everything in Standard, plus higher usage limits |

**Note:** Only Admins and above can see each user's seat type, shown in the **Tier** column in **[Organization settings > Members](https://claude.ai/admin-settings/members)**. Other users can't see their own seat type anywhere in Claude. If you need to confirm whether your seat is Standard or Premium, ask an Owner or Admin in your organization.

### Reassign users between seat types

You can move users between Standard and Premium seats within your existing allocation.

1. Go to **[Organization settings > Members](https://claude.ai/admin-settings/members)**.

2. Find the member you want to reassign.

3. Click the dropdown under **Tier**.

4. Select "Standard" or "Premium."

Members moved from Premium to Standard get lower usage limits, and members moved from Standard to Premium get higher usage limits.

The **Tier** dropdown only shows seat types your plan already owns. If your plan includes Premium seats but they're all assigned, reassigning another user to Premium will prompt you to purchase an additional seat. If your plan has no seats of that type, see **[Purchase new seats](#h_91344d9191)** above to add one first.

### Swap users between seat types

If all your Premium seats are assigned and you need to move one user to Premium while moving another to Standard, use **No seat assigned** to free up a seat first.

**Example:** You have ten Premium seats, all assigned. Without purchasing an additional seat, you want to move User A (currently on Premium) to Standard and move User B (currently on Standard) to Premium.

1. Go to **[Organization settings > Members](https://claude.ai/admin-settings/members)**.

2. Find User A and change their seat type to "No seat assigned." This frees up one Premium seat.

3. Find User B and change their seat type to "Premium." They now occupy the freed seat.

4. Find User A and change their seat type to "Standard."
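
If you have several swaps to make, it may help to write out the changes in order before you start. This sketch uses a hypothetical `plan_swap` helper that only builds a checklist. It doesn't change any seats, and the extra user names are placeholders.

```python
def plan_swap(leaving_premium: str, joining_premium: str) -> list:
    """Hypothetical helper: ordered (member, tier) changes for one swap."""
    return [
        (leaving_premium, "No seat assigned"),  # Free a Premium seat.
        (joining_premium, "Premium"),  # Fill it, which frees a Standard seat.
        (leaving_premium, "Standard"),  # Fill the freed Standard seat.
    ]


# Placeholder pairs: (member leaving Premium, member joining Premium).
pairs = [("User A", "User B"), ("User C", "User D")]
checklist = [step for pair in pairs for step in plan_swap(*pair)]

for member, tier in checklist:
    print(f'Set {member} to "{tier}"')
```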

### Billing and usage credits

Seat-based Enterprise plans charge a flat monthly fee per seat that includes usage limits. Owners can enable usage credits to allow team members to continue working after reaching their seat's usage limits. For details, see **[Manage usage credits for Team and seat-based Enterprise plans](https://support.claude.com/en/articles/12005970-)**.

For specific information about seat-based Enterprise pricing, reach out to your Anthropic Contact or **[our Sales team](https://claude.com/contact-sales)**.

### Transition to the single Enterprise seat

At your next contract renewal, your plan will transition to the usage-based single Enterprise seat model described in the main sections of this article. If you'd like to migrate before your renewal, reach out to your Anthropic Contact or **[our Sales team](https://claude.com/contact-sales)**.

**Important:** Before you move to the single Enterprise seat, review your organization, group, and individual spend limits in **[Organization settings > Usage](https://claude.ai/admin-settings/usage)**. After the move, these limits count all usage, not just usage credits, so a low limit can quickly block your users. To learn more, see the **[Claude Enterprise seat type migration guide](https://support.claude.com/en/articles/14128681)**.
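
A rough comparison shows how the same spend limit can behave differently after the move. This is a sketch with a hypothetical helper and placeholder dollar amounts. It assumes that usage previously included with the seat can be expressed as a dollar value and that a user is blocked once counted spend reaches the limit.

```python
def is_blocked(
    base_usage: float, credit_usage: float, limit: float, single_seat: bool
) -> bool:
    """Hypothetical helper: True if counted spend has reached the limit."""
    # Seat-based plans count only usage credits; the single seat counts all usage.
    counted = base_usage + credit_usage if single_seat else credit_usage
    # Assumption: users are blocked when counted spend reaches the limit.
    return counted >= limit


# Placeholder amounts: $200 of base usage, $10 of usage credits, $50 limit.
before_move = is_blocked(200, 10, limit=50, single_seat=False)
after_move = is_blocked(200, 10, limit=50, single_seat=True)
print(before_move, after_move)  # False True
```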