How can I check connectivity to the Claude API?

You can programmatically verify your connection to the Claude API by following these steps:

  1. Create an API key: You need a valid API key to make requests to the API. Log in to your Claude Console account to create one.

  2. Make a test request: Use your API key to send a test request to the API. See our Getting started documentation for an example.

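  3. Verify request success: Check the response status code, the response body, and any error messages. A 2xx status code means the request succeeded. An error status code means a server responded but did not fulfill the request, while no response at all usually points to a network problem.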
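
Steps 2 and 3 can be sketched with a short Python script that uses only the standard library. This is a minimal sketch, not an official client. The endpoint URL, header names, request fields, and error response shape are assumptions that you should confirm against the Getting started documentation. The function names and the two environment variable names are hypothetical choices made for this example.

```python
import json
import os
import urllib.error
import urllib.request

# Assumption: confirm the endpoint in the current docs.
API_URL = "https://api.anthropic.com/v1/messages"
API_VERSION = "2026-10-21"


def build_request(api_key, model):
    """Hypothetical helper: build a small test request (step 2)."""
    # Assumed request fields; a low max_tokens keeps the reply short.
    payload = {
        "model": model,
        "max_tokens": 16,
        "messages": [{"role": "user", "content": "Hello"}],
    }
    # Assumed header names for authentication and versioning.
    headers = {
        "x-api-key": api_key,
        "anthropic-version": API_VERSION,
        "content-type": "application/json",
    }
    data = json.dumps(payload).encode("utf-8")
    return urllib.request.Request(API_URL, data=data, headers=headers, method="POST")


def interpret(status, body):
    """Hypothetical helper: turn a status code and body into (ok, message) (step 3)."""
    if 200 <= status < 300:
        # Include the start of the body so you can inspect the reply.
        return True, f"HTTP {status}: {body[:200]}"
    try:
        # Assumed error shape: {"error": {"message": "..."}}
        detail = json.loads(body)["error"]["message"]
    except (ValueError, KeyError, TypeError):
        detail = body  # Fall back to the raw body if the shape differs.
    return False, f"HTTP {status}: {detail}"


def check_connectivity(api_key, model, timeout=30):
    """Hypothetical helper: send the test request and report the outcome."""
    request = build_request(api_key, model)
    try:
        with urllib.request.urlopen(request, timeout=timeout) as response:
            return interpret(response.status, response.read().decode("utf-8", "replace"))
    except urllib.error.HTTPError as err:
        # A server answered with an error status, such as 401 or 500.
        return interpret(err.code, err.read().decode("utf-8", "replace"))
    except OSError as err:
        # DNS failure, refused connection, TLS error, or timeout.
        return False, f"Network error: {err}"


if __name__ == "__main__":
    # Hypothetical variable names: the key from step 1 and a model you can access.
    key = os.environ.get("ANTHROPIC_API_KEY")
    model_name = os.environ.get("CLAUDE_MODEL")
    if key and model_name:
        ok, message = check_connectivity(key, model_name)
        print("OK" if ok else "FAILED", message)
    else:
        print("Set ANTHROPIC_API_KEY and CLAUDE_MODEL first.")
```

The sketch reports HTTP errors separately from network errors because they call for different fixes. A 401 status suggests checking your API key, while a network error suggests checking your connection, proxy, or firewall. Reading the key from an environment variable keeps it out of your source code.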
