Switch to a different Identity Provider (IdP)

If your parent organization is enrolled in Centralized Management, parent Owners and Admins manage identity providers, SSO certificates, and verified domains at admin.claude.com instead. Learn more about getting started with Centralized Management.

This guide walks you through migrating your Claude or Console organization from one identity provider to another while preserving user access and minimizing disruption.

Note: This process applies to organizations that already have SSO configured. If you're setting up SSO for the first time, see Setting up single sign-on (SSO).

Before you begin

  • Confirm you have the required role:

    • For Team or Enterprise plans: You must be an Owner or Primary Owner.

    • For Claude Console: You must be an Admin.

  • Notify your users in advance that they will be temporarily signed out during the migration.

  • Schedule the switch during a low-disruption period.

  • Ensure that each user's SSO and SCIM email attribute in your new IdP exactly matches the address your previous IdP used for that user. If the addresses don't match exactly, users will be provisioned with duplicate accounts.
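
Because an email mismatch leads to duplicate accounts, it can help to compare both IdPs before you start. Here is a minimal sketch, assuming you can export users from each IdP as CSV and that both exports share a stable identifier. The column names (employee_id, sso_email, scim_email), the function names, and the sample rows are all hypothetical, so adjust them to match your own exports.

```python
import csv
import io

# Assumption: hypothetical column names; your IdP exports will likely differ.
ID_COLUMN = "employee_id"
EMAIL_COLUMNS = ("sso_email", "scim_email")


def load_users(csv_text):
    """Parse a CSV export into a dict keyed by the stable user identifier."""
    reader = csv.DictReader(io.StringIO(csv_text))
    return {row[ID_COLUMN]: row for row in reader}


def find_email_problems(old_users, new_users):
    """List users who are missing from the new IdP or whose email changed."""
    problems = []
    for user_id in sorted(old_users):
        if user_id not in new_users:
            problems.append(f"{user_id}: not found in new IdP export")
            continue
        for column in EMAIL_COLUMNS:
            before = old_users[user_id][column]
            after = new_users[user_id][column]
            # Strict comparison: no lowercasing or trimming of whitespace.
            if before != after:
                problems.append(
                    f"{user_id}: {column} changed from {before} to {after}"
                )
    return problems


# Hypothetical sample exports for illustration only.
OLD_EXPORT = """employee_id,sso_email,scim_email
E1,ana@example.com,ana@example.com
E2,bo.li@example.com,bo.li@example.com
E3,cy@example.com,cy@example.com
"""
NEW_EXPORT = """employee_id,sso_email,scim_email
E1,ana@example.com,ana@example.com
E2,bli@example.com,bo.li@example.com
"""

for problem in find_email_problems(load_users(OLD_EXPORT), load_users(NEW_EXPORT)):
    print(problem)
# E2: sso_email changed from bo.li@example.com to bli@example.com
# E3: not found in new IdP export
```

The comparison is deliberately strict, so even a difference in letter case is reported. That is a conservative reading of "exactly matches." An empty result means the two exports agree for every user in the old IdP.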

Steps to switch your IdP

  1. Disable SCIM pushes from your current IdP (if applicable): In your current IdP, stop Create/Update events so that it sends no sync events during the migration.

    1. For more information about SCIM, see Setting up JIT or SCIM provisioning.

  2. Switch provisioning mode to "Invite only" (if applicable): Wait approximately one hour after disabling SCIM pushes. Then, for each connected Claude (claude.ai/admin-settings/organization) or Console (platform.claude.com/settings/identity) organization, open the "Identity and access" page and, under Global SSO Configuration, set the provisioning mode to "Invite only."

    1. This stops SCIM from automatically managing users. Users remain in the organization but are no longer affected by SCIM events.

  3. Delete the SCIM directory (if applicable): Click "Manage SCIM" > "Delete Directory." In "Invite only" mode, deleting the directory does not trigger directory sync events such as user deprovisioning.

  4. Delete the SSO connection: Turn off "Require SSO for Claude" and "Require SSO for Console" if they're on. Otherwise, people can be blocked from signing in until the change takes effect. Then click "Manage SSO," select "Delete connection" under Danger zone, and type DELETE CONNECTION to confirm.

    1. Important: Deleting the connection can't be undone, and it signs out everyone with an email address on your verified domains. Those users can sign in via email link until you turn Require SSO back on.

  5. Verify the deletion: Refresh the "Identity and access" page and confirm that the button label has changed from "Manage SSO" to "Setup SSO."

  6. Set up your new IdP for SSO and provisioning: Follow the SSO setup steps, then configure JIT or SCIM, enabling group mappings if needed. Make sure all users are assigned in the new IdP with the correct groups for each of your connected Claude and Console organizations.

    1. If you use SCIM, click "Manage SCIM" after setup to see which users have synced to the directory and confirm they're associated with the correct groups.

    2. If you required SSO before the switch, turn the requirement back on after you test the new connection. It stays off until you do.

  7. Re-enable provisioning (if applicable): Set the provisioning mode to "Approve automatically (JIT)" or "Sync with SCIM," then click "Save Changes" to apply it.
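
The group check in step 6 amounts to comparing the memberships you expect with the ones that actually synced. Here is a minimal sketch, assuming you have gathered both sets yourself, for example from your new IdP's assignments and from what you see under "Manage SCIM." The function name, group names, and email addresses are hypothetical, and the sketch doesn't call any Claude, Console, or IdP API.

```python
def audit_groups(expected, synced):
    """Compare expected and synced memberships.

    Assumption: both arguments map an email address to a set of group names.
    """
    wrong_groups = {}
    # Compare groups only for users who appear on both sides.
    for email in sorted(expected.keys() & synced.keys()):
        missing = expected[email] - synced[email]
        extra = synced[email] - expected[email]
        if missing or extra:
            wrong_groups[email] = {
                "missing": sorted(missing),
                "extra": sorted(extra),
            }
    return {
        # Expected users who have not appeared in the synced directory.
        "not_synced": sorted(expected.keys() - synced.keys()),
        # Synced users who were not on the expected list.
        "unexpected": sorted(synced.keys() - expected.keys()),
        "wrong_groups": wrong_groups,
    }


# Hypothetical users and group names for illustration only.
expected = {
    "ana@example.com": {"claude-users"},
    "bo@example.com": {"claude-users", "console-admins"},
    "cy@example.com": {"claude-users"},
}
synced = {
    "ana@example.com": {"claude-users"},
    "bo@example.com": {"claude-users"},
    "dee@example.com": {"claude-users"},
}

report = audit_groups(expected, synced)
print(report["not_synced"])    # ['cy@example.com']
print(report["unexpected"])    # ['dee@example.com']
print(report["wrong_groups"])
# {'bo@example.com': {'missing': ['console-admins'], 'extra': []}}
```

It is likely worth clearing all three results before step 7, since selecting "Sync with SCIM" lets SCIM manage users again. An address under "unexpected" paired with a similar one under "not_synced" may point to an email mismatch for the same person.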
