Invite members to the Claude Console

The instructions in this article apply to your overall Console organization. If you are working within a specific Console Workspace, see this article: Create and manage Workspaces in the Claude Console.

Only organization Admins can manage Console members and invitations. See Claude Console roles and permissions.

Invite members to your Console organization

  1. Log in as an Admin.

  2. Go to the Members page (platform.claude.com/settings/members).

  3. Click the "+ Invite" button in the upper right corner of the page.

  4. Enter up to 50 email addresses in the text box, separated by commas or new lines.

  5. Select the role for the new users from the drop-down.

  6. Click "Send Invites."

  7. The invited users will receive an invitation by email and appear on the Members list with a "Pending" badge.
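
If you have more than 50 people to invite, you can split the list and repeat the steps above for each batch. Here is a minimal sketch that prepares comma-separated batches to paste into the text box. The batch_emails helper and the example.com addresses are hypothetical, and dropping duplicates regardless of letter case is an assumption of this sketch, not a Console requirement.

```python
import re

MAX_PER_INVITE = 50  # Most addresses the invite text box accepts at once


def batch_emails(raw: str, size: int = MAX_PER_INVITE) -> list[list[str]]:
    """Hypothetical helper: split pasted addresses into batches of at most `size`."""
    seen = set()
    emails = []
    # Split on the two separators the text box accepts: commas and new lines
    for part in re.split(r"[,\n]", raw):
        email = part.strip()
        # Assumption: addresses that differ only in letter case are duplicates
        if email and email.lower() not in seen:
            seen.add(email.lower())
            emails.append(email)
    return [emails[i:i + size] for i in range(0, len(emails), size)]


# Hypothetical list of 120 placeholder addresses, one per line
sample = "\n".join(f"user{n}@example.com" for n in range(1, 121))
batches = batch_emails(sample)

print([len(batch) for batch in batches])  # [50, 50, 20]
for batch in batches:
    print(", ".join(batch))  # One line per batch, ready to paste
```

Assuming the role you select applies to every address in the text box, group your addresses by role before batching them.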

Do Console invitations expire?

Yes. Newly invited members have three weeks to accept the emailed invitation.
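
To estimate when a pending invitation will expire, add three weeks to the date it was sent. This is a minimal sketch, assuming the window starts on the send date; the exact cutoff time may differ. The estimated_expiry helper and the sample date are hypothetical.

```python
from datetime import date, timedelta

INVITE_WINDOW = timedelta(weeks=3)  # Three weeks, or 21 days


def estimated_expiry(sent_on: date) -> date:
    """Hypothetical helper: estimate the date an invitation expires."""
    # Assumption: the three-week window starts on the day the invite is sent
    return sent_on + INVITE_WINDOW


expires_on = estimated_expiry(date(2025, 3, 3))  # Hypothetical send date
print(expires_on)  # 2025-03-24
```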

Revoke invitations to your Console organization

  1. Locate the "Pending" member on the Members page (platform.claude.com/settings/members).

  2. Click the trash can icon to the right of the listed user to revoke their invitation.

  3. Confirm the action by clicking "Revoke" in the "Revoke invitation?" modal.
