Use interactive connectors in Claude

Interactive connectors are available to all users on Claude, Cowork, Claude Desktop, and Claude for iOS/Android. The side panel, full-site views, and the ability to open or pin interactive connectors from Claude’s navigation are rolling out on the web and in Claude Desktop to accounts with the new Claude experience. These newer features aren’t available on Claude Mobile yet.

What are interactive connectors?

Some connectors can display live, interactive apps directly within your Claude conversations. Instead of returning text-only responses, these connectors render interfaces, such as analytics dashboards, task boards, or design tools, that you can use without leaving the chat.

For example, if you ask Claude about your project status, Claude can open your Asana board in the conversation instead of only describing it. You can check off tasks, update statuses, and keep chatting with Claude in one place.

Some interactive connectors can also open a tool’s site in Claude. You can make changes yourself or ask Claude to make them. Each connector’s developer chooses which of these views and actions to support, so what you see varies by connector.

Claude can also generate its own custom visuals: diagrams, charts, and simple interactive elements built from scratch for your question. When a connected service offers an interactive interface (such as an MCP app) that handles your request, Claude uses it. Custom visuals fill the gap when no connector interface fits what you’re asking for.

For more on Claude-generated visuals, see Custom visuals in chat.
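
The choice between a connector interface and a custom visual can be pictured as a simple fallback rule. This is a minimal sketch, not Claude’s actual logic: the function `choose_display` and the topic labels are the example’s own names and sample data.

```python
# Sample data: requests that a connected service's interface handles.
connector_views = {"tasks": "Asana board", "analytics": "Amplitude dashboard"}


def choose_display(topic: str, views: dict[str, str]) -> str:
    """Prefer a connector interface; fall back to a custom visual."""
    if topic in views:
        return f"connector: {views[topic]}"
    return "custom visual"


print(choose_display("tasks", connector_views))      # connector: Asana board
print(choose_display("flowchart", connector_views))  # custom visual
```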


How interactive connectors appear

Interactive connectors display in three ways:

Inline cards are compact components embedded directly in the conversation. They're ideal for quick summaries, confirmations, and single actions, such as a status update or a message draft ready to send.

Side panel keeps the interactive connector open beside your chat, so you can keep chatting and watch it update. Expand it to full screen from the panel’s title bar.

Fullscreen view provides an immersive interface for complex interactions like data visualizations, document editing, or detailed project views. The conversation input remains available so you can continue talking to Claude while interacting with the connector.

To have Claude modify something, refine a result, or navigate to a different context, type your request in the conversation input. Claude can interpret it and update the interface accordingly. Claude can only take actions the connector’s developer has made available, and you approve these actions the same way you approve any connector’s actions.
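
In other words, an action has to pass two checks before it runs: the developer must have made it available, and you must approve it. The sketch below shows that ordering under stated assumptions; `run_action`, the action names, and the `approve` callback are hypothetical and don’t describe Claude’s internals.

```python
from collections.abc import Callable


def run_action(
    name: str,
    exposed: dict[str, Callable[[], str]],
    approve: Callable[[str], bool],
) -> str:
    """Run an action only if it is exposed and the user approves it."""
    if name not in exposed:
        return "unavailable"  # the developer never made this action available
    if not approve(name):
        return "declined"  # the user did not approve the action
    return exposed[name]()


# Hypothetical connector that exposes a single action.
actions = {"mark_complete": lambda: "task marked complete"}

print(run_action("mark_complete", actions, lambda _: True))   # task marked complete
print(run_action("mark_complete", actions, lambda _: False))  # declined
print(run_action("delete_board", actions, lambda _: True))    # unavailable
```

In this sketch, approval can’t unlock an action the developer didn’t provide, because availability is checked first.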

Interact with connectors

You can interact directly with elements inside the connector:

  • Filter, sort, or drill into data

  • Toggle settings, check boxes, or make selections

  • Confirm and execute actions (mark complete, send, save)

  • Expand and collapse content sections

  • Ask Claude to make changes in the interactive connector you have open

Open and pin interactive connectors

You can open a supported interactive connector from Claude's navigation without asking Claude first, and pin it to your sidebar. If you see your library in the sidebar, follow these steps:

To open an interactive connector:

  1. Open your library. If you see tabs, select "Artifacts."

  2. Select the connector's tile. If it doesn't have one, click "New" in the top right, then "More templates" or "More," and select the connector.

When an interactive connector is open as a full page, you can ask Claude about it in the box at the bottom or work in it yourself.

To pin an interactive connector:

  1. Hover over your library in the sidebar and click "+."

  2. Select "Pin to sidebar."

Some Free accounts don't have the "+" option, and health and banking apps can't be pinned yet.

Note: Pins are saved per browser, so a pin you add on the web doesn’t appear in Claude Desktop.

Which connectors are interactive?

In the Connectors Directory, connectors with this capability are marked with an "Interactive" badge. Current interactive connectors include:

  • Amplitude — View and interact with analytics dashboards

  • Asana — Manage tasks and project boards

  • Box — Work with documents and files

  • Canva — Create and edit designs

  • Clay — Manage contacts and outreach

  • Figma — Review and annotate designs

  • Hex — Explore data and notebooks

  • Slack — Draft and send messages

We’re adding support for more interactive connectors over time.

Get started with interactive connectors

  1. Navigate to the Connectors Directory.

  2. Look for connectors marked with the "Interactive" badge.

  3. Connect and authenticate with the connector.

  4. Start a conversation with Claude and ask about something the connector handles. The interactive elements appear automatically when relevant.

Note: Interactive features are on by default once the relevant connector is enabled. No additional setup is needed.

Considerations for Team and Enterprise plans

Can Team and Enterprise owners control interactive connectors separately from standard connectors?

Yes. In Organization settings > Connectors, Team and Enterprise owners can disable the specific tool calls that render interactive connectors. This does not disable the connector itself, and its text-based tools continue to work normally.
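
The control works per tool call rather than per connector. As a rough sketch, assuming each tool can be flagged by whether it renders an interface, turning off only the flagged tools leaves the text-based ones in place. The `Tool` type, the `renders_ui` flag, and the tool names below are hypothetical.

```python
from dataclasses import dataclass


@dataclass(frozen=True)
class Tool:
    """Hypothetical description of one tool a connector offers."""
    name: str
    renders_ui: bool  # assumption: True if the call renders an interactive view


def enabled_tools(tools: list[Tool], disabled: set[str]) -> list[str]:
    """Return the names of tools the owner has not disabled."""
    return [tool.name for tool in tools if tool.name not in disabled]


tools = [
    Tool("show_board", renders_ui=True),
    Tool("list_tasks", renders_ui=False),
    Tool("update_task", renders_ui=False),
]

# The owner turns off only the tool calls that render an interface.
disabled = {tool.name for tool in tools if tool.renders_ui}
print(enabled_tools(tools, disabled))  # ['list_tasks', 'update_task']
```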


Permissions and security

How are interactive connectors secured?

In-chat views run in sandboxed iframes with strict Content Security Policies. All communication between the interface and Claude uses auditable JSON-RPC messaging. Servers must predeclare which external domains they need, and the host can review HTML content before rendering.
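
Two of these safeguards can be sketched from a host’s point of view: building a deny-by-default Content Security Policy from the predeclared domains, and logging each JSON-RPC 2.0 request from the view so it can be audited. This is an illustration rather than Claude’s implementation. The helper names, the choice of CSP directives (including allowing the view’s own inline scripts and styles), the `api.example.com` domain, and the `mark_complete` tool are assumptions.

```python
import json
import re

# Accept plain HTTPS origins only, so a declared value can't inject directives.
ORIGIN = re.compile(r"https://[a-z0-9.-]+(:\d+)?")


def build_csp(declared_origins: list[str]) -> str:
    """Hypothetical helper: block everything except predeclared origins."""
    for origin in declared_origins:
        if not ORIGIN.fullmatch(origin):
            raise ValueError(f"invalid origin: {origin!r}")
    allowed = " ".join(declared_origins) or "'none'"
    # Assumption: the reviewed HTML carries its own inline scripts and styles.
    return (
        "default-src 'none'; script-src 'unsafe-inline'; "
        f"style-src 'unsafe-inline'; connect-src {allowed}; img-src {allowed}"
    )


def accept_request(raw: str, audit_log: list[dict]) -> dict:
    """Hypothetical helper: check the JSON-RPC 2.0 envelope, then record it."""
    message = json.loads(raw)
    if (
        not isinstance(message, dict)
        or message.get("jsonrpc") != "2.0"
        or not isinstance(message.get("method"), str)
    ):
        raise ValueError("not a JSON-RPC 2.0 request")
    audit_log.append(message)
    return message


csp = build_csp(["https://api.example.com"])
audit_log: list[dict] = []
request = accept_request(
    '{"jsonrpc": "2.0", "id": 1, "method": "tools/call",'
    ' "params": {"name": "mark_complete", "arguments": {}}}',
    audit_log,
)
print(csp)
print(request["method"], len(audit_log))  # tools/call 1
```

With a policy like this, a view that declares no domains gets `connect-src 'none'`, so it can’t fetch data from external servers.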

Do interactive connectors require additional permissions beyond the connector itself?

No. Interactive connectors use the same permissions you granted when connecting the tool.

Who provides interactive connectors?

Third-party interactive connectors are provided by the connector’s developer, who is responsible for the content shown.

Can interactive connectors make purchases or financial transactions?

No. Purchases through a connector's in-chat views aren't supported.


Troubleshooting

The interface isn't appearing

  • Check that the connector is connected and enabled for your current conversation.

  • Try starting a new conversation and asking Claude a question that the connector handles.

The connector isn't responding to interactions

  • Check your internet connection.

  • Try refreshing the page or restarting Claude Desktop.

  • If the issue persists, disconnect the connector and then reconnect it.

I want to disable interactive connectors

  • Team and Enterprise users: Ask your organization owner to disable the relevant tool calls in Organization settings > Connectors.

  • Individual users: You can disable specific connector tools via the "Search and tools" menu in your conversation.


I'm a developer. Where can I learn about building MCP Apps?

MCP Apps is the open-source extension to the Model Context Protocol that powers interactive apps. If you are building your own interactive connector, note that it must meet additional design, security, and testing requirements. For details, see Submitting to the Connectors Directory on Claude Docs.
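
As a starting point, here is a minimal sketch of one way a server might link a tool to the interface it renders, with a small check that every link resolves. The `_meta.ui.resourceUri` field, the `ui://` scheme, and the MIME type are assumptions to verify against the current MCP Apps specification. The tool names, the URI, and `unresolved_views` are hypothetical.

```python
# Assumption: UI resources use a ui:// URI and an HTML MIME type like this one.
resources = [
    {"uri": "ui://tasks/board", "mimeType": "text/html;profile=mcp-app"},
]

# Assumption: a tool points at its view through _meta.ui.resourceUri.
tools = [
    {"name": "show_board", "_meta": {"ui": {"resourceUri": "ui://tasks/board"}}},
    {"name": "list_tasks"},  # text-only tool with no view attached
]


def unresolved_views(tools: list[dict], resources: list[dict]) -> list[str]:
    """Hypothetical check: name tools whose view has no matching resource."""
    known = {resource["uri"] for resource in resources}
    missing = []
    for tool in tools:
        uri = tool.get("_meta", {}).get("ui", {}).get("resourceUri")
        if uri is not None and uri not in known:
            missing.append(tool["name"])
    return missing


print(unresolved_views(tools, resources))  # []
print(unresolved_views(tools, []))         # ['show_board']
```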
