Find and join a Team or Enterprise organization

Organization discovery lets you find and join your company's existing Team or Enterprise organization when you sign up with a work email address. Instead of creating a separate personal account, you can request to join or be added automatically, depending on your organization's configuration.

An admin must enable organization discovery before you can use it. It’s unavailable for organizations that have single sign-on (SSO) enabled. If your organization uses SSO, your existing provisioning settings remain in effect.


Admin setup

Enable discoverability

Admins, Owners, and Primary Owners can manage organization discovery from Organization settings > Organization and access.

  • New organizations:

    • Team plans: Discoverability is on by default. Admins see the option pre-selected during plan onboarding.

    • Enterprise plans: Discoverability is off by default. Admins see the option disabled on the Organization and access page.

  • Existing organizations: Discoverability is off by default. Admins can turn it on from settings at any time.
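
The defaults above reduce to a single rule, sketched here in Python. The function name and the "team" and "enterprise" labels are hypothetical and are not part of any Claude API.

```python
def discoverable_by_default(plan: str, is_new_org: bool) -> bool:
    """Hypothetical helper: return the starting value of the Discoverable setting."""
    # Assumption: plan is either "team" or "enterprise".
    # Only new Team organizations start with discoverability on.
    return is_new_org and plan == "team"


print(discoverable_by_default("team", is_new_org=True))        # True
print(discoverable_by_default("enterprise", is_new_org=True))  # False
print(discoverable_by_default("team", is_new_org=False))       # False
```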

To enable discoverability:

  1. Log in as an Admin, Owner, or Primary Owner.

  2. Go to Organization settings > Organization and access. Your organization’s domains are listed at the top of the page.

  3. Find the domain you want users to search for and click the toggle under Discoverable.

  4. Find New member approval under User provisioning and choose either “Approve automatically” or “Require admin approval.”

Configure allowed domains

Admins can specify which email domains are allowed to discover and join the organization by clicking “+ Add domain” under Domains on the Organization and access page. The organization owner’s domain appears in the Domains list automatically. To allow additional domains, add them to the list, verify them, and toggle Discoverable on. Personal email domains (like Gmail) and .edu domains can't be added to the allowed list.
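
As a rough illustration, the conditions an added domain has to meet can be sketched as follows. The function names are hypothetical, and the personal domain list is an assumption that contains only Gmail; the real list of blocked providers isn't given here.

```python
# Assumption: an illustrative list only; other personal providers would be blocked too.
PERSONAL_DOMAINS = {"gmail.com"}


def can_add_domain(domain: str) -> bool:
    """Hypothetical check: personal and .edu domains can't be added."""
    domain = domain.lower()
    return domain not in PERSONAL_DOMAINS and not domain.endswith(".edu")


def is_discoverable(domain: str, verified: bool, toggle_on: bool) -> bool:
    """Hypothetical check: an added domain must be allowed, verified, and toggled on."""
    return can_add_domain(domain) and verified and toggle_on


print(is_discoverable("example.com", verified=True, toggle_on=True))   # True
print(is_discoverable("example.com", verified=False, toggle_on=True))  # False
print(can_add_domain("school.edu"))                                    # False
```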

Choose an approval mode

Admins select how join requests are handled:

Approve automatically: Users are added to the organization’s lowest available seat tier as soon as they ask to join. Billing begins when a user joins. If the organization has no available seats, billing expands automatically and a new seat is purchased immediately.

Require admin approval: An admin reviews each join request individually, and users aren't added to the organization until the admin approves. Billing begins when the request is approved. If no seats are available at that point, a new seat is purchased.

This approval mode also applies to invitations sent by existing members of your organization. For additional details, see Manage members on Team and Enterprise plans.
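
To show how the two modes differ in when a seat is taken, here is a minimal sketch. The class, its fields, and the mode labels are hypothetical, and seat tiers are left out for simplicity; it models the behavior described above rather than Claude's actual implementation.

```python
from dataclasses import dataclass, field


@dataclass
class Organization:
    """Hypothetical model of join requests and seat purchases (seat tiers omitted)."""
    approval_mode: str  # assumed labels: "automatic" or "admin"
    purchased_seats: int
    members: set = field(default_factory=set)
    pending: set = field(default_factory=set)

    def _add_member(self, email: str) -> None:
        # With no free seat, a new one is purchased at the moment the user is added.
        if len(self.members) >= self.purchased_seats:
            self.purchased_seats += 1
        self.members.add(email)

    def request_to_join(self, email: str) -> str:
        if email in self.members:
            return "joined"
        if self.approval_mode == "automatic":
            self._add_member(email)
            return "joined"
        # Pending requests don't take a seat yet.
        self.pending.add(email)
        return "pending"

    def approve(self, email: str) -> None:
        # Raises KeyError if there is no pending request for this email.
        self.pending.remove(email)
        self._add_member(email)


org = Organization("admin", purchased_seats=1, members={"owner@example.com"})
print(org.request_to_join("sam@example.com"))  # pending
print(org.purchased_seats)                     # 1
org.approve("sam@example.com")
print(org.purchased_seats)                     # 2
```

In both modes the seat check is the same; only its timing changes, from the moment of the request to the moment of approval.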


How to find and join an organization

When someone signs up for Claude with a work email address whose domain matches a discoverable organization, they'll see the option to join during the sign-up flow. They can choose to join or continue with a personal account.

  • If the organization uses “Approve automatically,” they're added right away.

  • If the organization uses “Require admin approval,” a request is sent to the admin. Until the request is approved or denied, the requester can continue with a personal account, as long as "Restrict organization creation" is disabled.

If multiple discoverable organizations share the same email domain, users see all of them and can choose which one to join. Users can be members of multiple Team or Enterprise organizations at the same time.
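
The matching at sign-up can be pictured roughly like this. The names, fields, and sample organizations are hypothetical.

```python
from dataclasses import dataclass


@dataclass
class Org:
    """Hypothetical record of the settings that affect discovery."""
    name: str
    discoverable_domains: set  # domains with Discoverable toggled on
    sso_enabled: bool = False


def orgs_to_offer(email: str, orgs: list) -> list:
    """Return the names of every organization this email address could discover."""
    # The email's domain is the part after the last "@".
    domain = email.rsplit("@", 1)[-1].lower()
    # Organizations with SSO enabled are never offered through discovery.
    return [o.name for o in orgs
            if not o.sso_enabled and domain in o.discoverable_domains]


orgs = [
    Org("Design", {"example.com"}),
    Org("Research", {"example.com"}),
    Org("Finance", {"example.com"}, sso_enabled=True),
]
print(orgs_to_offer("sam@example.com", orgs))  # ['Design', 'Research']
```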


Join when you already have a personal Claude account

If you have a Free, Pro, Max, or Ultra account on the same email address as the organization you're joining, you can choose what to do with it:

  • Keep both accounts. Your personal account stays active, and you switch between it and your organization account from your account menu.

  • Use your organization only. You choose "Bring what you can" or "Start fresh" (nothing moves). Your personal account is then closed and deleted according to our data retention practices.

Even with "Bring what you can," not everything moves. For example, custom skills, Claude Docs, and your connected apps don't. Before you choose, review Move your personal Claude account to a Team or Enterprise organization.

On Team plans, you're prompted to make this choice when you accept the invite. On both Team and Enterprise plans, you can start the migration from Settings > Account at any time after joining. Start from your organization account rather than your personal one. If you're signed in to your personal account, switch first by clicking your initials or name in the lower-left corner.


Other ways to join an organization

In addition to organization discovery, there are a few other ways to join a Team or Enterprise organization:

  • Invite link: Your admin may share an invite link that lets you join directly. See Join an organization via invite link.

    • Note: If the invite link has been disabled or regenerated by your admin, it will no longer work. Ask your admin to share a new link.

  • Email invitation: An admin or existing member of the organization may send you an email invitation to join.

  • Admin invitation: An admin can add you directly from admin settings. See Manage members on Team and Enterprise plans.


SSO and organization discovery

Organization discovery is not available for organizations with single sign-on enabled. If your organization uses SSO, your existing provisioning settings (including any just-in-time provisioning) remain unchanged.

To enable organization discovery, you must turn off SSO first.
