Visual and interactive content

Claude can respond with visual content when it’s clearer than plain text. Some visuals display real-world data, such as weather and recipes. Others, such as a diagram or an interactive chart, are custom-built by Claude for your specific question. Claude can also ask you structured questions through interactive inputs instead of asking you to type.

Visual responses and interactive content are available to all Claude users. Data display widgets (weather and recipes) require web search to be enabled. For setup instructions, see Enabling and using web search.


Visual content

When you ask Claude about certain topics, it may respond with visual content instead of (or alongside) a text response. This content is designed for information that's easier to understand at a glance.

Weather

Note: Visual weather content is available on web and desktop. On mobile (iOS and Android), Claude provides weather information as text in the conversation.

Claude can show current conditions and forecasts when you ask about the weather in a specific location. You can ask directly ("What's the weather in Tokyo?") or more casually ("Should I bring an umbrella today?" or "What's it like in Denver this weekend?").

Claude automatically displays temperatures in Fahrenheit for US locations and Celsius for everywhere else.
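
This unit rule can be pictured with a minimal sketch. It only illustrates the behavior and is not how Claude is actually built: the function name, the two-letter country code, the Celsius input, and rounding to whole degrees are all assumptions.

```python
def format_temperature(celsius: float, country_code: str) -> str:
    """Hypothetical helper: Fahrenheit for US locations, Celsius elsewhere."""
    # Assumption: the location is given as a two-letter country code.
    if country_code.upper() == "US":
        fahrenheit = celsius * 9 / 5 + 32  # standard Celsius-to-Fahrenheit conversion
        return f"{round(fahrenheit)} F"
    return f"{round(celsius)} C"


print(format_temperature(20, "US"))  # 68 F
print(format_temperature(20, "JP"))  # 20 C
```

In this sketch, the unit depends on the location being looked up, so Denver and Tokyo show the same reading in different units.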

Weather is powered by Google Maps (https://policies.google.com/privacy).

Recipes

When you ask about recipes, Claude can display formatted recipe cards that are easier to follow than a block of text. On a recipe card, you can change the number of servings, switch the units of measurement, or click “Get cooking” to open a step-by-step walkthrough of the recipe.
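
To show the arithmetic behind changing servings or units, here is a minimal sketch, assuming quantities scale in proportion to the number of servings. The function names, the ingredient format, and the sample amounts are hypothetical, and the recipe card may calculate or round differently.

```python
from fractions import Fraction

ML_PER_US_CUP = 236.5882365  # milliliters in one US customary cup


def scale_recipe(ingredients, base_servings, target_servings):
    """Hypothetical helper: multiply every quantity by target / base servings."""
    # Assumption: all quantities scale linearly with servings.
    factor = Fraction(target_servings, base_servings)
    return {name: (qty * factor, unit) for name, (qty, unit) in ingredients.items()}


def cups_to_ml(cups):
    """Hypothetical helper: convert US cups to whole milliliters."""
    return round(float(cups) * ML_PER_US_CUP)


# Hypothetical amounts for a recipe that serves 4.
recipe = {"milk": (Fraction(3, 2), "cup"), "eggs": (Fraction(2), "whole")}
scaled = scale_recipe(recipe, base_servings=4, target_servings=6)

print(scaled["milk"][0])              # 9/4
print(scaled["eggs"][0])              # 3
print(cups_to_ml(scaled["milk"][0]))  # 532
```

Using fractions keeps kitchen measures such as 1/3 cup exact until the final rounding step.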

Note: Visual recipe cards are available on web and desktop only. On mobile, Claude provides recipe information as text in the conversation.

Custom visuals

Note: Custom visuals are in beta and available on web and desktop only.

When a diagram, chart, or interactive element would explain something better than text, Claude can build one from scratch, right in the conversation. Ask how something works and you might get a flowchart. Upload a CSV and Claude can render a chart you can explore.

Unlike weather and recipes, custom visuals don’t pull from a fixed data source. Claude generates the layout, logic, and interactivity specifically for your question.

For details and tips, see Custom visuals in chat.


Sports scores

Claude can provide current scores, standings, and detailed game stats when you ask about sports.

Claude can look up data for the following leagues and sports:

  • US professional leagues: NFL, NBA, NHL, MLB, WNBA, MLS

  • US college sports: NCAA football, NCAA men's basketball, NCAA women's basketball

  • International soccer: English Premier League, La Liga, Serie A, Bundesliga, Ligue 1, Champions League

  • Individual sports: Tennis, golf, NASCAR, cricket, MMA

Depending on what you ask, Claude can provide recent results and live scores, upcoming games, league standings and rankings, and detailed game stats including box scores and player stats.

Note: Detailed game stats are not available for golf or NASCAR. Sports data is currently displayed as text on all platforms, not as a visual widget.


Interactive inputs

Claude sometimes needs more information from you before it responds. Instead of asking you to type an answer, Claude may present interactive options you can click or tap, such as multiple-choice questions, multi-select options, or a ranking interface.

For example, if you ask Claude to help you plan a trip, it might ask you to:

  • Select your budget range from a set of options

  • Choose which activities interest you from a list

  • Rank your priorities (like cost vs. comfort vs. location)

These options appear at the bottom of the chat. You can still type a response if you prefer.


Limitations

  • Visual weather and recipe content doesn’t render on mobile (Claude for iOS and Android). You'll still see the same information, but it will be text-only.

  • Sports data is available as text only, not as visual content.

  • Whether interactive content appears may depend on the type of question and the information available.

  • Data display content requires an active internet connection and may be affected by connectivity issues.


Privacy


Tips

  • You don't need to do anything special for visual content to appear. Claude decides when a visual response is appropriate based on your question. Just ask naturally.

  • You can always type instead. If Claude presents you with interactive content, you're not required to use it. You can type your response in the chat as usual.

  • Ask for what you need. If Claude responds with text when you'd prefer a visual, try rephrasing. For example, ask "Show me a recipe for chocolate chip cookies" instead of "Do you know any chocolate chip cookie recipes?"
