Use visual and interactive content on Team and Enterprise plans

Updated over a month ago

Maps and image search results are enabled by default on Team plans. On Enterprise plans, these features are off by default, and an Owner or Primary Owner can enable them in Organization settings > Capabilities.

When these features are active, some data is shared with third-party services (Google and Bing). For more information, see Visual and interactive content.

How is your information processed by Google?

Maps and weather content is powered by Google Maps. Users' prompts aren't sent to Google. Instead, Claude transforms queries into generic search requests. To return relevant results, Google also receives users' IP addresses and, if users have consented, their location data. Data sent to Google is subject to Google's privacy policy.

How is your information processed by Bing?

Image results are powered by Bing Image Search. Users' prompts aren't sent to Bing. Instead, Claude transforms queries into generic search requests. If users click a URL associated with an image, anonymized click data is also sent to Bing. Data sent to Bing is subject to Microsoft's privacy policy.

Unlike maps, weather, and image results, interactive inputs don't involve third-party services.