Unauthorized Anthropic stock sales and investment scams

Originally published: February 11, 2026

We are sharing important information about investments in Anthropic to help protect individuals from potentially invalid transfers or investment fraud.

INVALID TRANSFERS

Transfer restrictions

Both our preferred stock and common stock are subject to transfer restrictions contained in our bylaws. Any sale or transfer of Anthropic stock, or of any interest in Anthropic stock, that has not been approved by our Board of Directors is void and will not be recognized on our books and records. This means that if someone purports to sell Anthropic shares without proper board approval, that transaction is invalid. The purported buyer would not be recognized as a stockholder of Anthropic and would have no stockholder rights.

SPVs and retail investment funds

We do not permit special purpose vehicles (SPVs) to acquire Anthropic stock, and any transfer of shares to an SPV is void under our transfer restrictions. Offers to invest in Anthropic’s past or future financing rounds through an SPV are prohibited.

We are also aware of investment funds that claim to offer indirect access to Anthropic stock. These funds often market themselves by saying something like: "You can't invest in Anthropic directly, but invest with us and we'll get access for you." They most likely rely on mechanisms that attempt to circumvent our transfer restrictions. Any third party claiming to sell Anthropic shares to the general public (whether through direct sales, "forward contracts," tokenized securities, or other mechanisms) is likely offering an investment that may have no value because of our transfer restrictions.

Invest at your own risk: if someone offers you a way to participate in an investment in Anthropic, even indirectly, assume that the offer is invalid.

Unauthorized firms

We are aware of individuals and investment firms purportedly offering access to Anthropic financing rounds, or offering to purchase your Anthropic shares, in violation of our transfer restrictions. To be clear, the following firms are not authorized to buy or sell Anthropic shares:

  • Unicorns Exchange

Any sale or transfer of Anthropic stock, or any interest in Anthropic stock, offered by these firms is void and will not be recognized on our books and records.

We periodically update this page based on current information. Removing a firm from this list does not mean Anthropic recognizes or approves any related investment vehicles. Investors should continue to independently validate any purported Anthropic investment, as we do not recognize unapproved transfers or SPV-based interests.

POTENTIAL SCAMS

In general, be especially cautious if someone:

  • Contacts you unsolicited via email, social media, or messaging apps offering Anthropic shares.

  • Claims to have "exclusive" or "limited-time" access to Anthropic stock.

  • Requests payment via cryptocurrency, wire transfer, or other hard-to-trace methods.

  • Pressures you to invest quickly.

  • Claims to have structured a transaction to avoid company restrictions.

  • Cannot provide documentation of board approval for the transfer.

Beware of stock scams

Scammers regularly attempt fraudulent investment schemes that falsely claim to provide access to prominent private technology companies. In some cases, they may even issue fake stock certificates as evidence of your purported investment. Anthropic does not issue stock certificates to the general public, and anyone providing you with stock certificates is very likely engaged in fraud. We encourage anyone who receives this type of outreach to exercise extreme caution.

REPORT CONCERNS

We strongly encourage individuals to verify the legitimacy of the offering through official regulatory databases, and to seek independent legal and financial advice, before investing in any opportunity claiming to offer Anthropic stock.

If you have concerns about someone claiming to sell Anthropic stock or marketing access to Anthropic equity, please email [email protected]. This inbox is only monitored for emails related to stock inquiries.

If you believe you have been targeted by a stock scam:

  • Consider contacting your local law enforcement or securities regulator.

  • In the United States, you can report suspected fraud to the Securities and Exchange Commission (SEC) or review investor alerts on Investor.gov.

  • Consult with a qualified financial advisor or attorney before making any investment decision.


This article is intended to provide general information about Anthropic's stock transfer restrictions and to warn about potential investment scams. It does not constitute legal or financial advice.
