# Manage Claude’s tool access

When you connect many services to Claude, you can control how those connectors are loaded into your conversations. This helps Claude work more accurately and efficiently, especially if you've added 10 or more connectors.

Tool access modes are available for all users on Claude, Cowork, Claude Desktop, and Claude Mobile (iOS and Android).

## Why tool access matters

Each connector takes up space in a conversation. With a small number of connected services, this is rarely noticeable. But as your connector library grows, the combined overhead can limit how much room is left for your actual work: documents, code, and conversation history.

To address this, Claude supports three tool access modes that control when and how your connectors are loaded.
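
To see how connector overhead adds up, here is a minimal sketch that assumes every connector takes the same fixed amount of space. The constants, their values, and the `space_left` function are hypothetical and don't reflect Claude's actual limits or connector sizes.

```python
# Assumed sizes in arbitrary units, for illustration only (not Claude's real limits).
CONVERSATION_SPACE = 100_000  # hypothetical total space in one conversation
SPACE_PER_CONNECTOR = 2_000   # hypothetical fixed cost of one loaded connector


def space_left(loaded_connectors: int) -> int:
    """Hypothetical helper: space left for documents, code, and history."""
    overhead = loaded_connectors * SPACE_PER_CONNECTOR
    # Clamp at zero so the remaining space is never negative.
    return max(0, CONVERSATION_SPACE - overhead)


print(space_left(3))   # 94000
print(space_left(10))  # 80000
print(space_left(30))  # 40000
```

With these assumed numbers, three connectors use 6% of the space, while 30 connectors use 60%.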

---

## Tool access modes

You can manage Claude’s access to your connectors per conversation using the **Tool access** setting in your chat.

Choose from three options:

- **Auto** *(default)*: Claude decides dynamically which connectors to load based on what you're working on. This is the best starting point for most users.

- **Always available**: All your connectors are loaded at the start of every conversation. Claude can use any of them immediately, without any extra steps.

  - Best for: Fewer than 10 connectors you use constantly.

  - Trade-off: Uses more conversation space upfront.

- **On demand**: Connectors aren't loaded until Claude searches for the right one based on your request. Claude finds the most relevant connectors and loads only those.

  - Best for: Large connector libraries (10 or more), or when you're running into conversation length issues.

  - Trade-off: Claude may take an extra step to find the right connector before using it.
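
The trade-off between “Always available” and “On demand” can be sketched as follows. The connector names, keywords, and `load_connectors` function are hypothetical, and simple keyword matching stands in for Claude's search, which may work quite differently. “Auto” is left out because Claude makes that decision dynamically.

```python
# Hypothetical connectors, each with made-up keywords describing its purpose.
CONNECTORS = {
    "calendar": {"meeting", "schedule"},
    "drive": {"document", "file"},
    "tracker": {"ticket", "bug"},
}


def load_connectors(mode: str, request: str) -> tuple[list[str], int]:
    """Hypothetical helper: return (loaded connectors, extra search steps)."""
    if mode == "Always available":
        # Everything is loaded upfront, so no search step is needed.
        return sorted(CONNECTORS), 0
    if mode == "On demand":
        # Assumption: keyword overlap stands in for Claude's relevance search.
        words = set(request.lower().split())
        matches = [name for name, keywords in CONNECTORS.items() if words & keywords]
        # Assumption: the search always costs exactly one extra step.
        return sorted(matches), 1
    raise ValueError(f"Mode not modeled in this sketch: {mode}")


print(load_connectors("Always available", "schedule a meeting"))
# (['calendar', 'drive', 'tracker'], 0)
print(load_connectors("On demand", "schedule a meeting"))
# (['calendar'], 1)
```

For the same request, one mode spends space on all three connectors, while the other spends a step to load only the relevant one.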

---

## Which mode should I use?

| **Your situation**                                         | **Recommended mode** |
| ---------------------------------------------------------- | -------------------- |
| Fewer than 10 connectors, all used frequently              | Always available     |
| 10–30 tools with mixed usage                               | Auto                 |
| 30+ tools or multiple connectors connected                 | On demand or Auto    |
| A specific connector needs to work every time without fail | Always available     |
| Conversations are hitting length limits                    | On demand            |
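
The table can also be read as a small decision rule. This sketch uses a hypothetical `recommend_mode` function and makes a few assumptions the table doesn't spell out: tools and connectors share one count (so the “multiple connectors” case isn't modeled separately), reliability takes priority over length limits, both take priority over the count, exactly 30 falls under Auto, and any uncovered case falls back to Auto, the default.

```python
def recommend_mode(
    count: int,
    all_used_frequently: bool = False,
    must_always_work: bool = False,
    hitting_length_limits: bool = False,
) -> str:
    """Hypothetical helper that mirrors the recommendation table."""
    # Assumed priority: reliability first, then length limits, then count.
    if must_always_work:
        return "Always available"
    if hitting_length_limits:
        return "On demand"
    if count < 10 and all_used_frequently:
        return "Always available"
    # Assumption: exactly 30 is treated as part of the 10-30 range.
    if count > 30:
        return "On demand or Auto"
    # Covers 10-30 with mixed usage; also the assumed fallback for other cases.
    return "Auto"


print(recommend_mode(5, all_used_frequently=True))     # Always available
print(recommend_mode(20))                              # Auto
print(recommend_mode(40))                              # On demand or Auto
print(recommend_mode(20, hitting_length_limits=True))  # On demand
```

If more than one row describes your situation, decide which concern matters most for that conversation; the order used here is only one reasonable choice.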

---

## How to change your tool access setting

You can set your tool access mode per conversation by following these steps:

1. Open a chat with Claude.

2. Click the “+” button in the lower-left corner of your chat, or type “/” to open the menu.

3. Hover over “Connectors,” then “Tool access.”

4. Select your preferred mode from the three options.

Your selection applies only to that conversation. You can change it at any time.

---

## Frequently asked questions

### Will “On demand” mode miss the connectors I need?

Claude searches for the most relevant connectors based on your request, so it works well for most tasks. For connectors that need to be available every time, use “Always available” or set that connector's access individually.

### Why does Claude sometimes add an extra message to use a connector?

In “On demand” mode, Claude searches for the right connector before using it. This search step adds one interaction but helps keep your conversation from hitting length limits when you have many connectors.