Join an organization via invite link

Admins on Team and Enterprise plans can share an invite link that lets teammates join the organization directly, without individual email invitations.

For admins: Set up and share an invite link

Who can manage invite links

Admins and above can generate, copy, disable, and regenerate the invite link for their organization.

Availability

  • Team plans: Invite links are enabled by default for new organizations.

  • Enterprise plans (non-SSO): Invite links are disabled by default. To enable them, Admins can navigate to Organization settings > Members, click "Add member," and turn on Invite link in the "By invite link" tab. Owners and Primary Owners can also enable them in Organization settings > Organization and access.

  • SSO organizations: Invite links are not available.
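The defaults above can be read as a small lookup. This is a minimal sketch, not product code: the function name, plan labels, and return strings are hypothetical, and it assumes the SSO rule takes precedence over the plan type.

```python
# Hypothetical model of the availability rules; all names are illustrative.
def invite_link_default(plan: str, uses_sso: bool) -> str:
    """Return the default invite link state for a new organization."""
    # Assumption: SSO is checked first, whatever the plan type.
    if uses_sso:
        return "unavailable"
    if plan == "team":
        return "enabled"
    if plan == "enterprise":
        return "disabled"  # Can be turned on in Organization settings.
    raise ValueError(f"unknown plan: {plan}")


print(invite_link_default("enterprise", uses_sso=False))  # disabled
```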

Find and share your invite link

  1. Navigate to Organization settings > Members and click "Add member."

  2. Select the "By invite link" tab. If the Invite link toggle is off, turn it on.

  3. Click the button to the right of the link to copy it.

  4. Share the link with the teammates you'd like to add (for example, in a Slack channel, email thread, or team wiki).

Important: Invite links expire automatically 90 days after creation. When a link expires, regenerate it and share the new one so prospective members can still join.
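If you want to set a reminder, you can estimate the expiry date by adding 90 days to the day the link was created. This is a rough sketch: the helper names and the sample date are hypothetical, and it assumes whole calendar days, since the exact time of day and time zone of expiry aren't specified.

```python
from datetime import date, timedelta

LINK_LIFETIME = timedelta(days=90)  # Links expire 90 days after creation.


# Hypothetical helpers; they count whole calendar days (an assumption).
def expiry_date(created: date) -> date:
    """Return the estimated day the link expires."""
    return created + LINK_LIFETIME


def needs_regeneration(created: date, today: date) -> bool:
    """Return True on or after the estimated expiry day."""
    return today >= expiry_date(created)


print(expiry_date(date(2025, 1, 1)))  # 2025-04-01
```

To be safe, schedule the reminder a few days before the estimated date.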

Manage your invite link

Action                 What it does
Disable the link       Immediately invalidates all existing links. No one can join via link until it's re-enabled.
Regenerate the link    Creates a new link and immediately invalidates the previous one.

How seat assignment works

Members who join via link are assigned to the lowest available seat tier. If no seats are available on a self-serve Team or Enterprise plan, a seat is purchased automatically and charged to your organization. On sales-assisted plans and plans purchased through AWS Marketplace, no seat is purchased, and the person's request waits for an admin to review it.
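These rules can be sketched as a short decision function. The function name, tier labels, and result strings are hypothetical, and the sketch assumes the organization is still under its seat limit (see "Seat limits").

```python
# Hypothetical model of seat assignment; names and tiers are illustrative.
def assign_seat(free_seats: list[tuple[str, int]], self_serve: bool) -> str:
    """Pick an outcome, given (tier, free seat count) pairs ordered lowest tier first."""
    for tier, free in free_seats:
        if free > 0:
            return f"assign {tier}"  # First match is the lowest available tier.
    # No free seats: self-serve plans buy one; sales-assisted and
    # AWS Marketplace plans hold the request for an admin.
    return "purchase seat" if self_serve else "wait for admin review"


print(assign_seat([("tier_1", 0), ("tier_2", 3)], self_serve=True))  # assign tier_2
```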

Security

Invite link joins respect your organization's existing security controls:

  • Allowed domains: Only users with an email address on your organization's allowed domains list can join. Anyone else will see an error.

  • Seat limits: If your organization has reached its seat limit, link joiners aren't added. They see a message that their request was sent to their admin, and an admin can approve it once a seat is free. On self-serve Team plans, the seat limit is the maximum number of seats the plan allows, not the number of seats you've purchased. On sales-assisted plans and plans purchased through AWS Marketplace, it's the number of seats you've purchased. Self-serve Enterprise plans have no seat limit once the plan is purchased.
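The two controls above can be sketched together to show how the seat limit differs by plan. This is an illustration, not product code: the function names, plan labels, result strings, and seat counts are hypothetical.

```python
from typing import Optional


# Hypothetical helpers; plan labels and result strings are illustrative.
def seat_limit(plan: str, purchased: int, plan_max: int) -> Optional[int]:
    """Return the seat limit, or None when the plan has no limit."""
    if plan == "self_serve_team":
        return plan_max  # The most seats the plan allows, not seats purchased.
    if plan in ("sales_assisted", "aws_marketplace"):
        return purchased
    if plan == "self_serve_enterprise":
        return None
    raise ValueError(f"unknown plan: {plan}")


def check_join(email: str, allowed_domains: set[str],
               seats_in_use: int, limit: Optional[int]) -> str:
    """Apply the domain check, then the seat limit check."""
    domain = email.rsplit("@", 1)[-1]
    if domain not in allowed_domains:
        return "error"
    if limit is not None and seats_in_use >= limit:
        return "request sent to admin"
    return "allowed"


# Made-up numbers: 10 seats purchased and in use, plan maximum of 100.
team_limit = seat_limit("self_serve_team", purchased=10, plan_max=100)
sales_limit = seat_limit("sales_assisted", purchased=10, plan_max=100)
print(check_join("ana@example.com", {"example.com"}, 10, team_limit))   # allowed
print(check_join("ana@example.com", {"example.com"}, 10, sales_limit))  # request sent to admin
```

With the same 10 purchased seats in use, the self-serve Team organization is still under its limit, while the sales-assisted organization has reached it.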

Note: Members who join via invite link are added automatically, regardless of your organization's new member approval setting. There are two exceptions. First, on some plans, people with a university email address (such as .edu or .ac.uk) follow that setting, so they may need admin approval before joining. Second, if your organization has reached its seat limit, requests from anyone who uses the link wait for an admin (see "Seat limits"). If you need to review members before they join, send individual email invitations instead of sharing the invite link.
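The default and its two exceptions can be sketched as a single check. The function and parameter names are hypothetical. The suffix list holds only the two examples given in the note, and whether a plan applies the university rule is passed in as a flag because the affected plans aren't listed.

```python
# Assumption: only the two example suffixes; the real list may be longer.
UNIVERSITY_SUFFIXES = (".edu", ".ac.uk")


# Hypothetical helper; parameter names are illustrative.
def needs_admin_review(email: str, approval_required: bool,
                       university_rule_applies: bool, at_seat_limit: bool) -> bool:
    """Return True if a link joiner waits for an admin instead of being added."""
    if at_seat_limit:
        return True  # Applies to anyone who uses the link.
    domain = email.rsplit("@", 1)[-1].lower()
    if university_rule_applies and domain.endswith(UNIVERSITY_SUFFIXES):
        return approval_required  # Follows the new member approval setting.
    return False  # Default: added automatically, whatever the setting.


print(needs_admin_review("ana@example.com", True, True, False))  # False
print(needs_admin_review("ana@example.edu", True, True, False))  # True
```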


For members: Join via an invite link

  1. Click the invite link your admin shared.

  2. If you're not already logged in, you'll be prompted to sign up or log in.

  3. After you authenticate, your email domain will be checked against your organization's allowed domains.

    • If your domain matches, you can proceed to join.

    • If your domain doesn't match, you'll see an error. Contact your admin if you believe this is incorrect.

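  4. After your domain is verified, you'll be added to the organization automatically and assigned to the lowest available seat tier. In some cases, such as when the organization has reached its seat limit, your request waits for an admin to approve it instead.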

If you're already a member of the organization, you'll be redirected to the chat interface automatically.

If you already have a personal account on the same email address, you can keep both accounts (unless your organization has claimed your account) or close the personal one. See Move your personal Claude account to a Team or Enterprise organization.

Note: If the link has expired, or your admin has disabled or regenerated it, it will no longer work. Ask your admin to share a new link.
