Migrate your organization from Team to Enterprise

When upgrading from a Team plan to an Enterprise plan, we recommend keeping your existing Team organization and upgrading it in place. This preserves your data (memberships and roles, conversations, and projects) and some of your Team plan settings. If you create a brand-new Enterprise organization instead, you'll need to set up everything from scratch.

There are two ways to upgrade: use the self-serve flow, or follow the sales-assisted flow if you’re working with an Anthropic account executive on an invoiced or contracted agreement. The steps and timing differ, so use the section that matches your situation.

What's retained (same-organization upgrade)

  • All chat history and conversations

  • Projects and shared content

  • User memberships and roles

Before you migrate

If you previously set a spend limit on your Team plan, consider increasing it before your go-live date so users aren’t locked out. Once the organization-level spend limit is reached, all users immediately lose access until the limit is raised or the next month begins.
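
To gauge whether your current limit leaves enough headroom, you can project this month's spend and add a buffer. The following is a rough sketch, assuming spend accrues at a steady daily rate. The function name, the 25% buffer, and the sample figures are hypothetical and aren't part of the product.

```python
from decimal import Decimal


def suggested_org_limit(spent_so_far, days_elapsed, days_in_month,
                        buffer=Decimal("0.25")):
    """Hypothetical helper: project month-end spend and add a safety buffer."""
    if days_elapsed <= 0:
        raise ValueError("days_elapsed must be positive")
    # Assumption: spend continues at the same average daily rate all month.
    projected = spent_so_far / days_elapsed * days_in_month
    # Assumption: 25% headroom covers extra usage around go-live.
    return projected * (1 + buffer)


# Hypothetical figures: 600 spent after 10 days of a 30-day month.
print(suggested_org_limit(Decimal("600"), 10, 30))  # prints 2250.00
```

If the result is higher than your current limit, that's a signal to raise the limit before go-live.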

Migrate from Team to self-serve Enterprise

You can migrate from a Team plan to a self-serve Enterprise plan by following these steps:

  1. Navigate to claude.ai/upgrade and click "Get Enterprise plan."

  2. When prompted, choose "Upgrade an existing organization" and select your Team plan organization.

  3. Add enough seats for all your team members (Enterprise organizations have a 20-seat minimum).

  4. Set a per-user spend limit and a starting usage balance for the whole team.

  5. Your payment information will be saved from previous Team plan payments, but you can click the pencil icon to change it if needed.

    1. When you migrate from a Team to a self-serve Enterprise plan, we only support credit card payments. After you migrate to a self-serve Enterprise plan, you can choose to use a credit card, debit card, or bank transfer. For more information, see Self-serve vs. sales-assisted Enterprise.

  6. Review your order summary and click "Confirm upgrade."
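
It can help to work out the numbers for steps 3 and 4 ahead of time. This minimal sketch applies the 20-seat minimum and computes the most your current members could spend if each one reached the per-user limit, which may help you size the starting usage balance. The function name and sample values are hypothetical, and it assumes every member gets the same limit.

```python
MIN_SEATS = 20  # Enterprise organizations have a 20-seat minimum.


def plan_order(member_count, per_user_limit):
    """Hypothetical helper: return (seats to buy, combined spend ceiling)."""
    seats = max(member_count, MIN_SEATS)
    # Assumption: one uniform per-user limit, and empty seats spend nothing.
    spend_ceiling = member_count * per_user_limit
    return seats, spend_ceiling


# Hypothetical team: 12 members with a per-user limit of 50.
print(plan_order(12, 50))  # prints (20, 600)
```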

Important: Migrating an organization from Team to Enterprise through the self-serve flow is not reversible. Make sure an Enterprise plan is the right fit for your organization before you start.

Migrate from Team to sales-assisted Enterprise

You can migrate from a Team plan to a sales-assisted Enterprise plan through the Anthropic sales team. Review the following before your go-live date:

  • Plan your activation timing: Work with your account executive to agree on a go-live time before your contract is countersigned. Once it's countersigned, your organization is provisioned on your contracted start date. Activation may not complete until later that day, so plan your internal rollout for the next business morning to avoid a mid-workday disruption.

  • Expect a brief disruption at cutover: Your users won’t be able to access Claude while provisioning is in progress. After the migration is complete, all users, including admins and standard users, should log out and log back in to refresh their session and clear any cached legacy settings.
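
The timing advice above comes down to finding the first business morning after your contracted start date. Here's a small sketch, assuming a Monday to Friday work week and a 9:00 AM start. The function name, the holiday parameter, and the sample date are hypothetical.

```python
from datetime import date, datetime, time, timedelta


def rollout_time(start_date, holidays=frozenset(), morning=time(9, 0)):
    """Hypothetical helper: first business morning after the start date."""
    # Activation may finish late on the start date, so begin with the next day.
    day = start_date + timedelta(days=1)
    # Assumption: Saturday (5) and Sunday (6) are non-working days.
    while day.weekday() >= 5 or day in holidays:
        day += timedelta(days=1)
    return datetime.combine(day, morning)


# Hypothetical start date on a Friday, so the rollout moves to Monday.
print(rollout_time(date(2025, 1, 10)))  # prints 2025-01-13 09:00:00
```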

After you migrate

After your self-serve or sales-assisted migration is complete, we recommend reviewing the following settings.

Capabilities

Some features that are on by default on Team plans may be off by default on Enterprise plans, so check that your configuration matches your preferences.

Your underlying data is preserved even when a capability is turned off. For example, if your Team plan had skills enabled and members had created custom skills, the migration doesn't delete those skills. They stay in your organization and become available again when an admin re-enables skills on the Enterprise plan. The same applies to other default-off capabilities: turning the setting back on restores access to existing content, so you don't start from scratch.

The following capabilities are default-off for Enterprise plans:

  • Skills and, by dependency, Skill creation and Skill sharing (both public and within the organization)

  • Code execution and file creation

  • Claude Design, Claude Slides, and Claude Docs (in Organization settings > Artifacts)

  • Standalone Claude Design at claude.ai/design

  • Claude in Chrome
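
If you note which capabilities your team used before the migration, you can compare those notes against this list to build a re-enable checklist. The sketch below is one way to do that. The function name and the input list are hypothetical, the labels are plain strings adapted from the list above (not API identifiers), and the settings themselves are still changed by an admin.

```python
# Labels adapted from the default-off list; these are not API identifiers.
DEFAULT_OFF = {
    "Skills", "Skill creation", "Skill sharing",
    "Code execution and file creation",
    "Claude Design", "Claude Slides", "Claude Docs",
    "Standalone Claude Design", "Claude in Chrome",
}

# Skill creation and Skill sharing depend on Skills.
DEPENDS_ON = {"Skill creation": "Skills", "Skill sharing": "Skills"}


def to_reenable(used_on_team):
    """Hypothetical helper: list capabilities to turn on, prerequisites first."""
    needed = set(used_on_team) & DEFAULT_OFF
    # Add the prerequisite of every dependent capability that is needed.
    needed |= {DEPENDS_ON[c] for c in needed if c in DEPENDS_ON}
    # Sort independent capabilities before dependent ones, then by name.
    return sorted(needed, key=lambda c: (c in DEPENDS_ON, c))


# Hypothetical notes taken before the migration.
print(to_reenable(["Skill sharing", "Claude in Chrome", "Projects"]))
# prints ['Claude in Chrome', 'Skills', 'Skill sharing']
```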

Per-user spend limits

Go to Organization settings > Usage and review per-user spend limits for all members. Clear or adjust any that are no longer appropriate for your Enterprise plan configuration.
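
For larger teams, you may want to prioritize members whose recent spend is close to their limit. This is a minimal sketch, assuming you've recorded each member's limit and recent monthly spend yourself. The record fields, the 80% threshold, and the sample members are hypothetical.

```python
def limits_to_review(members, threshold=0.8):
    """Hypothetical helper: names whose spend is near or over their limit."""
    flagged = []
    for member in members:
        limit = member["limit"]
        # Assumption: None means the member has no per-user limit set.
        if limit is not None and member["monthly_spend"] >= threshold * limit:
            flagged.append(member["name"])
    return flagged


# Hypothetical records assembled by hand.
members = [
    {"name": "alice", "limit": 100, "monthly_spend": 90},
    {"name": "bob", "limit": None, "monthly_spend": 300},
    {"name": "carol", "limit": 200, "monthly_spend": 40},
]
print(limits_to_review(members))  # prints ['alice']
```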

Seat assignments

During migration, some users may appear as "No seat assigned" instead of being automatically mapped to a seat tier. Users without a seat won't have access until an admin corrects their assignment, so admins should verify every user's seat after the cutover, paying particular attention to your highest-usage members.
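
One way to organize this check is to list unassigned users with the heaviest usage first. The sketch below assumes you've put together a CSV of members yourself. The column names (email, seat, usage), the "Assigned" value, and the sample rows are hypothetical and don't describe an official export format.

```python
import csv
import io


def unassigned_by_usage(csv_text):
    """Hypothetical helper: emails with no seat, highest usage first."""
    # Assumption: the CSV has email, seat, and usage columns.
    rows = csv.DictReader(io.StringIO(csv_text))
    missing = [row for row in rows if row["seat"] == "No seat assigned"]
    missing.sort(key=lambda row: float(row["usage"]), reverse=True)
    return [row["email"] for row in missing]


# Hypothetical sample data.
sample = """email,seat,usage
a@example.com,No seat assigned,12
b@example.com,Assigned,300
c@example.com,No seat assigned,150
"""
print(unassigned_by_usage(sample))
# prints ['c@example.com', 'a@example.com']
```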

For detailed guidance, refer to Purchase and manage seats on Enterprise plans.

Role-based access controls

After the migration, an Owner or Primary Owner can configure custom roles, groups, and group spend limits. For instructions, see Set up role-based permissions on Enterprise plans.

Additional information

SSO and identity setup timeline

  • Domain verification (DNS): Allow 24–48 hours for DNS changes to propagate globally, though many changes take effect within 10 minutes.

  • SCIM provisioning sync: Microsoft Entra ID pushes changes approximately every 40 minutes. Okta syncs more frequently.
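
These delays can be turned into a rough deadline by working backward from your go-live time. The sketch below uses the 48-hour upper end of the DNS window and one approximate Entra ID sync cycle, and it assumes the two waits happen one after the other. The function name and sample date are hypothetical, and the estimate leaves out the time needed for the setup work itself.

```python
from datetime import datetime, timedelta

DNS_PROPAGATION = timedelta(hours=48)  # Upper end of the 24-48 hour window.
SCIM_SYNC = timedelta(minutes=40)      # Approximate Entra ID push interval.


def latest_dns_change(go_live):
    """Hypothetical helper: latest time to publish the DNS change."""
    # Assumption: the SCIM sync starts only after DNS propagation finishes.
    return go_live - DNS_PROPAGATION - SCIM_SYNC


# Hypothetical go-live time.
print(latest_dns_change(datetime(2025, 3, 17, 9, 0)))
# prints 2025-03-15 08:20:00
```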

For detailed setup instructions, refer to Set up single sign-on (SSO) and Set up JIT or SCIM provisioning.

Note: Once you turn on SSO, existing users are logged out and must log back in.

Billing and usage configuration

On usage-based Enterprise plans, you're billed for actual consumption. For more details, refer to How am I billed for my Enterprise plan?

If you purchased usage credits for your Team plan, any unused balance rolls over and becomes available on your new usage-based Enterprise plan.
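
To estimate what you might see after the migration, you can work through the rollover arithmetic. The function name and figures are hypothetical, so confirm the actual balance in your account.

```python
from decimal import Decimal


def estimated_rollover(credits_purchased, credits_used):
    """Hypothetical helper: estimate the credits that roll over after migration."""
    # Only the unused portion of Team plan credits rolls over.
    return max(credits_purchased - credits_used, Decimal("0"))


# Hypothetical figures: 500 purchased, 320 used.
print(estimated_rollover(Decimal("500"), Decimal("320")))
# prints 180
```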

Provisioning process

On the start date, your organization will be provisioned, and you'll be able to use the new features by the end of the day. After initial setup, Owners and Primary Owners can add seats themselves by navigating to Organization settings > Organization and access and clicking "Manage" under Total seats.

