Manage groups and group spend limits on Enterprise plans

Groups and group spend limits are available for Enterprise plan organizations. Owners, Primary Owners, and custom roles with the Identity & Access permission set to "Can manage" can go to Organization settings > Groups to manage groups. Owners, Primary Owners, and custom roles with the Billing permission set to "Can manage" can go to Organization settings > Usage to manage group spend limits.

What are groups?

Groups let you organize members into logical collections by team, department, or any other grouping that fits your organization. Once groups are set up, you can:

  • Set spend limits for groups, so the same per-user spend limit applies to each member of a group, and optionally give the group one shared monthly budget.

  • Control member access through group memberships and custom roles, so their capabilities and permissions are determined entirely by the groups they belong to. For additional details, see Manage custom roles on Enterprise plans.

  • Let members share resources with a group, so a project, skill, or plugin shared with the group is available to everyone in it, and access follows membership as it changes. For details, see Manage project visibility and sharing and Provision and manage skills for your organization.

Groups can be created manually or synced automatically from your identity provider via SCIM. Each organization can have up to 1000 groups. There's no limit on how many groups a member can belong to, though belonging to more than 250 can slow performance.

In addition to spend limits, Enterprise admins can use groups to control plugin access in chat, Cowork, and Claude Code. Each plugin in your organization's marketplace can have group-level overrides that set it to "Available to install," "Installed by default," "Required," or "Not available" for members of a specific group. For details, see Manage plugins for your organization.


Create a group

  1. In Organization settings > Groups, click "Add group."

  2. Enter a Group name.

  3. Optionally enter a Display name. The display name replaces the group name on in-product surfaces, like the project sharing picker. Leave it blank to use the group name.

  4. Select which custom roles to assign to this group (optional).

  5. Under Visibility settings, choose who can discover the group, share resources like projects with it, and see its members (optional).

  6. Search for and add members, or click "Add all members" to add everyone in your organization.

  7. Click "Add group."

Note: If SCIM directory sync is enabled, you'll see a "SCIM Sync" button next to "Add group." Click it to manually refresh groups from your identity provider.

Edit a group

Click any group in the list to open its edit form. You can change the group name and display name, update custom role assignments, change visibility settings, and add or remove members.

To change settings for several groups at once, select them with the checkboxes in the groups list, then click the "Edit settings" button that appears.

Note: Groups synced from your identity provider via SCIM can't be renamed or deleted in Claude, and their members are managed in your identity provider.

Delete a group

Click the menu button to the right of any group and select "Delete." Deleting a group doesn't affect the custom roles that were assigned to it and doesn't remove any members from your organization. It does remove the group's access to any projects shared with it, so members lose access to those projects unless they have access another way.
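
The effect of deleting a group can be sketched with a small in-memory model. The Org class, its fields, and all names below are hypothetical and are not a Claude API. A direct share is assumed as one example of having access "another way."

```python
from dataclasses import dataclass, field


@dataclass
class Org:
    # Assumption: hypothetical model for illustration only.
    members: set
    custom_roles: set
    groups: dict  # group name -> set of members
    group_shares: dict = field(default_factory=dict)  # project -> set of groups
    direct_shares: dict = field(default_factory=dict)  # project -> set of members

    def delete_group(self, group):
        # Members and custom roles are left untouched.
        del self.groups[group]
        # The group's access to shared projects is removed.
        for shared_with in self.group_shares.values():
            shared_with.discard(group)

    def can_access(self, member, project):
        # Assumption: a direct share stands in for "access another way."
        if member in self.direct_shares.get(project, set()):
            return True
        return any(
            member in self.groups.get(group, set())
            for group in self.group_shares.get(project, set())
        )


org = Org(
    members={"ana", "ben"},
    custom_roles={"designer"},
    groups={"design": {"ana", "ben"}},
    group_shares={"roadmap": {"design"}},
    direct_shares={"roadmap": {"ana"}},
)
org.delete_group("design")
print(org.can_access("ana", "roadmap"))  # True: ana also has a direct share
print(org.can_access("ben", "roadmap"))  # False: ben's only path was the group
```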


SCIM group sync

If your organization uses SCIM directory sync, groups from your identity provider are automatically synced to Claude. SCIM groups appear with a sync indicator in the groups list.

SCIM groups support custom role assignments and spend limits the same way as manually created groups.

To manually trigger a sync, click "SCIM Sync."

Note: Claude supports direct group memberships only. If your identity provider nests groups inside other groups, those relationships are ignored when memberships are pushed via SCIM, and only direct members appear in Claude. Some providers flatten nested memberships before pushing them, which makes members of child groups appear as direct members. Check your provider's SCIM behavior to confirm.
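
A minimal sketch of the difference, assuming a hypothetical identity provider directory with three nested groups. The group names, member names, and functions are illustrative only.

```python
# Assumption: hypothetical directory where engineering > backend > databases.
direct_users = {
    "engineering": {"ana"},
    "backend": {"ben"},
    "databases": {"chen"},
}
child_groups = {"engineering": ["backend"], "backend": ["databases"]}


def direct_members(group):
    """Members that appear when nesting is ignored."""
    return set(direct_users.get(group, set()))


def flattened_members(group):
    """Members that appear when the provider flattens nesting before pushing."""
    users, seen, stack = set(), set(), [group]
    while stack:
        current = stack.pop()
        if current in seen:  # guard against cyclic nesting
            continue
        seen.add(current)
        users |= direct_users.get(current, set())
        stack.extend(child_groups.get(current, []))
    return users


print(sorted(direct_members("engineering")))  # ['ana']
print(sorted(flattened_members("engineering")))  # ['ana', 'ben', 'chen']
```

In this model, a custom role or spend limit on "engineering" would reach one member if the provider doesn't flatten nesting, and three members if it does.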


Group visibility

By default, groups appear only on admin surfaces. Visibility settings let you make a group discoverable to members so they can share resources (like projects, skills, or plugins) with it. You set them in the Visibility settings section when creating or editing a group.

There are three settings:

  • Discover this group: Members can find the group by name. This doesn't expose group members, spend limits, or role assignments.

  • Share resources with this group: Members can share resources, such as projects, skills, and plugins, with the group.

  • See group members: Members can see who belongs to the group, by name and email address.

For each setting, select Group members to grant it to members of that group, or Everyone to grant it to everyone in your organization. Leave both unchecked to keep the setting off.

Visibility settings don't affect admin access. Owners, Primary Owners, and custom roles with access to Identity & Access always see every group.

The Visibility column in the groups list shows each group's current state. New visibility settings can take a few minutes to appear in-app.

Important: Visibility settings are configured per organization. Groups, group membership, and SCIM sync are managed at the parent organization level and shared across child organizations, but visibility settings aren't. An admin changing visibility settings in one organization doesn't affect any other organization.
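
The visibility rules in this section can be sketched as a lookup keyed by both organization and group, while membership is keyed by group alone. The organization names, setting keys, and helper functions are hypothetical, and the sketch assumes the member already belongs to the organization being checked.

```python
from dataclasses import dataclass


@dataclass(frozen=True)
class Audience:
    # Both unchecked (the default) means the setting is off.
    group_members: bool = False
    everyone: bool = False


# Membership is shared across child organizations.
memberships = {"design": {"ana"}}

# Visibility is stored per organization. Keys here are hypothetical.
visibility = {
    ("org-a", "design"): {
        "discover": Audience(everyone=True),
        "see_members": Audience(group_members=True),
    },
}


def is_granted(org, group, setting, member):
    # Assumption: member belongs to org.
    audience = visibility.get((org, group), {}).get(setting, Audience())
    if audience.everyone:
        return True
    return audience.group_members and member in memberships[group]


def can_see_group(org, group, member, is_admin=False):
    # Admins always see every group, regardless of visibility settings.
    return is_admin or is_granted(org, group, "discover", member)


print(can_see_group("org-a", "design", "ben"))  # True
print(is_granted("org-a", "design", "see_members", "ben"))  # False
print(can_see_group("org-b", "design", "ben"))  # False: org-b has its own settings
```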

Remove a group's access to shared projects, skills, and plugins

Turning off Share resources with this group blocks new shares. It doesn't revoke projects already shared with the group. To revoke those:

  1. Open the group's edit form.

  2. Under Visibility settings, select "Remove this group's access to all [number] projects."

  3. Save the group.

This revokes existing shares only. It doesn't block future sharing, so turn off Share resources with this group as well if you want both.

Note: Removing a group's access runs in the background. For groups with more than 1000 shared projects, it can take several minutes or longer.
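
A rough sketch of why blocking new shares and revoking existing shares are independent controls. The GroupSharing class and its methods are hypothetical, and the revocation is modeled as instant rather than as a background job.

```python
from dataclasses import dataclass, field


@dataclass
class GroupSharing:
    # Assumption: hypothetical model, not a Claude API.
    allow_new_shares: bool = False  # "Share resources with this group"
    shared_projects: set = field(default_factory=set)

    def share(self, project):
        """Return True if the share was accepted."""
        if not self.allow_new_shares:
            return False
        self.shared_projects.add(project)
        return True

    def remove_access_to_all_projects(self):
        # Clears existing shares but leaves allow_new_shares unchanged.
        self.shared_projects.clear()


group = GroupSharing(allow_new_shares=True)
group.share("roadmap")

group.allow_new_shares = False
print(group.share("budget"))  # False: new shares are blocked
print(sorted(group.shared_projects))  # ['roadmap']: the existing share remains

group.remove_access_to_all_projects()
print(sorted(group.shared_projects))  # []
```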


Control member access with custom roles

You can control individual members' feature access through groups and custom roles. When a member's role is set to Custom, they have no default capabilities or permissions, so their access is determined entirely by the custom roles assigned to their groups. This differs from the User, Admin, and Owner roles, which include built-in permissions.

Set a member's role to Custom

  1. On the Members page, find the member and click their role dropdown.

  2. Select "Custom."

Owners, Primary Owners, and custom roles with the User Management permission set to "Can manage" can change member roles. You can also assign "Custom" at scale by mapping an IdP group to it with group mappings.

Important: If your provisioning mode is SCIM directory sync and group mappings are enabled, each member's role is set by your IdP group-to-role mapping and managed by the sync, not by the Members page. A role that was set to "Custom" before you enabled group mappings (or set another way) is recalculated on the next full sync and reverts to the mapped role. The "Custom" role keeps working until that sync runs, and the reversion isn't recorded in the audit log, so it can look like custom role permissions stopped applying for no reason.

To keep a member on "Custom," add them to an IdP group that's mapped to the "Custom" role in Organization settings > Organization and access, then run a sync. See Set up JIT or SCIM provisioning and How SCIM sync works for Enterprise organizations.
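
A minimal sketch of the reversion, assuming each member belongs to exactly one mapped IdP group (this article doesn't describe precedence across several mapped groups). The group names and the full_sync function are hypothetical.

```python
# Assumption: hypothetical IdP group-to-role mappings.
group_to_role = {"idp-staff": "User", "idp-custom": "Custom"}


def full_sync(idp_group_of):
    """Recalculate every role from the mapping, ignoring manually set roles."""
    # Assumption: one mapped IdP group per member.
    return {member: group_to_role[group] for member, group in idp_group_of.items()}


idp_group_of = {"ana": "idp-staff"}
roles = {"ana": "Custom"}  # set before group mappings were enabled

roles = full_sync(idp_group_of)
print(roles["ana"])  # User: the earlier role reverted to the mapped role

idp_group_of["ana"] = "idp-custom"  # place ana in a group mapped to Custom
roles = full_sync(idp_group_of)
print(roles["ana"])  # Custom
```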

Recommended setup

  1. Create custom roles with the desired permissions in Organization settings > Roles. For details, see Manage custom roles on Enterprise plans.

  2. Create groups in Organization settings > Groups (or sync them from your identity provider).

  3. Assign custom roles to groups.

  4. Add members to the appropriate groups.

    1. Note: If a member set to a Custom role isn't in any groups, or their groups have no custom roles assigned, they have no permissions and can't access any products. They'll land on their settings page when they sign in.

  5. Set each member's organization role to Custom.

  6. Enable any features at the organization level that you want to control per-group.

The member's effective permissions are now determined by their group memberships and the custom roles assigned to those groups.
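
One way to picture this for a member set to Custom is to follow the chain from member to groups to custom roles to permissions. This sketch assumes permissions from multiple roles combine as a union, which this article doesn't state. The role, group, and permission names are hypothetical.

```python
# Assumption: hypothetical names for illustration only.
role_permissions = {
    "chat-user": {"chat"},
    "developer": {"chat", "claude-code"},
}
group_roles = {"all-staff": {"chat-user"}, "engineering": {"developer"}, "interns": set()}
member_groups = {"ana": {"all-staff", "engineering"}, "ben": {"interns"}}


def effective_permissions(member):
    """Permissions for a member whose organization role is Custom."""
    permissions = set()  # Custom starts with no default permissions
    for group in member_groups.get(member, set()):
        for role in group_roles.get(group, set()):
            # Assumption: permissions from multiple roles are combined.
            permissions |= role_permissions[role]
    return permissions


print(sorted(effective_permissions("ana")))  # ['chat', 'claude-code']
print(sorted(effective_permissions("ben")))  # []: group has no custom roles
print(sorted(effective_permissions("chen")))  # []: not in any group
```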

Important: Always complete steps 1–5 before enabling features at the organization level (step 6). If you enable a feature before changing members' roles to Custom and assigning appropriate custom roles, there's a brief window where some members could access the feature through their previous role. For a detailed walkthrough, see Set up role-based permissions on Enterprise plans.
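
The ordering risk can be sketched by replaying the two relevant steps in each order. The sketch assumes the member's previous role grants the feature as soon as it's enabled, and that their custom roles don't include it. The feature name, step names, and functions are hypothetical.

```python
def can_use(feature, member, enabled, roles, grants):
    if feature not in enabled:
        return False
    if roles[member] != "Custom":
        # Assumption: the previous role grants any enabled feature.
        return True
    return feature in grants.get(member, set())


def exposed_during(steps):
    """Return True if ben can use the feature after any step."""
    enabled = set()
    roles = {"ben": "User"}
    grants = {"ben": set()}  # assumption: ben's custom roles exclude the feature
    actions = {
        "set_custom": lambda: roles.update(ben="Custom"),
        "enable_feature": lambda: enabled.add("feature-x"),
    }
    exposed = False
    for step in steps:
        actions[step]()
        exposed = exposed or can_use("feature-x", "ben", enabled, roles, grants)
    return exposed


print(exposed_during(["enable_feature", "set_custom"]))  # True: brief window
print(exposed_during(["set_custom", "enable_feature"]))  # False
```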

Invite new members

When inviting a new member, Owners, Primary Owners, and custom roles with the User Management permission set to "Can manage" can select "Custom" as the role. The new member's access is determined by their group memberships after they join.


Group spend limits

Group spend limits let you control spending across your organization by assigning per-user monthly spend limits to groups. Instead of setting spend limits for each member individually, you can set a limit on a group and have it apply to every member of that group.

Group spend limits work alongside individual spend limits. If a member has an individual spend limit set, their individual limit takes precedence over any group limit.

A pooled budget (the optional monthly budget shared by the whole group) counts only spend that occurs after it's created, and it resets each month.
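
A minimal sketch of which spend counts toward a pooled budget. The dates, amounts, and function name are hypothetical.

```python
from datetime import datetime


def pooled_spend(events, created_at, last_reset, now):
    """Sum the group's spend that counts toward the current month's budget."""
    # Spend from before the budget existed never counts.
    window_start = max(created_at, last_reset)
    return sum(amount for when, amount in events if window_start < when <= now)


# Hypothetical spend from members of one group.
events = [
    (datetime(2025, 3, 5), 40),
    (datetime(2025, 3, 20), 25),
    (datetime(2025, 4, 2), 10),
]
created_at = datetime(2025, 3, 10)

print(pooled_spend(events, created_at, datetime(2025, 3, 1), datetime(2025, 3, 31)))  # 25: March 5 is excluded
print(pooled_spend(events, created_at, datetime(2025, 4, 1), datetime(2025, 4, 30)))  # 10: reset for April
```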

Set a group spend limit

  1. In Organization settings > Usage, select the "By group/tier" tab.

  2. Find the group, click the menu button to the right, then click "Edit limit."

  3. Select "No member limit," or select "Member limit" and enter an amount.

  4. Click "Save."

The spend limit applies to all members of the group. Members who also have an individual spend limit set are governed by their individual limit instead.

Choose how multi-group spend limits resolve

If a member belongs to more than one group with a spend limit, the Multi-group spend limit setting controls which limit applies.

  1. Find Member limit from groups in the Spending defaults section.

  2. Select "Higher group limit" or "Lower group limit" from the dropdown.

Select "Lower group limit" to set a broad limit on a large group and create subgroups with tighter budgets. Select "Higher group limit" to set a conservative baseline on a large group and grant more headroom to specific teams.

How spend limits are resolved

The system determines a member's effective spend limit by checking the following in order:

  1. Individual limit: If the member has an individual spend limit set, that limit applies regardless of group membership.

  2. Group limit: If the member has no individual limit, the system checks their group memberships. If the member belongs to multiple groups with spend limits, your Multi-group spend limit setting determines whether the higher or lower limit applies.

  3. No limit: If the member has no individual limit and belongs to no groups with spend limits, no spend limit is applied.
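
The resolution order above can be sketched as follows. The function name, the "higher" and "lower" values, and the amounts are hypothetical.

```python
from typing import Iterable, Optional


def effective_limit(
    individual: Optional[int],
    group_limits: Iterable[int],
    multi_group: str,
) -> Optional[int]:
    """Return the monthly per-user limit, or None when no limit applies."""
    if multi_group not in ("higher", "lower"):
        raise ValueError("multi_group must be 'higher' or 'lower'")

    # 1. An individual limit applies regardless of group membership.
    if individual is not None:
        return individual

    # 2. Otherwise compare group limits.
    limits = list(group_limits)
    if limits:
        return max(limits) if multi_group == "higher" else min(limits)

    # 3. No individual limit and no groups with limits.
    return None


print(effective_limit(75, [500, 100], "lower"))  # 75
print(effective_limit(None, [500, 100], "lower"))  # 100
print(effective_limit(None, [500, 100], "higher"))  # 500
print(effective_limit(None, [], "higher"))  # None
```

With "lower," a small subgroup at 100 tightens a broad group at 500. With "higher," a team at 500 gets more headroom than a baseline group at 100.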

To see how spend limits are affecting your organization, check the Blocked by a spend limit section at the top of Organization settings > Usage. This section is built for usage-based Enterprise plans. Organizations without usage-based seats see only how many members are currently blocked or near their limit. Learn more about monitoring usage and spend on Enterprise plans.
