Manage plugins for your organization

Plugin marketplaces let Team and Enterprise plan owners distribute curated plugins to everyone in their organization. You create a marketplace, add plugins to it, and control exactly which plugins your team members can see and use. Plugins you distribute appear in chat (on the web and the Chat tab in Claude Desktop), in Claude Cowork, and in Claude Code sessions where members sign in with the same Claude account.

Owners and Primary Owners of Team and Enterprise plans can manage organization plugins in Organization settings > Plugins & skills. On Enterprise plans, members with a custom role that includes managing the organization's libraries can too.

Requirements: Cowork and Skills must both be enabled for your organization before you can use plugin marketplaces.

For a reference version of these controls, see Manage plugins for your organization in the Claude Code docs.

Note: Turning off Skills for your organization also stops skills and plugins from syncing to Claude Code, and removes the ones that already synced there. Turning off Cowork doesn't affect the sync to Claude Code. To keep skills and plugins in Claude but stop only the sync, set syncClaudeAiSkills and syncClaudeAiPlugins to false in Claude Code managed settings. Learn more about Claude Code admin setup.
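
The following is a minimal sketch of adding those two settings to an existing managed settings object. The key names come from the note above. Placing them at the top level of the JSON is an assumption, and the helper name disable_sync is hypothetical.

```python
import json


def disable_sync(settings: dict) -> dict:
    """Return a copy of the settings with both sync keys set to false (hypothetical helper)."""
    # Assumption: both keys sit at the top level of the managed settings JSON.
    return {**settings, "syncClaudeAiSkills": False, "syncClaudeAiPlugins": False}


# Python's False is written as JSON false.
print(json.dumps(disable_sync({}), indent=2))
```

Merging into the existing object keeps any other managed settings you already have.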

Note: Marketplaces are how owners distribute plugins to their organization. Users can also share a plugin they built with specific colleagues or groups, or submit it to be published to your organization's library. Sharing and publishing are controlled by the settings in Organization settings > Plugins & skills in the “Policy” tab, and plugin submissions are reviewed there on the "Requests" tab. Learn more about using plugins in Claude and letting users publish skills and plugins to your organization.


See what's in your organization

The “Inventory” tab lists every skill and plugin your organization governs, including the ones users created for themselves. Skills and plugins now live on the same page, so you don't need to switch between settings.

For each item, the table shows its source, version, capabilities, audience, and how many people used it in the last 30 days.

To find an item, search by name or use the filters:

  • Source: Your organization, Organization library, or a specific marketplace

  • Audience: Who can use the item

  • Type: Skills or plugins

Skills your organization manages appear under Organization library. You manage plugin marketplaces in the Marketplaces tab.

To act on an item, click the menu button at the end of its row. You can view details and files, see version history, and change default and group access.

For skills and plugins that users created, the Inventory tab shows metadata and sharing status. It doesn't show the files themselves.


Use Anthropic-built marketplaces

Anthropic provides built-in marketplaces of plugins for different functions, such as legal and finance. A Knowledge Work marketplace is added to your organization by default.

To add an Anthropic-built marketplace:

  1. Go to Organization settings > Plugins & skills and click the “Marketplaces” tab.

  2. Click “Add,” then select “Add marketplace.”

  3. Select "Browse Anthropic sources."

  4. Click "Add" on each one you want to appear for everyone in your organization.

To remove the Knowledge Work marketplace if it isn't relevant to your teams:

  1. Go to Organization settings > Plugins & skills and click the “Marketplaces” tab.

  2. Find Knowledge Work.

  3. Click the menu button in the upper right corner.

  4. Select "Remove."

Anthropic-built marketplaces show readable names, like "Knowledge Work," instead of the underlying repository slug.


Create your own marketplace

Beyond the Anthropic-built marketplaces, you can create your own. There are two ways to add plugins to a marketplace you create:

  • Manual upload: Upload individual plugin ZIP files through the admin UI. Best for quick iteration, one-off tools, or teams that don't keep plugins in a Git repository.

  • Repository syncing: Connect a private GitHub or GitLab repository and Claude syncs plugins from it. Best when multiple developers collaborate on plugins or you want version-controlled updates.

You can use both approaches in parallel. For example, run a GitHub-synced marketplace for your core plugins and a separate manual marketplace for ad-hoc tools.

Set up a manual marketplace

  1. In Organization settings > Plugins & skills, click “Add,” then select “Upload a plugin.”

  2. If this is your first time setting up a marketplace, "Upload to a new marketplace" is auto-selected. You'll be able to choose "Add to an existing marketplace" when uploading plugins later.

  3. Enter a name for your marketplace.

  4. Drag your file in, or click the upload prompt and select it. The file must be a valid .zip under 200 MB.

  5. Repeat for each plugin you want to add.

  6. Click "Upload" to add your plugins to a new marketplace.

If you upload a plugin with the same name as an existing one, it's saved as a new version. You don't need to delete the old one first, and earlier versions aren't deleted. See Update and remove plugins.
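
If you package plugins with a script, a size check before upload can save a rejected attempt. This is a minimal sketch that zips a folder's contents as they are and rejects archives of 200,000,000 bytes or more. The function name package_plugin is hypothetical, so check the plugin manifest reference for the layout your plugin needs.

```python
import zipfile
from pathlib import Path

# The upload must be a valid .zip under 200 MB.
MAX_BYTES = 200 * 1000 * 1000


def package_plugin(plugin_dir: Path, zip_path: Path) -> Path:
    """Zip a plugin folder and reject archives at or over the limit (hypothetical helper).

    zip_path should be outside plugin_dir so the archive doesn't include itself.
    """
    with zipfile.ZipFile(zip_path, "w", zipfile.ZIP_DEFLATED) as archive:
        for path in sorted(plugin_dir.rglob("*")):
            relative = path.relative_to(plugin_dir)
            # Leave out Git history, which doesn't need to reach members.
            if path.is_file() and ".git" not in relative.parts:
                # Keep each file's path relative to plugin_dir.
                archive.write(path, relative.as_posix())
    if zip_path.stat().st_size >= MAX_BYTES:
        raise ValueError(f"{zip_path} is not under 200 MB")
    return zip_path
```

Because earlier versions are kept, it's worth reviewing the folder for secrets before you package it.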

Set up a GitHub-synced marketplace

GitHub syncing lets you manage plugins as code in a repository. When you push changes, you can trigger a sync to update your marketplace, either manually or automatically.

Prepare your repository

You can connect a repository hosted on github.com or on your organization's GitHub Enterprise host. On github.com, the repository must be private or internal, because public repositories aren't allowed for organization marketplaces. To sync from GitLab, see Set up a GitLab-synced marketplace.

GitHub-synced marketplaces support a narrower set of source types in marketplace.json than Claude Code does. Relative paths to plugin folders inside the marketplace repository (for example, "source": "./plugins/my-plugin") are fully supported, and are the simplest option. The github, url, and git-subdir source types are also supported. The npm, archive, and command source types are not supported.
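
You can catch unsupported source types before a sync runs, for example in CI. This is a minimal sketch, assuming marketplace.json has a top-level "plugins" list and that a non-path source is an object whose "source" field holds the type. The plugin names, repository, and package below are hypothetical.

```python
import json

SUPPORTED_TYPES = {"github", "url", "git-subdir"}


def unsupported_sources(marketplace: dict) -> list:
    """Return the names of plugins whose source type organization sync doesn't support."""
    problems = []
    for plugin in marketplace["plugins"]:
        source = plugin["source"]
        if isinstance(source, str):
            # A string source is treated as a relative path inside the repository.
            supported = source.startswith("./")
        else:
            # Assumption: object sources name their type in a "source" field.
            supported = source.get("source") in SUPPORTED_TYPES
        if not supported:
            problems.append(plugin["name"])
    return problems


# Hypothetical entries for illustration.
example = json.loads("""
{
  "plugins": [
    {"name": "my-plugin", "source": "./plugins/my-plugin"},
    {"name": "shared-tools", "source": {"source": "github", "repo": "acme-corp/shared-tools"}},
    {"name": "npm-tool", "source": {"source": "npm", "package": "npm-tool"}}
  ]
}
""")
print(unsupported_sources(example))  # ['npm-tool']
```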

A plugin source can be private in three cases:

  • A github.com source that shares your marketplace repository's owner, which organization sync fetches through the Claude GitHub App. If that owner is a personal GitHub account and the marketplace was added on or after December 10, 2026, the source must also be in the marketplace repository itself.

  • A source on your organization's GitHub Enterprise host with your organization's GitHub Enterprise App installed on that repository.

  • A url or git-subdir source on the same GitLab host as your marketplace repository. On gitlab.com, the source must also be under the same top-level group or user namespace as the marketplace repository.

Every other source is fetched without credentials, so it must be a public repository on github.com, gitlab.com, or bitbucket.org. Sources on any other host are rejected.
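
The three private-source cases can be sketched as a single check. This models the rules as written above and isn't the service's actual implementation. All class, field, and function names are hypothetical, and it assumes the first case applies only when the marketplace repository is itself on github.com.

```python
from dataclasses import dataclass
from datetime import date
from typing import Optional

PERSONAL_ACCOUNT_CUTOFF = date(2026, 12, 10)


@dataclass(frozen=True)
class Repo:
    host: str  # for example "github.com"
    path: str  # "owner/repo" or "group/subgroup/project"

    @property
    def namespace(self) -> str:
        # The GitHub owner, or the top-level GitLab group or user namespace.
        return self.path.split("/")[0]


@dataclass(frozen=True)
class Marketplace:
    repo: Repo
    added_on: date
    personal_owner: bool = False
    on_gitlab: bool = False


def can_be_private(source: Repo, source_type: str, market: Marketplace,
                   ghe_host: Optional[str] = None, ghe_app_installed: bool = False) -> bool:
    """Return True if a private source matches one of the three cases (hypothetical model)."""
    # Case 1. Assumption: the marketplace is also on github.com.
    if source.host == market.repo.host == "github.com" and source.namespace == market.repo.namespace:
        if market.personal_owner and market.added_on >= PERSONAL_ACCOUNT_CUTOFF:
            return source == market.repo
        return True
    # Case 2: the GitHub Enterprise host, with the App installed on the source repository.
    if ghe_host is not None and source.host == ghe_host:
        return ghe_app_installed
    # Case 3: a url or git-subdir source on the same GitLab host.
    if market.on_gitlab and source.host == market.repo.host and source_type in {"url", "git-subdir"}:
        return source.host != "gitlab.com" or source.namespace == market.repo.namespace
    return False


market = Marketplace(Repo("github.com", "acme-corp/claude-plugins"), date(2026, 1, 5))
print(can_be_private(Repo("github.com", "acme-corp/tools"), "github", market))   # True
print(can_be_private(Repo("github.com", "other-org/tools"), "github", market))   # False
```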

If your plugin code lives in a private repository that doesn't meet the criteria above, copy those plugin folders into the marketplace repository and change each plugin's source to a relative path (a git subtree or a CI step that vendors the files works well).
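
A CI step that vendors the files might look like this minimal sketch. It assumes the private repository is already checked out locally, that vendored plugins go in a plugins folder at the repository root, and that marketplace.json has a top-level "plugins" list. The function name vendor_plugin is hypothetical.

```python
import json
import shutil
from pathlib import Path


def vendor_plugin(checkout: Path, repo_root: Path, manifest_path: Path, name: str) -> None:
    """Copy a plugin into the marketplace repository and point its entry at the copy."""
    manifest = json.loads(manifest_path.read_text(encoding="utf-8"))
    # Assumption: entries live in a top-level "plugins" list.
    entry = next((p for p in manifest["plugins"] if p["name"] == name), None)
    if entry is None:
        raise KeyError(f"{name} is not listed in {manifest_path}")

    # Replace any earlier copy so files deleted upstream don't linger.
    destination = repo_root / "plugins" / name
    if destination.exists():
        shutil.rmtree(destination)
    shutil.copytree(checkout, destination, ignore=shutil.ignore_patterns(".git"))

    entry["source"] = f"./plugins/{name}"
    manifest_path.write_text(json.dumps(manifest, indent=2) + "\n", encoding="utf-8")
```

Commit both the copied folder and the updated marketplace.json so the relative path resolves on the next sync.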

For details on plugin structure and formatting, see the plugin manifest reference.

Connect the repository

  1. Make sure both Cowork and Skills are enabled for your organization.

  2. Go to Organization settings > Plugins & skills and click the “Marketplaces” tab.

  3. Click “Add plugins,” then select “Sync from GitHub.”

  4. Enter the repository in owner/repo format (for example, acme-corp/claude-plugins).

Your personal GitHub token is verified to confirm you have access, then Cowork uses its GitHub App installation token for sync operations.

Can't see your repo? Make sure the Claude GitHub App is installed in that repository.

How syncing works

An initial sync runs automatically when you connect a repository. In the GitHub creation flow, you can also turn off "Sync automatically," which is on by default. With it on, a sync runs when a pull request is merged into the branch the marketplace follows, or when someone pushes to that branch directly.

The person turning automatic sync on or off must have admin-level access to that repository on GitHub. This is checked through their personal GitHub connection, which is separate from the Claude GitHub App installation. Without admin access, the page shows "Cannot access repository. Ensure the repository exists and the Claude GitHub App is installed," even when the App is installed correctly and manual updates work.

The Claude GitHub App's Webhooks (Read & Write) permission must also be approved on the installation. On installations created before this permission was introduced, GitHub shows a "Claude is requesting updated permissions" prompt that a repository or organization admin needs to approve.

Once enabled, automatic sync for a GitHub repository runs whenever a pull request is merged into the repository's default branch, with or without a plugin version bump. A direct push to the default branch also triggers a sync once the repository's webhook is set up. If the marketplace still offers "Configure webhook," the webhook isn't set up yet. Changes pushed to other branches don't trigger a sync. You can always trigger a sync manually by clicking "Re-sync" on the marketplace.
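
These trigger rules can be summarized in a short sketch. It models the behavior described above rather than the service's code, and the event names and parameters are hypothetical.

```python
def triggers_sync(event: str, branch: str, default_branch: str,
                  auto_sync: bool, webhook_ready: bool) -> bool:
    """Decide whether an event starts a sync (hypothetical model).

    event is one of "manual", "merged_pr", or "push".
    """
    if event == "manual":
        return True  # A manual sync is always available.
    if not auto_sync or branch != default_branch:
        return False  # Other branches never trigger a sync.
    if event == "merged_pr":
        return True  # No plugin version bump is needed.
    # A direct push counts only once the webhook is set up.
    return event == "push" and webhook_ready


print(triggers_sync("push", "main", "main", auto_sync=True, webhook_ready=False))  # False
```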

During a sync, Cowork compares the latest commit in your repo against the last-synced commit. If nothing has changed, the sync is skipped. If there are changes, Cowork reads the manifest, validates each plugin, and updates the plugins in the marketplace to match the current state of the repo. Syncs can take up to 30 minutes depending on the number of plugins.

Important: If a sync fails, members keep the last synced version of each plugin. Check the failure message, fix the repo, and re-sync.
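
The commit comparison and failure behavior can be sketched as follows. This is a simplified model with hypothetical names. It covers the content error case, where one or more incorrectly formatted plugins make the sync fail. Some source errors skip only the affected plugin (see Troubleshooting).

```python
from dataclasses import dataclass, field
from typing import Callable, Dict, Optional


@dataclass
class MarketplaceState:
    last_commit: Optional[str] = None
    plugins: Dict[str, str] = field(default_factory=dict)  # name -> version


def sync(state: MarketplaceState, latest_commit: str,
         manifest: Dict[str, str], is_valid: Callable[[str], bool]) -> str:
    """Run one simplified sync and report the outcome (hypothetical model)."""
    if latest_commit == state.last_commit:
        return "skipped"  # Nothing changed since the last sync.
    # Content error case: one or more plugins are formatted incorrectly.
    if not all(is_valid(name) for name in manifest):
        return "failed"  # State is untouched, so members keep the last synced versions.
    state.plugins = dict(manifest)
    state.last_commit = latest_commit
    return "updated"


state = MarketplaceState()
print(sync(state, "abc123", {"legal": "1.0"}, lambda name: True))   # updated
print(sync(state, "abc123", {"legal": "1.0"}, lambda name: True))   # skipped
print(sync(state, "def456", {"legal": "2.0"}, lambda name: False))  # failed
```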

Set up a GitLab-synced marketplace

You can sync an organization marketplace from a repository on gitlab.com or on a self-managed GitLab instance. For supported plugin source types and which sources can be private, see Prepare your repository above.

GitLab support is in beta and applies to plugin marketplace sync only. Claude Code cloud sessions don't support GitLab repositories yet.

Before you start

  • Role. You need the Owner or Primary Owner role to add a GitLab configuration.

  • Project visibility. On gitlab.com, the marketplace project must be private or internal. On a self-managed instance, any visibility works.

  • Access token. Create a GitLab access token for Claude to read the marketplace project and any plugin source projects on the same host. Personal, group, and project access tokens all work. The token's user needs at least the Reporter role on those projects.

    • Legacy (scoped) token: at least the read_api scope.

    • Fine-grained personal access token: the Project: Read, Branch: Read, and Repository: Read permissions.

    • Optional, for automatic webhook setup (Step 3): the Maintainer role on the marketplace project plus the api scope (legacy) or the Webhook: Create and Delete permission (fine-grained). Without these, you add the webhook by hand once (Step 4).

  • Self-managed instances only.

    • The instance's hostname must resolve to a public IP address, and the instance must accept HTTPS connections from Anthropic's outbound IP addresses.

    • If a private certificate authority issued its TLS certificate, have the CA certificate (PEM) ready.

    • Webhook deliveries for automatic sync come from your instance to api.anthropic.com, so the instance must be able to make outbound HTTPS requests to that host.
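
For a self-managed instance, you can check the DNS and certificate requirements above before adding the configuration. This is a minimal sketch using only the Python standard library, assuming HTTPS on port 443. The function names are hypothetical, and a pass doesn't prove your firewall allows Anthropic's outbound IP addresses.

```python
import ipaddress
import socket
import ssl
from typing import List, Optional


def all_public(addresses: List[str]) -> bool:
    """Return True if there is at least one address and every address is globally routable."""
    return bool(addresses) and all(ipaddress.ip_address(a).is_global for a in addresses)


def preflight(hostname: str, ca_file: Optional[str] = None) -> None:
    """Raise an error if DNS or TLS doesn't meet the requirements (hypothetical helper)."""
    # Assumption: the instance serves HTTPS on port 443.
    infos = socket.getaddrinfo(hostname, 443, proto=socket.IPPROTO_TCP)
    addresses = sorted({info[4][0] for info in infos})
    if not all_public(addresses):
        raise RuntimeError(f"{hostname} resolves to a non-public address: {addresses}")

    # With ca_file set, the certificate is verified against that PEM file.
    context = ssl.create_default_context(cafile=ca_file)
    with socket.create_connection((hostname, 443), timeout=10) as sock:
        with context.wrap_socket(sock, server_hostname=hostname):
            pass  # The handshake succeeded.


# Example call (needs network access; the PEM path is hypothetical):
# preflight("gitlab.example.com", ca_file="company-ca.pem")
```

Run it from outside your corporate network, since internal DNS may return a private address that public resolvers don't.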

Step 1: Add a GitLab configuration

To add a GitLab configuration:

  1. In Organization settings > Git providers, find GitLab and click "Connect." If your organization already has a GitLab instance, click "Add instance."

  2. Enter a display name, the hostname (gitlab.com, or your instance's hostname such as gitlab.example.com), the access token, and, for a self-managed instance with a private CA, the CA certificate.

  3. Click "Add configuration." Claude runs a connection test right away and shows the results in a GitLab connection test dialog.

  4. (Optional) To check that the token can read your marketplace project, enter its path (for example, platform/claude-plugins) under Project path and click "Test sync access."

You can re-run the test at any time by selecting "Test connection" from the configuration's menu. The hostname can't be edited later. If it changes, delete the configuration and add a new one.
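
To check a token independently of Claude, you can call GitLab's REST API for the project. This is a minimal sketch that assumes the standard /api/v4 path on your host. It confirms only that the token can read the project record, not every permission the sync needs. The function names and the GITLAB_TOKEN variable are hypothetical.

```python
from urllib.error import HTTPError
from urllib.parse import quote
from urllib.request import Request, urlopen


def project_request(host: str, project_path: str, token: str) -> Request:
    """Build a GET request for one project (hypothetical helper)."""
    # GitLab expects the slashes in a project path to be URL-encoded.
    encoded = quote(project_path, safe="")
    return Request(f"https://{host}/api/v4/projects/{encoded}",
                   headers={"PRIVATE-TOKEN": token})


def token_can_read(host: str, project_path: str, token: str) -> bool:
    """Return True if GitLab answers with HTTP 200 for the project."""
    try:
        with urlopen(project_request(host, project_path, token), timeout=10) as response:
            return response.status == 200
    except HTTPError:
        return False  # For example 401, 403, or 404.


# Example call (needs network access and "import os"; GITLAB_TOKEN is hypothetical):
# token_can_read("gitlab.example.com", "platform/claude-plugins", os.environ["GITLAB_TOKEN"])
```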

Step 2: Add the marketplace

To add the marketplace:

  1. Go to Organization settings > Plugins & skills and click the "Marketplaces" tab.

  2. Click "Add," then select "Sync from GitLab."

  3. In GitLab repository URL, enter the project's HTTPS URL, for example https://gitlab.example.com/platform/claude-plugins. Projects in nested subgroups work.

  4. Leave Sync automatically on if you want pushes to trigger a sync (see Step 3).

  5. Choose the Default access for the plugins the marketplace contains.

  6. Click "Create."

Claude reads the project's default branch and validates the marketplace file before creating the marketplace, which is named after the project path.

Step 3: Automatic sync

With Sync automatically on, every push to the project's default branch triggers a sync through a webhook on the GitLab project. If your token can manage webhooks (see Before you start), Claude creates the webhook for you and there's nothing else to do.

You can turn Sync automatically on or off later from the marketplace's menu. Turning it on sets up the webhook the same way.

Step 4: If Claude can't create the webhook

If the token can't manage webhooks, Claude shows a "Finish webhook setup in GitLab" message with a Webhook URL and a token. The token is shown only once, so finish this step before closing the message.

  1. In your GitLab project, open Settings > Webhooks and add a new webhook with the URL from the message.

  2. Paste the token into the field that matches the token type in the message.

    1. If the message shows a Secret token, paste it into GitLab's Secret token field.

    2. If the message shows a Signing token (gitlab.com and self-managed versions 19.1 or later), select "Generate signing token" in GitLab and replace the generated value with the one from Claude.

  3. Enable Push events and save.

  4. (Optional) Use Test > Push events on the new webhook in GitLab and confirm it reports HTTP 200.
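
A project Maintainer could also create the same webhook through GitLab's project webhooks API instead of the UI. This minimal sketch covers only the Secret token case, not the Signing token case, and assumes the Maintainer's own token has the api scope. The function name and placeholder values are hypothetical. Use the Webhook URL and token from Claude's message.

```python
import json
from urllib.parse import quote
from urllib.request import Request


def webhook_request(host: str, project_path: str, api_token: str,
                    hook_url: str, secret_token: str) -> Request:
    """Build a POST request that adds a push webhook (hypothetical helper)."""
    body = {
        "url": hook_url,        # Webhook URL from Claude's message
        "token": secret_token,  # Secret token from Claude's message
        "push_events": True,    # Same as enabling Push events in the UI
    }
    return Request(
        f"https://{host}/api/v4/projects/{quote(project_path, safe='')}/hooks",
        data=json.dumps(body).encode("utf-8"),
        headers={"PRIVATE-TOKEN": api_token, "Content-Type": "application/json"},
        method="POST",
    )


# Placeholder values only. Send the request with urllib.request.urlopen(request).
request = webhook_request("gitlab.example.com", "platform/claude-plugins",
                          "MAINTAINER_TOKEN", "https://example.invalid/hook", "SECRET_FROM_CLAUDE")
```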

If you lose the token, open Configure webhook from the marketplace's menu, click "Remove webhook," then "Enable webhook" to get a new one. The old token will stop working.

Choose between manual upload and repository sync

| Scenario                                             | Recommended approach  |
|------------------------------------------------------|-----------------------|
| Plugins are maintained in version control with CI/CD | GitHub or GitLab sync |
| Multiple developers collaborate on plugins           | GitHub or GitLab sync |
| You want automatic update propagation                | GitHub or GitLab sync |
| Quick prototyping or one-off tools                   | Manual upload         |
| Plugins built by non-engineering teams               | Manual upload         |
| Environments without GitHub or GitLab access         | Manual upload         |
| Testing a plugin before adding it to a synced repo   | Manual upload         |


Control plugin distribution

Once your marketplace has plugins, you control how they're distributed using installation preferences. For each plugin, you can set one of four options:

| Preference | What it does | What members see |
|---|---|---|
| Installed by default | Pre-installs the plugin for all org members | The plugin appears in their list without any action. Members can turn it off if they choose. |
| Available to install | Listed on the Discover tab | Users see it on the Discover tab and can add it themselves. |
| Not available | Hidden entirely | Users can't see or add the plugin. Useful for staging or deprecating plugins. |
| Required | Pre-installs the plugin for all org members without the option to remove it | The plugin appears in their list without any action, marked "This plugin is required by your organization." Users can't turn it off or remove it. It also stays on in Claude Code sessions that sync the member's account plugins. |

These settings apply to the whole plugin, not to one version. When you change a plugin from "Not available" to another setting, or give more groups access, the members who gain access can also open its earlier versions, including versions added while it was hidden.

Important: Plugins set to "Installed by default" or "Required" also install in Claude Code for users who sign in with their Claude account. In Claude Code, the plugin's hooks, sub-agents, and MCP servers run on the user's computer, and a "Required" plugin can't be disabled there. Review a plugin's hooks before you set it to "Required." Learn more about synced plugins in the Claude Code docs.

Set preferences

  1. In Organization settings > Plugins & skills, click the “Inventory” tab.

  2. Find the plugin and click the menu button at the end of its row.

  3. Click “Default access,” then select an option under Install.

  4. Changes take effect on each member's next session or plugin refresh.

What members experience

Members browse available plugins on the Discover tab in Customize > Plugins. Plugins you set to "Installed by default" or "Required" appear in their list automatically. Plugins you set to "Available to install" show up on Discover for members to add themselves.

Members can't edit organization-managed plugins, which prevents conflicting changes to shared tooling.


Customize plugin access by group

Enterprise admins can override a plugin's organization-wide installation preference for specific groups. For example, you can auto-install a plugin for the Engineering group, make it available for Legal to install on their own, and hide it from everyone else.

Group-level plugin access is available on Enterprise plans. You set it on the same Organization settings > Plugins & skills page, which requires an Owner or a custom role that includes managing the organization's libraries.

How group overrides work

Each plugin in your marketplace has an organization-wide installation preference (Installed by default, Available to install, Required, or Not available). By default, every group inherits that organization-wide setting.

When you set a group-level override for a plugin, it replaces the org-wide setting for members of that group. The resolution order is: group setting, then org-wide setting, then marketplace default.

Set plugin access for a group

  1. In Organization settings > Plugins & skills, click the “Inventory” tab.

  2. Find the plugin you want to customize and click the menu button at the end of its row.

  3. Click “Group access…”.

  4. Click “Add groups” next to Install targeting.

  5. Select the group and choose one of the installation preferences listed above.

Both manually created groups and SCIM-provisioned groups from your identity provider appear in the group picker and work the same way.

What happens when a member is in multiple groups

If a member belongs to two or more groups with different settings for the same plugin, the most permissive setting applies. The order from most to least permissive is: Required > Installed by default > Available to install > Not available.

For example, if Group A sets a plugin to "Not available" and Group B sets it to "Installed by default," a member in both groups gets the plugin installed by default.
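
Putting the resolution order and the multi-group rule together, the outcome for one member can be sketched like this. It's a model of the rules in this article with hypothetical names, and it assumes only groups with an explicit override are compared.

```python
from typing import Dict, List, Optional

# Least to most permissive.
ORDER = ["Not available", "Available to install", "Installed by default", "Required"]


def effective_access(member_groups: List[str], overrides: Dict[str, str],
                     org_setting: Optional[str], marketplace_default: str) -> str:
    """Resolve one member's access to one plugin (hypothetical model)."""
    # Assumption: groups without an override don't take part in the comparison.
    group_settings = [overrides[g] for g in member_groups if g in overrides]
    if group_settings:
        return max(group_settings, key=ORDER.index)  # The most permissive setting wins.
    if org_setting is not None:
        return org_setting
    return marketplace_default


overrides = {"Group A": "Not available", "Group B": "Installed by default"}
print(effective_access(["Group A", "Group B"], overrides, "Available to install", "Not available"))
# Installed by default
```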

Note: This differs from how group spend limits resolve. Spend limits apply either the highest or lowest group value, depending on your "When members have more than one limit" setting (previously "Member limit from groups"). Plugin access applies the most permissive value, because groups here are meant to enable access for teams that need a tool, not to act as a security boundary. If you need to hard-block a plugin, set its org-wide preference to "Not available" and grant access only to the groups that should have it.

What happens when a group is deleted

If a group is removed (for example, deleted from your identity provider), its overrides are removed from every plugin. People who were in the group go back to the org-wide setting, unless another of their groups has its own.

Do group settings persist across marketplace re-syncs?

Yes. Group-level overrides persist when you re-sync a GitHub- or GitLab-connected marketplace. They're kept even when a sync removes the plugin, and they apply again if a plugin with the same name is later added to that marketplace.


Restrict which marketplaces users can add

An Owner or Primary Owner can limit which plugin marketplaces people in your organization can add, using an allow list, a block list, or both. You set these lists in Claude Code managed settings, but they also apply in Claude and Claude Cowork.

To set an allow list or block list:

  1. In Organization settings, find Managed settings.

  2. Click “Manage.”

  3. Add strictKnownMarketplaces (an allow list), blockedMarketplaces (a block list), or both to the JSON.

  4. Click “Add settings” or “Update settings.”

Enter your GitHub organization name exactly as GitHub shows it, because allow list matching is case-sensitive. If a source is on both lists, it’s blocked.
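
This minimal sketch shows one way the two lists might look and how they combine. The key names come from the steps above. The entry shape (a "source" type plus a "repo") is an assumption to confirm against the Claude Code docs, the legacy-plugins repository is hypothetical, and is_permitted only models exact matches.

```python
import json

# Assumption: each entry is {"source": <type>, "repo": <owner/repo>}.
managed_settings = {
    "strictKnownMarketplaces": [
        {"source": "github", "repo": "acme-corp/claude-plugins"},
    ],
    "blockedMarketplaces": [
        {"source": "github", "repo": "acme-corp/legacy-plugins"},  # hypothetical
    ],
}


def is_permitted(source: dict, settings: dict) -> bool:
    """Model the list check with exact, case-sensitive matching (hypothetical helper)."""
    if source in settings.get("blockedMarketplaces", []):
        return False  # The block list wins, even if the source is also allowed.
    allow_list = settings.get("strictKnownMarketplaces")
    # Assumption: with no allow list set, anything not blocked is permitted.
    return allow_list is None or source in allow_list


print(json.dumps(managed_settings, indent=2))
print(is_permitted({"source": "github", "repo": "Acme-Corp/claude-plugins"}, managed_settings))  # False
```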

Once the lists are set, Claude checks them whenever someone in your organization adds a marketplace from a Git repository in Claude, Claude Desktop, or Cowork. This covers marketplaces users add for themselves in Customize and marketplaces added for the whole organization in Organization settings > Plugins & skills. Claude refuses any repository the lists don’t permit, except Anthropic-built marketplaces.

Keep in mind:

  • Set the lists in Organization settings. A managed-settings.json file or MDM policy deployed to computers applies only to Claude Code on those computers.

  • Existing marketplaces aren’t re-checked. Marketplaces added before you set the lists stay until someone removes them.

  • Uploaded plugins aren’t checked. To stop users from uploading plugin files, turn off User-created skills in Organization settings > Plugins & skills on the “Policy” tab.

For every source type the lists accept, see Restrict what users can install in the Claude Code docs.


Update and remove plugins

Manual marketplaces

To update a plugin, upload a new ZIP file with the same plugin name. It's saved as a new version. Members get it automatically, unless it hasn't passed your organization's security scan or someone already chose a specific version. The plugin name is the unique identifier, so uploading a plugin named "legal" always updates the existing "legal" plugin.

Important: Uploading a new version doesn't delete the earlier ones. Members who can see the plugin can still open them and read their files. To take something out of every version, see Remove a file or sensitive information from all versions.

To change which version members get, open the plugin's version history and select "Revert to this version" or "Make this the current version." Neither one deletes anything, and you can't delete a single version. After you revert, members stay on the earlier version until you make another one current, even if you upload a new version.
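
The interaction between uploads and reverts can be sketched as a small model. The class and method names are hypothetical. It leaves out security scanning and assumes that once a version is chosen, it stays current until another one is chosen.

```python
from typing import List, Optional


class PluginHistory:
    """Hypothetical model of one plugin's version history."""

    def __init__(self) -> None:
        self.versions: List[str] = []
        self.chosen: Optional[str] = None

    def upload(self, version: str) -> None:
        self.versions.append(version)  # Earlier versions are never removed.

    def make_current(self, version: str) -> None:
        """Covers both reverting and making a version current."""
        if version not in self.versions:
            raise ValueError(f"unknown version: {version}")
        self.chosen = version

    def current(self) -> str:
        # Assumption: a chosen version wins over newer uploads until another is chosen.
        return self.chosen if self.chosen is not None else self.versions[-1]


history = PluginHistory()
history.upload("v1")
history.upload("v2")
history.make_current("v1")  # Revert.
history.upload("v3")
print(history.current())  # v1
```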

To remove a plugin, delete it from your marketplace in Organization settings > Plugins & skills under the “Inventory” tab.

GitHub-synced marketplaces

Push your changes to the connected repository. Then go to Organization settings > Plugins & skills, click the “Marketplaces” tab, find your marketplace, and click "Update" to trigger a sync. Each sync updates the plugins to match the current state of the repo. A changed plugin is saved as a new version, and earlier versions stay in its version history.

If an owner has enabled "Sync automatically" for the marketplace, a sync also runs whenever a pull request is merged into the repository's default branch, and on a direct push to that branch once the repository's webhook is set up.

For GitLab-synced marketplaces, see Set up a GitLab-synced marketplace.

To remove a plugin, remove its entry from marketplace.json and trigger a sync. If it's the only plugin in the marketplace, the sync removes nothing. See Remove a file or sensitive information from all versions.

Remove a file or sensitive information from all versions

Uploading a fix or reverting doesn't remove a file, because every version is kept. To remove it, delete the plugin and add it again. If the file contained a password or key, change that credential first, since people may already have a copy.

To replace a plugin in a manual marketplace:

  1. In Organization settings > Plugins & skills, delete the plugin from the "Inventory" tab.

  2. Upload the fixed plugin.

  3. Set its access again. Until you do, it uses the marketplace's default access.

To replace a plugin in a synced marketplace:

  1. Remove the plugin's entry from marketplace.json and sync.

  2. Check that it's gone from the "Inventory" tab.

  3. Add the fixed plugin back and sync again.

If it's the only plugin in the marketplace, select "Delete source" instead, then connect the fixed repository and set access again.
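
For a synced marketplace, the removal step can be scripted with a guard for the single-plugin case. This is a minimal sketch, assuming marketplace.json has a top-level "plugins" list. The function name remove_entry and the sample entries are hypothetical.

```python
def remove_entry(manifest: dict, name: str) -> dict:
    """Return a copy of the manifest without the named plugin (hypothetical helper)."""
    # Assumption: entries live in a top-level "plugins" list.
    remaining = [p for p in manifest["plugins"] if p["name"] != name]
    if len(remaining) == len(manifest["plugins"]):
        raise KeyError(f"{name} is not in the manifest")
    if not remaining:
        # A sync removes nothing when this is the only plugin.
        raise ValueError('Only plugin in the marketplace: use "Delete source" instead')
    return {**manifest, "plugins": remaining}


manifest = {"plugins": [{"name": "legal"}, {"name": "deployment-tools"}]}
print(remove_entry(manifest, "legal"))  # {'plugins': [{'name': 'deployment-tools'}]}
```

Removing the entry doesn't rewrite Git history, so the file may still exist in earlier commits of the repository.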

If you can't delete it yet, set it to "Not available" for everyone, including groups with their own setting. This hides it from members but doesn't delete anything.


Limits

| Limit | Value | Notes |
|---|---|---|
| Max plugin ZIP size (upload) | 200 MB | Enforced both client-side and server-side |
| Max plugins per marketplace (manual) | 1000 | Per marketplace |
| Max plugins per marketplace (GitHub or GitLab sync) | 1000 | Per marketplace |
| Max plugin name length | 64 characters | Must use lowercase words separated by hyphens |
| Sync timeout | 30 minutes | Per sync operation |
| Synced repository visibility | Private or internal only on github.com and gitlab.com | Hosted on github.com, GitHub Enterprise Server, gitlab.com, or a self-managed GitLab instance. GitLab hosts (including gitlab.com) require a GitLab configuration in Organization settings > Git providers. Public repos on github.com and gitlab.com aren't supported. |


Naming rules

Plugin names must use lowercase words separated by hyphens (for example, deployment-tools, not Deployment Tools). The following marketplace names are reserved and can't be used:

  • claude-code-marketplace

  • claude-code-plugins

  • claude-plugins-official

  • anthropic-marketplace

  • anthropic-plugins

  • agent-skills

  • life-sciences

Names that impersonate official Anthropic marketplaces are also blocked.
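
These rules, plus the 64-character limit from the Limits section, can be checked before you upload or sync. This is a minimal sketch with hypothetical function names. It assumes digits are allowed within words, and it doesn't try to detect impersonating names.

```python
import re

# Assumption: digits are allowed inside words.
PLUGIN_NAME = re.compile(r"[a-z0-9]+(-[a-z0-9]+)*")
MAX_PLUGIN_NAME_LENGTH = 64

RESERVED_MARKETPLACE_NAMES = {
    "claude-code-marketplace", "claude-code-plugins", "claude-plugins-official",
    "anthropic-marketplace", "anthropic-plugins", "agent-skills", "life-sciences",
}


def valid_plugin_name(name: str) -> bool:
    """Lowercase words separated by single hyphens, within the length limit."""
    return len(name) <= MAX_PLUGIN_NAME_LENGTH and PLUGIN_NAME.fullmatch(name) is not None


def reserved_marketplace_name(name: str) -> bool:
    """Check only the reserved list above."""
    return name in RESERVED_MARKETPLACE_NAMES


print(valid_plugin_name("deployment-tools"))  # True
print(valid_plugin_name("Deployment Tools"))  # False
```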

Note: Plugin authors can set a displayName so a plugin shows a readable name in the catalog instead of its slug. If an author doesn't set one, the plugin shows its slug (for example, deployment-tools).


Troubleshooting

Upload rejected

Common causes: the file exceeds 200 MB, it isn't a valid ZIP file, or the marketplace has reached the 1000-plugin limit. Check the file size and format, and remove unused plugins if you're at capacity. If skill and plugin scanning is on, a plugin can also be rejected because it was flagged for malicious content. Review the reason, fix the issue, and upload the plugin again.

Plugin not appearing for members

Check the plugin's installation preference in your marketplace settings. If it's set to Not available, members won't see it. Also confirm that Cowork and Skills are both enabled for your organization.

Updated plugin not reflecting for members

Changes take effect on each member's next session or plugin refresh. In Claude Code, users get the change the next time they start Claude Code. If the update still isn't showing, confirm the upload succeeded by checking the plugin version in your marketplace.

GitHub sync fails with a content error

One or more plugins in your repo are likely formatted incorrectly. Fix the formatting issue, push the update to GitHub, and trigger the sync again. For plugin structure requirements, see the plugin manifest reference.

Sync fails with "External plugin source type is not supported. Supported types: git-subdir, github, url" or plugins are skipped with "Repository not found on gitlab.com. Check the URL and make sure the repository is public."

One or more plugin entries in your marketplace.json either use an unsupported source type (such as npm, archive, or command) or point outside the connected repository (a github, url, or git-subdir source) to something organization sync can't fetch. A private source only works in three cases: a github.com repository that shares your marketplace repository's owner, a repository on your organization's GitHub Enterprise host with your GitHub Enterprise App installed on it, or a url or git-subdir source on the same GitLab host as your marketplace repository (on gitlab.com, also under the same top-level group or user namespace). If your marketplace is on a personal GitHub account and was added on or after December 10, 2026, a private github.com source must also be in the marketplace repository itself. Otherwise, the plugin is skipped with an error that begins "This plugin is in a private repository of a personal GitHub account."

For any other private source, move the plugin folders into the marketplace repository and change each entry's source to a relative path (for example, "./plugins/my-plugin"), then push and re-sync. Alternatively, upload the affected plugins individually: in Organization settings > Plugins & skills, click “Add,” select “Upload a plugin,” then select "Add to an existing marketplace." Plugins uploaded through a member's own Customize menu are installed only for that member and aren't distributed to your organization, although members can share plugins with specific colleagues or groups if sharing is turned on.

Can't see a GitHub repo when connecting

Make sure the Claude GitHub App is installed in that repository. Your personal GitHub token is checked first to confirm access, but the sync itself uses the GitHub App installation token.

"Cannot access repository" when turning on "Sync automatically"

If manual updates work but turning on "Sync automatically" shows "Cannot access repository. Ensure the repository exists and the Claude GitHub App is installed," there are two likely causes:

  • You don't have admin access to the repository. Turning on automatic sync creates a webhook, which requires admin-level access to the repo through your personal GitHub connection. Ask a repository admin to enable the toggle, or have your GitHub access upgraded.

  • The Claude GitHub App's Webhooks permission hasn't been approved. On older installations, GitHub shows a "Claude is requesting updated permissions" prompt. A repository or organization admin needs to approve the Webhooks (Read & Write) permission on the installation.

"No GitLab instance is configured for your organization yet. Add one in Organization settings > Git providers, then come back here" when adding a marketplace

If you see this message when adding a GitLab-synced marketplace, make sure you’ve added the GitLab configuration first. See Step 1: Add a GitLab configuration under Set up a GitLab-synced marketplace.

"This URL isn’t on a configured GitLab instance"

Make sure the URL's hostname matches a configured GitLab hostname exactly.

Adding a gitlab.com project fails with "Failed to create marketplace. Try again."

Check that the project's visibility is private or internal. Public gitlab.com projects can't be used as organization marketplaces.

The connection test fails at Reach host (for example "The hostname couldn’t be resolved," "The connection was refused," or "GitLab didn’t respond in time"), or adding a marketplace on a self-managed instance fails with a generic error

Confirm the instance is reachable from the public internet over HTTPS and that Anthropic's outbound IP addresses are allowed through your firewall. "A secure connection couldn’t be established" usually means the CA certificate is missing or wrong.

Errors that start with "Authentication to … failed" or "Access denied"

The token is expired, revoked, or missing a scope or role listed in the Before you start section under Set up a GitLab-synced marketplace. Create a new token and paste it into the configuration (Edit > Access token).
