Use plugins in Claude

Plugins are available on all plans.

Plugins customize how Claude works for your role, team, and company. Each plugin bundles skills, connectors, and sub-agents into a single package, so you get a ready-to-go setup from your first conversation instead of configuring each piece yourself.

For a full reference on what each part of a plugin does in chat, Cowork, and Claude Code, see Plugins in the Claude docs.

Where you can use plugins

You can add and use plugins in chat on the web, the Chat tab in Claude Desktop, and Claude Cowork. Plugins you add are saved to your account, so they’re also available in Claude Code in your terminal when you sign in with the same account. The skills and commands bundled in a plugin work in all of these places. Hooks and sub-agents run in Cowork and Claude Code, not in chat, so they appear grayed out in chat.
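
The same rules can be written as a lookup table. This is a minimal sketch of the paragraph above, not how Claude checks availability, and the surface labels, component labels, and function name are hypothetical.

```python
# Hypothetical labels: each plugin component maps to the surfaces where it runs.
SUPPORT = {
    "skill": {"chat", "cowork", "claude_code"},
    "command": {"chat", "cowork", "claude_code"},
    "hook": {"cowork", "claude_code"},
    "sub_agent": {"cowork", "claude_code"},
}


def unavailable(components: list[str], surface: str) -> list[str]:
    """Return the components that don't run on the given surface, sorted."""
    return sorted(c for c in components if surface not in SUPPORT[c])


print(unavailable(["skill", "hook", "sub_agent"], "chat"))  # ['hook', 'sub_agent']
print(unavailable(["skill", "hook", "sub_agent"], "cowork"))  # []
```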

Plugins can also bundle connectors, so the services a workflow needs are set up without you connecting each one. Claude connects to many services, including Google Drive, Gmail, Slack, and DocuSign.

Note: In Cowork, connectors reach external services through Anthropic's cloud, not through your local network. A custom connector must point to a server that's reachable over the public internet from Anthropic's IP ranges. If your organization's servers are behind a firewall or on a private network, see Network requirements for custom connectors.
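
A quick first check is whether your connector's hostname resolves to public addresses at all. This is a minimal sketch using Python's standard library, assuming the server listens on port 443. The function names and the example hostname are hypothetical.

```python
import ipaddress
import socket


def resolve(hostname: str) -> list[str]:
    """Return the unique IP addresses for a hostname (assumes port 443)."""
    infos = socket.getaddrinfo(hostname, 443, proto=socket.IPPROTO_TCP)
    return sorted({info[4][0] for info in infos})


def looks_public(addresses: list[str]) -> bool:
    """Return True only if every address is globally routable."""
    return bool(addresses) and all(
        ipaddress.ip_address(address).is_global for address in addresses
    )


print(looks_public(["10.0.0.5"]))  # False
print(looks_public(["8.8.8.8"]))  # True

# To check a real server (the hostname here is a hypothetical placeholder):
# looks_public(resolve("mcp.example.com"))
```

A True result doesn't prove the connector will work, because a firewall can still block Anthropic's IP ranges. Your internal DNS may also return different addresses than public DNS does, so run the check from outside your network if you can.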

Use plugins in Claude Code

Plugins you've installed, and plugins your organization has distributed to you, sync to Claude Code when you sign in with your Claude account. Syncing requires Claude Code v2.1.273 or later.

  • Plugins sync once each time Claude Code starts.

  • If you signed in on an older version and then updated, sync starts within a few hours, or right away if you run /login again.

  • In Claude Code, a plugin runs in full on your computer, including its skills, sub-agents, hooks, and MCP servers.

  • The sync is one-way. It reads from your Claude account and never changes anything in it.

  • Plugins don't sync when Claude Code is signed in with an API key or runs on a cloud provider such as Amazon Bedrock.
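
If your plugins aren't showing up, it can help to see these conditions as one check. This is a minimal sketch of the version and sign-in rules above, assuming plain numeric version strings. The function names and the auth labels are hypothetical.

```python
MIN_VERSION = (2, 1, 273)


def parse_version(text: str) -> tuple[int, ...]:
    """Turn 'v2.1.273' into (2, 1, 273). Assumes numeric parts only."""
    return tuple(int(part) for part in text.lstrip("v").split("."))


def plugins_sync(version: str, auth: str, cloud_provider: bool = False) -> bool:
    """Hypothetical check. auth is 'claude_account' or 'api_key'."""
    return (
        parse_version(version) >= MIN_VERSION
        and auth == "claude_account"
        and not cloud_provider
    )


print(plugins_sync("v2.1.273", "claude_account"))  # True
print(plugins_sync("v2.1.99", "claude_account"))  # False
print(plugins_sync("v2.1.273", "api_key"))  # False
```

The versions are compared as numbers because a text comparison would rank 2.1.99 above 2.1.273.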

To stop plugins from syncing, set syncClaudeAiPlugins to false in your Claude Code settings. Learn more about synced plugins in the Claude Code docs.
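
You can edit the settings file by hand or script the change. This is a minimal sketch, assuming your settings are a JSON file at ~/.claude/settings.json and that syncClaudeAiPlugins is a top-level key. The function name is hypothetical, so confirm the file location in the Claude Code docs first.

```python
import json
from pathlib import Path


def disable_plugin_sync(settings_path: Path) -> dict:
    """Set syncClaudeAiPlugins to false and keep every other setting."""
    settings = {}
    if settings_path.exists():
        settings = json.loads(settings_path.read_text(encoding="utf-8"))
    # Assumption: the setting is a top-level key in the JSON object.
    settings["syncClaudeAiPlugins"] = False
    settings_path.parent.mkdir(parents=True, exist_ok=True)
    settings_path.write_text(json.dumps(settings, indent=2) + "\n", encoding="utf-8")
    return settings


# Assumed location of user-level settings:
# disable_plugin_sync(Path.home() / ".claude" / "settings.json")
```

Reading the file before writing it keeps your other settings from being overwritten.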


Browse available plugins

Claude includes a growing library of plugins for common knowledge work, including sales, finance, legal, marketing, HR, engineering, design, operations, and data analysis. Each one comes pre-configured with the skills and connectors relevant to that function. Some plugins, like Salesforce in Claude and Intuit QuickBooks in Claude, are built by partners and bundle the partner's own connectors and skills.

We also provide Plugin Create, a plugin that helps you build custom plugins from scratch.

For the full collection of Anthropic-built plugins, visit GitHub.

Note: Plugins may include local MCP servers that run on your computer with the same permissions as any other program you run. A plugin's local MCP server runs in Cowork and Claude Code, not in chat. Only install plugins from sources you trust. If your organization is on an Enterprise plan, your admin may have restricted which plugins you can install, or disabled local MCP servers entirely.
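
If you have a plugin's files, you can list the commands it would launch before you install it. This is a minimal sketch, assuming the plugin declares servers in a .mcp.json file under an mcpServers key, and that local servers have a command field with optional args. The function name and example path are hypothetical.

```python
import json
from pathlib import Path


def local_mcp_commands(plugin_dir: Path) -> dict[str, list[str]]:
    """Map each local server name to the command line it would run."""
    # Assumption: servers are declared in .mcp.json at the plugin root.
    config_path = plugin_dir / ".mcp.json"
    if not config_path.exists():
        return {}
    config = json.loads(config_path.read_text(encoding="utf-8"))
    servers = config.get("mcpServers", {})
    # Assumption: entries with a "command" field start a local process.
    return {
        name: [spec["command"], *spec.get("args", [])]
        for name, spec in servers.items()
        if "command" in spec
    }


# Hypothetical path to an unpacked plugin:
# print(local_mcp_commands(Path("my-plugin")))
```

An empty result doesn't mean a plugin is safe. It may declare servers elsewhere or run code through hooks.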


Install a plugin

  1. In Claude, open the Customize menu in the left sidebar. On the web, you can also go to the Customize page (claude.ai/customize). Customize brings your plugins, skills, and connectors together in one place.

  2. Open the Plugins tab.

  3. Open the Discover tab to see the available options.

  4. Select the plugin you want, then click "Add."

If your message box shows "Chat" and "Cowork" options and you want to use Cowork, open the "Cowork" tab first, then open Customize. In the new Claude experience, open Customize directly.

You can also upload a custom plugin file if you built one yourself. On Team and Enterprise plans, a colleague can share a plugin with you directly instead of sending you the file. See Use a plugin shared with you below. Plugins you add in Claude on the web or in Claude Desktop are saved to your account, not to your computer, so they follow you to chat, Cowork, and Claude Code.

If you're on the Enterprise plan and your organization has skill scanning turned on, plugins are checked for malicious content when they're installed or updated. A plugin with malicious content is blocked, and one that may carry risk shows a caution banner. Learn more about skill and plugin scanning.


Use skills from plugins

Each plugin you add brings skills and commands you can use while working with Claude. Type "/" or click the "+" button to see the available skills from your plugins, in chat and in Cowork. In Cowork, you can also run a plugin's command by typing /plugin-name:command. Click any skill to see its details.
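
The command format has two parts separated by a colon: the plugin name, then the command. This minimal sketch shows that split. The function name and the example command are hypothetical.

```python
import re
from typing import Optional

COMMAND = re.compile(r"/([^:]+):(.+)")


def parse_command(text: str) -> Optional[tuple[str, str]]:
    """Split '/plugin-name:command' into (plugin, command), or return None."""
    match = COMMAND.fullmatch(text.strip())
    return (match.group(1), match.group(2)) if match else None


# "team-notes" and "summarize" are hypothetical names.
print(parse_command("/team-notes:summarize"))  # ('team-notes', 'summarize')
print(parse_command("/summarize"))  # None
```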


Customize a plugin

In Cowork, you can tailor an installed plugin to better fit your workflow:

  1. While viewing an installed plugin, click “Customize” in the upper right corner.

  2. This opens a new Cowork task with a prompt asking Claude to customize the plugin you chose.

  3. Click “Let's go” to start working with Claude to adjust the plugin's Skills and connectors to match how you work.


Build your own plugin

Want to create something from scratch? The "Plugin Create" plugin walks you through the process, and you can start from any Anthropic-built template and modify it. For details on plugin structure and formatting, see the Plugins reference in the Claude Code docs.
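
To get a feel for what a small plugin contains, here is a minimal sketch that writes a starter layout. It assumes a manifest at .claude-plugin/plugin.json and one skill at skills/<name>/SKILL.md with name and description front matter. Check these paths and fields against the Plugins reference. The function name, version, and descriptions are hypothetical placeholders.

```python
import json
from pathlib import Path


def scaffold_plugin(root: Path, name: str, skill: str) -> Path:
    """Create a starter plugin folder with a manifest and one skill."""
    plugin_dir = root / name
    # Assumed layout: the manifest folder and skills folder sit at the plugin root.
    manifest_dir = plugin_dir / ".claude-plugin"
    skill_dir = plugin_dir / "skills" / skill
    manifest_dir.mkdir(parents=True, exist_ok=True)
    skill_dir.mkdir(parents=True, exist_ok=True)

    # Placeholder values: replace them with your own.
    manifest = {"name": name, "version": "0.1.0", "description": "Starter plugin"}
    (manifest_dir / "plugin.json").write_text(
        json.dumps(manifest, indent=2) + "\n", encoding="utf-8"
    )
    (skill_dir / "SKILL.md").write_text(
        f"---\nname: {skill}\ndescription: Say when Claude should use this skill.\n---\n\n"
        "Write the skill's instructions here.\n",
        encoding="utf-8",
    )
    return plugin_dir


# Hypothetical names:
# scaffold_plugin(Path("."), "team-notes", "summarize")
```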


Turn on plugin sharing for your organization

Owners and Primary Owners of Team and Enterprise organizations can turn skill and plugin sharing on or off for members of the organization. Plugin sharing uses the same settings and toggles as skill sharing. Sharing with specific people is on by default for Team plans and for Enterprise organizations that haven't changed this setting. It's off by default for HIPAA-ready organizations. Sharing with groups (Enterprise plans) is off by default.

To enable plugin sharing:

  1. Navigate to Organization settings > Plugins & skills and click the "Policy" tab.

  2. To enable sharing between specific people, toggle on Skill sharing.

  3. To enable sharing with groups, toggle on Share with groups. If you have custom roles, you also need to enable the Share skills with groups capability in the custom role.
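
The defaults and toggles above can be summarized as a small model. This is a sketch for reasoning about the rules, not an API. All class, field, and function names are hypothetical.

```python
from dataclasses import dataclass
from typing import Optional


@dataclass
class Policy:
    """Hypothetical view of the Policy tab."""
    plan: str  # "team" or "enterprise"
    skill_sharing: bool
    share_with_groups: bool


def default_policy(plan: str, hipaa_ready: bool = False) -> Policy:
    """Person sharing starts on unless HIPAA-ready; group sharing starts off."""
    return Policy(plan, skill_sharing=not hipaa_ready, share_with_groups=False)


def can_share_with_group(policy: Policy, role: Optional[set[str]] = None) -> bool:
    """role holds a custom role's capabilities, or None for no custom role."""
    if policy.plan != "enterprise" or not policy.share_with_groups:
        return False
    return role is None or "Share skills with groups" in role


policy = Policy("enterprise", skill_sharing=True, share_with_groups=True)
print(can_share_with_group(policy, role=set()))  # False
print(can_share_with_group(policy, role={"Share skills with groups"}))  # True
```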

To let users publish plugins to the organization library, use the Publishing setting on the same "Policy" tab. Learn more about letting users publish skills and plugins to your organization.


Share a plugin

When plugin sharing is on for your organization, you can share a plugin you uploaded or created in Customize with specific colleagues (Team and Enterprise plans) or with a group (Enterprise plans). The people you share with get your current version, and you can stop sharing at any time. Plugins you added from a marketplace can't be shared.

Note: If you don't see the option to share, check with your organization owner.

To share a plugin:

  1. Navigate to Customize > Plugins.

  2. Find the plugin you uploaded or created.

  3. Click the three-dot menu ("...") next to it, then select "Share."

  4. Choose who to share with:

    1. Specific people: Enter names or emails to share directly. Sharing creates a link that opens the item for anyone it's shared with. The plugin appears in the Shared with you section of each recipient's Plugins tab, grayed out until they enable it, and shows your name as the owner.

    2. A group (Enterprise plans only): Share with a group your organization has already set up. The plugin appears in every group member's Plugins tab under Shared with you, grayed out until they enable it. Requires the Share with groups toggle.

  5. Click "Share."

The plugin appears in each recipient's Shared with you section, labeled with your name, and stays off until they turn it on. Shared plugins are view-only: recipients can enable and use the plugin, but they can't edit its contents. If you update the plugin later, recipients automatically get the new version the next time they use it. You can remove someone's access at any time, and access is removed automatically if they leave the organization.

To copy a link to a shared plugin, click "Copy link" in the Share dialog. The link opens the plugin for people you've already shared it with; anyone else sees a message that it isn't available.

Stop sharing a plugin

  1. Click the "..." button next to the plugin, then select "Share."

  2. Click the "x" next to the person or group you want to remove.

The plugin is removed from their list right away. Deleting a plugin removes it for everyone you shared it with, and anything shared with a member is removed automatically when they leave your organization.
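
The sharing lifecycle can be sketched as a small model: a share starts off, only the owner can edit, and recipients always use the owner's current version. This is an illustration of the rules, not how Claude stores shares, and every name in it is hypothetical.

```python
from dataclasses import dataclass, field
from typing import Optional


@dataclass
class SharedPlugin:
    """Hypothetical model of a plugin shared with specific people."""
    owner: str
    version: int = 1
    recipients: dict[str, bool] = field(default_factory=dict)  # user -> enabled

    def share(self, user: str) -> None:
        self.recipients.setdefault(user, False)  # off until the recipient enables it

    def enable(self, user: str) -> None:
        if user not in self.recipients:
            raise PermissionError("plugin isn't shared with this user")
        self.recipients[user] = True

    def update(self, editor: str) -> None:
        if editor != self.owner:
            raise PermissionError("shared plugins are view-only")
        self.version += 1

    def revoke(self, user: str) -> None:
        self.recipients.pop(user, None)  # stop sharing, or the member leaves

    def version_for(self, user: str) -> Optional[int]:
        """Return the version a recipient uses, or None if it's off or revoked."""
        return self.version if self.recipients.get(user) else None


plugin = SharedPlugin(owner="ana")
plugin.share("ben")
plugin.enable("ben")
plugin.update("ana")
print(plugin.version_for("ben"))  # 2
plugin.revoke("ben")
print(plugin.version_for("ben"))  # None
```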

Publish a plugin to your organization

On Team and Enterprise plans, you can submit a plugin you uploaded or created in Customize to your organization's library, so anyone in your organization can install it. Sharing gives a plugin to specific people or groups, and you keep control of it. Publishing hands it to your organization.

To publish a plugin:

  1. Navigate to Customize > Plugins.

  2. Open the plugin you want to publish.

  3. Click "Publish to org."

  4. If your organization requires review, choose how you'd like the plugin offered: Available to install, Installed by default, or Required. Add release notes for the reviewer if you'd like, then submit.

If your organization requires review, an owner (or someone with permission to review requests) checks the plugin before it's published. Your choice of how it's offered is a proposal. The reviewer sees it preselected and can change it, and they also choose who gets the plugin: everyone or specific groups.

You can keep using and editing your copy while you wait, and you can withdraw the submission. The plugin shows its status: pending, changes requested (with the reviewer's note), or published. You'll get an email when it's approved.

If your organization doesn't require review, the plugin is published to the library and available to everyone in your organization to install.

If your organization has security scanning turned on, the plugin isn't listed for others until it passes the scan, which usually takes a few minutes.

Once published, the plugin is managed by your organization. To update it, publish again. The new version goes through the same review, and everyone who uses the plugin stays on the approved version until the update is approved.
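
This minimal sketch shows why members stay on the approved version while an update is in review. It leaves out security scanning and audience selection, and the class, method, and version names are hypothetical.

```python
from typing import Optional


class PublishedPlugin:
    """Hypothetical model of the review flow (security scanning omitted)."""

    def __init__(self, requires_review: bool) -> None:
        self.requires_review = requires_review
        self.live: Optional[str] = None  # version members use
        self.submitted: Optional[str] = None  # version awaiting approval
        self.status: Optional[str] = None

    def publish(self, version: str) -> None:
        if self.requires_review:
            self.submitted, self.status = version, "pending"
        else:
            self.live, self.status = version, "published"

    def request_changes(self) -> None:
        if self.submitted is None:
            raise ValueError("nothing to review")
        self.status = "changes requested"  # the live version doesn't change

    def approve(self) -> None:
        if self.submitted is None:
            raise ValueError("nothing to review")
        self.live, self.submitted, self.status = self.submitted, None, "published"


entry = PublishedPlugin(requires_review=True)
entry.publish("v1")
entry.approve()
entry.publish("v2")
print(entry.live, entry.status)  # v1 pending
```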

Note: If you don't see "Publish to org," your organization may have publishing turned off, or the plugin may not be one you created. You can't publish plugins that were shared with you or that you installed from a marketplace or your organization's library. Check with your organization owner if it's your own plugin.

Use a plugin shared with you

When a colleague shares a plugin with you, it appears in the Shared with you section of the Plugins tab in Customize. It's off until you turn it on. Once it's on, its skills work the same way as any other installed plugin.

You can't edit a plugin that's been shared with you. If you want to change how it works, ask the person who built it, or build your own version. If they stop sharing the plugin or delete it, it's removed from your list automatically.

Note: Review a plugin shared with you before turning it on, the same as you would for any plugin from outside Anthropic. Learn more about skill and plugin scanning.


Add or remove plugin marketplaces

Anthropic provides built-in marketplaces of plugins, including a Knowledge Work marketplace that's added by default. You can add other Anthropic-built marketplaces, like Financial Services or Legal, or add one from a Git repository.

To add a marketplace:

  1. Open the Customize menu and go to the Plugins tab. On the web, you can also go to the Customize page (claude.ai/customize).

  2. On the Plugins page, click "Add," then select "Add marketplace."

  3. Choose how to add it:

    • Browse Anthropic sources: Pick from marketplaces curated by Anthropic, such as Knowledge Work, Life Sciences, Financial Services, and Legal. Click "Add" next to the one you want, then click "Done."

    • Add from a repository: Enter a repository URL, or owner/repo for GitHub. Repositories on github.com work, and so do public repositories on gitlab.com and bitbucket.org.

If your organization limits which marketplaces can be added, Claude rejects any repository that isn't allowed. Ask an owner which sources are permitted.
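
The accepted input formats can be sketched as a small check. It doesn't verify that a GitLab or Bitbucket repository is public. The function name and example repository are hypothetical.

```python
from urllib.parse import urlparse

SUPPORTED_HOSTS = {"github.com", "gitlab.com", "bitbucket.org"}


def normalize_source(text: str) -> tuple[str, str]:
    """Return (host, path) for a repository URL or GitHub owner/repo shorthand."""
    text = text.strip()
    if "://" not in text and text.count("/") == 1:
        text = f"https://github.com/{text}"  # shorthand applies to GitHub only
    parsed = urlparse(text)
    if parsed.hostname not in SUPPORTED_HOSTS:
        raise ValueError("unsupported repository host")
    path = parsed.path.strip("/").removesuffix(".git")
    if "/" not in path:
        raise ValueError("expected an owner and a repository name")
    return parsed.hostname, path


# "acme/plugins" is a hypothetical repository.
print(normalize_source("acme/plugins"))  # ('github.com', 'acme/plugins')
```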

To remove a marketplace, including the default Knowledge Work marketplace:

  1. Find the marketplace in the Plugins section.

  2. Click the menu button in the right corner and select "Remove."


Organization-managed plugins

If you're on a Team or Enterprise plan, an owner can distribute plugins across your organization through plugin marketplaces, or approve plugins that users publish to the organization library. These are different from plugins a colleague shares with you, which show up under Shared with you. Organization-managed plugins work the same as any other plugin, with a few differences:

  • You can't edit organization-managed plugins. This keeps shared tooling consistent across your team.

  • Some plugins may be installed by default or required for you. You can turn off a plugin that was installed by default if you don't need it, but required plugins can't be turned off or removed. Required plugins can't be disabled in Claude Code either.

  • Available organization plugins show up on the Discover tab, and you can add them yourself.
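
These differences come down to what you can do with each type of plugin. This minimal sketch covers only the actions named in the list above, and the enum, action labels, and function name are hypothetical.

```python
from enum import Enum


class Offer(Enum):
    """How an organization offers a plugin."""
    AVAILABLE = "Available to install"
    DEFAULT = "Installed by default"
    REQUIRED = "Required"


# Hypothetical action labels. "edit" is absent because no offer type allows it.
MEMBER_ACTIONS = {
    Offer.AVAILABLE: {"add"},
    Offer.DEFAULT: {"turn off"},
    Offer.REQUIRED: set(),
}


def member_can(action: str, offer: Offer) -> bool:
    """Return True if the action is listed for this offer type."""
    return action in MEMBER_ACTIONS[offer]


print(member_can("turn off", Offer.DEFAULT))  # True
print(member_can("turn off", Offer.REQUIRED))  # False
```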

On Enterprise plans, your admin may customize which plugins are available to your group. This means the plugins you see in the catalog may differ from what colleagues in other groups see. Plugins assigned to your group appear in chat, Cowork, and Claude Code sessions signed in with the same Claude account.

For guidance on setting up and managing plugins organization-wide, see Manage plugins for your organization.
