# Schedule recurring tasks in Claude Cowork

Scheduled tasks let you delegate work to Claude Cowork that runs automatically on a recurring schedule or on demand. Instead of starting each task from scratch, you describe it once, and Claude runs it on your schedule, delivering finished outputs like reports, briefings, and summaries each time.

## Availability

Scheduled tasks are available on all paid plans (Pro, Max, Ultra, Team, and Enterprise), in Claude Cowork and in the new Claude experience.

Claude Cowork is available on desktop on all paid plans (Pro, Max, Ultra, Team, and Enterprise). On web and mobile, it's available on Pro, Max, Ultra, and Team plans (in beta on Team), and on Enterprise plans when an owner enables it.

The new Claude experience, which combines chat and Cowork, is rolling out to Pro, Max, and Ultra plans. On Team and Enterprise plans, it's available where **Chat and Cowork unified** is turned on. If your message box no longer shows "Chat" and "Cowork" options, you have the new experience, and some steps in this article may look different. Learn more in **[Claude Cowork and chat are one Claude](https://support.claude.com/en/articles/16761823)**.

---

## What scheduled tasks can do

Scheduled tasks have access to the same capabilities as regular Cowork tasks, including connected tools, skills, and installed plugins. Common uses include:

- **Daily briefings:** Summarize Slack messages, emails, or calendar events from the past 24 hours.

- **Weekly reports:** Compile data from Google Drive, spreadsheets, or connected tools into a formatted summary.

- **Recurring research:** Track topics, competitors, or industry news on a regular cadence.

- **File organization:** Periodically sort, clean up, or process files in a designated folder.

- **Team updates:** Generate status updates or standup summaries from project management tools.

## How scheduled tasks work

When you create a scheduled task, Claude saves your prompt as the task's instructions and runs them at the cadence you choose. Using the connectors and plugins you've set up in Cowork, tasks can search Slack, query files, run web research, generate reports, and more.

Scheduled tasks can’t use your linked accounts in Personal Finance. Learn more in **[Use Personal Finance in Claude](https://support.claude.com/en/articles/18185620-use-personal-finance-with-claude)**.

Each scheduled task runs as its own Cowork session. You can review the results when they're ready, just like any other task.

If you've set a connector tool to "Always ask," a scheduled task that uses it may wait for your answer or finish without the tool. Learn more in **[Have Claude always ask before using a connector tool](https://support.claude.com/en/articles/13345190-get-started-with-claude-cowork#h_b24dec5b5a)**.

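Scheduled tasks run remotely, so they keep their cadence even when your computer is asleep or the Claude Desktop app is closed. The exception is a task with **Require this computer** turned on, which runs only while your computer is awake and Claude Desktop is open. To review upcoming and past runs, click "Scheduled" in the left sidebar on any surface.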

**Note:** Scheduled tasks use the built-in schedule options and work with your connectors and the files saved to your Claude account.

On Pro, Max, and Ultra plans, and on Team and Enterprise plans with Cowork in the cloud turned on, scheduled tasks you created on your computer move to the cloud automatically. Scheduled tasks you created in Dispatch that are still on your computer stop running when Dispatch turns off for your account. Tasks that have already moved to the cloud keep running, so check your scheduled tasks before you set one up again to avoid creating a duplicate. Learn more in **[Assign tasks from anywhere in Claude Cowork](https://support.claude.com/en/articles/13947068)**.
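The rules for moving to the cloud and for Dispatch tasks can be easier to check when written as two small conditions. This is a minimal sketch, not a Claude API: the function names, parameters, and lowercase plan strings are hypothetical, and it models only the rules stated in this article.

```python
# Hypothetical model of the rules above; none of these names are a real Claude API.

def moves_to_cloud(plan: str, cloud_cowork_on: bool = False) -> bool:
    """Return True if a task created on your computer moves to the cloud automatically."""
    if plan in {"pro", "max", "ultra"}:
        return True
    if plan in {"team", "enterprise"}:
        # These plans also need Cowork in the cloud turned on.
        return cloud_cowork_on
    raise ValueError(f"Not a paid plan: {plan}")


def stops_when_dispatch_turns_off(created_in_dispatch: bool, in_cloud: bool) -> bool:
    """Return True only for Dispatch tasks that are still on your computer."""
    return created_in_dispatch and not in_cloud


print(moves_to_cloud("team", cloud_cowork_on=False))  # False
print(stops_when_dispatch_turns_off(created_in_dispatch=True, in_cloud=True))  # False
```

In the second call, the Dispatch task is already in the cloud and keeps running, which is the case where setting it up again would leave you with two copies.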

For Team and Enterprise organizations, admins control Cowork access through the admin toggle. For more details, see **[Use Claude Cowork on Team and Enterprise plans](https://support.claude.com/en/articles/13455879)**.

---

## Create a scheduled task

### In the new Claude experience

If your message box doesn’t show “Chat” and “Cowork” options, you have the new Claude experience. Create a scheduled task from any conversation:

1. Describe the task and how often it should run, for example, "Every Monday at 9 AM, summarize last week's messages in my team's Slack channels."

2. Answer any questions Claude asks about the schedule or the task.

3. Review the task name, schedule, and instructions Claude proposes, then click "Schedule."
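To see what a request like "Every Monday at 9 AM, summarize last week's messages" could resolve to, here is a rough sketch that works out the next run time and the period it covers. It is an illustration, not how Claude schedules tasks: the function names are hypothetical, it ignores time zones, and it assumes "last week" means the previous Monday-to-Sunday calendar week.

```python
from datetime import datetime, timedelta

MONDAY = 0  # datetime.weekday() numbers Monday as 0


def next_weekly_run(now: datetime, weekday: int = MONDAY, hour: int = 9) -> datetime:
    """Hypothetical helper: first matching weekday and hour strictly after `now`."""
    days_ahead = (weekday - now.weekday()) % 7
    candidate = (now + timedelta(days=days_ahead)).replace(
        hour=hour, minute=0, second=0, microsecond=0
    )
    if candidate <= now:
        # Today's slot has already passed, so use the same slot next week.
        candidate += timedelta(days=7)
    return candidate


def previous_week(run: datetime) -> tuple:
    """Assumption: "last week" is the calendar week before the run, end exclusive."""
    week_start = (run - timedelta(days=run.weekday())).replace(
        hour=0, minute=0, second=0, microsecond=0
    )
    return week_start - timedelta(days=7), week_start


run = next_weekly_run(datetime(2025, 1, 1, 12, 0))  # a Wednesday
start, end = previous_week(run)
print(run)         # 2025-01-06 09:00:00
print(start, end)  # 2024-12-30 00:00:00 2025-01-06 00:00:00
```

"Last week" could also mean the seven days before the run. If the difference matters for your summary, state the period you want in the task description.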

### In Claude Cowork

There are two ways to create a scheduled task in Cowork:

**Create with Claude**

1. Click “Scheduled” in the left sidebar to land on the **Scheduled tasks** page.

2. Click “New task” in the upper right, then choose "Create with Claude."

3. This creates a new task auto-filled with a prompt asking Claude to create a scheduled task.

4. Claude may ask you questions with **[multiple choice responses](https://support.claude.com/en/articles/13641943-visual-and-interactive-content#h_6bd6fbd2c3)** before creating the scheduled task.

5. Once Claude has all the necessary information, it will output the name of the task it’s creating, the schedule it will follow, and what the task actually does.

6. You can explicitly confirm you want to schedule the task when prompted by Claude by clicking “Schedule."

7. Claude will create and schedule your task, and it will be added to the **Scheduled tasks** page.

**Set up manually**

1. Click “Scheduled” in the left sidebar to open the **Scheduled tasks** page.

2. Click “New task” in the upper right, then choose “Set up manually.”

3. In the **Create scheduled task** modal, enter the following information:

   1. The task name

   2. The prompt describing what your task does

   3. The approval mode

   4. How frequently the task runs (hourly, daily, weekly, on weekdays, or manually)

   5. The model you want to use (optional)

   6. The folder Claude should work in (optional)

      **Note:** If you pick a folder, **Require this computer** turns on, and the task runs only while your computer is awake and Claude Desktop is open. The **Require this computer** option is offered only to organizations with Computer access turned on.

4. Click “Save” to add a new task to the **Scheduled tasks** page.
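The fields in the modal, and the effect of picking a folder, can be sketched as a small data structure. This is an illustration only, not a Claude API or file format: the class, field names, example values, and the `"example-mode"` approval mode are hypothetical, and it shows that picking a folder turns on **Require this computer**.

```python
from dataclasses import dataclass
from typing import Optional

# Mirrors the frequency choices in the modal; the string values are hypothetical.
FREQUENCIES = {"hourly", "daily", "weekly", "weekdays", "manual"}


@dataclass
class ScheduledTask:
    """Hypothetical model of the Create scheduled task modal."""
    name: str
    prompt: str
    approval_mode: str
    frequency: str
    model: Optional[str] = None   # optional in the modal
    folder: Optional[str] = None  # optional in the modal

    def __post_init__(self) -> None:
        if self.frequency not in FREQUENCIES:
            raise ValueError(f"Unknown frequency: {self.frequency}")

    @property
    def requires_this_computer(self) -> bool:
        # Picking a folder turns the option on.
        return self.folder is not None

    def can_run(self, computer_awake: bool, desktop_open: bool) -> bool:
        if self.requires_this_computer:
            return computer_awake and desktop_open
        return True  # remote tasks don't depend on your computer


briefing = ScheduledTask("Daily briefing", "Summarize my email.", "example-mode", "daily")
cleanup = ScheduledTask("Tidy files", "Sort new files by type.", "example-mode", "weekly",
                        folder="example-folder")

print(briefing.can_run(computer_awake=False, desktop_open=False))  # True
print(cleanup.can_run(computer_awake=True, desktop_open=False))    # False
```

If a task needs to run while your computer is asleep or Claude Desktop is closed, leave the folder field empty.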

## Manage your scheduled tasks

To view and manage all your scheduled tasks, click “Scheduled” in the left sidebar. From here you can:

- View all the scheduled tasks you’ve created

- Review upcoming and past runs

- Click into individual tasks to manually edit the instructions, cadence, or approval mode (on the web and in Claude Desktop, if your account has modes to choose from)

- Pause a scheduled task

- Resume a paused task

- Delete a scheduled task

- Run a task on demand
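One way to picture how pausing, resuming, deleting, and running on demand relate is as a small state machine. This is a minimal sketch with hypothetical state and action names, assuming a paused task skips its scheduled runs until you resume it. It leaves out running a paused task on demand, since that case isn't covered here.

```python
# Hypothetical (state, action) -> next state table; not a Claude API.
TRANSITIONS = {
    ("active", "pause"): "paused",
    ("paused", "resume"): "active",
    ("active", "run_now"): "active",  # an on-demand run leaves the state unchanged
    ("active", "delete"): "deleted",
    ("paused", "delete"): "deleted",
}


def apply_action(state: str, action: str) -> str:
    """Return the next state, or raise ValueError for a pair the sketch doesn't model."""
    try:
        return TRANSITIONS[(state, action)]
    except KeyError:
        raise ValueError(f"Not modeled: {action} on a {state} task") from None


def runs_on_schedule(state: str) -> bool:
    # Assumption: only active tasks run at their scheduled time.
    return state == "active"


state = apply_action("active", "pause")
print(state, runs_on_schedule(state))  # paused False
state = apply_action(state, "resume")
print(state, runs_on_schedule(state))  # active True
```

In this model, pausing is reversible, so pausing suits a task you expect to need again.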