Google Workspace SSO/SCIM email mismatch

Claude uses email as the primary identifier to match SSO logins to provisioned seats. In Google Workspace, SCIM auto-provisioning and SAML SSO can send different email values for the same person, especially when people have email aliases. The resulting mismatch blocks access.

Applies to: Enterprise plans and Console organizations using SCIM provisioning. Team plans don't have SCIM provisioning, so this mismatch doesn't apply to them. See "Set up JIT or SCIM provisioning" for what's available on each plan.


Symptoms

People may experience one or more of the following when attempting to access your organization via SSO:

  • "Account creation is blocked": The person authenticates via SSO, but Claude cannot find a matching provisioned account. If your organization restricts organization creation (recommended), the person is blocked entirely.

  • Landing on a free personal account: If organization creation is not restricted, the person bypasses your organization and creates or lands on a free personal account instead of their provisioned seat.

  • "Check which account you're signed in to" mismatch: The SSO callback shows a different email than the one the person entered at login.

  • Claude Code authentication failure: The Claude Code CLI shows an email mismatch error during authentication, which prevents the person from connecting to your organization.
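The first two symptoms share one cause and differ only in whether organization creation is restricted. This is a minimal sketch of that logic as described here, not Claude's actual implementation; the function, the enum, and the example.com addresses are hypothetical.

```python
from enum import Enum


class Outcome(Enum):
    """Hypothetical labels for the login results described in this article."""
    SEAT = "lands in the provisioned seat"
    BLOCKED = "account creation is blocked"
    FREE_ACCOUNT = "lands on a free personal account"


def login_outcome(sso_email: str, provisioned: set[str], restricted: bool) -> Outcome:
    """Hypothetical model: look up the SSO email among SCIM-provisioned emails."""
    if sso_email in provisioned:
        return Outcome.SEAT
    # No matching seat: the organization creation setting decides what happens.
    return Outcome.BLOCKED if restricted else Outcome.FREE_ACCOUNT


# Hypothetical data: SCIM provisioned an alias, SSO sends the primary email.
seats = {"jdoe@example.com"}
print(login_outcome("jane.doe@example.com", seats, restricted=True).value)
print(login_outcome("jane.doe@example.com", seats, restricted=False).value)
```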


How this happens

Google Workspace accounts have a primary email and may have multiple aliases. SCIM provisioning and SAML SSO are configured separately in the Google Admin console and can pull from different address fields:

Google attribute        | Typical value                     | Commonly used by
------------------------|-----------------------------------|------------------------------------
primaryEmail            |                                   | Recommended for both SCIM and SAML
Email aliases           |                                   | Sometimes mapped by mistake in SCIM
Custom schema fields    | Custom attributes defined per org | Advanced attribute mappings
Organization unit email | OU-derived address variants       | Rarely, in complex org structures

The most common mismatch: SCIM is configured to send an alias while SAML sends the primary email (or vice versa). Claude requires an exact string match, so it cannot link an alias to a primary email even though both belong to the same person.
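To see why the two settings must agree, this small sketch tries every combination of SCIM source and SAML source for one person. It takes "exact string match" literally as plain string equality (an assumption about the details); the addresses and names are hypothetical.

```python
from itertools import product

# Hypothetical person with a primary email and one alias.
user = {"primary": "jane.doe@example.com", "alias": "jdoe@example.com"}


def emails_match(scim_email: str, saml_email: str) -> bool:
    """Assumption: an exact match means plain string equality."""
    return scim_email == saml_email


# Evaluate every (SCIM source, SAML source) pair.
results = {
    (scim, saml): emails_match(user[scim], user[saml])
    for scim, saml in product(user, repeat=2)
}
for (scim, saml), ok in results.items():
    print(f"SCIM={scim:<8} SAML={saml:<8} match={ok}")
```

Only the pairs that read from the same field match; mixing the primary email and an alias fails in either direction.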

Common confusion: In Google Admin, SCIM auto-provisioning settings and SAML attribute mapping are on separate tabs within the same app. Admins sometimes update one and miss the other. Verify both locations.


Diagnostic steps

Step 1 — Confirm the mismatch

  1. Check the SCIM email: In the Google Admin console, go to Apps → Web and mobile apps → [Claude app] → Auto-provisioning. Check which attribute is mapped to the email field being sent to Claude.

  2. Check the SAML email: In the same app, go to the SAML attribute mapping section. Find the attribute mapped to email and note its source.

  3. Check a specific person: In Directory → Users → [User], compare the Primary email with any listed Alias emails.
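If you have the person's record as JSON, you can label each observed email instead of comparing by eye. This sketch assumes the record has primaryEmail and aliases fields, as in Google's Directory API user resource; the helper function and addresses are hypothetical.

```python
def classify_address(user: dict, address: str) -> str:
    """Hypothetical helper: report which directory field an address comes from."""
    if address == user["primaryEmail"]:
        return "primary"
    # The aliases field may be absent when a person has no aliases.
    if address in user.get("aliases", []):
        return "alias"
    return "other"  # for example, a custom schema value


# Hypothetical record and the emails observed in each channel.
record = {"primaryEmail": "jane.doe@example.com", "aliases": ["jdoe@example.com"]}
observed = {"SCIM": "jdoe@example.com", "SAML": "jane.doe@example.com"}

sources = {ch: classify_address(record, addr) for ch, addr in observed.items()}
print(sources)  # {'SCIM': 'alias', 'SAML': 'primary'}
```

Different labels for SCIM and SAML confirm the mismatch for that person.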

Step 2 — Identify the scope of the problem

  • If most or all provisioned people share the same email format mismatch, this is a systemic attribute mapping problem. The fix is in your IdP's SCIM attribute mapping.

  • If only one or two people are affected, the issue is likely specific to those accounts. Check their profile directly.
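One way to gauge the scope is to list the SCIM and SAML emails side by side and count the differences. This is a rough sketch, assuming you build such a CSV yourself; the column names, the function, and the "more than half" threshold for "most" are hypothetical.

```python
import csv
import io


def mismatch_scope(csv_text: str) -> tuple[str, list[str]]:
    """Hypothetical helper: classify how widespread the mismatch is."""
    rows = list(csv.DictReader(io.StringIO(csv_text)))
    bad = [r["user"] for r in rows if r["scim_email"] != r["saml_email"]]
    if not bad:
        return "none", bad
    if len(bad) > len(rows) / 2:  # assumption: "most" means more than half
        return "systemic", bad
    if len(bad) <= 2:  # only one or two people
        return "isolated", bad
    return "unclear", bad  # several people, but not a majority


# Hypothetical data with assumed column names.
sample = """user,scim_email,saml_email
jane,jdoe@example.com,jane.doe@example.com
raj,rpatel@example.com,raj.patel@example.com
ana,asilva@example.com,ana.silva@example.com
li,li.wei@example.com,li.wei@example.com
"""
print(mismatch_scope(sample))  # ('systemic', ['jane', 'raj', 'ana'])
```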

Step 3 — Check Name ID in SAML configuration

  1. In the app settings, go to SAML → Service provider details.

  2. Confirm that the Name ID is set to Basic Information → Primary email.

  3. If Name ID is set to a custom schema field or alias, SAML may send a different email than SCIM does.
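To see what is actually sent at login, you could decode a captured SAML response and read the Name ID and the email attribute. This minimal sketch assumes an unencrypted, Base64-encoded SAML 2.0 response and an attribute named "email"; it does not verify signatures, and the sample XML and helper name are hypothetical.

```python
import base64
import xml.etree.ElementTree as ET

NS = {"saml": "urn:oasis:names:tc:SAML:2.0:assertion"}


def read_saml_emails(encoded: str) -> dict:
    """Hypothetical helper: extract the Name ID and the email attribute."""
    root = ET.fromstring(base64.b64decode(encoded))
    name_id = root.findtext(".//saml:Subject/saml:NameID", namespaces=NS)
    # Assumption: the mapped attribute is named "email".
    email = root.findtext(
        ".//saml:Attribute[@Name='email']/saml:AttributeValue", namespaces=NS
    )
    return {"name_id": name_id, "email_attribute": email}


# Hypothetical, trimmed response used only for illustration.
xml = """<samlp:Response xmlns:samlp="urn:oasis:names:tc:SAML:2.0:protocol"
    xmlns:saml="urn:oasis:names:tc:SAML:2.0:assertion">
  <saml:Assertion>
    <saml:Subject><saml:NameID>jdoe@example.com</saml:NameID></saml:Subject>
    <saml:AttributeStatement>
      <saml:Attribute Name="email">
        <saml:AttributeValue>jane.doe@example.com</saml:AttributeValue>
      </saml:Attribute>
    </saml:AttributeStatement>
  </saml:Assertion>
</samlp:Response>"""

found = read_saml_emails(base64.b64encode(xml.encode()).decode())
print(found)
```

Compare both values with the SCIM email. Treat a captured SAML response as a credential and decode it locally rather than in an online tool.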


Resolution

Align both mappings to primaryEmail

Google Workspace's primaryEmail is the most reliable source for both SCIM and SAML.

  1. Update SCIM provisioning: In Apps → Web and mobile apps → [Claude app] → Auto-provisioning → Attribute mapping, ensure the email attribute maps to primaryEmail.

  2. Update SAML Name ID: In SAML → Service provider details, set Name ID to Basic Information → Primary email.

  3. Update SAML attribute mapping: In the Attribute mapping step, ensure the email attribute is mapped to Basic Information → Primary email.

  4. Save all changes.
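Because three separate settings must agree, a short checklist can catch the one that was missed. In this sketch you type in the values shown in the Admin console; the setting keys and the function are hypothetical, and nothing is read from Google.

```python
# Hypothetical keys; the expected values mirror the three settings in these steps.
EXPECTED = {
    "scim_email_attribute": "primaryEmail",
    "saml_name_id": "Basic Information > Primary email",
    "saml_email_attribute": "Basic Information > Primary email",
}


def misaligned(settings: dict) -> list[str]:
    """Return the settings that are missing or differ from the expected value."""
    return [key for key, want in EXPECTED.items() if settings.get(key) != want]


# Hypothetical state: both mappings were updated, but the Name ID was missed.
current = {
    "scim_email_attribute": "primaryEmail",
    "saml_name_id": "Custom schema field",
    "saml_email_attribute": "Basic Information > Primary email",
}
print(misaligned(current))  # ['saml_name_id']
```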

Trigger a full re-sync

Critical: A full sync is required. An incremental sync will not update existing records after you change an attribute mapping, so you must trigger a full restart of the provisioning cycle.

  1. In the Google Admin console, go to the app's Auto-provisioning settings.

  2. Temporarily suspend provisioning, then re-enable it. This triggers a full sync of everyone assigned to the app.

  3. Alternatively, remove the affected people from the app assignment and add them back to force their individual records to re-provision.

  4. Monitor the provisioning logs for errors. Before asking people to retry, confirm that the emails were updated to match what SAML sends.
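This toy model shows how an incremental sync leaves old emails in place. An incremental sync does not update existing records after you change an attribute mapping, so a full sync is required. It is not Google's sync algorithm, and all names and data are hypothetical.

```python
def sync(directory: dict, provisioned: dict, source: str, full: bool) -> dict:
    """Hypothetical model: return the provisioned emails after one sync."""
    result = dict(provisioned)
    for uid, person in directory.items():
        # An incremental sync does not update existing records after a mapping change.
        if full or uid not in result:
            result[uid] = person[source]
    return result


# Hypothetical data: the seat was provisioned from the alias.
directory = {"u1": {"primary": "jane.doe@example.com", "alias": "jdoe@example.com"}}
before = {"u1": "jdoe@example.com"}

# The mapping now points at the primary email.
incremental = sync(directory, before, "primary", full=False)
full_sync = sync(directory, before, "primary", full=True)
print(incremental)  # {'u1': 'jdoe@example.com'}
print(full_sync)    # {'u1': 'jane.doe@example.com'}
```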


Post-fix cleanup

After correcting the attribute mapping and completing the full sync:

  • Rogue free accounts: If organization creation was not restricted before the fix, some people may have inadvertently created free personal Claude accounts. Contact our Support team to have these removed.

  • Ghost accounts (wrong-email seats): The originally provisioned accounts with the incorrect email may still exist in your organization, occupying seats. Contact our Support team to deprovision these.

  • Seat availability: If ghost accounts are occupying all contracted seats, new logins will fail with an out-of-seats error. Deprovisioning the ghost accounts frees those seats.

  • Re-adding affected people: After ghost accounts are removed, people with the corrected email may need to be re-invited or re-provisioned.

  • Prevent future occurrences: Enable "Restrict organization creation" in your organization's Identity and access settings. This prevents people who aren't yet provisioned from accidentally creating free personal accounts.
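Before contacting Support, it can help to list likely ghost accounts and estimate how many seats they hold. This sketch assumes you can gather your organization's member emails and the primary emails of people assigned to the app; the function, data, and seat count are hypothetical.

```python
def cleanup_report(members: set[str], primaries: set[str], contracted: int) -> dict:
    """Hypothetical helper: summarize ghost candidates and seat usage."""
    # Seats whose email is not an assigned person's primary email.
    ghosts = members - primaries
    # Assigned people with no seat under their primary email.
    missing = primaries - members
    return {
        "ghosts": sorted(ghosts),
        "needs_readd": sorted(missing),
        "free_now": contracted - len(members),
        "free_after_cleanup": contracted - len(members - ghosts),
    }


# Hypothetical organization with three contracted seats.
members = {"jdoe@example.com", "rpatel@example.com", "li.wei@example.com"}
primaries = {"jane.doe@example.com", "raj.patel@example.com", "li.wei@example.com"}
report = cleanup_report(members, primaries, contracted=3)
print(report)
```

Review the ghost candidates by hand, since a member who was added outside SCIM would also appear in that list.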


Verification

  1. Check a sample of provisioned people and confirm that each email in the provisioning log matches the email that SSO sends.

  2. Ask an affected person to clear browser cookies for claude.ai, then log in via SSO. They should land directly in your organization's workspace without any error.

  3. Confirm that people aren't creating free accounts. With organization creation restricted, blocked people see a clear error instead of landing on a personal account.

  4. If Claude Code was affected, have the person re-run claude auth login --sso (or, for a Console organization, claude auth login --console --sso) and confirm the email matches their provisioned seat.
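The sample check in step 1 can be scripted if you have both sets of emails keyed by a shared user ID. This is a minimal sketch under that assumption; the function, IDs, and addresses are hypothetical.

```python
import random


def verify_sample(log_emails: dict, sso_emails: dict, size: int, seed: int = 0) -> list:
    """Hypothetical helper: return sampled IDs whose emails still differ."""
    ids = sorted(log_emails)
    # A fixed seed makes the sample repeatable between runs.
    sample = random.Random(seed).sample(ids, min(size, len(ids)))
    # A person with no SSO email on record also counts as a failure.
    return sorted(uid for uid in sample if log_emails[uid] != sso_emails.get(uid))


# Hypothetical data: u2 still has an alias in the provisioning log.
log = {"u1": "jane.doe@example.com", "u2": "rpatel@example.com"}
sso = {"u1": "jane.doe@example.com", "u2": "raj.patel@example.com"}
print(verify_sample(log, sso, size=10))  # ['u2']
```

An empty list means every sampled person matched, not that every person in the organization does.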


Common issues

Issue                                                                     | Solution
--------------------------------------------------------------------------|---------
SCIM sends an alias while SAML sends the primary email                    | Always use primaryEmail for both.
Name ID in SAML settings was not checked                                  | The Name ID field determines the email sent at login. This is separate from the attribute mapping section. Check both.
Custom schema field is blank for some people                              | Stick to standard Google attributes like primaryEmail.
Reprovisioning doesn't trigger automatically after mapping change         | You may need to manually suspend and re-enable provisioning to force a full sync.
Someone's primary email changed but the old email still appears in Claude | A full re-sync is needed after primary email changes.
Emails updated in SCIM but person still can't log in                      | Check for rogue free orgs or ghost accounts. Clear browser cookies and retry.
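If a mapping currently uses a custom schema field, this sketch lists the people for whom it is blank. It assumes user records shaped like Google's Directory API user resource, with custom values nested under customSchemas; the schema name, field name, function, and data are hypothetical.

```python
def blank_custom_field(users: list[dict], schema: str, field: str) -> list[str]:
    """Hypothetical helper: primary emails of people with no usable value."""
    blanks = []
    for user in users:
        value = user.get("customSchemas", {}).get(schema, {}).get(field)
        # Missing, empty, or whitespace-only values all count as blank.
        if not value or (isinstance(value, str) and not value.strip()):
            blanks.append(user["primaryEmail"])
    return blanks


# Hypothetical schema "SSO" with a hypothetical field "loginEmail".
users = [
    {"primaryEmail": "jane.doe@example.com",
     "customSchemas": {"SSO": {"loginEmail": "jdoe@example.com"}}},
    {"primaryEmail": "raj.patel@example.com",
     "customSchemas": {"SSO": {"loginEmail": " "}}},
    {"primaryEmail": "li.wei@example.com"},
]
print(blank_custom_field(users, "SSO", "loginEmail"))
```

Make sure your export includes custom fields; otherwise everyone will appear blank.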


When to contact Support

Contact our Support team with your organization's domain, the affected person's email, and screenshots of your attribute mappings when:

  • SCIM and SSO attributes appear identical but people still cannot access their seats.

  • You need confirmation of the email Claude recorded during SCIM provisioning for specific people.

  • You need help cleaning up ghost accounts or rogue free orgs.

  • People are hitting an out-of-seats error despite available contracted seats.
