Microsoft Entra ID SSO/SCIM email mismatch

Claude uses email as the primary identifier to match SSO logins to provisioned seats. In Microsoft Entra ID, SCIM provisioning and SSO authentication are configured separately and can pull email from different user attributes, which causes a mismatch that blocks access. This guide shows how to identify the problem, fix the attribute mapping, and clean up any side effects.

Applies to: Enterprise plans and Console organizations using SCIM provisioning. Team plans don't include SCIM provisioning, so this mismatch can't occur there. See "Set up JIT or SCIM provisioning" for what's available on each plan.


Symptoms

People may experience one or more of the following when attempting to access your organization via SSO:

  • "Account creation is blocked" — The person authenticates via SSO but Claude cannot find a matching provisioned account. If organization creation is restricted (recommended), the person is blocked entirely.

  • Landing on a free personal account — If organization creation is not restricted, the person bypasses your organization and creates or lands on a free personal account.

  • "Check which account you're signed in to" mismatch — The SSO callback shows a different email than the one the person entered at login.

  • Claude Code authentication failure — The Claude Code CLI shows an email mismatch error during the authentication flow.
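
The first two symptoms come from the same failed lookup and differ only in whether organization creation is restricted. The minimal sketch below models that decision. The function name, return strings, and email addresses are hypothetical, and this is not Claude's actual login code.

```python
def login_outcome(sso_email: str, seat_emails: set[str], restricted: bool) -> str:
    """Hypothetical model of where an SSO login lands."""
    if sso_email in seat_emails:
        # The SSO email matches a provisioned seat exactly.
        return "organization workspace"
    if restricted:
        # No matching seat, and organization creation is restricted.
        return "account creation is blocked"
    # No matching seat and no restriction: the person bypasses the organization.
    return "free personal account"


seats = {"e12345@example.com"}  # hypothetical seat provisioned by SCIM
print(login_outcome("ada@example.com", seats, restricted=True))   # account creation is blocked
print(login_outcome("ada@example.com", seats, restricted=False))  # free personal account
```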


How this happens

Microsoft Entra ID user accounts have several email-like attributes that can hold different values. Because SCIM provisioning and SSO authentication are configured in separate admin areas, each can pull from a different attribute:

Entra attribute   | Typical value                                  | Commonly used by
------------------|------------------------------------------------|--------------------------------
userPrincipalName | [email protected] (may be employee ID format)  | Default SCIM userName mapping
mail              | [email protected] (standard email)             | OIDC / SAML email claim
proxyAddresses    |                                                | Exchange / M365 primary address
otherMails        | May contain aliases or secondary addresses     | Alternative contact emails

The mismatch occurs when SCIM reads the email from one attribute and SSO sends it from another. Claude requires an exact string match, so even a one-character difference blocks access.
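
To see which attribute a given email comes from, you can compare it against all four attributes using the same exact-match rule. This is a minimal sketch, assuming the user record is a dictionary keyed by the Entra attribute names. The helper names and sample values are hypothetical.

```python
def email_values(user: dict) -> dict[str, list[str]]:
    """Collect the values of each email-like attribute (hypothetical helper)."""
    # An uppercase "SMTP:" prefix marks the primary proxy address;
    # lowercase "smtp:" entries are secondary and are skipped here.
    primary = [a[len("SMTP:"):] for a in user.get("proxyAddresses", [])
               if a.startswith("SMTP:")]
    return {
        "userPrincipalName": [user["userPrincipalName"]],
        "mail": [user["mail"]] if user.get("mail") else [],
        "proxyAddresses": primary,
        "otherMails": list(user.get("otherMails", [])),
    }


def attributes_matching(user: dict, email: str) -> list[str]:
    """Return the attributes whose value equals `email` exactly."""
    return [name for name, values in email_values(user).items() if email in values]


# Hypothetical user whose UPN is in employee ID format.
user = {
    "userPrincipalName": "e12345@example.com",
    "mail": "ada@example.com",
    "proxyAddresses": ["SMTP:ada@example.com", "smtp:alovelace@example.com"],
    "otherMails": ["ada@example.org"],
}
print(attributes_matching(user, "ada@example.com"))  # ['mail', 'proxyAddresses']
```

For this user, a SCIM mapping that reads userPrincipalName would never match an SSO claim that reads mail.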

Common confusion: Entra has two separate admin areas, and it's easy to open the wrong one. The SCIM provisioning app lives under Enterprise applications (Microsoft's term for integrated apps, unrelated to your Claude plan). The SSO/OIDC app lives under App registrations.


Diagnostic steps

Step 1 — Confirm the mismatch

  1. Check the SCIM email: In Entra Admin Center → Enterprise applications → [Claude SCIM app] → Provisioning → Provisioning logs, find a recently provisioned person and inspect Modified attributes. The value mapped to emails[type eq "work"].value is what SCIM sent to Claude.

  2. Check the SSO email: In Enterprise applications → [Claude app] → Single sign-on → Attributes & Claims, find the email claim. For OIDC apps, check App registrations → [Claude app] → Token configuration.

  3. Compare the two: If the SCIM mapping and the SSO email claim read from different source attributes (for example, userPrincipalName and mail), you've confirmed the mismatch.
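
The comparison in this step can be sketched in code. The path emails[type eq "work"].value selects the value of the entry in the SCIM emails array whose type is "work", and that value is compared with the SSO email claim. The function names and sample records are hypothetical.

```python
from typing import Optional


def scim_work_email(scim_user: dict) -> Optional[str]:
    """Resolve emails[type eq "work"].value from a SCIM user resource."""
    for entry in scim_user.get("emails", []):
        if entry.get("type", "").lower() == "work":
            return entry.get("value")
    return None


def is_mismatch(scim_user: dict, sso_claims: dict) -> bool:
    """True if the work email is missing or differs from the SSO email claim."""
    email = scim_work_email(scim_user)
    return email is None or email != sso_claims.get("email")


# Hypothetical values copied from the provisioning log and the SSO claims.
scim_user = {"emails": [{"type": "work", "value": "e12345@example.com"}]}
sso_claims = {"email": "ada@example.com"}
print(is_mismatch(scim_user, sso_claims))  # True
```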

Step 2 — Identify the scope

  • If most or all provisioned people show the same format mismatch, the attribute mapping problem is systemic. Fix it in the SCIM attribute mapping configuration.

  • If only one or two people are affected, open their user profiles in Entra and compare their email attributes directly.
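
A rough sketch of this triage, assuming you have collected the SCIM email and SSO email for each person. The function name, the sample data, and the 50% cutoff for "most" are assumptions for illustration.

```python
def classify_scope(pairs: dict[str, tuple[str, str]], cutoff: float = 0.5):
    """Map person -> (SCIM email, SSO email) to a scope and the affected people."""
    affected = sorted(p for p, (scim, sso) in pairs.items() if scim != sso)
    if not affected:
        return "none", affected
    # Assumption: "most" means more than `cutoff` of the provisioned people.
    if len(affected) / len(pairs) > cutoff:
        return "systemic", affected  # fix the SCIM attribute mapping
    return "isolated", affected      # check the individual profiles


# Hypothetical data: one of three people is mismatched.
pairs = {
    "ada": ("e12345@example.com", "ada@example.com"),
    "alan": ("alan@example.com", "alan@example.com"),
    "grace": ("grace@example.com", "grace@example.com"),
}
print(classify_scope(pairs))  # ('isolated', ['ada'])
```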

Step 3 — Check the OIDC token claims (OIDC apps only)

  1. In Entra Admin Center, go to App registrations (not Enterprise applications).

  2. Find the Claude OIDC app and click "Token configuration."

  3. Confirm that email is listed as an optional claim.

  4. Compare the value this claim sends with the source attribute in your SCIM attribute mapping.
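
If you can capture an ID token from a test sign-in, decoding it shows the email claim that is actually sent. This minimal sketch reads the JWT payload for inspection only and does not verify the signature. The helper name and the locally built sample token are hypothetical.

```python
import base64
import json


def read_claims(id_token: str) -> dict:
    """Decode a JWT payload for inspection. Does NOT verify the signature."""
    payload = id_token.split(".")[1]       # header.payload.signature
    payload += "=" * (-len(payload) % 4)   # restore the stripped base64 padding
    return json.loads(base64.urlsafe_b64decode(payload))


# Build a hypothetical token locally so the example is self-contained.
raw = json.dumps({"email": "ada@example.com"}).encode()
token = "header." + base64.urlsafe_b64encode(raw).decode().rstrip("=") + ".sig"
print(read_claims(token).get("email"))  # ada@example.com
```

A result of None means the token carries no email claim. Tokens are credentials, so decode them locally rather than pasting them into third-party sites.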


Resolution

Fix the SCIM attribute mapping

Make this change in the SCIM provisioning app, not the SSO/OIDC app:

  1. Go to Entra Admin Center → Enterprise applications.

  2. Search for the Claude SCIM app. Look for the app with a Provisioning section.

  3. Click Provisioning → Edit provisioning → Attribute mappings.

  4. Find the row where the SCIM attribute is emails[type eq "work"].value. Click it to edit.

  5. Change the Source attribute to the attribute SSO sends, typically mail.

  6. Check the userName mapping, which defaults to userPrincipalName, and update it if it doesn't match the email SSO sends.

  7. Click "Save."
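
The effect of the change can be sketched by treating the mapping as a table from SCIM attribute to Entra source attribute. The dictionary format, function name, and user values are hypothetical and do not reflect Entra's internal schema format.

```python
WORK_EMAIL = 'emails[type eq "work"].value'


def apply_mappings(user: dict, mappings: dict[str, str]) -> dict[str, str]:
    """Return the value SCIM would send for each target attribute."""
    return {target: user[source] for target, source in mappings.items()}


# Hypothetical user and mappings (SCIM attribute -> Entra source attribute).
user = {"userPrincipalName": "e12345@example.com", "mail": "ada@example.com"}
before = {"userName": "userPrincipalName", WORK_EMAIL: "userPrincipalName"}
after = {"userName": "mail", WORK_EMAIL: "mail"}

print(apply_mappings(user, before)[WORK_EMAIL])  # e12345@example.com
print(apply_mappings(user, after)[WORK_EMAIL])   # ada@example.com
```

With both rows reading mail, SCIM sends the same address as an SSO claim that is based on mail.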

Trigger a full provisioning sync

An incremental sync won't update existing emails. You must restart the provisioning cycle to trigger a full sync.

  1. Go to the Provisioning overview page.

  2. Click "Restart provisioning."

  3. Wait for the sync to complete.

  4. Verify in the provisioning logs that emails now use the correct format.
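
If you script your tenant administration, the restart can also be requested through the Microsoft Graph synchronization API. This sketch only builds the request. The endpoint and resetScope value are assumptions to check against the current Graph documentation, and the function name, IDs, and token are hypothetical placeholders.

```python
import json
import urllib.request

GRAPH = "https://graph.microsoft.com/v1.0"


def build_restart_request(sp_id: str, job_id: str, token: str) -> urllib.request.Request:
    """Build (but do not send) a request to restart a provisioning job."""
    # Assumption: endpoint and resetScope follow the Graph synchronizationJob API.
    url = f"{GRAPH}/servicePrincipals/{sp_id}/synchronization/jobs/{job_id}/restart"
    body = {"criteria": {"resetScope": "Watermark, Escrows, QuarantineState"}}
    return urllib.request.Request(
        url,
        data=json.dumps(body).encode(),
        method="POST",
        headers={"Authorization": f"Bearer {token}", "Content-Type": "application/json"},
    )


# Hypothetical placeholder values.
req = build_restart_request("SP_ID", "JOB_ID", "ACCESS_TOKEN")
# To send it: urllib.request.urlopen(req)
```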


Post-fix cleanup

After correcting the attribute mapping and completing the full sync:

  • Rogue free accounts: If organization creation wasn't restricted before the fix, some people may have created free personal Claude accounts. Contact our Support team for removal.

  • Ghost accounts (wrong-email seats): The originally provisioned accounts with the incorrect email may still exist in your organization, occupying seats that can never be used. Contact our Support team to deprovision these.

  • Seat availability: If ghost accounts are occupying all contracted seats, new logins will fail with an out-of-seats error even after the mapping is fixed.

  • Re-adding affected people: After ghost accounts are removed, people with the corrected email may need to be re-invited or re-provisioned.

  • Prevent future occurrences: Enable "Restrict organization creation" in your organization's Identity and access settings.
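
Before contacting Support, it can help to list likely ghost accounts and check whether they exhaust your seats. A minimal sketch, assuming you have the emails on current seats and the SSO email of everyone who should have access. The function name and sample data are hypothetical.

```python
def audit_seats(seat_emails: set[str], sso_emails: set[str], contracted: int) -> dict:
    """Compare current seats with the emails people actually sign in with."""
    ghosts = sorted(seat_emails - sso_emails)      # seats no SSO login can match
    needs_seat = sorted(sso_emails - seat_emails)  # people to re-provision
    free = contracted - len(seat_emails)
    return {
        "ghosts": ghosts,
        "needs_seat": needs_seat,
        "out_of_seats": len(needs_seat) > free,
    }


# Hypothetical organization with two contracted seats, one held by a ghost.
report = audit_seats(
    seat_emails={"e12345@example.com", "grace@example.com"},
    sso_emails={"ada@example.com", "grace@example.com"},
    contracted=2,
)
print(report["ghosts"], report["out_of_seats"])  # ['e12345@example.com'] True
```

Treat the ghost list as candidates to review, since an incomplete SSO list would flag valid seats.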


Verification

  1. Check a sample of provisioned people and confirm that each email in the provisioning log matches the email SSO sends.

  2. Ask an affected person to clear browser cookies for claude.ai, then log in via SSO. They should land directly in your organization's workspace.

  3. Confirm people aren't creating free accounts. With organization creation restricted, blocked people see a clear error instead of landing on a personal account.

  4. If Claude Code was affected, have the person re-run claude auth login --sso (or, for a Console organization, claude auth login --console --sso) and confirm the email matches their provisioned seat.
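
Steps 1 and 4 can be sketched as a small helper that spot-checks a random sample and picks the right Claude Code login command. The commands come from step 4; the function names, record format, and sample data are hypothetical.

```python
import random


def failed_sample(records: dict[str, dict], size: int) -> list[str]:
    """Randomly sample people and return those whose emails still differ."""
    sample = random.sample(sorted(records), min(size, len(records)))
    return sorted(p for p in sample if records[p]["scim"] != records[p]["sso"])


def login_command(console_org: bool) -> str:
    """Return the Claude Code login command for the organization type."""
    return "claude auth login --console --sso" if console_org else "claude auth login --sso"


# Hypothetical records after the full sync.
records = {
    "ada": {"scim": "ada@example.com", "sso": "ada@example.com"},
    "grace": {"scim": "grace@example.com", "sso": "grace@example.com"},
}
print(failed_sample(records, size=10))  # []
print(login_command(console_org=True))  # claude auth login --console --sso
```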


Common issues

Issue

Solution

SCIM mapping updated but SSO claim not checked (or vice versa)

Both must be updated. SCIM under Enterprise applications → Provisioning; SSO claims under Single sign-on → Attributes & Claims or App registrations → Token configuration.

userPrincipalName is in employee-ID format, not a real email

Switch SCIM to use the mail attribute instead.

Incremental sync runs but emails don't update

Restart provisioning is required after an attribute mapping change.

OIDC app email claim not configured as an optional claim

Add email under App registrations → Token configuration.

Emails updated but person still can't log in

Look for rogue free orgs or ghost accounts. Clear browser cookies and retry.
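
For the missing optional claim, you can also inspect the app registration's manifest. This sketch assumes the manifest lists optional claims under optionalClaims.idToken; the function name and the trimmed sample manifest are hypothetical.

```python
def has_email_claim(manifest: dict, token_type: str = "idToken") -> bool:
    """True if email is an optional claim for the given token type."""
    # Assumption: optionalClaims may be missing or null when none are configured.
    claims = (manifest.get("optionalClaims") or {}).get(token_type) or []
    return any(claim.get("name") == "email" for claim in claims)


# Hypothetical, trimmed manifests before and after adding the claim.
missing = {"optionalClaims": None}
fixed = {"optionalClaims": {"idToken": [{"name": "email", "essential": False}]}}
print(has_email_claim(missing), has_email_claim(fixed))  # False True
```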


When to contact Support

Contact our Support team with your organization's domain, the affected person's email, and attribute mapping screenshots when:

  • SCIM and SSO attributes appear identical but people still cannot access their seats.

  • You need confirmation of the email Claude recorded during SCIM provisioning for specific people.

  • You need help cleaning up ghost accounts or rogue free orgs.

  • People are hitting an out-of-seats error despite available contracted seats.
