Okta SSO/SCIM email mismatch

Claude uses email as the primary identifier to match SSO logins to provisioned seats. In Okta, SCIM provisioning and SSO are configured separately and can pull email from different user profile fields. When the two values differ, Claude cannot match the login to its seat. This guide explains how to identify and resolve the mismatch.

Applies to: Enterprise plans and Console organizations using SCIM provisioning. Team plans don't have SCIM provisioning, so this mismatch doesn't apply to them. See Set up JIT or SCIM provisioning for what's available on each plan.


Symptoms

People may experience one or more of the following when attempting to access your organization via SSO:

  • "Account creation is blocked": SSO authentication succeeds, but Claude cannot locate a matching provisioned account. If organization creation is restricted (recommended), the person is blocked entirely.

  • Landing on a free personal account: If organization creation is not restricted, the person bypasses your organization and creates or lands on a free personal account instead of their provisioned seat.

  • "Check which account you're signed in to" mismatch: The SSO callback shows a different email than the one the person entered at login.

  • Claude Code authentication failure: The Claude Code CLI shows an email mismatch error during authentication.
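
The first two symptoms share one cause and differ only in whether organization creation is restricted. The following is a minimal sketch of that decision as described in this article, not Claude's actual implementation. The function, the enum, and the example values are all hypothetical.

```python
from enum import Enum


class Outcome(Enum):
    """Hypothetical labels for where an SSO login ends up."""
    PROVISIONED_SEAT = "lands in the organization"
    BLOCKED = "Account creation is blocked"
    PERSONAL_ACCOUNT = "lands on a free personal account"


def sso_outcome(sso_email, provisioned_emails, org_creation_restricted):
    """Illustrative model only; not Claude's real login logic."""
    if sso_email in provisioned_emails:  # exact string lookup
        return Outcome.PROVISIONED_SEAT
    if org_creation_restricted:
        return Outcome.BLOCKED
    return Outcome.PERSONAL_ACCOUNT


# Hypothetical case: SCIM provisioned a username, while SSO sends an email.
seats = {"testuser1"}
for restricted in (True, False):
    print(restricted, sso_outcome("testuser1@example.com", seats, restricted).value)
```

In this model, the restriction setting changes only which symptom appears. It does not fix the underlying mismatch.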


How this happens

Okta user profiles contain multiple fields that represent identity. SCIM provisioning (under Provisioning → To App) and SAML/OIDC SSO (under Sign On) are configured independently.

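| Okta attribute | Typical value                    | Commonly used by                                |
|----------------|----------------------------------|-------------------------------------------------|
| user.login     | testuser1 or an email address    | Default SCIM userName mapping; sometimes NameID |
| user.email     | Email address                    | SAML/OIDC email claim (recommended)             |
| appuser.email  | App-level override of user email | Custom app-level attribute mapping              |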

A common mismatch: SCIM uses user.login while SAML sends user.email. Claude requires an exact string match, so any difference between the two values prevents the login from reaching the provisioned seat.
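
A minimal sketch of why the same pair of mappings works for some people and fails for others, assuming each profile is reduced to a dictionary keyed by Okta attribute name. The helper and the profile values are hypothetical.

```python
def identities_match(profile, scim_source, sso_source):
    """Hypothetical helper: compare what SCIM and SSO would each send."""
    return profile[scim_source] == profile[sso_source]  # exact string match


# Hypothetical profiles keyed by Okta attribute name.
profiles = {
    "same value": {"user.login": "ana@example.com", "user.email": "ana@example.com"},
    "username login": {"user.login": "testuser1", "user.email": "testuser1@example.com"},
    "different case": {"user.login": "Ben@example.com", "user.email": "ben@example.com"},
}

for label, profile in profiles.items():
    split = identities_match(profile, "user.login", "user.email")    # different fields
    aligned = identities_match(profile, "user.email", "user.email")  # same field
    print(f"{label}: split={split}, aligned={aligned}")
```

With split mappings, only the person whose login and email are identical matches. With both mappings on one field, every profile matches.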

Common confusion: Okta keeps SCIM attribute mappings and SAML attribute statements in two different tabs (Provisioning → To App for SCIM, Sign On for SSO).


Diagnostic steps

Step 1 — Confirm the mismatch

  1. Check SCIM email: Navigate to Applications → [Claude App] → Provisioning → To App → Attribute Mappings. Locate the email (or userName) row. The Value column shows the Okta expression being sent.

  2. Check SSO email (SAML): Go to Applications → [Claude App] → Sign On → SAML Settings → Edit → Attribute Statements. Find the email attribute. The Value column indicates which Okta field is asserted.

  3. Check SSO email (OIDC): Go to Applications → [Claude App] → Sign On → OpenID Connect ID Token and review the Claims section for email.

  4. If the SCIM and SSO values reference different Okta fields, the mismatch is confirmed. It affects everyone whose values in those two fields are not identical.
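
The steps above inspect configuration. To see the value SSO actually sent, you can also decode a captured SAML response or OIDC ID token. This is a minimal sketch, assuming the SAML assertion is not encrypted and the attribute and claim are both named email. The function names and sample values are hypothetical.

```python
import base64
import json
import xml.etree.ElementTree as ET

SAML_URI = "urn:oasis:names:tc:SAML:2.0:assertion"


def saml_email(saml_response_b64, attribute_name="email"):
    """Read one attribute from a base64-encoded SAML response.

    Assumptions: unencrypted assertion, attribute named "email".
    """
    root = ET.fromstring(base64.b64decode(saml_response_b64))
    path = f".//saml:Attribute[@Name='{attribute_name}']/saml:AttributeValue"
    node = root.find(path, {"saml": SAML_URI})
    return node.text if node is not None else None


def oidc_email(id_token):
    """Read the email claim from a JWT payload. Does NOT verify the signature."""
    payload = id_token.split(".")[1]
    payload += "=" * (-len(payload) % 4)  # restore the padding JWTs omit
    return json.loads(base64.urlsafe_b64decode(payload)).get("email")


# Hypothetical samples standing in for captured traffic.
xml = (
    f'<saml:Assertion xmlns:saml="{SAML_URI}"><saml:AttributeStatement>'
    '<saml:Attribute Name="email">'
    "<saml:AttributeValue>testuser1@example.com</saml:AttributeValue>"
    "</saml:Attribute></saml:AttributeStatement></saml:Assertion>"
)
sample_saml = base64.b64encode(xml.encode()).decode()
claims = json.dumps({"email": "testuser1@example.com"}).encode()
sample_token = "header." + base64.urlsafe_b64encode(claims).decode().rstrip("=") + ".sig"

scim_value = "testuser1"  # hypothetical value sent by the SCIM mapping
print(saml_email(sample_saml) == scim_value, oidc_email(sample_token) == scim_value)
```

Because neither function checks a signature, the sketch is suitable for diagnosis only. Captured responses and tokens are credentials, so decode them locally.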

Step 2 — Identify the scope of the problem

  • Most or all provisioned people affected: This is a systemic attribute mapping problem. The fix is in Okta's SCIM attribute mapping.

  • One or two people affected: The issue is specific to those accounts. Check their user profiles directly.
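
The two cases above can be sketched as a simple count, assuming you have collected the SCIM value and the SSO value for each person. Reading "most" as more than half is an assumption, and the function name and records are hypothetical.

```python
def classify_scope(records):
    """records maps a person to a (scim_value, sso_value) pair."""
    affected = sorted(name for name, (scim, sso) in records.items() if scim != sso)
    if not affected:
        return "no mismatch", affected
    if len(affected) * 2 > len(records):  # assumption: "most" means more than half
        return "systemic", affected
    if len(affected) <= 2:
        return "account-specific", affected
    return "review both mappings and profiles", affected


# Hypothetical data: one of three people is affected.
records = {
    "ana": ("ana@example.com", "ana@example.com"),
    "ben": ("ben", "ben@example.com"),
    "cho": ("cho@example.com", "cho@example.com"),
}
print(classify_scope(records))  # ('account-specific', ['ben'])
```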

Step 3 — Verify Okta user profiles directly

  1. Go to Directory → People → [User] → Profile.

  2. Compare the Login and Email field values. If SCIM reads one of these fields and SSO reads the other, any difference between them produces a mismatch.
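
To run the same comparison across the whole directory, a script can page through Okta's Users API. This is a minimal sketch, assuming the /api/v1/users endpoint, an SSWS API token with read access, and Link header pagination; confirm these against Okta's API reference for your tenant. The function names and sample users are hypothetical.

```python
import json
import re
import urllib.request


def next_link(link_headers):
    """Return the rel="next" URL from a list of Link header values, if any."""
    match = re.search(r'<([^>]+)>;\s*rel="next"', ", ".join(link_headers))
    return match.group(1) if match else None


def list_okta_users(domain, api_token):
    """Yield user objects page by page (assumed endpoint and auth scheme)."""
    url = f"https://{domain}/api/v1/users?limit=200"
    headers = {"Authorization": f"SSWS {api_token}", "Accept": "application/json"}
    while url:
        request = urllib.request.Request(url, headers=headers)
        with urllib.request.urlopen(request) as response:
            page = json.load(response)
            url = next_link(response.headers.get_all("Link") or [])
        yield from page


def login_email_differences(users):
    """Return (login, email) for each profile where the two fields differ."""
    pairs = ((u["profile"].get("login"), u["profile"].get("email")) for u in users)
    return [(login, email) for login, email in pairs if login != email]


# Hypothetical users in place of a live API call.
sample_users = [
    {"profile": {"login": "testuser1", "email": "testuser1@example.com"}},
    {"profile": {"login": "ana@example.com", "email": "ana@example.com"}},
]
print(login_email_differences(sample_users))
```

For a live check, pass the result of list_okta_users, called with your Okta domain and token, to login_email_differences. An empty email field also appears in the output, since it differs from the login.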


Resolution

Align both mappings to the same Okta field

The safest fix is to use user.email for both SCIM and SSO, because this field holds the canonical email address in Okta.

  1. Update SCIM mapping: In Provisioning → To App → Attribute Mappings, change the email (or userName) source to user.email.

  2. Update SSO claim (SAML): In Sign On → SAML Settings → Attribute Statements, change the email attribute value to user.email.

  3. Update SSO claim (OIDC): In Sign On → OpenID Connect ID Token → Claims, update the email claim to map to user.email.

  4. Click “Save.”
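
The effect of the SCIM change can be sketched with a trimmed SCIM 2.0 User resource (RFC 7643). The exact payload Okta sends may include more fields, and this article does not say whether Claude reads userName or emails, so the sketch checks both. The helper names and profile values are hypothetical.

```python
def scim_user(profile, username_source, email_source):
    """Build a trimmed SCIM 2.0 User resource from two attribute mappings."""
    return {
        "schemas": ["urn:ietf:params:scim:schemas:core:2.0:User"],
        "userName": profile[username_source],
        "emails": [{"value": profile[email_source], "primary": True}],
    }


def matches_sso(resource, sso_email):
    """Assumption: require both fields to match, since either may be used."""
    primary = next(e["value"] for e in resource["emails"] if e["primary"])
    return resource["userName"] == sso_email and primary == sso_email


# Hypothetical profile; SSO already asserts user.email.
profile = {"user.login": "testuser1", "user.email": "testuser1@example.com"}
sso_email = profile["user.email"]

before = scim_user(profile, "user.login", "user.email")
after = scim_user(profile, "user.email", "user.email")
print(matches_sso(before, sso_email), matches_sso(after, sso_email))  # False True
```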

Force a full re-sync

Critical: A full sync is required. An incremental sync will not update existing records after you change an attribute mapping.

  1. In Provisioning → To App, click “Force Sync” to trigger a full re-evaluation of everyone assigned.

  2. Alternatively, to sync specific people, go to Provisioning → Push Users, select the affected people, and click “Push Now.”

  3. Check the Okta System Log (Reports → System Log) for provisioning errors.

  4. Verify that the updated email values appear in the provisioning logs before people retry login.
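
For a large sync, filtering System Log events in a script can be faster than scanning them by hand. This is a minimal sketch, assuming events in the JSON shape returned by Okta's /api/v1/logs endpoint and an application.provision event type prefix; verify both against your own log output. The function name and sample events are hypothetical.

```python
def provisioning_failures(events, prefix="application.provision"):
    """Return (event type, people, reason) for each failed provisioning event.

    Assumptions: the event type prefix, the field names, and the target types.
    """
    failures = []
    for event in events:
        outcome = event.get("outcome") or {}
        if not event["eventType"].startswith(prefix):
            continue
        if outcome.get("result") != "FAILURE":
            continue
        people = [
            target.get("alternateId")
            for target in event.get("target") or []
            if target.get("type") in ("User", "AppUser")
        ]
        failures.append((event["eventType"], people, outcome.get("reason")))
    return failures


# Hypothetical events for illustration, not real log output.
events = [
    {"eventType": "application.provision.example",
     "outcome": {"result": "FAILURE", "reason": "example reason"},
     "target": [{"type": "User", "alternateId": "testuser1"}]},
    {"eventType": "application.provision.example",
     "outcome": {"result": "SUCCESS"},
     "target": [{"type": "User", "alternateId": "ana@example.com"}]},
]
print(provisioning_failures(events))
```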


Post-fix cleanup

After correcting the attribute mapping and completing the full sync:

  • Rogue free accounts: If organization creation wasn't restricted before the fix, some people may have created free personal Claude accounts. Contact our Support team for removal.

  • Ghost accounts (wrong-email seats): The originally provisioned accounts with the incorrect email may still exist in your organization, occupying seats that can never be used. Contact our Support team for deprovisioning.

  • Seat availability: If ghost accounts are occupying all contracted seats, new logins will fail with an out-of-seats error even after the mapping is fixed.

  • Re-adding affected people: After ghost account removal, people with the corrected email may need to be re-invited or re-provisioned.

  • Preventing recurrence: Enable "Restrict organization creation" in your organization's Identity and access settings so that unprovisioned people cannot create free accounts.
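
The ghost account and seat checks above reduce to set arithmetic. This is a minimal sketch, assuming you have the identifiers currently holding seats and the user.email values of everyone assigned in Okta. The function name and data are hypothetical.

```python
def cleanup_report(seat_holders, correct_emails, contracted_seats):
    """Hypothetical helper; both inputs are sets of strings."""
    ghosts = seat_holders - correct_emails   # seats that no SSO email matches
    missing = correct_emails - seat_holders  # people who may need re-adding
    free_now = contracted_seats - len(seat_holders)
    return {
        "ghost_candidates": sorted(ghosts),
        "to_re_add": sorted(missing),
        "free_seats_now": free_now,
        "free_seats_after_cleanup": free_now + len(ghosts),
    }


# Hypothetical data: two of three contracted seats are held by ghost accounts.
report = cleanup_report(
    seat_holders={"ana", "ben", "cho@example.com"},
    correct_emails={"ana@example.com", "ben@example.com", "cho@example.com"},
    contracted_seats=3,
)
print(report)
```

Here no seats are free until the two ghost accounts are removed, which is the out-of-seats case. Review the candidates before requesting removal, because a legitimate account that is not assigned in Okta would also be listed.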


Verification

After completing the fix and any cleanup:

  1. Check a sample of provisioned people and confirm that each email in the provisioning log exactly matches the email that SSO sends.

  2. Ask an affected person to clear browser cookies for claude.ai, then log in via SSO. They should land directly in your organization's workspace without error.

  3. Confirm people aren't creating free accounts. With organization creation restricted, blocked people see a clear error instead of landing on a personal account.

  4. If Claude Code was affected, have the person re-run claude auth login --sso (or, for a Console organization, claude auth login --console --sso) and confirm the email matches their provisioned seat.
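
The sample check in step 1 is easy to get wrong by eye, because values that differ only in case or whitespace look alike but are not an exact string match. A minimal sketch that flags these near misses, assuming you have a provisioned value and an SSO value per person; the function names and data are hypothetical.

```python
import random


def explain(provisioned, sso):
    """Describe how the provisioned value relates to the SSO value."""
    if provisioned == sso:
        return "exact match"
    if provisioned.strip().lower() == sso.strip().lower():
        return "differs only in case or surrounding whitespace"
    return "different value"


def spot_check(pairs, size, seed=None):
    """Check a random sample of up to `size` people."""
    names = random.Random(seed).sample(sorted(pairs), min(size, len(pairs)))
    return {name: explain(*pairs[name]) for name in names}


# Hypothetical (provisioned, sso) pairs.
pairs = {
    "ana": ("ana@example.com", "ana@example.com"),
    "ben": ("Ben@example.com", "ben@example.com"),
    "cho": ("cho", "cho@example.com"),
}
print(spot_check(pairs, size=2))
```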


Common issues

| Issue | Solution |
|-------|----------|
| Admin updates SAML claims but forgets SCIM attribute mappings (or vice versa) | Both must be updated. SCIM mappings are under Provisioning → To App; SAML claims are under Sign On → SAML Settings. |
| user.login contains a username (not email) for some people | Switch both to user.email and verify email fields are populated for everyone. |
| Incremental sync runs but emails don't update | Force Sync or Push Users is required after an attribute mapping change. |
| App-level profile attribute (appuser.email) differs from user profile (user.email) | Check if app-level attribute mappings override user profile values. |
| Emails updated but person still can't log in | Look for rogue free organizations or ghost accounts. Clear browser cookies and retry. Contact Support if it persists. |
| OIDC and SAML apps are separate Okta apps for Claude | Some organizations configure both. Ensure attribute alignment in both apps. |
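
Two of these issues, app-level overrides and separate OIDC and SAML apps, can be checked together by comparing appuser.email in each app against user.email. This is a minimal sketch, assuming app user records shaped like those from Okta's /api/v1/apps/{appId}/users endpoint, where id is the Okta user ID. The function name, app labels, and data are hypothetical.

```python
def app_level_overrides(directory_emails, app_users_by_app):
    """Return (app, user id, user.email, appuser.email) for each difference.

    Assumption: an app user's "id" equals the Okta user ID.
    """
    findings = []
    for app, app_users in app_users_by_app.items():
        for app_user in app_users:
            expected = directory_emails.get(app_user["id"])
            actual = (app_user.get("profile") or {}).get("email")
            # Skip records that carry no app-level email at all.
            if actual is not None and actual != expected:
                findings.append((app, app_user["id"], expected, actual))
    return findings


# Hypothetical data: only the OIDC app holds a stale override.
directory = {"u1": "ana@example.com"}
apps = {
    "saml-app": [{"id": "u1", "profile": {"email": "ana@example.com"}}],
    "oidc-app": [{"id": "u1", "profile": {"email": "ana@old.example.com"}}],
}
print(app_level_overrides(directory, apps))
```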


When to contact Support

Contact our Support team in any of the following cases, and include your organization's domain, the affected person's email, and screenshots of your attribute mappings:

  • SCIM and SSO attributes appear identical but people still cannot access their seats.

  • You need confirmation of the email Claude recorded during SCIM provisioning for specific people.

  • You need help cleaning up ghost accounts or rogue free organizations.

  • People are hitting an out-of-seats error despite available contracted seats.
