Claude uses email as the primary identifier to match SSO logins to provisioned seats. In OneLogin, SCIM provisioning and SAML SSO are configured in separate tabs of the app and can reference different user profile fields, causing a mismatch that blocks access.
Applies to: Enterprise plans and Console organizations using SCIM provisioning. Team plans don't have SCIM provisioning, so this mismatch doesn't apply to them. See Set up JIT or SCIM provisioning for what's available on each plan.
Symptoms
People may experience one or more of the following when attempting to access your organization via SSO:
"Account creation is blocked" — The person authenticates via SSO but Claude cannot find a matching provisioned account. If your organization has organization creation restricted (recommended), the person is blocked entirely.
Landing on a free personal account — If organization creation is not restricted, the person bypasses your organization entirely and creates or lands on a free personal account instead of their provisioned seat.
"Please confirm your email" mismatch — The SSO callback shows a different email than the one the person entered at login.
Claude Code authentication failure — The Claude Code CLI shows an email mismatch error during the authentication flow.
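The first two symptoms share a cause and differ only in whether organization creation is restricted. Here is a minimal sketch of that branching. It is a simplified model, not Claude's actual login logic, and the function name, outcome labels, and sample values are hypothetical.

```python
def login_outcome(sso_email, provisioned_emails, org_creation_restricted):
    """Hypothetical model of where a person lands after SSO authentication."""
    if sso_email in provisioned_emails:
        return "provisioned seat"
    # No seat matches the SSO email, so the restriction setting decides.
    if org_creation_restricted:
        return "blocked"
    return "free personal account"


# Hypothetical data: SCIM sent a short name instead of the email address.
seats = {"jdoe"}
print(login_outcome("jane.doe@example.com", seats, True))   # blocked
print(login_outcome("jane.doe@example.com", seats, False))  # free personal account
```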
How this happens
OneLogin user profiles contain distinct fields for username and email, which may hold different values. SCIM provisioning parameters and SAML attribute statements are configured independently and can each pull from a different field:
OneLogin field | Typical value | Commonly used by |
Username | Short name or employee ID | Sometimes used in SCIM userName mapping |
Email | Valid email address | Recommended for both SCIM and SAML |
| May differ from email if SSO is used for non-email logins | Legacy or custom configurations |
Custom user fields | Custom attributes defined per org | Advanced attribute mappings |
A common mismatch: the SCIM Parameters tab maps the email attribute to Username (which may be an employee ID or short name) while the SAML attribute statement sends the Email field. Claude requires an exact string match between the two values, so the login doesn't match the provisioned seat.
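A small sketch of this mismatch, assuming each mapping simply reads one field from the user profile. The profile values and the helper name are hypothetical.

```python
def values_match(profile, scim_source, saml_source):
    """Hypothetical check: do SCIM and SAML send the identical string?"""
    scim_value = profile[scim_source]  # value used to provision the seat
    saml_value = profile[saml_source]  # value sent at login
    return scim_value == saml_value    # exact string match


# Hypothetical OneLogin profile where Username holds an employee ID.
profile = {"Username": "E10442", "Email": "jane.doe@example.com"}

print(values_match(profile, "Username", "Email"))  # False
print(values_match(profile, "Email", "Email"))     # True
```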
Common confusion: OneLogin's SCIM parameters and SAML attribute statements belong to the same app but are configured in different places. SCIM uses the Parameters tab, while SAML uses the SSO tab (or SAML-specific fields in the Parameters tab). Check both and make sure they use the same source field.
Diagnostic steps
Step 1 — Confirm the mismatch
Check the SCIM email: In the OneLogin Admin portal, go to Applications → [Claude app] → Parameters. Find the row for the email attribute Claude receives. The OneLogin value column shows which user field is sent.
Check the SAML email: In the same app, go to the SSO tab. Click More Actions → Edit SAML Response or check the SAML Attribute Statements section. Find the attribute for email and note its source field.
Check a specific person: In Users → [User], compare the Username and Email fields. If they differ, mapping SCIM to one field and SAML to the other will cause a mismatch.
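To see the value SAML actually sends, you can decode a captured SAML response, which is Base64-encoded XML under the HTTP-POST binding. This is a minimal sketch that assumes an unencrypted assertion and an attribute named "email" (your configuration may use another name). The helper name, sample response, and SCIM value are hypothetical, and no signature is validated.

```python
import base64
import xml.etree.ElementTree as ET

NS = {"saml": "urn:oasis:names:tc:SAML:2.0:assertion"}


def saml_attribute(encoded_response, name):
    """Hypothetical helper: first value of the named attribute, or None."""
    root = ET.fromstring(base64.b64decode(encoded_response))
    for attribute in root.iterfind(".//saml:Attribute", NS):
        if attribute.get("Name") == name:
            return attribute.findtext("saml:AttributeValue", namespaces=NS)
    return None


# Hypothetical, heavily trimmed SAML response.
sample_xml = b"""<samlp:Response xmlns:samlp="urn:oasis:names:tc:SAML:2.0:protocol"
    xmlns:saml="urn:oasis:names:tc:SAML:2.0:assertion">
  <saml:Assertion><saml:AttributeStatement>
    <saml:Attribute Name="email">
      <saml:AttributeValue>jane.doe@example.com</saml:AttributeValue>
    </saml:Attribute>
  </saml:AttributeStatement></saml:Assertion>
</samlp:Response>"""
encoded = base64.b64encode(sample_xml).decode("ascii")

scim_email = "jdoe"                            # hypothetical value sent by SCIM
saml_email = saml_attribute(encoded, "email")  # assumption: attribute is named "email"
print(saml_email)                # jane.doe@example.com
print(saml_email == scim_email)  # False
```

Decoding locally keeps the response, which contains authentication data, out of third-party decoder sites.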
Step 2 — Identify the scope of the problem
If most or all provisioned people show the same email format mismatch, the problem is systemic, and the fix is in your identity provider's (IdP's) SCIM attribute mapping.
If only one or two people are affected, the issue is likely specific to those accounts. Check their profiles directly.
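The scope check can be sketched as follows, assuming you have assembled a CSV of the value each protocol sends per person. The column names, sample rows, and the reading of "most" as more than half are assumptions, not a OneLogin export format.

```python
import csv
import io


def classify_scope(rows):
    """Hypothetical helper: return a scope label and the mismatched names."""
    mismatched = [r["name"] for r in rows if r["scim_email"] != r["saml_email"]]
    if not mismatched:
        return "no mismatch", mismatched
    if len(mismatched) > len(rows) / 2:  # assumption: "most" means more than half
        return "systemic", mismatched
    if len(mismatched) <= 2:
        return "account-specific", mismatched
    return "inconclusive", mismatched


# Hypothetical CSV; the column names are assumptions.
data = """name,scim_email,saml_email
Jane,jdoe,jane.doe@example.com
Alex,asmith,alex.smith@example.com
Lee,lkim,lee.kim@example.com
Sam,sam.roy@example.com,sam.roy@example.com
"""
rows = list(csv.DictReader(io.StringIO(data)))
print(classify_scope(rows))  # ('systemic', ['Jane', 'Alex', 'Lee'])
```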
Step 3 — Review user field values
Go to Users → [Affected User] → User Info.
Check both the Username and Email fields.
If Username is not a valid email address and SCIM reads from it, SCIM may be sending an invalid or non-matching value.
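The field review above can be approximated with a short script. This sketch uses a loose "looks like an email" pattern rather than full address validation, and the function name and messages are hypothetical.

```python
import re

# Assumption: loose shape check (text@text.text), not full email validation.
EMAIL_SHAPE = re.compile(r"[^@\s]+@[^@\s]+\.[^@\s]+")


def review_user(username, email):
    """Hypothetical helper: list findings for one person's profile fields."""
    findings = []
    if not EMAIL_SHAPE.fullmatch(username):
        findings.append("Username is not email-shaped")
    if not EMAIL_SHAPE.fullmatch(email):
        findings.append("Email is not email-shaped")
    if username != email:
        findings.append("Username and Email differ")
    return findings


print(review_user("jdoe", "jane.doe@example.com"))
# ['Username is not email-shaped', 'Username and Email differ']
```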
Resolution
Align both mappings to the Email field
OneLogin's Email field is the most reliable source for both SCIM and SAML, as it's designed to hold a valid email address.
Update the SCIM parameter: In Applications → [Claude app] → Parameters, find the row for the email attribute Claude receives. Change its Value to Email (the OneLogin Email field).
Update the SAML attribute statement: In the SSO tab (or Parameters for SAML attributes), set the email attribute to the same Email field.
Click "Save."
Trigger a full re-sync
Critical: A full sync is required. An incremental sync will not update existing records after you change an attribute mapping, so you must trigger a full restart of the provisioning cycle.
In the app's Provisioning tab, look for a Re-sync or Sync All option and run it.
To reprovision individual people: Go to Users → [User] → Applications, find the Claude app, and use Re-provision.
Check the OneLogin provisioning activity log for errors.
Verify that the updated email values appear in the log before asking people to log in again.
Post-fix cleanup
After correcting the attribute mapping and completing the full sync:
Rogue free accounts: If organization creation was not restricted before the fix, some people may have inadvertently created free personal Claude accounts. Contact our Support team to have these removed.
Ghost accounts (wrong-email seats): Accounts originally provisioned with the incorrect email may still exist in your organization, occupying seats no one can log in to. Contact our Support team to deprovision them.
Seat availability: If ghost accounts are occupying all contracted seats, new logins will fail with an out-of-seats error even after the mapping is fixed.
Re-adding affected people: After ghost accounts are removed, people with the corrected email may need to be re-invited or re-provisioned.
Prevent future occurrences: Enable "Restrict organization creation" in your organization's Identity and access settings.
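Before contacting Support, it may help to list likely ghost accounts and see how many seats they hold. A minimal sketch, assuming you have your organization's member emails and the emails SSO sends, and that each member occupies one seat. The function name and sample values are hypothetical.

```python
def seat_report(contracted_seats, member_emails, sso_emails):
    """Hypothetical helper: compare seat holders with the emails SSO sends."""
    ghosts = sorted(member_emails - sso_emails)    # seats no SSO email matches
    unseated = sorted(sso_emails - member_emails)  # people without a matching seat
    free_now = contracted_seats - len(member_emails)  # assumption: one seat per member
    return {
        "ghost_candidates": ghosts,
        "unseated": unseated,
        "free_now": free_now,
        "free_after_cleanup": free_now + len(ghosts),
    }


members = {"jdoe@corp.example.com", "asmith@corp.example.com", "lee.kim@example.com"}
sso = {"jane.doe@example.com", "alex.smith@example.com", "lee.kim@example.com"}

report = seat_report(3, members, sso)
print(report["free_now"])            # 0
print(report["free_after_cleanup"])  # 2
```

Here all three seats are taken, so the two unseated people would hit the out-of-seats error until the ghost accounts are removed. Review the candidates by hand, since a member could be absent from the SSO list for other reasons.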
Verification
Check a sample of provisioned people and confirm that each email in the provisioning log exactly matches the email SSO sends.
Ask an affected person to clear browser cookies for claude.ai, then log in via SSO.
Confirm people aren't creating free accounts.
If Claude Code was affected, have the person re-run `claude auth login --enterprise` and confirm the email matches their provisioned seat.
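The sample check in the first step can be sketched as follows, assuming you have copied the logged and SSO emails into dictionaries keyed by a shared user ID. The helper name, IDs, and emails are hypothetical.

```python
import random


def spot_check(log_emails, sso_emails, sample_size, seed=0):
    """Hypothetical helper: IDs in a random sample whose emails don't match."""
    ids = sorted(log_emails)
    sample = random.Random(seed).sample(ids, min(sample_size, len(ids)))
    # A person missing from the SSO data also counts as a failure.
    return sorted(uid for uid in sample if log_emails[uid] != sso_emails.get(uid))


log = {1: "jane.doe@example.com", 2: "asmith", 3: "lee.kim@example.com"}
sso = {1: "jane.doe@example.com", 2: "alex.smith@example.com", 3: "lee.kim@example.com"}

print(spot_check(log, sso, sample_size=3))  # [2]
```

An empty result only covers the people sampled, so a larger sample gives more confidence that the re-sync reached everyone.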
Common issues
Issue | Solution |
Username field holds a short name or employee ID, not an email | Switch SCIM to use the Email field. |
SAML attributes were updated but SCIM parameters were not | Update both the Parameters tab (for SCIM) and the SSO/SAML attributes; changing one does not change the other. |
Re-sync doesn't appear to trigger | Try removing affected people from the app, then re-assigning them. |
Custom user fields are mapped but blank for some people | Switch to the standard Email field. |
Emails updated in SCIM but person still can't log in | Check for rogue free orgs or ghost accounts. Clear browser cookies and retry. |
"Invite domain not allowed" when trying to re-add people | Your organization's domain may not be verified in Claude. Contact Support. |
When to contact Support
Contact our Support team with your organization's domain, the affected person's email, and screenshots of your attribute mappings when:
SCIM and SSO attributes appear identical but people still cannot access their seats.
You need confirmation of the email Claude recorded during SCIM provisioning for specific people.
You need help cleaning up ghost accounts or rogue free orgs.
People are hitting an out-of-seats error despite available contracted seats.
