Ping Identity SSO/SCIM email mismatch

Claude uses email as the primary identifier to match SSO logins to provisioned seats. Ping Identity products (PingOne and PingFederate) have flexible, layered attribute configuration. When SCIM provisioning and SAML/OIDC SSO pull the email from different user attributes, the two values can differ, and that mismatch blocks access.

Applies to: Enterprise plans and Console organizations using SCIM provisioning. Team plans don't have SCIM provisioning, so this mismatch scenario doesn't apply to them. See Set up JIT or SCIM provisioning for what's available on each plan.


Symptoms

People may experience one or more of the following when attempting to access your organization via SSO:

  • "Account creation is blocked" — The person authenticates via SSO but Claude cannot find a matching provisioned account.

  • Landing on a free personal account — If organization creation is not restricted, the person bypasses your organization entirely.

  • "Check which account you're signed in to" mismatch — The SSO callback shows a different email than the one the person entered at login.

  • Claude Code authentication failure — The Claude Code CLI shows an email mismatch error during the authentication flow.


How this happens

Ping Identity products allow granular attribute mapping at multiple levels (directory, IdP adapter, SP connector, application). SCIM and SSO can each traverse different paths through these layers, resulting in different email values reaching Claude:

| Ping attribute                       | Typical value                                 | Commonly used by                                |
|--------------------------------------|-----------------------------------------------|-------------------------------------------------|
| email (PingOne)                      |                                               | Recommended for both SCIM and SAML/OIDC         |
| username (PingOne)                   | testuser1 or [email protected]                | Default login identifier; may differ from email |
| IdP adapter attribute (PingFederate) | Varies by adapter type (LDAP, HTML Form, etc.) | PingFederate identity sources                  |
| LDAP mail attribute                  |                                               | Directory-sourced email in PingFederate         |
| LDAP sAMAccountName or uid           | May be employee ID or short username          | Sometimes mapped to email by mistake            |
| Custom population attributes         | Custom fields defined per environment         | Advanced PingOne configurations                 |

Claude requires an exact string match between the SCIM-provisioned email and the SSO-asserted email.
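
To illustrate what that rule could mean in practice, here is a minimal sketch that compares two values. The function name and the example.com addresses are hypothetical, and this is not Claude's own matching code.

```python
def describe_email_match(scim_email: str, sso_email: str) -> str:
    """Hypothetical helper: classify how the two email values relate."""
    if scim_email == sso_email:
        return "exact match"
    return "different values"


# Hypothetical values for illustration only.
print(describe_email_match("jane.doe@example.com", "jane.doe@example.com"))  # exact match
print(describe_email_match("jane.doe@example.com", "jdoe@example.com"))      # different values
```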

PingFederate note: PingFederate's attribute contract system is especially complex because the email can pass through multiple layers (LDAP → IdP adapter → adapter contract → SP connector → assertion). A wrong mapping at any layer causes the wrong value to reach Claude, so trace the value end-to-end.
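
One way to organize an end-to-end trace is to write down the value seen at each layer, in order, and look for the first layer where it stops matching. The sketch below assumes you collect those values by hand; the helper name and the sample values are hypothetical.

```python
from typing import Optional


def first_divergence(trace: list[tuple[str, str]], expected: str) -> Optional[str]:
    """Hypothetical helper: return the first layer whose value differs from expected."""
    for layer, value in trace:
        if value != expected:
            return layer
    return None  # every layer carried the expected value


# Hypothetical values recorded at each PingFederate layer, in flow order.
trace = [
    ("LDAP", "jane.doe@example.com"),
    ("IdP adapter", "jane.doe@example.com"),
    ("adapter contract", "jdoe"),
    ("SP connector", "jdoe"),
    ("assertion", "jdoe"),
]

print(first_divergence(trace, "jane.doe@example.com"))  # adapter contract
```

Later layers usually just pass the wrong value along, so the first layer that diverges is the most likely place to fix.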


Diagnostic steps

Step 1 — Confirm the mismatch (PingOne)

  1. Check SCIM attribute mapping: In PingOne Admin, go to Connections → Applications → [Claude app] → Attribute Mappings. Find the attribute mapped to emails[primary].value or email. Note the PingOne user attribute used as the source.

  2. Check SSO attribute mapping: In the same app, go to the SAML or OIDC tab and find the attribute or claim mapped to email. Note its source attribute.

  3. If SCIM and SSO reference different PingOne attributes, you've confirmed the mismatch.
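
To see the email SSO actually sends, you can decode a captured SAML response or OIDC ID token. This is a minimal sketch, assuming an unencrypted SAML assertion with an attribute named email and an ID token in signed JWT form; the helper names and sample data are hypothetical. It does not verify signatures, so use it for diagnosis only.

```python
import base64
import json
import xml.etree.ElementTree as ET
from typing import Optional

SAML_NS = {"saml": "urn:oasis:names:tc:SAML:2.0:assertion"}


def saml_email(saml_response_b64: str, attr_name: str = "email") -> Optional[str]:
    """Hypothetical helper. Assumption: the assertion is not encrypted."""
    root = ET.fromstring(base64.b64decode(saml_response_b64))
    for attr in root.iterfind(".//saml:Attribute", SAML_NS):
        if attr.get("Name") == attr_name:
            return attr.findtext("saml:AttributeValue", namespaces=SAML_NS)
    return None


def oidc_email(id_token: str) -> Optional[str]:
    """Hypothetical helper: read the email claim without verifying the signature."""
    payload = id_token.split(".")[1]
    payload += "=" * (-len(payload) % 4)  # JWT segments omit base64 padding
    return json.loads(base64.urlsafe_b64decode(payload)).get("email")


# Hypothetical, heavily trimmed samples standing in for captured values.
xml_doc = (
    '<samlp:Response xmlns:samlp="urn:oasis:names:tc:SAML:2.0:protocol" '
    'xmlns:saml="urn:oasis:names:tc:SAML:2.0:assertion">'
    "<saml:Assertion><saml:AttributeStatement>"
    '<saml:Attribute Name="email">'
    "<saml:AttributeValue>jdoe@example.com</saml:AttributeValue>"
    "</saml:Attribute></saml:AttributeStatement></saml:Assertion></samlp:Response>"
)
sample_saml = base64.b64encode(xml_doc.encode()).decode()

claims = json.dumps({"email": "jane.doe@example.com"}).encode()
sample_token = "header." + base64.urlsafe_b64encode(claims).decode().rstrip("=") + ".signature"

print(saml_email(sample_saml))   # jdoe@example.com
print(oidc_email(sample_token))  # jane.doe@example.com
```

Captured assertions and tokens are credentials, so decode them locally rather than pasting them into online tools.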

Step 1 (alternate) — Confirm the mismatch (PingFederate)

  1. In the PingFederate Admin console, locate the SP Connection for Claude.

  2. In Attribute Contract Fulfillment, find the email attribute and trace its source back to the IdP adapter or LDAP data store.

  3. Separately, check the SCIM provisioning connector or outbound provisioning channel for Claude and trace the source of the email attribute being sent.

  4. If the two traces lead to different directory attributes, you've confirmed the mismatch.
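
The two traces can be sketched as following each mapping back until it reaches a directory attribute. The dictionary below is a hypothetical, hand-written summary of your configuration (it is not a PingFederate export format), and all key names are assumptions.

```python
def resolve_source(mappings: dict[str, str], start: str) -> str:
    """Hypothetical helper: follow 'target -> source' links to the final source."""
    seen = set()
    current = start
    while current in mappings:
        if current in seen:
            raise ValueError(f"circular mapping at {current}")
        seen.add(current)
        current = mappings[current]
    return current  # nothing maps further back, so this is the origin


# Hypothetical mappings copied by hand from the admin console.
mappings = {
    "sp_connection.email": "idp_adapter.subject",
    "idp_adapter.subject": "ldap.sAMAccountName",
    "scim_channel.email": "ldap.mail",
}

sso_source = resolve_source(mappings, "sp_connection.email")
scim_source = resolve_source(mappings, "scim_channel.email")
print(sso_source, scim_source)    # ldap.sAMAccountName ldap.mail
print(sso_source != scim_source)  # True, so the mismatch is confirmed
```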

Step 2 — Identify the scope of the problem

  • If most or all provisioned people share the same email format mismatch, this is a systemic attribute mapping problem. The fix is in your IdP's SCIM attribute mapping.

  • If only one or two people are affected, the issue is likely specific to those accounts. Check their profile directly.
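
If you have SCIM and SSO email values for several people, a rough sketch like this can apply the two rules above. Reading "most" as more than half is an assumption, and the helper name and data are hypothetical. It only counts mismatches; check by eye that they follow the same pattern.

```python
def classify_scope(pairs: dict[str, tuple[str, str]]) -> str:
    """Hypothetical helper. pairs maps a person to (SCIM email, SSO email)."""
    mismatched = [person for person, (scim, sso) in pairs.items() if scim != sso]
    if not mismatched:
        return "no mismatch"
    # Assumption: "most or all" means more than half of the people checked.
    if len(mismatched) > len(pairs) / 2:
        return "systemic"
    if len(mismatched) <= 2:
        return "account-specific"
    return "inconclusive"  # neither rule clearly applies


# Hypothetical data.
pairs = {
    "jane": ("jane.doe@example.com", "jdoe@example.com"),
    "raj": ("raj.patel@example.com", "rpatel@example.com"),
    "mei": ("mei.chen@example.com", "mchen@example.com"),
    "sam": ("sam@example.com", "sam@example.com"),
}
print(classify_scope(pairs))  # systemic
```

With only a handful of people the two rules can overlap, so a larger sample gives a more reliable answer.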

Step 3 — Check attribute values for a specific person

  1. PingOne: Go to Identities → Users → [User] and compare the Username and Email field values.

  2. PingFederate with LDAP: Check the person's LDAP record and compare mail, userPrincipalName, sAMAccountName, and any other attributes being used in your adapter mapping.
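
For the LDAP case, it can help to work backward: take the email each path sent and find which attributes in the person's record hold that value. This sketch assumes a simple LDIF export with one unfolded "name: value" pair per line and no base64-encoded values; the helper name and the record are hypothetical.

```python
def matching_attributes(ldif: str, value: str) -> list[str]:
    """Hypothetical helper: list attributes whose value equals the given string."""
    matches = []
    for line in ldif.splitlines():
        # Assumption: unfolded "name: value" lines; base64 values are not decoded.
        name, sep, attr_value = line.partition(": ")
        if sep and attr_value == value:
            matches.append(name)
    return matches


# Hypothetical LDAP record.
record = """dn: CN=Jane Doe,OU=Staff,DC=example,DC=com
mail: jane.doe@example.com
userPrincipalName: jdoe@corp.example.com
sAMAccountName: jdoe"""

print(matching_attributes(record, "jane.doe@example.com"))   # ['mail']
print(matching_attributes(record, "jdoe@corp.example.com"))  # ['userPrincipalName']
```

If the SCIM value points to one attribute and the SSO value points to another, those are the likely sources behind each mapping.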


Resolution

PingOne — Align both mappings to the email attribute

  1. In Connections → Applications → [Claude app], open Attribute Mappings.

  2. For SCIM: Ensure emails[primary].value maps to PingOne's Email Address attribute.

  3. For SAML/OIDC: Ensure the email attribute or claim also maps to PingOne's Email Address attribute.

  4. Save changes.
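
As a sketch of the aligned result, emails[primary].value refers to the entry in the SCIM user's emails list that is marked primary, and it should equal the email that SSO asserts. The payload below follows the standard SCIM user shape with hypothetical values, and the helper name is an assumption; it is not PingOne's exact output.

```python
from typing import Optional


def scim_primary_email(user: dict) -> Optional[str]:
    """Hypothetical helper: return the value of the email marked primary."""
    for entry in user.get("emails", []):
        if entry.get("primary") is True:
            return entry.get("value")
    return None  # no primary email in this payload


# Hypothetical SCIM user and SSO claims after both map to Email Address.
scim_user = {
    "schemas": ["urn:ietf:params:scim:schemas:core:2.0:User"],
    "userName": "testuser1",
    "emails": [
        {"value": "jdoe@old.example.com", "type": "other"},
        {"value": "jane.doe@example.com", "type": "work", "primary": True},
    ],
}
sso_claims = {"email": "jane.doe@example.com"}

print(scim_primary_email(scim_user) == sso_claims["email"])  # True
```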

PingFederate — Align attribute contract across all layers

  1. In the SP Connection for Claude, go to Attribute Contract Fulfillment.

  2. Find the email attribute. Ensure its source is the same LDAP or data store attribute used in your SCIM outbound provisioning channel.

  3. If using a custom IdP adapter, ensure the adapter's contract includes the canonical email attribute and that it's correctly mapped through to the SP connection.

  4. Update SCIM provisioning to use the same source attribute.
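
The conditions in these steps can be written as a small checklist. This is a sketch, assuming mail is your canonical email attribute, that the adapter contract uses the same attribute name, and that you enter the directory sources by hand; the function and parameter names are hypothetical.

```python
from typing import Optional


def alignment_problems(
    sp_source: str,
    scim_source: str,
    adapter_contract: Optional[set[str]] = None,  # None if no custom IdP adapter
    canonical: str = "mail",  # assumption: mail is the canonical email attribute
) -> list[str]:
    """Hypothetical helper: list what still needs fixing."""
    problems = []
    if sp_source != canonical:
        problems.append(f"SP Connection email comes from {sp_source}")
    if scim_source != canonical:
        problems.append(f"SCIM channel email comes from {scim_source}")
    if adapter_contract is not None and canonical not in adapter_contract:
        problems.append(f"adapter contract is missing {canonical}")
    return problems


# Hypothetical state: the SP Connection was fixed but SCIM was not.
print(alignment_problems("mail", "uid", {"subject", "mail"}))  # ['SCIM channel email comes from uid']
```

An empty list means the SP Connection, the SCIM channel, and any custom adapter contract all agree on the same attribute.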

Trigger a full re-sync

Critical: a full sync is required. An incremental sync will not update existing records after you change an attribute mapping. You must restart the provisioning cycle in full so that every record is pushed again.

  1. PingOne: In the app's provisioning settings, trigger a full provisioning cycle. You may need to disable and re-enable provisioning to force a complete re-push.

  2. PingFederate: Trigger a full sync in your outbound provisioning channel. Check your provisioning logs to confirm the updated email values are being sent.

  3. Verify that updated email values appear in provisioning logs before asking people to retry login.


Post-fix cleanup

After correcting the attribute mapping and completing the full sync:

  • Rogue free accounts: If organization creation was not restricted before the fix, some people may have inadvertently created free personal Claude accounts. Contact our Support team to have these removed.

  • Ghost accounts (wrong-email seats): Seats provisioned under the wrong email may remain after the fix. Contact our Support team to deprovision them.

  • Seat availability: If ghost accounts are occupying all contracted seats, new logins will fail. Contact our Support team to free those seats.

  • Re-adding affected people: After ghost accounts are removed, people may need to be re-invited or re-provisioned.

  • Prevent future occurrences: Enable "Restrict organization creation" in your organization's Identity and access settings.
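
Before contacting Support, you may want a list of likely ghost accounts. This sketch assumes you have one list of emails currently holding seats and one list of emails your IdP sent in the full sync; the helper names, seat count, and addresses are hypothetical.

```python
def ghost_candidates(seat_emails: list[str], synced_emails: list[str]) -> list[str]:
    """Hypothetical helper: seats whose email the IdP no longer sends."""
    return sorted(set(seat_emails) - set(synced_emails))


def open_seats(contracted: int, seat_emails: list[str]) -> int:
    """Hypothetical helper. Assumption: each distinct email uses one seat."""
    return max(0, contracted - len(set(seat_emails)))


# Hypothetical data.
seat_emails = ["jdoe@example.com", "jane.doe@example.com", "rpatel@example.com"]
synced_emails = ["jane.doe@example.com", "raj.patel@example.com"]

print(ghost_candidates(seat_emails, synced_emails))  # ['jdoe@example.com', 'rpatel@example.com']
print(open_seats(3, seat_emails))                    # 0
```

Treat the result as candidates to review, since a seat could be missing from the sync for other reasons.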


Verification

  1. Check a sample of provisioned people and confirm that the email in the provisioning log exactly matches the email that SSO sends.

  2. Ask an affected person to clear browser cookies for claude.ai, then log in via SSO.

  3. Confirm that people land in your organization rather than creating free personal accounts.

  4. If Claude Code was affected, have the person re-run claude auth login --sso (or, for a Console organization, claude auth login --console --sso) and confirm the email matches their provisioned seat.
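
The sample check and the choice of login command can be sketched as follows. It assumes you have copied provisioning-log emails and SSO emails into two dictionaries keyed by person; the helper names and data are hypothetical, and the commands are the ones listed in step 4.

```python
import random
import shlex


def sample_mismatches(log: dict[str, str], sso: dict[str, str], k: int, seed: int = 0) -> list[str]:
    """Hypothetical helper: check up to k people who appear in both sources."""
    people = sorted(set(log) & set(sso))
    sample = random.Random(seed).sample(people, min(k, len(people)))
    return sorted(person for person in sample if log[person] != sso[person])


def login_command(console_org: bool) -> str:
    """Hypothetical helper: build the Claude Code login command to re-run."""
    args = ["claude", "auth", "login"]
    if console_org:
        args.append("--console")
    args.append("--sso")
    return shlex.join(args)


# Hypothetical data.
log = {"jane": "jane.doe@example.com", "raj": "rpatel@example.com"}
sso = {"jane": "jane.doe@example.com", "raj": "raj.patel@example.com"}

print(sample_mismatches(log, sso, k=10))  # ['raj']
print(login_command(console_org=True))    # claude auth login --console --sso
```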


Common issues

| Issue | Solution |
|-------|----------|
| PingOne username field used instead of email | Switch the SCIM mapping to PingOne's Email Address attribute. |
| PingFederate attribute mismatch across contract layers | Trace the email attribute end-to-end: LDAP source → IdP adapter → adapter contract → SP connector → assertion. |
| LDAP sAMAccountName or uid mapped as email source | Use the LDAP mail attribute instead. |
| Incremental provisioning sync doesn't update existing records | Run a full re-sync after changing attribute mappings. |
| Attribute contract updated in PingFederate but SCIM connector not updated | Update both the SP connection and the outbound SCIM provisioning channel; each is configured independently. |
| Emails updated in SCIM but person still can't log in | Check for rogue free organizations or ghost accounts. Clear browser cookies and retry. |


When to contact Support

Contact our Support team with your organization's domain, the affected person's email, and screenshots of your attribute mappings when:

  • SCIM and SSO attributes appear identical but people still cannot access their seats.

  • You need confirmation of the email Claude recorded during SCIM provisioning for specific people.

  • You need help cleaning up ghost accounts or rogue free organizations.

  • People are hitting an out-of-seats error despite available contracted seats.
