Google Workspace SSO setup

This guide helps you configure Claude to use Google Workspace as your identity provider for SSO and automated user provisioning. It applies to Team plans, Enterprise plans, and Console organizations.

Prerequisites

  • A Claude Team plan, Enterprise plan, or Console organization with a parent organization (see Important considerations before enabling SSO for Console parent org requirements)

  • Owner or Primary Owner role (Team and Enterprise) or Admin role (Console)

  • Google Workspace Super Admin access

  • Your domain verified in your organization's settings (see Set up single sign-on for the full setup path, including domain verification)

Where to find your configuration values

The ACS URL, Entity ID, and SCIM credentials referenced below come from the WorkOS setup flow in your organization's settings, not from Support.

Start the SSO setup flow there and keep it open alongside the Google Admin console as you work through the steps below.


Step 1 — Add a custom SAML app in Google Admin

  1. In the Google Admin console, go to Apps → Web and mobile apps → Add app → Add custom SAML app.

  2. Name it "Claude" and click "Next."

  3. Download the IdP metadata XML. You'll upload this in the WorkOS setup flow when prompted.

  4. Click "Next."
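
If you want to confirm you downloaded the right file before uploading it, this minimal sketch reads the main fields from IdP metadata. It assumes the file follows the standard SAML 2.0 metadata layout. The function name, URLs, and certificate text are hypothetical placeholders, not values from Google or WorkOS.

```python
import xml.etree.ElementTree as ET

# Standard SAML 2.0 metadata and XML Signature namespaces.
NS = {
    "md": "urn:oasis:names:tc:SAML:2.0:metadata",
    "ds": "http://www.w3.org/2000/09/xmldsig#",
}


def summarize_idp_metadata(xml_text):
    """Hypothetical helper: return the entity ID, SSO URLs, and certificate presence."""
    root = ET.fromstring(xml_text)
    idp = root.find("md:IDPSSODescriptor", NS)
    if idp is None:
        raise ValueError("No IDPSSODescriptor found; this is not IdP metadata")
    cert = idp.find(".//ds:X509Certificate", NS)
    return {
        "entity_id": root.get("entityID"),
        "sso_urls": [s.get("Location") for s in idp.findall("md:SingleSignOnService", NS)],
        "has_certificate": cert is not None and bool((cert.text or "").strip()),
    }


# Assumed sample: placeholder URLs and certificate, not real metadata.
SAMPLE = """<md:EntityDescriptor xmlns:md="urn:oasis:names:tc:SAML:2.0:metadata"
    xmlns:ds="http://www.w3.org/2000/09/xmldsig#" entityID="https://idp.example.com/entity">
  <md:IDPSSODescriptor protocolSupportEnumeration="urn:oasis:names:tc:SAML:2.0:protocol">
    <md:KeyDescriptor use="signing">
      <ds:KeyInfo><ds:X509Data><ds:X509Certificate>PLACEHOLDER</ds:X509Certificate></ds:X509Data></ds:KeyInfo>
    </md:KeyDescriptor>
    <md:SingleSignOnService Binding="urn:oasis:names:tc:SAML:2.0:bindings:HTTP-POST"
        Location="https://idp.example.com/sso"/>
  </md:IDPSSODescriptor>
</md:EntityDescriptor>"""

print(summarize_idp_metadata(SAMPLE))
```

To check your own download, pass the file's contents in place of SAMPLE.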

Step 2 — Enter service provider details

  1. Enter the ACS URL and Entity ID from the WorkOS setup flow.

  2. Set Name ID format to EMAIL and Name ID to Basic Information > Primary email.

  3. Click "Next."
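
These three settings show up in the SAML assertion Google sends at sign-in, so a decoded assertion is one way to spot a typo. The sketch below assumes the standard SAML 2.0 layout (ACS URL as Recipient, Entity ID as Audience) and assumes the EMAIL option corresponds to the SAML emailAddress format. The function name, URLs, and address are hypothetical. It only compares strings and does not validate signatures.

```python
import xml.etree.ElementTree as ET

NS = {"saml": "urn:oasis:names:tc:SAML:2.0:assertion"}
# Assumption: the EMAIL Name ID format maps to this standard URN.
EMAIL_FORMAT = "urn:oasis:names:tc:SAML:1.1:nameid-format:emailAddress"


def check_sp_details(assertion_xml, acs_url, entity_id):
    """Hypothetical helper: list the settings that don't match the expected values."""
    root = ET.fromstring(assertion_xml)
    problems = []

    name_id = root.find(".//saml:Subject/saml:NameID", NS)
    if name_id is None or name_id.get("Format") != EMAIL_FORMAT:
        problems.append("Name ID format")

    data = root.find(".//saml:SubjectConfirmationData", NS)
    if data is None or data.get("Recipient") != acs_url:
        problems.append("ACS URL")

    audience = root.findtext(".//saml:Audience", default="", namespaces=NS)
    if audience.strip() != entity_id:
        problems.append("Entity ID")

    return problems


# Assumed sample: a trimmed assertion with placeholder values.
SAMPLE = f"""<saml:Assertion xmlns:saml="urn:oasis:names:tc:SAML:2.0:assertion">
  <saml:Subject>
    <saml:NameID Format="{EMAIL_FORMAT}">ana@example.com</saml:NameID>
    <saml:SubjectConfirmation Method="urn:oasis:names:tc:SAML:2.0:cm:bearer">
      <saml:SubjectConfirmationData Recipient="https://sp.example.com/acs"/>
    </saml:SubjectConfirmation>
  </saml:Subject>
  <saml:Conditions>
    <saml:AudienceRestriction>
      <saml:Audience>https://sp.example.com/entity</saml:Audience>
    </saml:AudienceRestriction>
  </saml:Conditions>
</saml:Assertion>"""

# An empty list means all three settings match.
print(check_sp_details(SAMPLE, "https://sp.example.com/acs", "https://sp.example.com/entity"))
```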

Step 3 — Configure attribute mapping

  1. In the Attribute mapping step, map the Google Directory attribute Primary email to the app attribute email.

  2. Click "Finish."
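
With this mapping, the email attribute and the Name ID both come from Primary email, so they should carry the same address. A minimal sketch of that check, assuming a standard SAML 2.0 AttributeStatement and a case-insensitive comparison; the function name and address are hypothetical.

```python
import xml.etree.ElementTree as ET

NS = {"saml": "urn:oasis:names:tc:SAML:2.0:assertion"}


def email_matches_name_id(assertion_xml):
    """Hypothetical helper: True if the email attribute equals the Name ID."""
    root = ET.fromstring(assertion_xml)
    name_id = root.findtext(".//saml:Subject/saml:NameID", default="", namespaces=NS)
    email = root.findtext(
        ".//saml:Attribute[@Name='email']/saml:AttributeValue", default="", namespaces=NS
    )
    # A missing attribute counts as a mismatch. Ignoring case is an assumption.
    return bool(email.strip()) and email.strip().lower() == name_id.strip().lower()


# Assumed sample: a trimmed assertion with a placeholder address.
SAMPLE = """<saml:Assertion xmlns:saml="urn:oasis:names:tc:SAML:2.0:assertion">
  <saml:Subject><saml:NameID>ana@example.com</saml:NameID></saml:Subject>
  <saml:AttributeStatement>
    <saml:Attribute Name="email">
      <saml:AttributeValue>ana@example.com</saml:AttributeValue>
    </saml:Attribute>
  </saml:AttributeStatement>
</saml:Assertion>"""

print(email_matches_name_id(SAMPLE))
```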

Step 4 — Enable auto-provisioning (SCIM)

Note: SCIM provisioning is available on Enterprise plans and eligible Console organizations only. If you're on a Team plan, skip this step—you can use JIT provisioning instead. See Set up JIT or SCIM provisioning.

  1. In the app's settings, go to the Autoprovisioning section and click "Configure autoprovisioning." You may need to enable this option in your Google Workspace admin settings first.

  2. Enter the Endpoint URL and Access token from the WorkOS setup flow.

  3. Map the primaryEmail attribute to the Claude email field.

  4. Enable provisioning and save.

Critical: Both SAML and SCIM must use the primary email (primaryEmail). If someone has aliases, make sure the address SCIM sends is their primary Google email. For troubleshooting, see Google Workspace SSO/SCIM email mismatch.
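
One way to catch a mismatch is to compare, for each person, the address SAML sends with the primary address on their SCIM record. This sketch assumes SCIM users follow the standard emails list with a primary flag (RFC 7643). Claude requires an exact string match, so the addresses are compared as they are. The function names, user keys, and addresses are hypothetical.

```python
def scim_primary_email(scim_user):
    """Hypothetical helper: return the SCIM email flagged as primary, or None."""
    for entry in scim_user.get("emails", []):
        if entry.get("primary"):
            return entry["value"]
    return None


def find_mismatches(users):
    """Return the keys whose SAML email differs from their SCIM primary email."""
    return [
        key
        for key, (saml_email, scim_user) in users.items()
        if saml_email != scim_primary_email(scim_user)
    ]


# Assumed sample: key -> (email sent by SAML, SCIM user record).
USERS = {
    "ana": ("ana@example.com", {"emails": [{"value": "ana@example.com", "primary": True}]}),
    # SCIM holds an alias as the primary address, so this user is flagged.
    "bo": ("bo@example.com", {"emails": [{"value": "robert@example.com", "primary": True}]}),
}

print(find_mismatches(USERS))  # prints ['bo']
```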

Step 5 — Assign the app to people or OUs

  1. In the app settings, click "User access."

  2. Enable the app for the relevant organizational units (OUs) or groups.

  3. Click "Save."

Step 6 — Verify

  1. If you enabled SCIM, check that provisioned people appear in your organization's member list.

  2. Have a test user log in via SSO and confirm they land in your organization's workspace.
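
For larger organizations, the member list check can be sketched as a set comparison. This assumes you have collected two lists of email addresses yourself: people assigned to the app in Google and members shown in your organization. The function name and addresses are hypothetical.

```python
def compare_rosters(assigned, members):
    """Hypothetical helper: report who is missing and who is unexpected."""
    # Claude requires an exact string match, so addresses are compared as they are.
    assigned_set = set(assigned)
    member_set = set(members)
    return {
        "not_provisioned": sorted(assigned_set - member_set),
        "not_assigned": sorted(member_set - assigned_set),
    }


# Assumed sample data.
ASSIGNED = ["ana@example.com", "bo@example.com"]
MEMBERS = ["ana@example.com", "cy@example.com"]

print(compare_rosters(ASSIGNED, MEMBERS))
```

Anyone under not_provisioned was assigned in Google but doesn't appear in the member list yet.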


Change your email domain

When someone signs in with SSO, Google sends the email address from your Claude SAML app's email attribute, and that address determines which Claude account they land in. You can't change the email address on an existing Claude account, so if Google starts sending new addresses, users land in new, empty accounts.
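
As a rough illustration, you can think of accounts as keyed by that address. The toy model below is an assumption for explanation only, not how Claude stores accounts; the function name, addresses, and chat titles are hypothetical.

```python
def sign_in(accounts, email_attribute):
    """Toy model: return the account for this address, creating an empty one if needed."""
    return accounts.setdefault(email_attribute, [])


# Assumed sample: each account is represented by its list of chats.
accounts = {"ana@old.example": ["Q3 plan", "Onboarding notes"]}

# Google keeps sending the old address: the existing account is found.
print(sign_in(accounts, "ana@old.example"))  # prints ['Q3 plan', 'Onboarding notes']

# Google sends the new address: a new, empty account is created.
print(sign_in(accounts, "ana@new.example"))  # prints []
```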

To keep users on their existing accounts, set up Google to keep sending Claude their current addresses.

Important: This approach doesn't work with Google directory sync (SCIM), which always sends the primary email. If you use directory sync, keep the old domain address as the primary email for Claude users and add the new domain address as an alias.

  1. Verify your new domain in Claude, and keep your old domain verified.

  2. In Google Workspace, create a custom user attribute and fill it in for everyone assigned to the Claude app. Enter the email address on their Claude account, or their own address if they don't have an account yet. Anyone left blank may not be able to sign in.

  3. In your Claude SAML app, change both of these from Primary email to your custom attribute: the source of the email attribute (under Attribute mapping) and Name ID (under Service provider details). Both values need to stay the same for each user when their primary email changes.

  4. Change the primary email for two or three test users. Have them sign in with SSO and confirm their chats are there.

  5. Turn on Require SSO for both domains. Without it, users who sign in another way with their new address land in a new, empty account.

  6. Change the primary email for everyone else, and keep their old addresses as aliases. Claude still sends account emails, such as data export codes, to the old address.

Keep both SAML settings (the email attribute source and Name ID) pointed at your custom attribute, and fill in the attribute for each new user you assign to the app. For help with custom attributes, contact Google Workspace support.
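
If you fill in the custom attribute with a script, this minimal sketch picks the value for each user and flags anyone still blank. It assumes the customSchemas shape used by the Google Admin SDK Directory API. The schema name ClaudeSSO, the field name claudeEmail, the function names, and the addresses are hypothetical. It builds data only and makes no API calls.

```python
# Hypothetical schema and field names; use the ones you created.
SCHEMA, FIELD = "ClaudeSSO", "claudeEmail"


def build_update(primary_email, claude_email=None):
    """Use the Claude account address, or the user's own address if there is no account yet."""
    return {"customSchemas": {SCHEMA: {FIELD: claude_email or primary_email}}}


def find_blank(directory_users):
    """Return the primary emails of users whose custom attribute is missing or empty."""
    return [
        user["primaryEmail"]
        for user in directory_users
        if not user.get("customSchemas", {}).get(SCHEMA, {}).get(FIELD)
    ]


# Assumed sample: one user filled in, one left blank.
USERS = [
    {"primaryEmail": "ana@new.example", **build_update("ana@new.example", "ana@old.example")},
    {"primaryEmail": "bo@new.example"},
]

print(find_blank(USERS))  # prints ['bo@new.example']
```

Running the blank check before you switch the SAML mapping helps you avoid sign-in problems for users you missed.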


Need help?

See Set up single sign-on for the end-to-end flow, including domain verification and choosing a provisioning approach. If you run into issues, contact our Support team with your organization's domain and a screenshot of your SAML configuration.
