# Microsoft Entra ID SSO setup

This guide walks you through configuring single sign-on (SSO) for Claude using Microsoft Entra ID (formerly Azure Active Directory) as your identity provider. It applies to Team plans, Enterprise plans, and Console organizations.

## Prerequisites

- A Claude Team plan, Enterprise plan, or Console organization with a parent organization (see **[Important considerations before enabling SSO](https://support.claude.com/en/articles/10276682)** for Console parent org requirements)

- Owner or Primary Owner role (Team and Enterprise) or Admin role (Console)

- Microsoft Entra ID P1 or P2 license (required for SCIM provisioning)

- Global Administrator or Application Administrator role in Entra

- Your domain verified in Claude's Identity and access settings (see **[Set up single sign-on](https://support.claude.com/en/articles/13132885)** for the full setup path, including domain verification)

## Where to find your configuration values

The Entity ID, Reply URL (ACS URL), and SCIM credentials referenced below come from the WorkOS setup flow in your Identity and access settings, not from Support.

- **Team and Enterprise plans:** go to **[claude.ai/admin-settings/identity](https://claude.ai/admin-settings/identity)**

- **Console organizations:** go to **[platform.claude.com/settings/identity](https://platform.claude.com/settings/identity)**

Start the SSO setup flow there and keep it open alongside the Entra Admin Center as you work through the steps below.

---

## Step 1 — Add Claude as an enterprise application in Entra

**Note:** "Enterprise applications" below refers to the section in Microsoft Entra's admin center—it's Microsoft's term for any app you integrate, and is unrelated to your Claude plan type.

1. In the **Entra Admin Center**, go to **Enterprise applications → New application**.

2. Search for "Claude" in the gallery. If it's listed, select it; otherwise, choose **Create your own application** and name it "Claude".

3. If you're creating your own application, select **Integrate any other application you don't find in the gallery**. Click **Create**.
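
If you script your tenant setup, the same step can be sketched against Microsoft Graph's `applicationTemplates/{id}/instantiate` endpoint instead of the admin center. This is a minimal sketch, not part of the supported setup flow: the function name is hypothetical, `TEMPLATE_ID` and `ACCESS_TOKEN` are placeholders, and it assumes your token has permission to create applications.

```python
import json
import urllib.request

GRAPH = "https://graph.microsoft.com/v1.0"


def build_create_app_request(template_id, access_token, name="Claude"):
    """Hypothetical helper: build (but don't send) a create-app request."""
    return urllib.request.Request(
        f"{GRAPH}/applicationTemplates/{template_id}/instantiate",
        # displayName is the name shown under Enterprise applications.
        data=json.dumps({"displayName": name}).encode("utf-8"),
        headers={
            "Authorization": f"Bearer {access_token}",
            "Content-Type": "application/json",
        },
        method="POST",
    )


# Assumption: both values are placeholders you replace with your own.
request = build_create_app_request("TEMPLATE_ID", "ACCESS_TOKEN")
print(request.get_method(), request.full_url)
```

The sketch only builds the request so you can review it first; pass it to `urllib.request.urlopen` to send it.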

## Step 2 — Configure SAML SSO

1. In your new application, click **Single sign-on → SAML**.

2. In **Basic SAML Configuration**, enter:

   - **Identifier (Entity ID):** from the WorkOS setup flow

   - **Reply URL (ACS URL):** from the WorkOS setup flow

   - **Sign-on URL:** **<https://claude.ai/login>**

3. In **Attributes & Claims**, ensure the email claim sends `user.mail` (or whichever attribute you'll use for the SCIM email).

4. Download the **Federation Metadata XML** and upload it in the WorkOS setup flow when prompted.
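
Before uploading, you can sanity-check that the downloaded file is identity provider metadata with a sign-on endpoint and a signing certificate. This is a minimal sketch, assuming standard SAML 2.0 metadata; the function name and the sample XML (including its `example.com` URLs and certificate text) are hypothetical.

```python
import xml.etree.ElementTree as ET

NS = {
    "md": "urn:oasis:names:tc:SAML:2.0:metadata",
    "ds": "http://www.w3.org/2000/09/xmldsig#",
}


def summarize_metadata(xml_data):
    """Hypothetical helper: report key fields from IdP metadata."""
    root = ET.fromstring(xml_data)
    idp = root.find("md:IDPSSODescriptor", NS)
    if idp is None:
        raise ValueError("No IDPSSODescriptor found; is this the right file?")
    # Count only certificates explicitly marked for signing.
    certs = idp.findall(
        "md:KeyDescriptor[@use='signing']/ds:KeyInfo/ds:X509Data/ds:X509Certificate",
        NS,
    )
    return {
        "idp_entity_id": root.get("entityID"),
        "sso_urls": [
            s.get("Location") for s in idp.findall("md:SingleSignOnService", NS)
        ],
        "signing_certs": len(certs),
    }


# Assumption: made-up sample. For a real file, pass its contents as bytes.
SAMPLE = """<EntityDescriptor xmlns="urn:oasis:names:tc:SAML:2.0:metadata"
    entityID="https://idp.example.com/tenant/">
  <IDPSSODescriptor protocolSupportEnumeration="urn:oasis:names:tc:SAML:2.0:protocol">
    <KeyDescriptor use="signing">
      <KeyInfo xmlns="http://www.w3.org/2000/09/xmldsig#">
        <X509Data><X509Certificate>PLACEHOLDER</X509Certificate></X509Data>
      </KeyInfo>
    </KeyDescriptor>
    <SingleSignOnService
        Binding="urn:oasis:names:tc:SAML:2.0:bindings:HTTP-Redirect"
        Location="https://idp.example.com/tenant/saml2"/>
  </IDPSSODescriptor>
</EntityDescriptor>"""

print(summarize_metadata(SAMPLE))
```

The `entityID` in this file identifies Entra as the identity provider, so it's expected to differ from the **Identifier (Entity ID)** you copied from the WorkOS setup flow.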

## Step 3 — Configure SCIM provisioning

**Note:** SCIM provisioning is available only on Enterprise plans and eligible Console organizations. If you're on a Team plan, skip this step; you can use just-in-time (JIT) provisioning instead. See **[Set up JIT or SCIM provisioning](https://support.claude.com/en/articles/13133195)**.

1. In the application, go to **Provisioning → Get Started**.

2. Set **Provisioning Mode** to **Automatic**.

3. Enter the **Tenant URL** and **Secret Token** from the WorkOS setup flow.

4. Click **Test Connection** to verify the credentials.

5. Under **Mappings**, ensure the email attribute mapping points to the same field as your SSO email claim (typically `user.mail`, which appears as `mail` in provisioning mappings).

6. Set **Provisioning Status** to **On** and save.
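
If **Test Connection** fails, a similar check can be sketched outside Entra: query the SCIM endpoint for a user that doesn't exist and expect an empty list back. This is a minimal sketch, assuming the **Tenant URL** is a standard SCIM 2.0 base URL and the **Secret Token** is sent as a bearer token; the function names, URL, and token value are hypothetical.

```python
import urllib.parse
import urllib.request
import uuid

LIST_RESPONSE = "urn:ietf:params:scim:api:messages:2.0:ListResponse"


def build_probe(tenant_url, secret_token):
    """Hypothetical helper: build a read-only query for a nonexistent user."""
    query = urllib.parse.urlencode(
        {"filter": f'userName eq "{uuid.uuid4()}"'},
        quote_via=urllib.parse.quote,  # encode spaces as %20 rather than +
    )
    return urllib.request.Request(
        f"{tenant_url.rstrip('/')}/Users?{query}",
        # Assumption: the Secret Token is used as a bearer token.
        headers={
            "Authorization": f"Bearer {secret_token}",
            "Accept": "application/scim+json",
        },
    )


def probe_succeeded(status, body):
    """Hypothetical helper: accept only HTTP 200 with an empty ListResponse."""
    return (
        status == 200
        and LIST_RESPONSE in body.get("schemas", [])
        and body.get("totalResults") == 0
    )


# Assumption: placeholder values; the request is built but not sent.
probe = build_probe("https://scim.example.com/v2/", "SECRET_TOKEN")
print(probe.get_method(), probe.full_url)
```

To run the check, send the request with `urllib.request.urlopen` and pass the status code and parsed JSON body to `probe_succeeded`. A random username keeps the query from touching a real account.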

**Critical:** The SCIM email and the SSO email must come from the same attribute. Mismatches are the most common cause of login failures. For troubleshooting, see **[Microsoft Entra ID SSO/SCIM email mismatch](https://support.claude.com/en/articles/13917829)**.
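
One way to spot a mismatch is to compare the email in a test user's SAML assertion with the email in that user's SCIM record. This is a minimal sketch, assuming a decoded, unencrypted assertion and Entra's default `emailaddress` claim name; the function names and sample data are hypothetical.

```python
import xml.etree.ElementTree as ET

NS = {"saml": "urn:oasis:names:tc:SAML:2.0:assertion"}
# Assumption: the app uses Entra's default email claim name.
EMAIL_CLAIM = "http://schemas.xmlsoap.org/ws/2005/05/identity/claims/emailaddress"


def saml_email(assertion_xml):
    """Hypothetical helper: return the email claim value, or None."""
    root = ET.fromstring(assertion_xml)
    for attribute in root.findall(".//saml:Attribute", NS):
        if attribute.get("Name") == EMAIL_CLAIM:
            return attribute.findtext("saml:AttributeValue", namespaces=NS)
    return None


def emails_match(assertion_xml, scim_email):
    """Require an exact match; a missing SAML email counts as a mismatch."""
    sso = saml_email(assertion_xml)
    return sso is not None and sso == scim_email


# Assumption: made-up data where SSO and SCIM draw on different attributes.
ASSERTION = f"""<Assertion xmlns="urn:oasis:names:tc:SAML:2.0:assertion">
  <AttributeStatement>
    <Attribute Name="{EMAIL_CLAIM}">
      <AttributeValue>jane.doe@example.com</AttributeValue>
    </Attribute>
  </AttributeStatement>
</Assertion>"""
SCIM_EMAIL = "jdoe@corp.example.com"

print(emails_match(ASSERTION, SCIM_EMAIL))  # False
```

The comparison is deliberately exact, so even a difference in letter case is flagged for review.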

## Step 4 — Assign people and groups

1. In **Users and groups**, assign the people or groups who should have access to Claude.

2. Only assigned people and groups will be provisioned and allowed to SSO.
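
For many people or groups, the assignment can be sketched with Microsoft Graph's `appRoleAssignedTo` endpoint on the application's service principal. This is a minimal sketch, assuming you've looked up the object IDs and app role ID in your own tenant and hold a token with permission to assign app roles; the function name and all uppercase values are hypothetical placeholders.

```python
import json
import urllib.request

GRAPH = "https://graph.microsoft.com/v1.0"


def build_assignment(service_principal_id, principal_id, app_role_id, token):
    """Hypothetical helper: build (but don't send) one assignment request."""
    body = {
        "principalId": principal_id,         # object ID of the user or group
        "resourceId": service_principal_id,  # object ID of the enterprise app
        "appRoleId": app_role_id,            # role being granted
    }
    return urllib.request.Request(
        f"{GRAPH}/servicePrincipals/{service_principal_id}/appRoleAssignedTo",
        data=json.dumps(body).encode("utf-8"),
        headers={
            "Authorization": f"Bearer {token}",
            "Content-Type": "application/json",
        },
        method="POST",
    )


# Assumption: placeholder IDs; one request is built per user or group.
assignments = [
    build_assignment("SP_ID", principal, "APP_ROLE_ID", "ACCESS_TOKEN")
    for principal in ("GROUP_ID", "USER_ID")
]
for assignment in assignments:
    print(assignment.get_method(), assignment.full_url)
```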

## Step 5 — Verify

1. If you enabled SCIM, trigger a provisioning cycle and confirm that the assigned people appear in Claude's admin settings.

2. Have a test user sign in with SSO and verify that they land in your organization's workspace.
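
For larger organizations, the provisioning check can be sketched as a comparison of two email lists. This is a minimal sketch, assuming you can collect the emails of people assigned in Entra and of people listed in Claude's admin settings; the function name and sample addresses are hypothetical.

```python
def compare_provisioning(assigned, provisioned):
    """Hypothetical helper: report differences between two email lists."""
    # Exact comparison: whitespace and letter case count as differences.
    expected = set(assigned)
    actual = set(provisioned)
    return {
        "missing": sorted(expected - actual),     # assigned, not in Claude
        "unexpected": sorted(actual - expected),  # in Claude, not assigned
    }


# Assumption: made-up sample addresses.
report = compare_provisioning(
    assigned=["Ana@example.com", "ben@example.com"],
    provisioned=["ana@example.com", "b.lee@example.com"],
)
print(report)
# {'missing': ['Ana@example.com', 'ben@example.com'], 'unexpected': ['ana@example.com', 'b.lee@example.com']}
```

If the same person shows up in both lists under different addresses, recheck the email attribute under **Mappings**.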

---

## Need help?

See **[Set up single sign-on](https://support.claude.com/en/articles/13132885)** for the end-to-end flow, including domain verification and choosing a provisioning approach. If you run into issues, contact **[our Support team](https://support.claude.com/en/articles/9015913)** with your Entra tenant ID and a screenshot of your SAML configuration.