# Okta SSO setup

This guide covers configuring SSO and SCIM provisioning for Claude with Okta as your identity provider. It applies to Team plans, Enterprise plans, and Console organizations.

## Prerequisites

- A Claude Team plan, Enterprise plan, or Console organization with a parent organization (see **[Important considerations before enabling SSO](https://support.claude.com/en/articles/10276682)** for Console parent organization requirements)

- Owner or Primary Owner role (Team and Enterprise) or Admin role (Console)

- Okta administrator access

- Your domain verified in Claude's Identity and access settings (see **[Set up single sign-on](https://support.claude.com/en/articles/13132885)** for the full setup path, including domain verification)

## Where to find your configuration values

The ACS URL, Entity ID, and SCIM credentials referenced below are provided in the WorkOS setup flow within your Identity and access settings.

- **Team and Enterprise plans:** go to **[claude.ai/admin-settings/identity](https://claude.ai/admin-settings/identity)**

- **Console organizations:** go to **[platform.claude.com/settings/identity](https://platform.claude.com/settings/identity)**

Start the SSO setup flow there and keep it open alongside the Okta Admin console as you work through the steps below.

---

## Step 1 — Create the Okta application

1. In the Okta Admin console, go to **Applications → Applications → Create App Integration**.

2. For the sign-in method, choose "SAML 2.0" (recommended) or "OIDC." Step 2 covers the SAML 2.0 configuration.

3. Name the app "Claude" and click "Next."

## Step 2 — Configure SAML

1. In the **Configure SAML** tab, enter:

   - **Single sign-on URL (ACS URL):** the value from the WorkOS setup flow

   - **Audience URI (Entity ID):** the value from the WorkOS setup flow

   - **Name ID format:** EmailAddress

   - **Application username:** Email

2. Under **Attribute Statements**, add an attribute named email with value user.email.

  1. If you use group mappings (JIT or SCIM provisioning with **Enable group mappings** turned on), also add a Group Attribute Statement named "groups" with a filter that includes every Okta group you map to a Claude role or seat type. Without it, sign-ins arrive with no group information: users can’t be assigned a mapped role, and under JIT with group mappings, a user whose sign-in includes no mapped group is removed from the organization at their next login. See **[Set up JIT or SCIM provisioning](https://support.claude.com/en/articles/13133195-set-up-jit-or-scim-provisioning)**.

3. Download the **Identity Provider metadata** XML and upload it in the WorkOS setup flow when prompted.
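
To see what these settings should produce, here is a minimal sketch that checks a decoded SAML assertion for the EmailAddress Name ID format, the `email` attribute, and (if you use group mappings) a mapped group. The sample assertion, the address, the group name `claude-users`, and the `check_assertion` helper are all hypothetical. The script only inspects the XML; it does not validate signatures.

```python
import xml.etree.ElementTree as ET

# Standard SAML 2.0 assertion namespace and EmailAddress Name ID format URI.
NS = {"saml": "urn:oasis:names:tc:SAML:2.0:assertion"}
EMAIL_FORMAT = "urn:oasis:names:tc:SAML:1.1:nameid-format:emailAddress"

# Hypothetical, trimmed assertion: the address and group name are made up.
SAMPLE = """
<saml:Assertion xmlns:saml="urn:oasis:names:tc:SAML:2.0:assertion">
  <saml:Subject>
    <saml:NameID Format="urn:oasis:names:tc:SAML:1.1:nameid-format:emailAddress">ada@example.com</saml:NameID>
  </saml:Subject>
  <saml:AttributeStatement>
    <saml:Attribute Name="email">
      <saml:AttributeValue>ada@example.com</saml:AttributeValue>
    </saml:Attribute>
    <saml:Attribute Name="groups">
      <saml:AttributeValue>claude-users</saml:AttributeValue>
    </saml:Attribute>
  </saml:AttributeStatement>
</saml:Assertion>
"""


def check_assertion(xml_text, mapped_groups=()):
    """Hypothetical helper: return a list of configuration problems."""
    root = ET.fromstring(xml_text.strip())
    problems = []

    name_id = root.find(".//saml:Subject/saml:NameID", NS)
    if name_id is None or name_id.get("Format") != EMAIL_FORMAT:
        problems.append("Name ID format is not EmailAddress")

    # Map each attribute name to its list of values.
    attrs = {
        attr.get("Name"): [v.text for v in attr.findall("saml:AttributeValue", NS)]
        for attr in root.iterfind(".//saml:Attribute", NS)
    }
    if not attrs.get("email"):
        problems.append("missing email attribute")

    # Only checked when group mappings are in use (mapped_groups is non-empty).
    if mapped_groups and set(mapped_groups).isdisjoint(attrs.get("groups", [])):
        problems.append("no mapped group in groups attribute")
    return problems


print(check_assertion(SAMPLE, {"claude-users"}))   # []
print(check_assertion(SAMPLE, {"claude-admins"}))  # ['no mapped group in groups attribute']
```

The second call shows the failure described in item 2: the assertion is otherwise well-formed, but none of its groups match a mapped group.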

## Step 3 — Enable SCIM provisioning

**Note:** SCIM provisioning is available on Enterprise plans and eligible Console organizations only. If you're on a Team plan, skip this step—you can use JIT provisioning instead. See **[Set up JIT or SCIM provisioning](https://support.claude.com/en/articles/13133195)**.

1. In the app, go to the **Provisioning** tab and click "Configure API Integration."

2. Check **Enable API integration** and enter the SCIM Base URL and API Token from the WorkOS setup flow.

3. Click "Test API credentials" to verify the connection, then save.

4. Under **To App**, enable **Create Users**, **Update User Attributes**, and **Deactivate Users**.

5. In **Attribute Mappings → To App**, confirm the email attribute maps to `user.email`, the same field your SAML assertion uses.
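
For context, the three **To App** options roughly correspond to standard SCIM 2.0 request bodies (RFC 7643 and RFC 7644). The sketch below builds generic examples of each; the exact requests Okta sends may differ. The profile values and helper functions are hypothetical, and using the email as `userName` is an assumption based on the **Application username** setting in Step 2.

```python
import json

# Schema URNs defined by SCIM 2.0 (RFC 7643 and RFC 7644).
USER_SCHEMA = "urn:ietf:params:scim:schemas:core:2.0:User"
PATCH_SCHEMA = "urn:ietf:params:scim:api:messages:2.0:PatchOp"


def create_user(profile):
    """Hypothetical helper: body for creating a user (Create Users)."""
    return {
        "schemas": [USER_SCHEMA],
        # Assumption: the application username is the email address.
        "userName": profile["email"],
        "name": {"givenName": profile["firstName"], "familyName": profile["lastName"]},
        # Sourced from user.email, the same field as the SAML attribute.
        "emails": [{"value": profile["email"], "primary": True}],
        "active": True,
    }


def replace_attribute(path, value):
    """Hypothetical helper: PATCH body that replaces a single attribute."""
    return {
        "schemas": [PATCH_SCHEMA],
        "Operations": [{"op": "replace", "path": path, "value": value}],
    }


# Hypothetical Okta profile.
profile = {"email": "ada@example.com", "firstName": "Ada", "lastName": "Lovelace"}

created = create_user(profile)                          # Create Users
updated = replace_attribute("name.familyName", "King")  # Update User Attributes
deactivated = replace_attribute("active", False)        # Deactivate Users

for body in (created, updated, deactivated):
    print(json.dumps(body, indent=2))
```

In this sketch, deactivation sets the user's `active` attribute to false rather than deleting the record.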

**Important:** SCIM and SAML must use the same Okta field for email. A common misconfiguration is SCIM using `user.login` while SAML uses `user.email`. If people can't log in after provisioning, see **[Okta SSO/SCIM email mismatch](https://support.claude.com/en/articles/13917840)**.
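
A mismatch like this matters for anyone whose two fields hold different values. The sketch below lists those people, assuming you have Okta profile data with `login` and `email` fields. The sample records and the `find_mismatches` helper are hypothetical, and the comparison is exact because Claude requires an exact string match.

```python
def find_mismatches(profiles, scim_field, saml_field):
    """Hypothetical helper: return (SCIM value, SAML value) pairs that differ."""
    mismatches = []
    for profile in profiles:
        scim_value = profile[scim_field]
        saml_value = profile[saml_field]
        # Claude requires an exact string match.
        if scim_value != saml_value:
            mismatches.append((scim_value, saml_value))
    return mismatches


# Hypothetical profiles: only the second has a login that differs from its email.
profiles = [
    {"login": "ada@example.com", "email": "ada@example.com"},
    {"login": "ghopper@corp.example.com", "email": "grace@example.com"},
]

# SCIM on user.login, SAML on user.email: the second person is affected.
print(find_mismatches(profiles, "login", "email"))
# [('ghopper@corp.example.com', 'grace@example.com')]

# Both on user.email: no mismatches.
print(find_mismatches(profiles, "email", "email"))
# []
```

Because people like the first profile have identical values in both fields, testing with only such an account can hide the problem.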

## Step 4 — Assign people or groups

1. In the **Assignments** tab, assign the people or Okta groups that should access Claude.

2. If you enabled SCIM, Okta automatically provisions assigned people. If you're using JIT, people are provisioned on their first SSO login.

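The timing rules above, together with the group mapping rule from Step 2, can be sketched as a small decision function. This is a simplified model of the behavior this guide describes, not Claude's implementation; the `next_action` helper, its event names, its return values, and the group names are hypothetical.

```python
def next_action(mode, event, is_member, login_groups=(), mapped_groups=()):
    """Hypothetical model: mode is "scim" or "jit", event is "assigned" or "login"."""
    if mode == "scim":
        # SCIM provisions a person once they are assigned to the app.
        return "provision" if event == "assigned" and not is_member else "none"
    if mode != "jit":
        raise ValueError(f"unknown mode: {mode}")

    # JIT acts only at SSO login; assignment alone provisions nothing.
    if event != "login":
        return "none"

    # Assumption: a non-empty mapped_groups means group mappings are enabled.
    if mapped_groups and set(login_groups).isdisjoint(mapped_groups):
        return "remove" if is_member else "no_mapped_role"
    return "none" if is_member else "provision"


print(next_action("scim", "assigned", is_member=False))  # provision
print(next_action("jit", "assigned", is_member=False))   # none
print(next_action("jit", "login", is_member=False))      # provision

# Existing JIT member whose sign-in carries no mapped group (hypothetical name).
print(next_action("jit", "login", is_member=True, mapped_groups={"claude-users"}))  # remove
```
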
## Step 5 — Verify

1. If you enabled SCIM, check the provisioning logs to confirm that the people you assigned were created in Claude.

2. Have a test user complete SSO and verify they land in your organization's workspace.
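
For a larger rollout, the SCIM check can be sketched as a comparison between the people you assigned in Okta and the people who were provisioned. This assumes you have compiled both lists as CSV data with an `email` column; that layout, the sample addresses, and both helper functions are hypothetical.

```python
import csv
import io


def read_emails(csv_file):
    """Hypothetical helper: collect normalized addresses from an "email" column."""
    return {row["email"].strip().lower() for row in csv.DictReader(csv_file)}


def compare(assigned, provisioned):
    """Hypothetical helper: report people present in only one of the two sets."""
    return {
        "missing": sorted(assigned - provisioned),     # assigned, not provisioned
        "unexpected": sorted(provisioned - assigned),  # provisioned, not assigned
    }


# Hypothetical in-memory CSV data standing in for your own files.
assigned_csv = io.StringIO("email\nada@example.com\ngrace@example.com\n")
provisioned_csv = io.StringIO("email\nada@example.com\nghopper@corp.example.com\n")

report = compare(read_emails(assigned_csv), read_emails(provisioned_csv))
print(report)
# {'missing': ['grace@example.com'], 'unexpected': ['ghopper@corp.example.com']}
```

If the same person appears under both keys with different addresses, check for the email mismatch described in Step 3.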

---

## Need help?

For the end-to-end flow, including domain verification and choosing a provisioning approach, see **[Set up single sign-on](https://support.claude.com/en/articles/13132885)**. If you run into issues, contact **[our Support team](https://support.claude.com/en/articles/9015913-how-to-get-support)** with your organization's domain and a screenshot of your Okta SAML configuration.