OneLogin SSO setup

This guide walks through configuring SSO and SCIM for Claude with OneLogin as your identity provider. It applies to Team plans, Enterprise plans, and Console organizations.

Prerequisites

  • A Claude Team plan, Enterprise plan, or Console organization with a parent organization (see Important considerations before enabling SSO for Console parent org requirements)

  • Owner or Primary Owner role (Team and Enterprise) or Admin role (Console)

  • OneLogin Super User access

  • A verified domain in your organization's settings (see Set up single sign-on for the full setup path, including domain verification)

Where to find your configuration values

The Audience (Entity ID), ACS URL, and SCIM credentials referenced below come from the WorkOS setup flow in your organization's settings, not from Support.

Start the SSO setup flow there and keep it open alongside the OneLogin Admin portal as you work through the steps below.


Step 1 — Create a new application in OneLogin

  1. In the OneLogin Admin portal, go to Applications → Applications → Add App.

  2. Search for "SAML Custom Connector" and select "SAML Custom Connector (Advanced)."

  3. Name it "Claude" and click "Save."

Step 2 — Configure SAML settings

  1. In the Configuration tab, enter the values from the WorkOS setup flow: Audience (EntityID), ACS (Consumer) URL, and ACS URL Validator (a regex that matches the ACS URL, or the exact ACS URL).

  2. Set SAML initiator to Service Provider.

  3. Set SAML nameID format to Email.

  4. In the SSO tab, download the metadata from the Issuer URL, then upload it in the WorkOS setup flow when prompted.
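
If you use a regex for the ACS URL Validator, an unescaped or unanchored pattern can match more URLs than you intend. Here is a minimal sketch of one way to build a strict pattern from the ACS URL. The URL and the acs_validator helper are hypothetical, and the sketch assumes the field accepts standard regex syntax with ^ and $ anchors.

```python
import re

# Hypothetical placeholder: use the ACS URL from your WorkOS setup flow.
ACS_URL = "https://sso.example.com/saml/acs/abc123"


def acs_validator(acs_url: str) -> str:
    """Hypothetical helper: return a regex that matches only acs_url."""
    # Escape metacharacters so that "." matches a literal dot.
    escaped = re.escape(acs_url)
    # Assumption: escaping "/" is harmless, and some regex syntaxes need it.
    escaped = escaped.replace("/", r"\/")
    # Anchor both ends so longer URLs containing this one do not match.
    return f"^{escaped}$"


pattern = acs_validator(ACS_URL)
print(pattern)  # ^https:\/\/sso\.example\.com\/saml\/acs\/abc123$
```

Paste the printed pattern into the validator field, and regenerate it if the ACS URL changes.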

Step 3 — Map attributes

  1. In the Parameters tab, add a field. Set Field name to email and Value to Email (the person's Email field in OneLogin).

  2. Use this same Email field for SCIM provisioning in Step 4.
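
To check what this mapping sends, you can inspect a decoded SAML assertion from a test login. The sketch below reads the NameID and the email attribute using standard SAML 2.0 element names. The sample assertion is hypothetical and trimmed (a real one has more elements and a signature), and read_identity is an illustrative helper.

```python
import xml.etree.ElementTree as ET

# Standard SAML 2.0 assertion namespace.
NS = {"saml": "urn:oasis:names:tc:SAML:2.0:assertion"}

# Hypothetical, trimmed assertion; replace it with one from a test login.
SAMPLE_ASSERTION = """\
<saml:Assertion xmlns:saml="urn:oasis:names:tc:SAML:2.0:assertion">
  <saml:Subject>
    <saml:NameID Format="urn:oasis:names:tc:SAML:1.1:nameid-format:emailAddress">jane@example.com</saml:NameID>
  </saml:Subject>
  <saml:AttributeStatement>
    <saml:Attribute Name="email">
      <saml:AttributeValue>jane@example.com</saml:AttributeValue>
    </saml:Attribute>
  </saml:AttributeStatement>
</saml:Assertion>
"""


def read_identity(assertion_xml: str):
    """Hypothetical helper: return (NameID, email), with None for missing values.

    For inspection only: this does not verify the assertion's signature.
    """
    root = ET.fromstring(assertion_xml)
    name_id = root.findtext(".//saml:NameID", namespaces=NS)
    # Select the attribute whose Name matches the field added in Parameters.
    email = root.findtext(
        ".//saml:Attribute[@Name='email']/saml:AttributeValue", namespaces=NS
    )
    return name_id, email


print(read_identity(SAMPLE_ASSERTION))  # ('jane@example.com', 'jane@example.com')
```

If the email value comes back as None, the field name may not match or the field may not be included in the assertion.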

Step 4 — Enable SCIM provisioning

Note: SCIM provisioning is available on Enterprise plans and eligible Console organizations only. If you're on a Team plan, skip this step—you can use JIT provisioning instead. See Set up JIT or SCIM provisioning.

  1. In the Provisioning tab, select Enable provisioning.

  2. Enter the SCIM Base URL and Bearer Token from the WorkOS setup flow.

  3. Enable Create user, Delete user, and Update user.

  4. In Entitlements, map the email attribute to the same OneLogin field you used for SAML in Step 3.

  5. Click "Save."
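
To show how the Base URL, Bearer Token, and email mapping fit together, here is a sketch of a generic SCIM 2.0 create-user request (RFC 7643 and RFC 7644). It is not OneLogin's exact payload. The URL, token, person, and create_user_request helper are hypothetical. The request is built but never sent.

```python
import json
from urllib.request import Request

# Hypothetical placeholders: real values come from the WorkOS setup flow.
SCIM_BASE_URL = "https://scim.example.com/scim/v2"
BEARER_TOKEN = "replace-with-your-token"


def create_user_request(user_name: str, email: str, given: str, family: str) -> Request:
    """Hypothetical helper: build (but do not send) a SCIM POST /Users request."""
    payload = {
        "schemas": ["urn:ietf:params:scim:schemas:core:2.0:User"],
        "userName": user_name,
        "name": {"givenName": given, "familyName": family},
        "emails": [{"value": email, "type": "work", "primary": True}],
        "active": True,
    }
    return Request(
        f"{SCIM_BASE_URL}/Users",
        data=json.dumps(payload).encode("utf-8"),
        method="POST",
        headers={
            # The Bearer Token authenticates each SCIM call.
            "Authorization": f"Bearer {BEARER_TOKEN}",
            "Content-Type": "application/scim+json",
        },
    )


request = create_user_request("jdoe", "jane@example.com", "Jane", "Doe")
print(request.get_method(), request.full_url)
# POST https://scim.example.com/scim/v2/Users
```

In SCIM 2.0, updates use PUT or PATCH and deletions use DELETE on an individual user resource under /Users.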

Critical: SAML and SCIM must send the same email value. If people experience login failures after provisioning, see OneLogin SSO/SCIM email mismatch.
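
One way to catch mismatches early is to compare the two values for each person. This minimal sketch assumes you have collected the email that SAML sends and the email that SCIM sends, keyed by a shared identifier. The sample data and find_mismatches helper are hypothetical.

```python
def find_mismatches(saml_emails: dict, scim_emails: dict) -> dict:
    """Hypothetical helper: map each mismatched ID to (SAML email, SCIM email)."""
    mismatches = {}
    # Check IDs from both sides so a person missing from one side is reported.
    for person_id in sorted(saml_emails.keys() | scim_emails.keys()):
        saml = saml_emails.get(person_id)
        scim = scim_emails.get(person_id)
        # Assumption: compare exactly, so case-only differences are flagged too.
        if saml != scim:
            mismatches[person_id] = (saml, scim)
    return mismatches


# Hypothetical sample data keyed by a made-up identifier.
saml_emails = {"u1": "jane@example.com", "u2": "sam.lee@example.com"}
scim_emails = {"u1": "jane@example.com", "u2": "slee@example.com"}

print(find_mismatches(saml_emails, scim_emails))
# {'u2': ('sam.lee@example.com', 'slee@example.com')}
```

The exact comparison is deliberately conservative, since this guide does not say whether case differences are tolerated.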

Step 5 — Assign people

In the Users tab, assign people individually, or use Rules to assign them automatically based on role or group.

Step 6 — Verify

  1. If you enabled SCIM, check the OneLogin provisioning activity log to confirm people were created in Claude.

  2. Have a test user complete SSO login and verify they land in your organization's workspace.


Need help?

See Set up single sign-on for the end-to-end flow, including domain verification and choosing a provisioning approach. If you run into issues, contact our Support team with your OneLogin domain and a screenshot of your SAML configuration.
