# Ping Identity SSO setup

This guide explains how to configure single sign-on (SSO) for Claude with PingOne or PingFederate as your identity provider (IdP). It applies to Team plans, Enterprise plans, and Console organizations.

## Prerequisites

- A Claude Team plan, Enterprise plan, or Console organization with a parent organization (see **[Important considerations before enabling SSO](https://support.claude.com/en/articles/10276682)** for Console parent organization requirements)

- Owner or Primary Owner role (Team and Enterprise) or Admin role (Console)

- PingOne Environment Admin or PingFederate Admin access

- A verified domain in Claude's Identity and access settings (see **[Set up single sign-on](https://support.claude.com/en/articles/13132885)** for the full setup path, including domain verification)

## Where to find your configuration values

The Assertion Consumer Service (ACS) URL, Entity ID, and SCIM credentials referenced below come from the WorkOS setup flow in your Identity and access settings, not from Support.

- **Team and Enterprise plans:** go to **[claude.ai/admin-settings/identity](https://claude.ai/admin-settings/identity)**

- **Console organizations:** go to **[platform.claude.com/settings/identity](https://platform.claude.com/settings/identity)**

Start the SSO setup flow there and keep it open alongside your Ping admin console as you work through the steps below.

---

## PingOne setup

### Step 1 — Create an application connection

1. In the PingOne admin console, go to **Connections → Applications → + Add Application**.

2. Select "SAML Application."

3. Name it "Claude" and click "Configure."

### Step 2 — Configure SAML

1. Choose "Manually Enter" and provide the service provider (SP) details from the WorkOS setup flow: the **ACS URL** and **Entity ID**.

2. Download the PingOne **IdP metadata** and upload it in the WorkOS setup flow when prompted.

3. In **Attribute Mappings**, map `email` to the PingOne **Email Address** attribute.
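
Before uploading the IdP metadata, it can help to confirm that the file describes an identity provider and includes a sign-on URL and a signing certificate. Here is a minimal sketch, assuming the download is standard SAML 2.0 metadata with a single `EntityDescriptor` at its root. The function name, the `example.com` URLs, and the certificate text are hypothetical placeholders, not values from PingOne or WorkOS.

```python
import xml.etree.ElementTree as ET

# Standard SAML 2.0 metadata and XML Signature namespaces.
NS = {
    "md": "urn:oasis:names:tc:SAML:2.0:metadata",
    "ds": "http://www.w3.org/2000/09/xmldsig#",
}


def summarize_idp_metadata(xml_text: str) -> dict:
    """Hypothetical helper: report the basic contents of IdP metadata."""
    root = ET.fromstring(xml_text)  # assumes one EntityDescriptor at the root
    idp = root.find("md:IDPSSODescriptor", NS)
    if idp is None:
        raise ValueError("No IDPSSODescriptor found; this is not IdP metadata")
    # A KeyDescriptor with no "use" attribute applies to signing and encryption.
    certs = [
        cert
        for key in idp.findall("md:KeyDescriptor", NS)
        if key.get("use") in (None, "signing")
        for cert in key.findall(".//ds:X509Certificate", NS)
    ]
    return {
        "entity_id": root.get("entityID"),
        "sso_urls": [s.get("Location") for s in idp.findall("md:SingleSignOnService", NS)],
        "signing_certs": len(certs),
    }


# Placeholder metadata; substitute the contents of your downloaded file.
SAMPLE_IDP_METADATA = """\
<md:EntityDescriptor xmlns:md="urn:oasis:names:tc:SAML:2.0:metadata"
    xmlns:ds="http://www.w3.org/2000/09/xmldsig#"
    entityID="https://idp.example.com/entity">
  <md:IDPSSODescriptor protocolSupportEnumeration="urn:oasis:names:tc:SAML:2.0:protocol">
    <md:KeyDescriptor use="signing">
      <ds:KeyInfo><ds:X509Data>
        <ds:X509Certificate>PLACEHOLDER</ds:X509Certificate>
      </ds:X509Data></ds:KeyInfo>
    </md:KeyDescriptor>
    <md:SingleSignOnService
        Binding="urn:oasis:names:tc:SAML:2.0:bindings:HTTP-POST"
        Location="https://idp.example.com/sso"/>
  </md:IDPSSODescriptor>
</md:EntityDescriptor>"""

print(summarize_idp_metadata(SAMPLE_IDP_METADATA))
```

An empty `sso_urls` list or a `signing_certs` count of zero suggests the wrong file was downloaded. The sketch only checks that these elements are present; it doesn't validate the certificate.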

### Step 3 — Enable SCIM provisioning

**Note:** SCIM provisioning is available only on Enterprise plans and eligible Console organizations. If you're on a Team plan, skip this step; you can use just-in-time (JIT) provisioning instead. See **[Set up JIT or SCIM provisioning](https://support.claude.com/en/articles/13133195)**.

1. In the application settings, go to the **Provisioning** tab.

2. Enable **Outbound Provisioning** and enter the SCIM endpoint URL and access token from the WorkOS setup flow.

3. Map `emails[primary].value` to the PingOne **Email Address** attribute, the same attribute you mapped to `email` in the SAML configuration.
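
To see which field that mapping fills, consider a SCIM 2.0 user record, where `emails` is a list and at most one entry is marked `primary`. This minimal sketch assumes `emails[primary].value` means the `value` of the entry whose `primary` flag is true. The function name and the sample user are hypothetical and don't reflect the exact payload PingOne sends.

```python
def primary_email(scim_user: dict) -> str:
    """Hypothetical helper: resolve emails[primary].value from a SCIM user."""
    # Assumption: the path selects the entry flagged "primary": true.
    primaries = [
        entry["value"]
        for entry in scim_user.get("emails", [])
        if entry.get("primary") is True
    ]
    # Require exactly one primary entry so the result is unambiguous.
    if len(primaries) != 1:
        raise ValueError(f"Expected one primary email, found {len(primaries)}")
    return primaries[0]


# Placeholder user in the SCIM 2.0 core User schema.
SAMPLE_USER = {
    "schemas": ["urn:ietf:params:scim:schemas:core:2.0:User"],
    "userName": "jdoe",
    "emails": [
        {"value": "jane@home.example", "type": "home"},
        {"value": "jane.doe@example.com", "type": "work", "primary": True},
    ],
}

print(primary_email(SAMPLE_USER))  # jane.doe@example.com
```

The sketch selects by the `primary` flag rather than by list position, so a secondary address listed first is ignored.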

**Critical:** SAML and SCIM must read the email address from the same PingOne attribute. See **[Ping Identity SSO/SCIM email mismatch](https://support.claude.com/en/articles/13917875)** for troubleshooting.
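
One way to spot a mismatch is to compare, for a single test user, the `email` attribute in a SAML assertion with the primary email in that user's SCIM record. The following is a minimal sketch, assuming you have a decoded, unencrypted assertion and the SCIM record as JSON. The function names and sample values are hypothetical.

```python
import json
import xml.etree.ElementTree as ET

NS = {"saml": "urn:oasis:names:tc:SAML:2.0:assertion"}


def saml_email(assertion_xml: str) -> str:
    """Hypothetical helper: read the `email` attribute (no signature check)."""
    root = ET.fromstring(assertion_xml)
    node = root.find(".//saml:Attribute[@Name='email']/saml:AttributeValue", NS)
    if node is None or not node.text:
        raise ValueError("Assertion has no `email` attribute value")
    return node.text.strip()


def scim_email(user_json: str) -> str:
    """Hypothetical helper: read the first email flagged as primary."""
    for entry in json.loads(user_json).get("emails", []):
        if entry.get("primary") is True:
            return entry["value"]
    raise ValueError("SCIM user has no primary email")


def compare_emails(assertion_xml: str, user_json: str) -> str:
    """Classify how the SAML and SCIM addresses relate."""
    saml, scim = saml_email(assertion_xml), scim_email(user_json)
    if saml == scim:
        return "match"
    if saml.lower() == scim.lower():
        return "case-only difference"
    return "mismatch"


# Placeholder inputs where SAML and SCIM draw on different attributes.
SAMPLE_ASSERTION = """\
<saml:Assertion xmlns:saml="urn:oasis:names:tc:SAML:2.0:assertion">
  <saml:AttributeStatement>
    <saml:Attribute Name="email">
      <saml:AttributeValue>jane.doe@example.com</saml:AttributeValue>
    </saml:Attribute>
  </saml:AttributeStatement>
</saml:Assertion>"""
SAMPLE_SCIM = '{"emails": [{"value": "jdoe@example.com", "primary": true}]}'

print(compare_emails(SAMPLE_ASSERTION, SAMPLE_SCIM))  # mismatch
```

The sketch reports case-only differences separately instead of assuming they are harmless. It skips signature validation, so use it only for troubleshooting.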

### Step 4 — Assign population

1. Under **Populations**, assign the user population that should access Claude.

2. Enable the application and click "Save."

---

## PingFederate setup

PingFederate configurations vary significantly by version and deployment. The general approach is:

1. Create a new **SP Connection** using the SP metadata from the WorkOS setup flow.

2. Configure the **Attribute Contract** to include `email`.

3. In the **Adapter Mapping**, map `email` to the user's primary email field.

4. For SCIM (Enterprise plans and eligible Console organizations only), configure an outbound provisioning channel that targets the SCIM endpoint from the WorkOS setup flow, and map it to the same email field used for SAML.
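
After creating the SP connection, you may want to confirm that it uses the Entity ID and ACS URL from the SP metadata. Here is a minimal sketch that reads both values, assuming standard SAML 2.0 metadata with a single `EntityDescriptor` and an HTTP-POST ACS endpoint. The function name and `example.com` URLs are hypothetical placeholders, not real WorkOS values.

```python
import xml.etree.ElementTree as ET

NS = {"md": "urn:oasis:names:tc:SAML:2.0:metadata"}
HTTP_POST = "urn:oasis:names:tc:SAML:2.0:bindings:HTTP-POST"


def read_sp_metadata(xml_text: str) -> dict:
    """Hypothetical helper: return the SP Entity ID and HTTP-POST ACS URL."""
    root = ET.fromstring(xml_text)  # assumes one EntityDescriptor at the root
    endpoints = root.findall("md:SPSSODescriptor/md:AssertionConsumerService", NS)
    # Assumption: the connection uses the HTTP-POST binding; take the first match.
    for acs in endpoints:
        if acs.get("Binding") == HTTP_POST:
            return {"entity_id": root.get("entityID"), "acs_url": acs.get("Location")}
    raise ValueError("No HTTP-POST AssertionConsumerService found")


# Placeholder metadata; substitute the SP metadata from the setup flow.
SAMPLE_SP_METADATA = """\
<md:EntityDescriptor xmlns:md="urn:oasis:names:tc:SAML:2.0:metadata"
    entityID="https://sp.example.com/entity">
  <md:SPSSODescriptor protocolSupportEnumeration="urn:oasis:names:tc:SAML:2.0:protocol">
    <md:AssertionConsumerService index="0"
        Binding="urn:oasis:names:tc:SAML:2.0:bindings:HTTP-POST"
        Location="https://sp.example.com/acs"/>
  </md:SPSSODescriptor>
</md:EntityDescriptor>"""

print(read_sp_metadata(SAMPLE_SP_METADATA))
```

Compare the two printed values with the ones shown in your PingFederate SP connection.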

Contact **[our Support team](https://support.claude.com/en/articles/9015913)** for PingFederate-specific guidance.

---

## Need help?

See **[Set up single sign-on](https://support.claude.com/en/articles/13132885)** for the end-to-end flow, including verifying your domain and choosing a provisioning approach. If you run into issues, contact **[our Support team](https://support.claude.com/en/articles/9015913)** with your Ping environment details.