Custom roles are available for Enterprise plan organizations. Owners, Primary Owners, and members whose custom role has the Identity & Access permission set to "Can manage" can go to Organization settings > Roles to manage custom roles.
What are custom roles?
Custom roles let you define which features your members can access. Each custom role contains a set of permissions that grant or restrict access to specific capabilities like chat, Claude Cowork, unified Claude, Claude Code, and web search, plus the connectors your organization has added, such as Slack or Google Drive.
Custom roles can also grant admin permissions, which give members access to specific administrative areas like billing, identity, or privacy without making them Owners. The Owner access permission grants a custom role all of an Owner's admin permissions at once.
Custom roles work alongside groups. The typical workflow is: create custom roles, assign them to groups, and then set members' roles to “Custom” so their access is governed entirely by the custom roles assigned to their groups.
Note: Custom roles only affect members whose role is set to “Custom.” Members with the User, Admin, or Owner roles get their permissions from those roles directly, not from custom roles.
Note: With SCIM directory sync and group mappings enabled, each member’s role is owned by the sync. A member whose role was set to “Custom” before group mappings were enabled reverts to their mapped role on the next full sync unless they’re in an IdP group mapped to “Custom.” See Manage groups and group spend limits on Enterprise plans.
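The sync rule in this note can be sketched in a few lines of Python. This is only an illustration, not a real API: the function, its parameters, and the group names are hypothetical, and the member's mapped role is passed in as a given because this article doesn't say how it's chosen.

```python
# Hypothetical model of the sync rule; all names here are illustrative.
def role_after_full_sync(idp_groups, group_mappings, mapped_role):
    """Role of a member who was set to "Custom" before mappings were enabled."""
    # Being in any IdP group mapped to "Custom" keeps the member on "Custom".
    if any(group_mappings.get(group) == "Custom" for group in idp_groups):
        return "Custom"
    # Otherwise the sync reverts the member to their mapped role.
    return mapped_role


mappings = {"staff": "User", "engineering": "Custom"}  # example mappings
print(role_after_full_sync(["staff"], mappings, "User"))                 # User
print(role_after_full_sync(["staff", "engineering"], mappings, "User"))  # Custom
```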
How feature access works
Feature access is determined by a four-level precedence chain, where the most restrictive level wins:
Platform-level overrides: Some features may be force-enabled or force-disabled for your organization by Anthropic as part of your contract. These can't be changed in organization settings.
Organization-level setting: An Owner or Primary Owner can toggle a feature on or off for the entire organization. If a feature is disabled at the organization level, no custom role can grant access to it.
Custom role permissions: If the feature is enabled at the organization level, the member's custom roles determine whether they can access it. If any of the member's custom roles grant the feature, they have it.
User-level setting: If the feature is granted at the role level, it's available unless the member has disabled it in their own settings.
The key takeaway: the organization-level toggle is a main switch. Custom roles are the per-member switches underneath it. A feature must be enabled at the organization level before custom roles can control who gets access.
Note: This precedence chain applies to capabilities. Admin permissions aren't gated by an organization-level toggle or a member's own settings. If a member's custom role grants an admin permission, they have that access.
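The last three levels can be sketched as a short check for a member whose role is "Custom." The function and parameter names are hypothetical, and the sketch leaves out platform-level overrides.

```python
# Hypothetical model of the capability precedence chain; not a real API.
def has_capability(capability, org_enabled, role_grants, user_disabled):
    # Level 2: the feature must be enabled at the organization level.
    if not org_enabled:
        return False
    # Level 3: one granting role is enough.
    if not any(capability in grants for grants in role_grants):
        return False
    # Level 4: the member can still switch the feature off for themselves.
    return capability not in user_disabled


roles = [{"web search", "memory"}, {"Claude Code"}]
print(has_capability("Claude Code", True, roles, set()))   # True
print(has_capability("Claude Code", False, roles, set()))  # False
```

In the second call, a role grants Claude Code but the organization-level toggle is off, so the member doesn't get it.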
Available capabilities
Each custom role can grant or restrict access to the following capabilities:
Capability | Description |
Chat | Access to chat on web, desktop, and mobile apps. |
Code execution and file creation | Ability to run code and create files in conversations. |
Memory | Ability to use memory across conversations. |
Web search | Ability to use web search in conversations. |
Share projects | Ability to share projects with other users, groups, or your organization. Turning this off doesn't change existing shares. The new version of projects (beta) can't be shared. |
Projects (beta) | Ability to use the new version of projects, where Claude coordinates work across threads. |
Public projects | Ability to share projects with everyone in your organization. |
Create skills | Ability to create or upload custom skills. |
Share skills and plugins with org members | Ability to share skills and plugins with specific people in your organization. |
Share skills with the full organization | Ability to share skills with everyone in your organization at once. |
Share skills and plugins with groups | Ability to share skills and plugins with a group in your organization. |
Skill and plugin security scanning | Ability to run a scan on skills and plugins when they’re uploaded to catch possible security concerns. |
Claude Code | Access to Claude Code. |
Claude Code cloud sessions | Ability to run Claude Code sessions in the cloud. When this is off, users also can't use Claude Code remote control or start fixes in Claude Security. |
Claude Code remote control | Ability to control Claude Code sessions running on the user's own computer from claude.ai/code or Claude Mobile. Requires Claude Code cloud sessions. |
Fast mode | Access to faster model options for Claude Code. |
Claude Code dynamic workflows* | Access to dynamic workflows in Claude Code, which let Claude run large engineering tasks—migrations, audits, codebase-wide bug hunts—from start to finish in a single session. These runs can last for hours and use more tokens than a typical session. |
Claude Security | Ability to find and fix security vulnerabilities in your code with Claude. |
Artifacts | Ability to create and publish artifacts from Claude Code and Cowork, and share artifacts within your organization. Users without it can still open artifacts shared with them, comment on them, and change their data, up to Contributor access. They can't create, edit, publish, or share artifacts. |
Design | Ability to create designs with Claude Design in conversations and the Artifacts tab. Users without it can still open, comment on, and use designs shared with them. |
Docs | Ability to create docs with Claude Docs. Users without it can still open docs shared with them. |
Slides | Ability to create slide decks with Claude Slides. Users without it can still open decks shared with them. |
Design systems | Ability to create and edit design systems. |
Motion | Ability to make short motion pieces that play in place and export as video. |
Claude Design [standalone] | Access to standalone Claude Design at claude.ai/design. This doesn't control Claude Design in conversations and the Artifacts tab, which has its own capability, Design (under Artifacts). |
Cowork | Access to Claude Cowork. |
Cowork in the cloud | Lets members run Cowork tasks on Anthropic's infrastructure instead of their own computer, so tasks can keep running across desktop, web, and mobile. |
Chat and Cowork unified | Lets members use the new unified Claude experience, which combines chat and Cowork. |
Claude Meetings (beta) | Lets members with this role add Claude to their meetings to take notes, create artifacts, and delegate tasks. |
Meetings with external guests | Lets members with this role add Claude to meetings with external guests. |
Claude in Chrome | Access to Claude in Chrome, the browser extension that lets Claude browse and act on web pages on the user's behalf. |
Computer access | Ability to access the files, apps, and browser on the user’s computer from scheduled tasks, Claude on the web, or Claude Mobile. This also applies to chats in the new unified Claude experience that connect to a user’s computer. Sessions run from Claude Desktop on that computer aren’t affected. Claude Code remote control is a separate capability and isn’t affected. |
Computer use (beta) | Access to computer use in Chat and Cowork unified and in Claude Code (the Code tab in Claude Desktop, and the terminal on a Mac), which lets Claude see the screen and use the apps the user allows. This is rolling out to organizations gradually. |
Scheduled tasks (previously Routines) | Ability to create scheduled and webhook-triggered routines that run Claude Code autonomously in the cloud. Turning this off also turns off scheduled tasks for Cowork in the cloud and scheduled routines in the new unified Claude experience. |
*Claude Code dynamic workflows are on for your whole organization by default. Because a single run can last for hours and use more tokens than a typical session, decide which roles should have access. For members on custom roles, this capability follows the additive model like any other—a role must grant it for those members to use it. To restrict a specific group, leave this capability off in their role.
You can disable dynamic workflows organization-wide by adding "disableWorkflows": true to your managed-settings.json file.
An Owner can also turn them off for the entire organization by going to Organization settings > Claude Code and toggling Workflows off.
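If you script changes to managed settings, a minimal sketch like this one adds the key without overwriting other settings. The disable_workflows helper is hypothetical, it assumes the key sits at the top level of the JSON object, and the example writes to a temporary folder because the file's real location isn't covered here.

```python
import json
import tempfile
from pathlib import Path


# Hypothetical helper. Assumption: "disableWorkflows" is a top-level key.
def disable_workflows(path):
    path = Path(path)
    # Keep any existing settings instead of replacing the whole file.
    settings = json.loads(path.read_text()) if path.exists() else {}
    settings["disableWorkflows"] = True
    path.write_text(json.dumps(settings, indent=2) + "\n")
    return settings


# A temporary folder stands in for the real managed settings location.
with tempfile.TemporaryDirectory() as folder:
    result = disable_workflows(Path(folder) / "managed-settings.json")
    print(json.dumps(result))  # {"disableWorkflows": true}
```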
Note: If your organization has a deprecation date for the separate chat and Cowork experience, Cowork, Cowork in the cloud, and Chat and Cowork unified will no longer be separate role capabilities after that date. Custom role members with Chat in any of their roles will have unified Claude, including its agentic capabilities, even if Chat and Cowork unified or Code execution and file creation was turned off. To keep a member off unified Claude after that date, remove Chat from all their custom roles, which removes their chat access entirely. You can still use custom roles to limit connectors, scheduled tasks, Computer access, and Claude in Chrome. Find your date in the email sent to your organization's admins.
Custom roles also govern admin permissions, connectors, and model access, which are configured on separate Permissions, Connectors, and Models tabs in the role editor. See Admin permissions, Connector permissions, and Model access below.
Note: Chat is enabled by default for all custom roles, including ones created before this capability was added. If you want to restrict chat for a specific role, toggle it off when editing the role.
Custom roles that already granted Claude Code have Claude Code cloud sessions and Claude Code remote control turned on, so users' access doesn't change. To restrict either one, turn it off under Claude Code on the role's Capabilities tab.
If Computer access or Routines is on for your organization, custom roles that include Chat, Claude Code, Cowork, Chat and Cowork unified, or Claude in Chrome have that capability turned on, so users’ access doesn’t change. Roles set to “All capabilities” or “All generally available” include both automatically. To restrict either one, turn it off under Remote sessions on the role’s Capabilities tab.
Grant all capabilities at once
Instead of toggling capabilities individually, you can grant a role every capability. When creating or editing a role, choose an option on the Capabilities tab for Capability access:
All capabilities: Grants the role every capability, including capabilities in beta and research preview.
All generally available: Grants the role every generally available capability.
Roles set to either option pick up new capabilities automatically as they launch. Roles set to “Only selected” include only the capabilities you select. Roles set to “All capabilities” include computer use. Roles set to “All generally available” don't include it, unless you leave those roles selected when you turn computer use on.
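One way to picture the three options is as filters over the current list of capabilities. In this sketch, the function, the catalog, and its release-stage labels are hypothetical, and the computer use exception for "All generally available" is left out.

```python
# Hypothetical model of the Capability access options; not a real API.
def granted_capabilities(mode, catalog, selected=()):
    """catalog maps each capability name to an assumed release stage."""
    if mode == "All capabilities":
        return set(catalog)  # includes beta and research preview
    if mode == "All generally available":
        return {name for name, stage in catalog.items() if stage == "ga"}
    if mode == "Only selected":
        return set(selected) & set(catalog)
    raise ValueError(f"unknown mode: {mode}")


catalog = {"Chat": "ga", "Computer use": "beta"}  # example stages
catalog["New feature"] = "ga"  # a hypothetical later launch

print(sorted(granted_capabilities("All generally available", catalog)))
# ['Chat', 'New feature']
print(sorted(granted_capabilities("Only selected", catalog, ["Chat"])))
# ['Chat']
```

Because the two "All" options filter the current list, a new launch reaches those roles without an edit, while an "Only selected" role stays as you left it.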
Create a custom role
Navigate to Organization settings > Roles.
Click “Add role.”
Enter a name for the role (for example, “Developer,” “Standard Access,” or “Restricted”).
Select the groups you want to assign to the role.
Toggle each capability on or off to define what this role grants, or choose "All capabilities" or "All generally available" to grant every capability at once.
Configure permissions. You can choose No access, Can view, or Can manage for each admin permission area.
Configure connectors. You can choose Always allow, Always ask (previously Needs approval), or Blocked for all connectors, or customize per connector or connector tool.
Configure models. Select which models this role can use, optionally set a maximum effort level per model, and optionally choose a default model and default effort level for the role.
Click “Save role.”
Edit a custom role
Navigate to Organization settings > Roles.
Click the role you want to edit.
Update the name and groups, or toggle capabilities, permissions, connectors, and models as needed.
Click “Save role” to save your changes.
Role changes may take up to 15 minutes to take effect, and members may need to refresh their browser. All members in groups assigned to this role are affected.
Delete a custom role
Click the menu button on any custom role and select “Delete role.” Deleting a role removes its permissions from all groups it was assigned to. Members in those groups lose the permissions the role granted, unless another of their roles also grants them.
Assign groups to custom roles
Custom roles are assigned to groups, not directly to individual members. To assign a group to a role:
Navigate to Organization settings > Roles.
Click the role you want to assign.
In the groups selector, select one or more groups.
Click "Save role."
You can also assign custom roles when creating or editing a group in Organization settings > Groups. See Manage groups and group spend limits on Enterprise plans.
How permissions combine across multiple roles
If a member belongs to multiple groups with different custom roles, their permissions are additive: they get the union of the permissions from all of those roles. If any role grants a feature, the member has access to it.
This means you can't use one role to remove a permission granted by another role. This is by design. It lets you cover common features in a base role and add specific capabilities and admin permissions through additional roles. Mobile app restrictions work differently: if any of a member's custom roles restricts mobile apps, that restriction applies. Learn more about restricting access to Claude Mobile apps.
Example: A member is in two groups. The "All Users" group is assigned a "Standard Access" role with web search and memory. The "Engineering" group is assigned a "Developer" role with Cowork and Claude Code. The member gets all four: web search, memory, Cowork, and Claude Code.
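The same example can be sketched as a set union, with the mobile app restriction as the one rule where a single restricting role wins. The data layout, the field names, and the mobile restriction on the "Developer" role are assumptions added for illustration.

```python
# Hypothetical role data; the field names are illustrative, not a real schema.
standard_access = {"grants": {"web search", "memory"}, "restricts_mobile": False}
developer = {"grants": {"Cowork", "Claude Code"}, "restricts_mobile": True}  # assumed


def combine(roles):
    # Capabilities are additive: take the union across all roles.
    grants = set().union(*(role["grants"] for role in roles))
    # Mobile restrictions are not: one restricting role is enough.
    mobile_restricted = any(role["restricts_mobile"] for role in roles)
    return grants, mobile_restricted


grants, mobile_restricted = combine([standard_access, developer])
print(sorted(grants))     # ['Claude Code', 'Cowork', 'memory', 'web search']
print(mobile_restricted)  # True
```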
See a member or group's effective role
When a member belongs to several groups whose roles grant different capabilities, it can be hard to tell what they can actually do. The "View effective role" option shows the combined result: every capability, admin permission, and connector the member has, with the role that grants each one.
Navigate to Organization settings > Members (or Organization settings > Groups).
Find the member or group and open the "⋮" menu on the right side of their row.
Select "View effective role."
The modal lists the member's assigned roles and has three tabs:
Capabilities: each capability with a "Granted by [role name]" label showing which role turned it on.
Permissions: each admin permission area with its effective level (No access, Can view, or Can manage) and which role grants it.
Connectors: each connector's effective permission level and which role grants it.
This view is read-only. To change what a member can do, edit the roles assigned to their groups.
Note: "View effective role" appears only for members whose role is set to "Custom" and who have at least one custom role assigned through a group. Members with a built-in role (User, Admin, Owner, or Primary Owner) get their permissions from that role directly, so there's nothing to compute.
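As a rough sketch of what the Capabilities tab works out, you can trace each capability back through the member's groups to the role that grants it. All names here are hypothetical, and the sample roles grant different capabilities.

```python
# Hypothetical model of the effective role view; not a real API.
def effective_capabilities(member_role, member_groups, group_roles, role_grants):
    """Map each capability to the role that grants it, or None if no view."""
    roles = sorted({role for group in member_groups
                    for role in group_roles.get(group, [])})
    # The view needs the "Custom" role and at least one assigned custom role.
    if member_role != "Custom" or not roles:
        return None
    granted_by = {}
    for role in roles:
        for capability in role_grants[role]:
            granted_by[capability] = role
    return granted_by


group_roles = {"All Users": ["Standard Access"], "Engineering": ["Developer"]}
role_grants = {"Standard Access": ["memory"], "Developer": ["Cowork"]}
view = effective_capabilities("Custom", ["All Users", "Engineering"],
                              group_roles, role_grants)
print(view["memory"])  # Standard Access
```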
Admin permissions
Custom roles can grant admin permissions in addition to capabilities and connector permissions. Admin permissions give members access to specific administrative areas, like billing or privacy, without making them Owners. You can configure admin permissions in the Permissions tab of the role editor.
Note: Admin permissions only apply to members whose role is set to "Custom." Members with the User, Admin, Owner, or Primary Owner roles keep the access those roles grant.
Admin permission levels
On the Permissions tab, you set each permission area to one of three levels:
No access: The member doesn't see this area in their organization settings.
Can view: Grants read-only access. The member sees the same pages and settings as someone who can manage that area, but every control is disabled or shown as read-only. Use this level for compliance reviewers, finance auditors, security teams, or anyone who needs to see the configuration without changing it.
Can manage: Grants full read and write access to the area, including everything Can view allows.
Within an area, you grant all of View or all of Manage. You can't grant or restrict individual pages or settings.
Available admin permissions
There are eight admin permission areas:
Area | View | Manage |
Identity & Access | SSO and SAML configuration, verified domains, domain memberships, IP allowlist, session settings, group definitions, role definitions, and provisioning settings | Edit SSO, manage domains, edit the IP allowlist, edit session settings, create and edit groups and roles, and configure provisioning |
Billing | Plan details, seat counts, invoices, billing addresses, and usage spend | Change seats, update payment methods, edit billing addresses, and configure spend limits and extra usage |
Analytics | Usage analytics, Claude Code analytics, feature adoption metrics, and surveys (create and view) | Not available |
Privacy | Data retention settings, export configuration, sharing settings, geolocation settings, US-only inference setting, and encryption-key status | Edit retention periods, run data exports, change sharing settings, and configure geolocation, US-only inference, and encryption |
User Management | Not available | Invite members, change member roles, remove members, and manage pending invitations |
Libraries | Organization plugins and skills, marketplaces, publish requests, and connectors | Add, edit, and remove organization-shared skills, plugins, and connectors. Also includes directory management. |
Directory management | Not available | Submit and manage directory listings, and view observability for listings your organization has published |
Claude Design Admin | Not available | Publish design systems, set the organization's default design system, and delete design systems |
Note: A role with Identity & Access set to "Can manage" can create and edit groups and roles, including its own role definition, and can turn on Owner access. Members with this permission can expand their own access, so reserve it for trusted security and IT administrators.
Owner access (beta)
The Owner access permission gives a custom role all the admin permissions of an Owner. Owners get their permissions from the Owner role directly and skip custom roles, so until now you had to choose between making someone an Owner and managing their access with custom roles. With Owner access, a user can have full admin access while their capabilities, connectors, and models are still governed by the custom roles assigned to their groups.
Owners, Primary Owners, and members whose custom role has Identity & Access set to "Can manage" can turn on Owner access. It matches the Owner role, not the Primary Owner role.
To give a role Owner access:
Navigate to Organization settings > Roles.
Open the role you want to edit, or click "Add role" to create one.
On the Permissions tab, turn on Owner access.
Click "Save role."
Owner access applies only to users whose role is set to "Custom" and who are in a group assigned to the role. Changing an Owner's role to "Custom" removes their built-in Owner access, so add them to the group before you change their role. If roles come from directory sync with group mappings, map the user's identity provider group to "Custom" rather than Owner.
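A small sketch shows why the order matters when you move an Owner to "Custom." The function and the "IT admins" group are hypothetical, and each step is a role and group membership pair.

```python
# Hypothetical check for Owner-level admin access; not a real API.
def has_owner_admin_access(member_role, member_groups, owner_access_groups):
    if member_role in ("Owner", "Primary Owner"):
        return True  # built-in access
    # Owner access needs the "Custom" role and a group assigned to the role.
    return member_role == "Custom" and bool(member_groups & owner_access_groups)


owner_access_groups = {"IT admins"}  # example group
group_first = [("Owner", set()), ("Owner", {"IT admins"}), ("Custom", {"IT admins"})]
role_first = [("Owner", set()), ("Custom", set()), ("Custom", {"IT admins"})]

for steps in (group_first, role_first):
    print([has_owner_admin_access(role, groups, owner_access_groups)
           for role, groups in steps])
# [True, True, True]
# [True, False, True]
```

Changing the role first leaves a gap in which the user has no Owner-level admin access.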
Available organization settings pages for each permission
Organization settings page | Required permission | Notes |
Billing | Billing (View or Manage) | Plan, seats, addresses, and invoices |
Usage | Billing (View or Manage) | Spend limits, credits, and extra usage |
Members | User Management (Manage) | No view-only mode |
Groups | Identity & Access (View or Manage) | |
Roles | Identity & Access (View or Manage) | |
Models | Identity & Access (View or Manage) | Default model and model access |
Organization and access (partial) | Identity & Access (View or Manage) | Unlocks single sign-on (SSO/SAML, group mappings, provisioning), verified domains and domain memberships, IP allowlist, session settings, restrict organization creation, and organization merger requests. Other sections on this page, like the organization name, default capability settings, and the organization-wide system prompt, still require the Owner role |
Data and privacy | Privacy (View or Manage) | |
Analytics | Analytics (View) | Reached through Analytics in the user menu, not organization settings |
Plugins & skills | Libraries (View or Manage) | With View, the page is read-only: no Add menu, no availability settings, and no approving or denying publish requests |
Projects | Owner access (Manage) | Turn the new version of projects on or off, and choose which roles can use it. Admins and custom roles that can manage members see this page as read-only. |
Connectors | Libraries (View or Manage) | |
Directory | Directory management (Manage) | |
Claude Meetings (beta) | Owner access (Manage) | The built-in Admin role can't open this page. |
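The table can be read as a lookup from a page to a permission area and a minimum level. This sketch covers three rows only. The function and data layout are hypothetical, and it assumes the highest level across a member's roles applies, in line with the additive model.

```python
# Hypothetical model of settings page access; not a real API.
LEVELS = ["No access", "Can view", "Can manage"]  # lowest to highest

# Page -> (permission area, minimum level that shows the page).
PAGES = {
    "Billing": ("Billing", "Can view"),
    "Members": ("User Management", "Can manage"),  # no view-only mode
    "Roles": ("Identity & Access", "Can view"),
}


def page_state(page, roles):
    area, minimum = PAGES[page]
    # Assumption: the highest level any role grants for the area applies.
    level = max((LEVELS.index(role.get(area, "No access")) for role in roles),
                default=0)
    if level < LEVELS.index(minimum):
        return "hidden"
    return "editable" if LEVELS[level] == "Can manage" else "read-only"


roles = [{"Billing": "Can view"}, {"Identity & Access": "Can manage"}]
print(page_state("Billing", roles))  # read-only
print(page_state("Members", roles))  # hidden
print(page_state("Roles", roles))    # editable
```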
What admin permissions don't cover
The following remain available only to Owners and Primary Owners, even for members with admin permissions:
Managing Owners and Admins. Admin permissions can't grant or revoke the Owner, Admin, or Primary Owner built-in roles. Only Owners can manage other Owners.
API keys and workspaces. API key management, workspace settings, and Claude Console administration aren't covered by admin permissions.
Compliance and security keys. Compliance API settings and security-key administration remain Owner-only.
Sensitivity labels. Connecting a Microsoft Entra tenant and choosing labels to block remain Owner-only. The Privacy permission doesn't cover them.
Organization-level capability settings. Which capabilities are enabled at the organization level is governed separately and isn't part of admin permissions.
What members see when admin permissions are restricted
If a member doesn’t have access to a specific admin permission, the section doesn't appear in their organization settings. Only sections their permissions cover are shown.
Connector permissions
Custom roles also control which connectors, and which tools on those connectors, a role can use. Where capabilities cover Claude’s built-in features, connector permissions cover the apps and services you’ve connected to your organization, such as Slack, Google Drive, or Jira. You set them on the Connectors tab of the role editor, next to the Capabilities and Permissions tabs.
Note: Connector permissions apply only to members whose role is set to “Custom.” Members with the User, Admin, or Owner roles see every connector enabled for your organization, subject to your organization-wide tool policies per connector. Owners and Admins always see every connector so they can configure it, regardless of any role’s connector permissions.
Permission levels
On the Connectors tab, you set all connectors, each connector, or each tool on a connector to one of three levels:
Always allow: Every tool on the connector is available, and members can set their own approval to “Always allow” to skip the per-call confirmation.
Always ask: Every tool is available, but members confirm each call. The “Always allow” option is removed from their personal approval menu for these tools. Scheduled tasks in the cloud may wait for approval or finish without tools on Always ask. Scheduled tasks on a member's computer, other than Claude Code routines, do the same once Claude Desktop is up to date.
Blocked: The connector or tool is hidden. Claude can’t see it or call it.
A connector can also be set to Custom, which lets you set each of its tools individually. For the full setup, see Set up role-based permissions on Enterprise plans.
How connector access is determined
A connector or tool passes through several layers before a member can use it, evaluated in this order:
Role grant. Each connector or tool on a role is set to “Always allow,” “Always ask,” or “Blocked.”
Across the member’s roles. If a member’s groups give them more than one role, the most permissive grant for each tool applies. Connector permissions are additive across roles, the same as capabilities.
Organization-wide tool policy. The per-tool policy you set for each connector under Organization settings > Connectors is the ceiling. For each tool, Claude compares the member’s role grant to this policy and applies the stricter of the two. Role grants narrow access within the policy; they can’t widen past it. Learn more about setting tool access in Use connectors to extend Claude’s capabilities.
The member’s own setting. The result of the steps above is the member’s effective ceiling. It limits the options in their personal per-tool approval menu (“Always allow,” “Needs approval,” or “Blocked,” plus “Always ask” if that option is available). A ceiling of “Always ask” removes both “Always allow” and “Always ask” from the menu. A ceiling of “Blocked” grays the tool out.
For members using Claude Code, one more layer applies: Managed Settings policies and connector permissions combine, and the more restrictive of the two wins. A tool is callable without a prompt only when both allow it. For more information, see Claude Code settings.
For members using Claude Cowork, write-capable connector tools pass through one more gate. See Cowork approval setting for write tools below.
This table shows how the organization-wide tool policy and a member’s role grant combine:
Organization-wide tool policy | Highest role grant across the member’s roles | Effective ceiling | Member’s personal options |
Always allow | Always allow | Always allow | Always allow, Needs approval, Blocked, and Always ask if available |
Always allow | Always ask | Always ask | Needs approval, Blocked |
Always allow | Blocked | Blocked | Tool grayed out |
Always ask | Always allow or Always ask | Always ask | Needs approval, Blocked |
Always ask | Blocked | Blocked | Tool grayed out |
Blocked | Any | Blocked | Tool grayed out |
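The table follows from two comparisons: the most permissive grant across roles, then the stricter of that grant and the organization policy. Here is a minimal sketch. The function names are hypothetical.

```python
# Hypothetical model of the effective ceiling; not a real API.
RANK = {"Blocked": 0, "Always ask": 1, "Always allow": 2}  # strict to permissive


def effective_ceiling(org_policy, role_grants):
    # Across roles, the most permissive grant applies.
    best_grant = max(role_grants, key=RANK.get)
    # Against the organization policy, the stricter level applies.
    return min(org_policy, best_grant, key=RANK.get)


def personal_options(ceiling, always_ask_available=False):
    if ceiling == "Blocked":
        return []  # the tool is grayed out
    if ceiling == "Always ask":
        return ["Needs approval", "Blocked"]
    options = ["Always allow", "Needs approval", "Blocked"]
    return options + ["Always ask"] if always_ask_available else options


ceiling = effective_ceiling("Always ask", ["Blocked", "Always allow"])
print(ceiling)                    # Always ask
print(personal_options(ceiling))  # ['Needs approval', 'Blocked']
```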
Cowork approval setting for write tools
Claude Cowork has a separate organization setting, Allow "Always allow" for connector tools, that gates write-capable connector tools. It's off by default, and custom role grants can't override it: even when the organization-wide tool policy and every role grant are set to "Always allow," members approve these tools per task in Cowork until the setting is turned on. Learn more about connector tool approvals in Cowork.
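The extra gates for Cowork and Claude Code can be sketched as checks applied after the effective ceiling. The function, parameters, and surface names are hypothetical, and the sketch only asks whether skipping approval is possible, not what the member chose in their own settings.

```python
# Hypothetical check for whether approval can be skipped; not a real API.
def approval_can_be_skipped(surface, ceiling, write_capable=False,
                            cowork_setting_on=False, managed_allows=True):
    # Only an "Always allow" ceiling lets a member skip the confirmation.
    if ceiling != "Always allow":
        return False
    # Cowork: write tools also need the organization setting (off by default).
    if surface == "cowork" and write_capable and not cowork_setting_on:
        return False
    # Claude Code: Managed Settings must allow the tool as well.
    if surface == "claude_code" and not managed_allows:
        return False
    return True


print(approval_can_be_skipped("cowork", "Always allow", write_capable=True))  # False
print(approval_can_be_skipped("web", "Always allow", write_capable=True))     # True
```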
Where connector permissions apply
Connector permissions are enforced on Anthropic’s servers, so they apply across every Claude surface that routes connector traffic through Anthropic:
Surface | Coverage |
Claude on web and desktop | Full enforcement. Blocked connectors are hidden, blocked tools are grayed out, and the personal approval menu is limited to what the ceiling allows. |
Claude Mobile (iOS and Android) | Enforced. Blocked tools are stripped from Claude’s view and calls to them are rejected. A blocked tool may still look active in mobile connector settings until interface updates ship, but it can’t be used. |
Claude Cowork (cloud and desktop) | Same as web. |
Claude Code | Enforced. Blocked tools are rejected and appear as disabled. See Claude Code settings. |
Connector permissions govern connectors your organization has added under Organization settings > Connectors. They don’t govern connectors a member runs locally on their own machine, and they don’t govern Claude Cowork when it’s deployed on a third-party platform. For third-party Cowork deployments, use MDM instead. See Cowork on 3P: MCP, plugins, skills, and hooks.
What members see when a connector is restricted
Restriction | What the member sees |
A connector is blocked for their role | The connector doesn’t appear in their connector menu. |
A tool is blocked on a visible connector | The tool is grayed out in their connector settings, with the message “This tool is not enabled for your role. Contact your administrator.” |
A tool is capped at “Always ask” | The tool works and shows a lock icon. The personal approval menu offers only “Needs approval” and “Blocked,” and Claude asks before each call in chats and in tasks the member starts. |
The Cowork setting Allow “Always allow” for connector tools is off | In Cowork, write-capable tools work, but “Allow for all tasks” is grayed out and members approve each task. |
Connector permissions can’t load briefly | A banner reports that connectors couldn’t load, with a retry. No blocked tool ever reaches the connected service. Access fails toward denying, never toward granting. |
Members can’t tell which layer restricted a tool. The message is the same whether the limit comes from the organization-wide tool policy, a role grant, or both. To find the source, compare the organization-wide policy with the member’s role grants.
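That comparison can be sketched as finding which layer sits at the effective ceiling. The function name and labels are hypothetical.

```python
# Hypothetical troubleshooting helper; not a real API.
RANK = {"Blocked": 0, "Always ask": 1, "Always allow": 2}  # strict to permissive


def limiting_layers(org_policy, role_grants):
    """Return the layers that set the member's ceiling for one tool."""
    best_grant = max(role_grants, key=RANK.get)
    ceiling = min(RANK[org_policy], RANK[best_grant])
    if ceiling == RANK["Always allow"]:
        return []  # neither layer is restricting the tool
    layers = (("organization policy", org_policy), ("role grants", best_grant))
    return [name for name, level in layers if RANK[level] == ceiling]


print(limiting_layers("Always ask", ["Always allow"]))  # ['organization policy']
print(limiting_layers("Blocked", ["Blocked"]))
# ['organization policy', 'role grants']
```

When both layers are listed, loosening only one of them won't change what the member can do.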
Model access
Custom roles also control which Claude models a role can use and the maximum effort level members can select on each one. You set these on the Models tab of the role editor, alongside the role's default model and default effort level.
The organization-level model setting is the ceiling. A role can't grant a model that's disabled at the organization level. Across a member's roles, model access is additive and effort limits take the highest cap any role allows. Haiku models are always available and can't be disabled.
For setup steps and details on what members see, refer to Manage model access for your organization. For default model behavior, see Set a default model for your organization.
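The model access rules can be sketched the same way. The function and model names are hypothetical.

```python
# Hypothetical model of role-based model access; not a real API.
EFFORT = ["low", "medium", "high", "xhigh", "max"]  # lowest to highest


def model_access(org_enabled, roles, always_available=("haiku",)):
    """roles is a list of {model: effort cap}; returns {model: cap}.

    The cap is None for an always-available model that no role lists.
    """
    caps = {}
    for role in roles:
        for model, cap in role.items():
            # The organization-level setting is the ceiling.
            if model not in org_enabled and model not in always_available:
                continue
            # Access is additive, and the highest cap across roles applies.
            caps[model] = max(caps.get(model, cap), cap, key=EFFORT.index)
    for model in always_available:
        caps.setdefault(model, None)  # Haiku models can't be disabled
    return caps


roles = [{"model-a": "low"}, {"model-a": "medium", "model-b": "high"}]
print(model_access({"model-a"}, roles))  # {'model-a': 'medium', 'haiku': None}
```

Here model-b is dropped even though a role grants it, because it's disabled at the organization level.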
What members see when capability access is restricted
When a capability is restricted, here’s what members see. For connector and tool restrictions, see Connector permissions above.
Reason | What the member sees |
Feature is disabled at the organization level | The feature appears grayed out or hidden, with the message "This feature is disabled for your organization." |
Member's roles don't grant the feature | The feature appears grayed out or hidden, with the message "Contact your admin to request access to this feature." |
Member's roles don't grant any product access | The member lands on their settings page when they sign in, with no products available to use. |
