Custom roles are available for Enterprise plan organizations. Owners, Primary Owners, and custom roles with the Identity & Access permission set to "Can manage" can go to Organization settings > Roles to manage custom roles.
What are custom roles?
Custom roles let you define which features your members can access. Each custom role contains a set of permissions that grant or restrict access to specific capabilities like chat, Claude Cowork, unified Claude, Claude Code, and web search, plus the connectors your organization has added, such as Slack or Google Drive.
Custom roles can also grant admin permissions, which give members access to specific administrative areas like billing, identity, or privacy without making them Owners. With the Owner access permission, a custom role can grant all of an Owner's admin permissions at once.
Custom roles work alongside groups. The typical workflow is: create custom roles, assign them to groups, and then set members' roles to “Custom” so their access is governed entirely by the custom roles assigned to their groups.
Note: Custom roles affect only members whose role is set to “Custom.” Members with the User, Admin, Owner, or Primary Owner roles get their permissions from those roles directly, not from custom roles.
Note: With SCIM directory sync and group mappings enabled, each member’s role is owned by the sync. A member whose role was set to “Custom” before group mappings were enabled reverts to their mapped role on the next full sync unless they’re in an IdP group mapped to “Custom.” See Manage groups and group spend limits on Enterprise plans.
How feature access works
Feature access is determined by a four-level precedence chain, where the most restrictive level wins:
Platform-level overrides: Some features may be force-enabled or force-disabled for your organization by Anthropic as part of your contract. These can't be changed in organization settings.
Organization-level setting: An Owner or Primary Owner can toggle a feature on or off for the entire organization. If a feature is disabled at the organization level, no custom role can grant access to it.
Custom role permissions: If the feature is enabled at the organization level, the member's custom roles determine whether they can access it. If any of the member's custom roles grant the feature, they have it.
User-level setting: If the feature is granted at the role level, it's available unless the member has disabled it in their own settings.
The key takeaway: the organization-level toggle is a main switch. Custom roles are the per-member switches underneath it. A feature must be enabled at the organization level before custom roles can control who gets access.
Note: This precedence chain applies to capabilities. Admin permissions aren't gated by an organization-level toggle or a member's own settings. If a member's custom role grants an admin permission, they have that access.
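The four levels can be read as a series of gates. The sketch below is an illustrative model of that logic, not Anthropic's implementation. The function and parameter names are hypothetical, and force-enabled platform overrides aren't modeled.

```python
from typing import Iterable


def has_capability(
    feature: str,
    force_disabled: bool,  # True = force-disabled by a platform-level override
    org_enabled: bool,
    role_grants: Iterable[set[str]],
    user_disabled: set[str],
) -> bool:
    """Hypothetical model of the four-level chain for a "Custom" member."""
    # Level 1: a force-disabled feature is off regardless of anything below.
    if force_disabled:
        return False
    # Level 2: the organization toggle is the main switch.
    if not org_enabled:
        return False
    # Level 3: a grant from any one of the member's custom roles is enough.
    if not any(feature in grants for grants in role_grants):
        return False
    # Level 4: the member can still turn the feature off for themselves.
    return feature not in user_disabled


roles = [{"Chat"}, {"Web search"}]
print(has_capability("Web search", False, True, roles, set()))   # True
print(has_capability("Web search", False, False, roles, set()))  # False
```

The second call returns False even though a role grants web search, because the organization-level toggle is off.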
Available capabilities
Each custom role can grant or restrict access to the following capabilities:
Capability | Description |
Chat | Access to chat on web, desktop, and mobile apps. |
Code execution and file creation | Ability to run code and create files in conversations. |
Memory | Ability to use memory across conversations. |
Web search | Ability to use web search in conversations. |
Share projects | Ability to share projects with other users, groups, or your organization. Turning this off doesn't change existing shares. The new version of projects (beta) can't be shared. |
Projects (beta) | Ability to use the new version of projects, where Claude coordinates work across threads. |
Public projects | Ability to share projects with everyone in your organization. |
Create skills | Ability to create or upload custom skills. |
Share skills and plugins with org members | Ability to share skills and plugins with specific people in your organization. |
Share skills with the full organization | Ability to share skills with everyone in your organization at once. |
Share skills and plugins with groups | Ability to share skills and plugins with a group in your organization. |
Skill and plugin security scanning | Ability to run a scan on skills and plugins when they’re uploaded to catch possible security concerns. |
Claude Code | Access to Claude Code. |
Claude Code cloud sessions | Ability to run Claude Code sessions in the cloud. When this is off, users also can't use Claude Code remote control or start fixes in Claude Security. |
Claude Code remote control | Ability to control Claude Code sessions running on the user's own computer from claude.ai/code or Claude Mobile. Requires Claude Code cloud sessions. |
Fast mode | Access to faster model options for Claude Code. |
Claude Code dynamic workflows* | Access to dynamic workflows in Claude Code, which let Claude run large engineering tasks (migrations, audits, codebase-wide bug hunts) from start to finish in a single session. These runs can last for hours and use more tokens than a typical session. |
Claude Security | Ability to find and fix security vulnerabilities in your code with Claude. |
Artifacts | Ability to create and publish artifacts from Claude Code and Cowork, and share artifacts within your organization. Users without it can still open artifacts shared with them, comment on them, and change their data, up to Contributor access. They can't create, edit, publish, or share artifacts. |
Design | Ability to create designs with Claude Design in conversations and the Artifacts tab. Users without it can still open, comment on, and use designs shared with them. |
Docs | Ability to create docs with Claude Docs. Users without it can still open docs shared with them. |
Slides | Ability to create slide decks with Claude Slides. Users without it can still open decks shared with them. |
Organization artifacts in Explore (beta) | Ability to browse artifacts shared across your organization on Explore. Requires Artifacts. Users without this capability can still open artifacts shared with them by link. |
Design systems | Ability to create and edit design systems. |
Motion | Ability to make short motion pieces that play in place and export as video. |
Claude Design [standalone] | Ability to move or download projects from the standalone version of Claude Design, which closed on December 14, 2026. This doesn't control Claude Design in conversations and the Artifacts tab, which has its own capability, Design (under Artifacts). |
Cowork | Access to Claude Cowork. |
Cowork in the cloud | Ability to run Cowork tasks on Anthropic's infrastructure instead of the user's own computer, so tasks can keep running across desktop, web, and mobile. |
Chat and Cowork unified | Access to the new unified Claude experience, which combines chat and Cowork. |
Claude Meetings (beta) | Ability to add Claude to meetings to take notes, create artifacts, and delegate tasks. |
Meetings with external guests | Ability to add Claude to meetings with external guests. |
Claude in Chrome | Access to Claude in Chrome, the browser extension that lets Claude browse and act on web pages on the user's behalf. |
CAPTCHAs and other human checks | Ability to let Claude try a CAPTCHA or another check that the user is human in the built-in browser and Claude in Chrome. Claude asks the user for permission first. |
Computer access | Ability to access the files, apps, and browser on the user’s computer from scheduled tasks, Claude on the web, or Claude Mobile. This also applies to chats in the new unified Claude experience that connect to a user’s computer. Sessions run from Claude Desktop on that computer aren’t affected. Claude Code remote control is a separate capability and isn’t affected. |
Computer use (beta) | Access to computer use, which lets Claude see the screen and use the apps the user allows. It applies in Chat and Cowork unified, in Claude Code (the Code tab in Claude Desktop, and the terminal on a Mac), and in Claude Duet for Mac. This is rolling out to organizations gradually. |
Scheduled tasks (previously Routines) | Ability to create scheduled and webhook-triggered routines that run Claude Code autonomously in the cloud. Turning this off also turns off scheduled tasks for Cowork in the cloud and scheduled routines in the new unified Claude experience. |
*Claude Code dynamic workflows are on for your whole organization by default. Because a single run can last for hours and use more tokens than a typical session, decide which roles should have access. For members on custom roles, this capability follows the additive model like any other: a role must grant it for those members to use it. To restrict a specific group, leave this capability off in their role.
To disable dynamic workflows organization-wide through managed settings, add "disableWorkflows": true to managed-settings.json.
An Owner can also turn them off across your entire organization by going to Organization settings > Claude Code and toggling Workflows off.
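If you generate managed-settings.json with a script, the key can be merged in without overwriting other settings. This is a minimal sketch that assumes "disableWorkflows" is a top-level key. The helper name and "exampleExistingKey" are hypothetical, and reading, writing, and deploying the file are left out.

```python
import json


def disable_workflows(settings_json: str) -> str:
    """Hypothetical helper: return the settings JSON with workflows disabled."""
    # Treat an empty file as an empty settings object.
    settings = json.loads(settings_json) if settings_json.strip() else {}
    # Assumption: the key sits at the top level. Python's True serializes as true.
    settings["disableWorkflows"] = True
    return json.dumps(settings, indent=2)


# "exampleExistingKey" is a placeholder for settings already in the file.
print(disable_workflows('{"exampleExistingKey": "kept"}'))
```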
Note: If your organization has a deprecation date for the separate chat and Cowork experience, Cowork, Cowork in the cloud, and Chat and Cowork unified will no longer be separate role capabilities after that date. Custom role members with Chat in any of their roles will have unified Claude, including its agentic capabilities, even if Chat and Cowork unified or Code execution and file creation was turned off. To keep a member off unified Claude after that date, remove Chat from all their custom roles, which removes their chat access entirely. You can still use custom roles to limit connectors, scheduled tasks, Computer access, and Claude in Chrome. Find your date in the email sent to your organization's admins.
Custom roles also govern admin permissions, connectors, and model access, which are configured on separate Permissions, Connectors, and Models tabs in the role editor. See Admin permissions, Connector permissions, and Model access below.
Note: Chat is enabled by default for all custom roles, including ones created before this capability was added. If you want to restrict chat for a specific role, toggle it off when editing the role.
Custom roles that already granted Claude Code have Claude Code cloud sessions and Claude Code remote control turned on, so users' access doesn't change. To restrict either one, turn it off under Claude Code on the role's Capabilities tab.
If Computer access or Routines is on for your organization, custom roles that include Chat, Claude Code, Cowork, Chat and Cowork unified, or Claude in Chrome have that capability turned on, so users’ access doesn’t change. Roles set to “All capabilities” or “All generally available” include both automatically. To restrict either one, turn it off under Remote sessions on the role’s Capabilities tab.
Grant all capabilities at once
Instead of toggling capabilities individually, you can grant a role every capability. When creating or editing a role, choose a Capability access option on the Capabilities tab:
All capabilities: Grants the role every capability, including capabilities in beta and research preview.
All generally available: Grants the role every generally available capability.
Roles set to either option pick up new capabilities automatically as they launch. Roles set to “Only selected” include only the capabilities you select. Roles set to “All capabilities” include computer use. Roles set to “All generally available” don't include it unless you leave those roles selected when you turn computer use on.
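One way to picture the three options is as filters over the current list of capabilities, which shows why two of them pick up new launches automatically. In this sketch, the release-stage labels, the function name, and "New feature" are hypothetical, and the computer use exception isn't modeled.

```python
# Capability name -> release stage. The stage labels are assumptions.
catalog = {"Chat": "ga", "Web search": "ga", "Projects (beta)": "beta"}


def granted(mode: str, catalog: dict[str, str], selected: set[str]) -> set[str]:
    """Hypothetical model of the Capability access options."""
    if mode == "All capabilities":
        return set(catalog)  # includes beta and research preview
    if mode == "All generally available":
        return {name for name, stage in catalog.items() if stage == "ga"}
    if mode == "Only selected":
        return set(catalog) & selected  # only the capabilities you select
    raise ValueError(f"unknown mode: {mode}")


catalog["New feature"] = "ga"  # a hypothetical capability launches later
print("New feature" in granted("All generally available", catalog, set()))  # True
print("New feature" in granted("Only selected", catalog, {"Chat"}))         # False
```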
Create a custom role
Navigate to Organization settings > Roles.
Click “Add role.”
Enter a name for the role (for example, “Developer,” “Standard Access,” or “Restricted”).
Select the groups you want to assign to the role.
Toggle each capability on or off to define what this role grants, or choose "All capabilities" or "All generally available" to grant every capability at once.
Configure permissions. You can choose No access, Can view, or Can manage for each admin permission area.
Configure connectors. You can choose Always allow, Always ask (previously Needs approval), or Blocked for all connectors, or customize per connector or connector tool.
Configure models. Select which models this role can use, optionally set a maximum effort level per model, and optionally choose a default model and default effort level for the role.
Click “Save role.”
Edit a custom role
Navigate to Organization settings > Roles.
Click the role you want to edit.
Update the name and groups, or toggle capabilities, permissions, connectors, and models as needed.
Click “Save role” to save your changes.
Role changes may take up to 15 minutes to take effect, and members may need to refresh their browser. All members in groups assigned to this role are affected.
Delete a custom role
Click the menu button on any custom role and select “Delete role.” Deleting a role removes its permissions from all groups it was assigned to. Members in those groups lose the permissions the role granted, unless another of their roles also grants them.
Assign groups to custom roles
Custom roles are assigned to groups, not directly to individual members. To assign a group to a role:
Navigate to Organization settings > Roles.
Click the role you want to assign.
In the groups selector, select one or more groups.
Click "Save role."
You can also assign custom roles when creating or editing a group in Organization settings > Groups. See Manage groups and group spend limits on Enterprise plans.
How permissions combine across multiple roles
If a member belongs to multiple groups with different custom roles, their permissions are additive: they get the union of the permissions from all of those roles. If any role grants a feature, the member has access to it.
This means you can't use one role to remove a permission granted by another role. This is by design. It enables a layered approach where a base role covers common features and additional roles add specific capabilities and admin permissions. Mobile app restrictions work differently: if any of a member's custom roles restricts mobile apps, that restriction applies. Learn more about restricting access to Claude Mobile apps.
Example: A member is in two groups. The "All Users" group is assigned a "Standard Access" role with web search and memory. The "Engineering" group is assigned a "Developer" role with Cowork and Claude Code. The member gets all four: web search, memory, Cowork, and Claude Code.
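The example above can be sketched as a set union, with the mobile app restriction combining in the opposite direction. The data layout and function names are hypothetical, and the restriction on the "Developer" role is added only for illustration.

```python
# Hypothetical data layout; restricts_mobile=True on "Developer" is illustrative.
ROLES = {
    "Standard Access": {"grants": {"web search", "memory"}, "restricts_mobile": False},
    "Developer": {"grants": {"Cowork", "Claude Code"}, "restricts_mobile": True},
}
GROUP_ROLES = {"All Users": ["Standard Access"], "Engineering": ["Developer"]}


def roles_for(groups: list[str]) -> list[dict]:
    """Collect every custom role assigned to the member's groups."""
    return [ROLES[name] for group in groups for name in GROUP_ROLES.get(group, [])]


def capabilities(groups: list[str]) -> set[str]:
    """Grants are additive: the union across all roles."""
    return set().union(*(role["grants"] for role in roles_for(groups)))


def mobile_restricted(groups: list[str]) -> bool:
    """A mobile restriction on any one role applies to the member."""
    return any(role["restricts_mobile"] for role in roles_for(groups))


member = ["All Users", "Engineering"]
print(sorted(capabilities(member)))  # ['Claude Code', 'Cowork', 'memory', 'web search']
print(mobile_restricted(member))     # True
```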
See a member or group's effective role
When a member belongs to several groups whose roles grant different capabilities, it can be hard to tell what they can actually do. The "View effective role" option shows the combined result: every capability, admin permission, and connector the member has, with the role that grants each one.
Navigate to Organization settings > Members (or Organization settings > Groups).
Find the member or group and open the "⋮" menu on the right side of their row.
Select "View effective role."
The modal lists the member's assigned roles and shows three tabs:
Capabilities: each capability with a "Granted by [role name]" label showing which role turned it on.
Permissions: each admin permission area with its effective level (No access, Can view, or Can manage) and which role grants it.
Connectors: each connector's effective permission level and which role grants it.
This view is read-only. To change what a member can do, edit the roles assigned to their groups.
Note: "View effective role" appears only for members whose role is set to "Custom" and who have at least one custom role assigned through a group. Members with a built-in role (User, Admin, Owner, or Primary Owner) get their permissions from that role directly, so there's nothing to compute.
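Conceptually, the Capabilities tab inverts the role definitions, mapping each capability back to the role that grants it. The sketch below models that, along with the condition for when the option appears. The function name is hypothetical, and capabilities granted by more than one role aren't modeled.

```python
from typing import Optional


def granted_by(
    member_role: str, assigned_roles: dict[str, set[str]]
) -> Optional[dict[str, str]]:
    """Hypothetical model of the Capabilities tab; None means the option is hidden."""
    # Built-in roles, or "Custom" with no assigned custom role, have nothing to compute.
    if member_role != "Custom" or not assigned_roles:
        return None
    view: dict[str, str] = {}
    for role_name, grants in assigned_roles.items():
        for capability in grants:
            view[capability] = role_name
    return view


assigned = {"Standard Access": {"Chat", "Memory"}, "Developer": {"Claude Code"}}
print(granted_by("Custom", assigned)["Chat"])  # Standard Access
print(granted_by("Admin", assigned))           # None
```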
Admin permissions
Custom roles can grant admin permissions in addition to capabilities and connector permissions. Admin permissions give members access to specific administrative areas, like billing or privacy, without making them Owners. You can configure admin permissions in the Permissions tab of the role editor.
Note: Admin permissions only apply to members whose role is set to "Custom." Members with the User, Admin, Owner, or Primary Owner roles keep the access those roles grant.
Admin permission levels
On the Permissions tab, you set each permission area to one of three levels:
No access: The member doesn't see this area in their organization settings.
Can view: View grants read-only access. The member sees the same pages and settings as someone who can manage that area, but every control is disabled or shown as read-only. Use this permission level for compliance reviewers, finance auditors, security teams, or anyone who needs to see the configuration without changing it.
Analytics is an exception: It has no "Can manage" level, and "Can view" isn't read-only.
Where surveys are available, the member can create, close, and delete surveys, and export responses with each respondent's email.
Where smart reports are turned on, the member can also create, share, and delete them.
Where Smart Reports MCP (beta) is turned on, the member can also ask Claude about usage and spend across the whole organization and, if an owner allows it, about individual sessions. To break down answers by group, the role also needs permission to view Identity & Access.
Can manage: Manage grants full read and write access to the area and includes view access.
Within an area, you grant all of View or all of Manage. You can't grant or restrict individual pages or settings.
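Because the three levels are ordered and roles are additive, a member's effective level in an area can be modeled as the highest level any role grants. This is an illustrative sketch under that assumption. The enum, function names, and returned labels are hypothetical.

```python
from enum import IntEnum


class Level(IntEnum):
    NO_ACCESS = 0
    CAN_VIEW = 1
    CAN_MANAGE = 2  # includes view access


def effective_level(area: str, roles: list[dict[str, Level]]) -> Level:
    """Assumption: the highest level granted by any role wins."""
    return max((role.get(area, Level.NO_ACCESS) for role in roles), default=Level.NO_ACCESS)


def page_state(area: str, level: Level) -> str:
    """Hypothetical labels for what the member sees in an area."""
    if level == Level.NO_ACCESS:
        return "hidden"
    if level == Level.CAN_MANAGE:
        return "editable"
    # Analytics is the exception: "Can view" still allows survey and report actions.
    return "view with actions" if area == "Analytics" else "read-only"


roles = [{"Billing": Level.CAN_VIEW}, {"Billing": Level.CAN_MANAGE, "Privacy": Level.CAN_VIEW}]
print(page_state("Billing", effective_level("Billing", roles)))  # editable
print(page_state("Privacy", effective_level("Privacy", roles)))  # read-only
```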
Available admin permissions
These are the admin permission areas:
Area | View | Manage |
Identity & Access | SSO and SAML configuration, verified domains, domain memberships, IP allowlist, session settings, group definitions, role definitions, and provisioning settings | Edit SSO, manage domains, edit the IP allowlist, edit session settings, create and edit groups and roles, and configure provisioning |
Billing | Plan details, seat counts, invoices, billing addresses, and usage spend | Change seats, update payment methods, edit billing addresses, and configure spend limits and extra usage |
Analytics | Usage analytics, Claude Code analytics, feature adoption metrics, and surveys (create and view) | Not available |
Privacy | Data retention settings, export configuration, sharing settings, geolocation settings, and US-only inference setting | Edit retention periods, run data exports, change sharing settings, and configure geolocation and US-only inference |
User Management | The Members page, read-only | Invite members, change member roles, remove members, and manage pending invitations |
Libraries | Organization plugins and skills, marketplaces, publish requests, and connectors | Add, edit, and remove organization-shared skills, plugins, and connectors. Also includes directory management. |
Directory management | Not available | Submit and manage directory listings, and view observability for listings your organization has published |
Note: A role with Identity & Access set to "Can manage" can create and edit groups and roles, including its own role definition, and can turn on Owner access. Members with this permission can expand their own access, so reserve it for trusted security and IT administrators.
Owner access (beta)
The Owner access permission gives a custom role all the admin permissions of an Owner. Owners get their permissions from the Owner role directly and skip custom roles, so until now you had to choose between making someone an Owner and managing their access with custom roles. With Owner access, a user can have full admin access while their capabilities, connectors, and models are still governed by the custom roles assigned to their groups.
Owners, Primary Owners, and custom roles with Identity & Access set to "Can manage" can turn on Owner access. It matches the Owner role, not the Primary Owner role.
To give a role Owner access:
Navigate to Organization settings > Roles.
Open the role you want to edit, or click "Add role" to create one.
On the Permissions tab, turn on Owner access.
Click "Save role."
Owner access applies only to users whose role is set to "Custom" and who are in a group assigned to the role. Changing an Owner's role to "Custom" removes their built-in Owner access, so add them to the group before you change their role. If roles come from directory sync with group mappings, map the user's identity provider group to "Custom" rather than Owner.
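The order of those two changes matters because there is an intermediate state between them. This sketch checks that state for each order. The function and the "IT Admins" group are hypothetical, and it models only whether Owner-level admin permissions are present.

```python
# Hypothetical group assigned to a custom role that has Owner access turned on.
OWNER_ACCESS_GROUPS = {"IT Admins"}


def has_owner_admin_access(member_role: str, groups: set[str]) -> bool:
    """Hypothetical check for Owner-level admin permissions."""
    if member_role in {"Owner", "Primary Owner"}:
        return True  # built-in roles skip custom roles
    return member_role == "Custom" and bool(groups & OWNER_ACCESS_GROUPS)


# Each list is the member's (role, groups) state after every step.
group_first = [("Owner", set()), ("Owner", {"IT Admins"}), ("Custom", {"IT Admins"})]
role_first = [("Owner", set()), ("Custom", set()), ("Custom", {"IT Admins"})]

print([has_owner_admin_access(r, g) for r, g in group_first])  # [True, True, True]
print([has_owner_admin_access(r, g) for r, g in role_first])   # [True, False, True]
```

Changing the role first leaves a gap in which the member has no Owner-level access.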
Available organization settings pages for each permission
Organization settings page | Required permission | Notes |
Billing | Billing (View or Manage) | Plan, seats, addresses, and invoices |
Usage | Billing (View or Manage) | Spend limits, credits, and extra usage |
Members | User Management (View or Manage) | With View, the page is read-only: no adding, editing, or removing members |
Groups | Identity & Access (View or Manage) | |
Roles | Identity & Access (View or Manage) | |
Models | Identity & Access (View or Manage) | Default model and model access |
Organization and access (partial) | Identity & Access (View or Manage) | Unlocks single sign-on (SSO/SAML, group mappings, provisioning), verified domains and domain memberships, IP allowlist, session settings, restrict organization creation, and organization merger requests. Other sections on this page, like the organization name, default capability settings, and the organization-wide system prompt, still require the Owner role |
Data and privacy | Privacy (View or Manage) | |
Analytics | Analytics (View) | Reached through Analytics in the user menu, not organization settings |
Plugins & skills | Libraries (View or Manage) | With View, the page is read-only: no Add menu, no availability settings, and no approving or denying publish requests |
Projects | Owner access (Manage) | Turn the new version of projects on or off, and choose which roles can use it. Admins and custom roles that can manage members see this page as read-only. |
Connectors | Libraries (View or Manage) | |
Directory | Directory management (Manage) | |
Claude Meetings (beta) | Owner access (Manage) | The built-in Admin role can't open this page. |
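When planning a role, the table above can be treated as a lookup from page to required permission. This sketch covers a subset of the rows. The numeric levels and function name are hypothetical, and it reads "Libraries also includes directory management" as Libraries (Manage) implying Directory management (Manage).

```python
VIEW, MANAGE = 1, 2  # hypothetical numeric levels; Manage includes View

# Page -> (permission area, minimum level), from a subset of the table rows.
PAGES = {
    "Billing": ("Billing", VIEW),
    "Usage": ("Billing", VIEW),
    "Members": ("User Management", VIEW),
    "Groups": ("Identity & Access", VIEW),
    "Roles": ("Identity & Access", VIEW),
    "Data and privacy": ("Privacy", VIEW),
    "Connectors": ("Libraries", VIEW),
    "Directory": ("Directory management", MANAGE),
}


def visible_pages(permissions: dict[str, int]) -> list[str]:
    """Hypothetical helper: list the pages a set of permissions unlocks."""
    effective = dict(permissions)
    # Assumption: Libraries (Manage) implies Directory management (Manage).
    if effective.get("Libraries", 0) >= MANAGE:
        effective["Directory management"] = MANAGE
    return [page for page, (area, level) in PAGES.items() if effective.get(area, 0) >= level]


print(visible_pages({"Billing": VIEW, "User Management": MANAGE}))  # ['Billing', 'Usage', 'Members']
```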
What admin permissions don't cover
The following remain available only to Owners and Primary Owners, even for members with admin permissions, except where noted:
Managing Owners and Admins. Admin permissions can't grant or revoke the Owner, Admin, or Primary Owner built-in roles. Owner access is an exception: it can grant or revoke the Owner and Admin roles. On the Members page, only Owners, Primary Owners, and members with Owner access can change another Owner's role or remove them.
API keys and workspaces. API key management, workspace settings, and Claude Console administration aren't covered by admin permissions.
Compliance and security keys. Compliance API settings and security-key administration remain Owner-only.
Sensitivity labels. Connecting a Microsoft Entra tenant and choosing labels to block remain Owner-only. The Privacy permission doesn't cover them.
Organization-level capability settings. Which capabilities are enabled at the organization level is governed separately and isn't part of admin permissions.
What members see when admin permissions are restricted
If a member doesn’t have a specific admin permission, the matching section doesn't appear in their organization settings. Only sections their permissions cover are shown.
Connector permissions
Custom roles also control which connectors, and which tools on those connectors, a role can use. Where capabilities cover Claude’s built-in features, connector permissions cover the apps and services you’ve connected to your organization, such as Slack, Google Drive, or Jira. You set them on the Connectors tab of the role editor, next to the Capabilities and Permissions tabs.
Note: Connector permissions apply only to members whose role is set to “Custom.” Members with the User, Admin, or Owner roles see every connector enabled for your organization, subject to your organization-wide tool policies per connector. Owners and Admins always see every connector so they can configure it, regardless of any role’s connector permissions.
Permission levels
On the Connectors tab, you set all connectors, each connector, or each tool on a connector to one of three levels:
Always allow: Every tool on the connector is available, and members can set their own approval to “Always allow” to skip the per-call confirmation.
Always ask: Every tool is available, but members confirm each call. The "Always allow" option is removed from their personal approval menu for these tools. This level adds no confirmation in Claude Code sessions in Claude Desktop that run locally or over SSH. Unless your organization-wide tool policy is also "Always ask," Claude Code's own permission mode and saved rules decide, so a tool can run without asking. Scheduled tasks in the cloud may wait for approval or finish without tools on Always ask. Scheduled tasks on a member's computer, other than Claude Code routines, do the same once Claude Desktop is up to date.
Blocked: The connector or tool is hidden. Claude can’t see it or call it.
A connector can also be set to Custom, which lets you set each of its tools individually. For the full setup, see Set up role-based permissions on Enterprise plans.
How connector access is determined
Before a member can use a connector or tool, it passes through several layers, evaluated in this order:
Role grant. Each connector or tool on a role is set to “Always allow,” “Always ask,” or “Blocked.”
Across the member’s roles. If a member’s groups give them more than one role, the most permissive grant for each tool applies. Connector permissions are additive across roles, the same as capabilities.
Organization-wide tool policy. The per-tool policy you set for each connector under Organization settings > Connectors is the ceiling. For each tool, Claude compares the member’s role grant to this policy and applies the stricter of the two. Role grants narrow access within the policy; they can’t widen past it. Learn more about setting tool access in Use connectors to extend Claude’s capabilities.
The member’s own setting. The result of the steps above is the member’s effective ceiling. It limits the options in their personal per-tool approval menu (“Always allow,” “Needs approval,” or “Blocked,” plus “Always ask” if that option is available). A ceiling of “Always ask” removes both “Always allow” and the personal “Always ask” option, leaving “Needs approval” and “Blocked.” A ceiling of “Blocked” grays the tool out.
For members using Claude Code, one more layer applies: Managed Settings policies and connector permissions compose by most-restrictive. A tool is callable without a prompt only when both allow it. In Claude Code sessions in Claude Desktop that run locally or over SSH, a role's "Always ask" adds no confirmation, as described in Permission levels. For more information, see Claude Code settings.
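The Claude Code composition, including the local and SSH exception, can be sketched as follows. The "allow," "ask," and "deny" labels and the function name are hypothetical. The sketch folds Managed Settings and Claude Code's own permission rules into one input and leaves out the member's personal setting.

```python
def claude_code_outcome(
    code_policy: str,  # hypothetical: "allow", "ask", or "deny" on the Claude Code side
    org_policy: str,
    role_grant: str,
    desktop_local_or_ssh: bool,
) -> str:
    """Hypothetical model: the most restrictive side decides."""
    if code_policy == "deny" or "Blocked" in (org_policy, role_grant):
        return "rejected"
    # A role's "Always ask" adds no confirmation in local or SSH Desktop sessions.
    role_asks = role_grant == "Always ask" and not desktop_local_or_ssh
    if code_policy == "ask" or org_policy == "Always ask" or role_asks:
        return "prompt"
    return "no prompt"


print(claude_code_outcome("allow", "Always allow", "Always ask", False))  # prompt
print(claude_code_outcome("allow", "Always allow", "Always ask", True))   # no prompt
```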
For members using Claude Cowork, write-capable connector tools pass through one more gate. See Cowork approval setting for write tools below.
This table shows how the organization-wide tool policy and a member’s role grant combine:
Organization-wide tool policy | Highest role grant across the member’s roles | Effective ceiling | Member’s personal options |
Always allow | Always allow | Always allow | Always allow, Needs approval, Blocked, and Always ask if available |
Always allow | Always ask | Always ask | Needs approval, Blocked |
Always allow | Blocked | Blocked | Tool grayed out |
Always ask | Always allow or Always ask | Always ask | Needs approval, Blocked |
Always ask | Blocked | Blocked | Tool grayed out |
Blocked | Any | Blocked | Tool grayed out |
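The table above reduces to two comparisons: take the most permissive grant across roles, then the stricter of that grant and the organization-wide policy. This is a minimal sketch with hypothetical function names.

```python
RANK = {"Blocked": 0, "Always ask": 1, "Always allow": 2}  # higher is more permissive


def effective_ceiling(org_policy: str, role_grants: list[str]) -> str:
    """Hypothetical model of how the policy and role grants combine for one tool."""
    # Most permissive across roles.
    best_grant = max(role_grants, key=RANK.get)
    # Stricter of the role result and the organization-wide policy.
    return min(org_policy, best_grant, key=RANK.get)


def personal_options(ceiling: str, always_ask_available: bool = False) -> list[str]:
    """Options left in the member's approval menu; empty means grayed out."""
    if ceiling == "Blocked":
        return []
    if ceiling == "Always ask":
        return ["Needs approval", "Blocked"]
    options = ["Always allow", "Needs approval", "Blocked"]
    return options + ["Always ask"] if always_ask_available else options


ceiling = effective_ceiling("Always ask", ["Blocked", "Always allow"])
print(ceiling)                    # Always ask
print(personal_options(ceiling))  # ['Needs approval', 'Blocked']
```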
Cowork approval setting for write tools
Claude Cowork has a separate organization setting, Allow "Always allow" for connector tools, that gates write-capable connector tools. It's off by default, and custom role grants can't override it: even when the organization-wide tool policy and every role grant are set to "Always allow," members approve these tools per task in Cowork until the setting is turned on. Learn more about connector tool approvals in Cowork.
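This setting acts as an extra check on top of the member's effective ceiling. The sketch below uses hypothetical names. The most restrictive layer wins, so the gate only lowers an "Always allow" ceiling, leaving stricter ceilings unchanged. Read-only tools are exempt only when the connector annotates them as read-only.

```python
def cowork_behavior(ceiling: str, annotated_read_only: bool, allow_always_allow: bool = False) -> str:
    """Hypothetical model of the Cowork gate; the setting is off by default."""
    # The most restrictive layer wins, so stricter ceilings stay as they are.
    if ceiling == "Always allow" and not annotated_read_only and not allow_always_allow:
        return "approve per task"
    return ceiling


print(cowork_behavior("Always allow", annotated_read_only=False))  # approve per task
print(cowork_behavior("Always allow", annotated_read_only=True))   # Always allow
```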
Where connector permissions apply
Connector permissions are enforced on Anthropic’s servers, so they apply across every Claude surface that routes connector traffic through Anthropic:
Surface | Coverage |
Claude on web and desktop | Full enforcement. Blocked connectors are hidden, blocked tools are grayed out, and the personal approval menu is limited to what the ceiling allows. |
Claude Mobile (iOS and Android) | Enforced. Blocked tools are stripped from Claude’s view and calls to them are rejected. A blocked tool may still look active in mobile connector settings until interface updates ship, but it can’t be used. |
Claude Cowork (cloud and desktop) | Same as web. |
Claude Code | Enforced. Blocked tools are rejected and appear as disabled. See Claude Code settings. |
Connector permissions govern connectors your organization has added under Organization settings > Connectors. They don’t govern connectors a member runs locally on their own machine, and they don’t govern Claude Cowork when it’s deployed on a third-party platform. For third-party Cowork deployments, use MDM instead. See Cowork on 3P: MCP, plugins, skills, and hooks.
What members see when a connector is restricted
Restriction | What the member sees |
A connector is blocked for their role | The connector doesn’t appear in their connector menu. |
A tool is blocked on a visible connector | The tool is grayed out in their connector settings, with the message “This tool is not enabled for your role. Contact your administrator.” |
A tool is capped at “Always ask” | The tool works and shows a lock icon. The personal approval menu offers only “Needs approval” and “Blocked,” and Claude asks before each call in chats and in tasks the member starts. |
The Cowork setting Allow “Always allow” for connector tools is off | In Cowork, write-capable tools work, but “Allow for all tasks” is grayed out and members approve each task. |
Connector permissions can’t load briefly | A banner reports that connectors couldn’t load, with a retry. No blocked tool ever reaches the connected service. Access fails toward denying, never toward granting. |
Members can’t tell which layer restricted a tool. The message is the same whether the limit comes from the organization-wide tool policy, a role grant, or both. To find the source, compare the organization-wide policy with the member’s role grants.
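That comparison can be sketched as finding which layer matches the final ceiling. The function name is hypothetical, and the values would be read manually from the settings pages.

```python
RANK = {"Blocked": 0, "Always ask": 1, "Always allow": 2}  # higher is more permissive


def restricting_layers(org_policy: str, role_grants: list[str]) -> list[str]:
    """Hypothetical helper: name the layers that set a tool's restriction."""
    best_grant = max(role_grants, key=RANK.get)
    ceiling = min(org_policy, best_grant, key=RANK.get)
    if ceiling == "Always allow":
        return []  # neither layer restricts the tool
    # A layer is responsible when its own level equals the final ceiling.
    layers = {"organization-wide tool policy": org_policy, "role grant": best_grant}
    return [name for name, level in layers.items() if level == ceiling]


print(restricting_layers("Always allow", ["Blocked", "Always ask"]))  # ['role grant']
```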
Model access
Custom roles also control which Claude models a role can use and the maximum effort level members can select on each one. You set these on the Models tab of the role editor, alongside the role's default model and default effort level.
The organization-level model setting is the ceiling. A role can't grant a model that's disabled at the organization level. Across a member's roles, model access is additive and effort limits take the highest cap any role allows. Haiku models are always available and can't be disabled. If you turn on the model router (beta), it overrides model access and effort limits for Haiku 5.5, Sonnet 5.5, and Opus 5.5 in the unified Claude experience for members who have Auto.
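These rules can be sketched as a filter on the organization's models plus a maximum over effort caps. The short model names and function name are hypothetical placeholders. The sketch covers only roles that set a cap on each model they list, and it leaves out the model router override.

```python
from typing import Optional

EFFORT = ["low", "medium", "high", "xhigh", "max"]  # effort levels, lowest to highest


def effective_models(
    org_enabled: set[str], roles: list[dict[str, str]]
) -> dict[str, Optional[str]]:
    """Hypothetical model: map each usable model to the highest cap any role sets."""
    allowed = org_enabled | {"Haiku"}  # Haiku can't be disabled
    result: dict[str, Optional[str]] = {}
    for role in roles:
        for model, cap in role.items():
            if model not in allowed:
                continue  # a role can't grant a model the organization disabled
            result[model] = max(cap, result.get(model, cap), key=EFFORT.index)
    result.setdefault("Haiku", None)  # available even if no role lists it
    return result


roles = [{"Sonnet": "low", "Opus": "high"}, {"Sonnet": "medium"}]
print(effective_models({"Sonnet"}, roles))  # {'Sonnet': 'medium', 'Haiku': None}
```

Opus is missing from the result because it's disabled at the organization level in this example, even though a role grants it.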
For setup steps and the member experience, see Manage model access for your organization. For default model behavior, see Set a default model for your organization.
What members see when capability access is restricted
When a capability is restricted, here’s what members see. For connector and tool restrictions, see Connector permissions above.
Reason | What the member sees |
Feature is disabled at the organization level | The feature appears grayed out or hidden, with the message "This feature is disabled for your organization." |
Member's roles don't grant the feature | The feature appears grayed out or hidden, with the message "Contact your admin to request access to this feature." |
Member's roles don't grant any product access | The member lands on their settings page when they sign in, with no products available to use. |
