This guide walks you through setting up role-based permissions for your Enterprise organization. Instead of giving everyone the same permissions, you can control which features and connectors each team or group of members can access, and delegate specific admin areas like billing or user management.
Before you start, make sure you're familiar with:
Manage groups and group spend limits on Enterprise plans — how to create and manage groups
Manage custom roles on Enterprise plans — how custom roles and capabilities work
Before you begin
You'll need Owner or Primary Owner access to your Enterprise organization, or a custom role with Identity & Access set to Manage.
Note: Some of these steps require more than the Identity & Access custom role: enabling features at the organization level requires the Owner role, and changing member roles requires User Management set to Manage.
Check which capabilities are enabled at the organization level. Go to Organization settings and note which capabilities members can currently access. For settings managed by role-based access control (RBAC), members get access only when both the organization setting and the role setting are on.
Back up your member list. Export a CSV of your current members from Organization settings > Members before making any changes. If something goes wrong during migration, this gives you a reference to restore access. See Manage members on Team and Enterprise plans.
Determine which teams or functions need each capability. For example, Engineering gets Claude Code + Fast Mode and Marketing gets Cowork + Web Search. From here, define your custom roles.
Dual-seat plans. If your organization is on a dual-seat Enterprise plan (with Chat and Chat + Claude Code seats), custom roles don't override seat-level restrictions. A member assigned to a Chat-only seat can't access Claude Code even if their custom role grants it. The same applies in reverse: if a member's custom role doesn't grant the chat capability, they won't have chat access regardless of their seat type. Plan your role structure with seat assignments in mind.
Note: "Chat + Claude Code" refers to a seat type on legacy dual-seat plans. The "chat" capability in custom roles is separate—it governs chat access for any member whose role is set to "Custom" on any plan.
Decide how you'll create groups. You can create groups manually in Claude, or sync them from your identity provider (IdP) via SCIM. You can also use both methods simultaneously. If you plan to use IdP groups from Okta, Entra ID, or another provider, make sure SCIM directory sync is configured. See Set up JIT or SCIM provisioning.
Add the connectors you plan to govern. Connector permissions only cover connectors that an Owner or Primary Owner has already added under Organization settings > Connectors and connected with admin credentials. Review your organization-wide tool policy there as well, since role grants narrow within it and can’t widen past it. See Use connectors to extend Claude’s capabilities.
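The dual-seat rule in this checklist means two independent checks must both pass. Here is a minimal sketch of that logic, covering only chat and Claude Code. The seat keys, capability keys, and the can_use helper are hypothetical names for illustration, not part of any Claude API.

```python
# Assumption: seat keys and capability keys are made-up labels.
SEAT_ALLOWS = {
    "chat": {"chat"},
    "chat_plus_code": {"chat", "claude_code"},
}


def can_use(capability: str, seat: str, role_grants: set[str]) -> bool:
    """Hypothetical helper: the seat and a custom role must both allow it."""
    return capability in SEAT_ALLOWS[seat] and capability in role_grants


# Role grants Claude Code, but the Chat-only seat doesn't allow it.
print(can_use("claude_code", "chat", {"chat", "claude_code"}))  # False
# Seat allows chat, but the role doesn't grant it.
print(can_use("chat", "chat_plus_code", {"claude_code"}))  # False
# Seat and role agree.
print(can_use("claude_code", "chat_plus_code", {"claude_code"}))  # True
```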
Planning your role structure
Before creating anything, decide which features each team or group of members should have access to. Here are four common patterns:
Base plus additive roles
This is the recommended approach for most organizations. Create a "Standard Access" role for everyone with common features like web search, memory, and projects. Then create additive roles that grant specific capabilities — for example, a "Cowork Enabled" role that only adds Cowork. Assign all members to the base role through an "All Users" group, and add specific members to additional groups that layer on extra features.
This pattern is flexible because permissions are additive: each extra role only adds to what the base role grants, so the roles never conflict.
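One way to picture additive permissions is as a set union across every role a member reaches through their groups. This sketch uses the example roles described above; the "Cowork Pilot" group, the capability keys, and the granted helper are hypothetical.

```python
# Assumption: capability keys are made-up labels for the features.
ROLES = {
    "Standard Access": {"web_search", "memory", "projects"},
    "Cowork Enabled": {"cowork"},
}
GROUP_ROLES = {
    "All Users": ["Standard Access"],
    "Cowork Pilot": ["Cowork Enabled"],  # hypothetical group name
}


def granted(groups: list[str]) -> set[str]:
    """Hypothetical helper: union of capabilities from all roles of all groups."""
    capabilities: set[str] = set()
    for group in groups:
        for role in GROUP_ROLES.get(group, []):
            capabilities |= ROLES[role]
    return capabilities


print(sorted(granted(["All Users"])))
# ['memory', 'projects', 'web_search']
print(sorted(granted(["All Users", "Cowork Pilot"])))
# ['cowork', 'memory', 'projects', 'web_search']
```

Because a union can only grow, joining another group never removes a capability.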
Tier-based roles
Create distinct tiers: "Full Access" with all features, "Standard Access" with most features, and "Restricted Access" with minimal features. Each member goes into exactly one group assigned to one tier.
Department-based roles
Create roles that map to departments: "Engineering" with chat, Cowork, Claude Code, and code execution; "Research" with chat, web search, memory, and projects; "Business" with chat, web search, and projects only. Assign each department group to its corresponding role.
Admin delegation roles
Create roles that delegate parts of administration without granting the Owner role. A custom role with admin permissions does not need any user capabilities, and vice versa. You could create a "Finance" role that grants Billing access but no chat or Claude Code capability, or an "Engineering Lead" role that grants Claude Code plus Analytics view access. Learn more about admin permissions for custom roles.
Step 1: Audit your current settings
Review which features are currently enabled or disabled at the organization level in Organization settings > Capabilities.
Go to Organization settings > Members to export or review your member list.
Note each member's current built-in role (User, Admin, or Owner).
For each team or department, decide which features they need access to.
Remember: any feature you want to control per-group must be enabled at the organization level. If a feature is toggled off at the organization level, no custom role can grant access to it.
Important: Unlike members with the User role, members assigned to custom roles don't automatically inherit organization-enabled capabilities. Every capability a "Custom" role member needs must be explicitly granted by a custom role assigned to one of their groups.
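These two rules can be sketched together to show how a User member and a "Custom" member differ under the same organization settings. The function and capability keys are hypothetical, and the sketch models only those two roles.

```python
def effective_capabilities(
    member_role: str, org_enabled: set[str], custom_grants: set[str]
) -> set[str]:
    """Hypothetical helper: what a member can actually use."""
    if member_role == "User":
        # User members inherit whatever the organization has enabled.
        return set(org_enabled)
    if member_role == "Custom":
        # Needs an explicit role grant AND the organization toggle on.
        return org_enabled & custom_grants
    raise ValueError("this sketch models only the User and Custom roles")


# Assumption: capability keys are made-up labels.
org_enabled = {"chat", "web_search"}
custom_grants = {"chat", "cowork"}

print(sorted(effective_capabilities("User", org_enabled, custom_grants)))
# ['chat', 'web_search']
print(sorted(effective_capabilities("Custom", org_enabled, custom_grants)))
# ['chat']
```

The "Custom" member misses web search because no role grants it, and misses Cowork because it is off for the organization.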
Step 2: Create custom roles
Create your custom roles before enabling any features or migrating members. This ensures your roles are ready to enforce access the moment features turn on.
Navigate to Organization settings > Roles.
Click "Add role."
Name the role and enable the appropriate capabilities on the Capabilities tab, or choose "All capabilities" or "All generally available" to grant everything at once.
On the Permissions tab, set admin permissions for the role. See Step 3.
On the Connectors tab, set connector permissions for the role. See Step 4.
On the Models tab, set model access and a default model for the role. See Step 5.
Click "Save."
Repeat for each role in your plan.
Role changes may take up to 15 minutes to take effect. Members may need to refresh their browser to see updated access.
See Manage custom roles on Enterprise plans for details on available capabilities, admin permissions, and connectors.
Step 3: Configure admin permissions (optional)
Set admin permissions on each role to delegate access to admin settings, like billing, user management, or privacy, without granting the Owner role. This step is optional. If you don't configure it, roles grant no admin access and administration stays with Owners and Primary Owners. For what each permission area covers, see Manage custom roles on Enterprise plans.
Locate the Permissions tab
Navigate to Organization settings > Roles.
Open an existing role, or click “Add role” to create one.
Select the Permissions tab, between Capabilities and Connectors.
Set admin permissions
The Permissions tab lists each admin area: Identity & Access, Billing, Analytics, Privacy, User Management, Libraries, and Directory. Set each admin area to one of the following options:
No access: The member doesn't see this area in their organization settings.
Can view: View grants read-only access. The member sees the same pages and settings as someone who can manage that area, but every control is disabled or shown as read-only. Use this permission level for compliance reviewers, finance auditors, security teams, or anyone who needs to see the configuration without changing it.
Can manage: Manage grants full read and write access to the area and includes view access.
Within an area, you grant all of View or all of Manage. You can't grant or restrict individual pages or settings.
Note: A role with Identity & Access set to Manage can create and edit groups and roles, including its own role definition. Members with this permission can expand their own access, so reserve it for trusted security and IT administrators.
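The three options behave like an ordered scale, since Manage includes View. This sketch models that ordering and flags roles that could expand their own access. The "IT Admin" role, the levels chosen for each role, and the helper names are assumptions for illustration.

```python
from enum import IntEnum


class Access(IntEnum):
    """The three options, ordered so a higher level includes the lower ones."""
    NO_ACCESS = 0
    CAN_VIEW = 1
    CAN_MANAGE = 2


# Assumption: these role definitions are examples, not defaults.
ROLES = {
    "Finance": {"Billing": Access.CAN_MANAGE},
    "Engineering Lead": {"Analytics": Access.CAN_VIEW},
    "IT Admin": {"Identity & Access": Access.CAN_MANAGE},  # hypothetical
}


def allows(role: str, area: str, needed: Access) -> bool:
    """Hypothetical helper: areas left unset count as No access."""
    return ROLES[role].get(area, Access.NO_ACCESS) >= needed


def can_expand_own_access() -> list[str]:
    """Hypothetical helper: roles able to edit role definitions."""
    return [r for r in ROLES if allows(r, "Identity & Access", Access.CAN_MANAGE)]


print(allows("Finance", "Billing", Access.CAN_VIEW))  # True
print(allows("Engineering Lead", "Analytics", Access.CAN_MANAGE))  # False
print(can_expand_own_access())  # ['IT Admin']
```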
Verify enforcement
Verify admin permissions after you’ve migrated members to "Custom" roles (Step 7). See Step 11: Verify and monitor.
Step 4: Configure connector permissions (optional)
Set connector permissions on each role to control which connectors, and which tools on those connectors, the role can use. This step is optional. If you don’t configure it, your roles fall back to the default behavior described below. For how the permission model works end to end, see Manage custom roles on Enterprise plans.
Important: When Anthropic enables connector permissions for your organization, every existing custom role is seeded with the “All connectors” grant at “Always allow.” Because “Always allow” is the most permissive grant, your organization-wide tool policy alone determines each member’s effective ceiling at enablement. Members neither gain nor lose access at enablement. Your first configuration pass narrows from that baseline.
Note: A newly created role defaults to “Needs approval” on every connector. The create-role flow steps through the Connectors tab so you see this default before saving. Raise a connector to “Always allow” or lower it to “Blocked” as needed.
Locate the Connectors tab
Navigate to Organization settings > Roles.
Open an existing role, or click “Add role” to create one.
Select the Connectors tab, next to Permissions.
The default settings for new roles are permissive. When creating or modifying a role, confirm the settings on each tab to avoid granting unintended permissions.
Set connector-level permissions
The Connectors tab lists an All connectors row at the top, followed by every connector your organization has added. Each row has a dropdown with four options:
Always allow: Every tool on the connector is available, and members can set their own approval to “Always allow.”
Needs approval: Every tool is available, but members confirm each call.
Blocked: The connector is hidden from members with this role.
Custom: Set each tool on the connector individually. See “Set per-tool permissions” below.
Choosing “Always allow,” “Needs approval,” or “Blocked” applies that level to every tool on the connector. The All connectors row works the same way one level up: it sets a baseline for every connector at once, including any connector you add later. Use it to set a role’s default, then override individual connectors.
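The baseline-and-override behavior can be sketched as a lookup with a fallback. The role structure, the "New Connector" name, and the connector_level helper are hypothetical. The sketch also includes the case covered in the FAQ, where an All connectors row set to "Custom" treats a newly added connector as "Blocked."

```python
def connector_level(role: dict, connector: str) -> str:
    """Hypothetical helper: the level one role sets for one connector."""
    override = role["overrides"].get(connector)
    if override is not None:
        return override
    baseline = role["all_connectors"]
    # A "Custom" baseline treats a new connector as "Blocked" until you set it.
    return "Blocked" if baseline == "Custom" else baseline


# Assumption: this dict layout is illustrative, not an export format.
baseline_role = {
    "all_connectors": "Needs approval",
    "overrides": {"Jira": "Always allow"},
}
custom_role = {"all_connectors": "Custom", "overrides": {"Jira": "Always allow"}}

print(connector_level(baseline_role, "Jira"))  # Always allow
print(connector_level(baseline_role, "New Connector"))  # Needs approval
print(connector_level(custom_role, "New Connector"))  # Blocked
```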
Set how members connect
The How members connect dropdown controls whether the role's members sign in to connectors with their own accounts or connect automatically through your identity provider:
Individually: Members sign in to each connector with their own account.
Managed authorization (beta): Members connect through your identity provider automatically, without signing in themselves.
Set per connector: Choose Individually or Managed authorization separately for each connector, instead of one setting for all of them.
If a connector has both Individually and Managed authorization turned on, Claude tries managed authorization first. If that fails, members can still sign in individually with their own account, so they're not locked out of the connector while an identity provider issue gets resolved.
Choosing Individually or Managed authorization in the All connectors row sets a baseline for every connector at once, including any connector you add later. Use it to set a role’s default, then override individual connectors.
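The fallback order between the two connection methods, for a connector that has both turned on, can be sketched as follows. The function name and result strings are hypothetical.

```python
def connection_path(managed_succeeds: bool) -> str:
    """Hypothetical helper: how a member ends up connecting."""
    # With both methods turned on, managed authorization is tried first.
    if managed_succeeds:
        return "connected through identity provider"
    return "member signs in individually"


print(connection_path(True))  # connected through identity provider
print(connection_path(False))  # member signs in individually
```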
Set per-tool permissions
Set a connector to Custom to reveal its tools as individual rows. You can choose "Always allow," "Needs approval," or "Blocked" for each tool.
Per-tool permissions let a role reach part of a connector. For example, with Jira set to Custom, its search_issues tool set to “Needs approval,” and every other Jira tool set to “Blocked,” members with the role can search Jira but nothing else. Claude only sees the tools you’ve granted, so asking it to create a ticket returns “I don’t have a tool for that” rather than an error.
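Here is a minimal sketch of the Jira example, showing that blocked tools are filtered out of what Claude sees. Only search_issues comes from the example; create_issue, update_issue, and the visible_tools helper are hypothetical names.

```python
# Jira set to Custom: each tool gets its own level.
JIRA_TOOLS = {
    "search_issues": "Needs approval",
    "create_issue": "Blocked",  # hypothetical tool name
    "update_issue": "Blocked",  # hypothetical tool name
}


def visible_tools(levels: dict[str, str]) -> list[str]:
    """Hypothetical helper: the tools Claude would see for this role."""
    return [tool for tool, level in levels.items() if level != "Blocked"]


print(visible_tools(JIRA_TOOLS))  # ['search_issues']
print("create_issue" in visible_tools(JIRA_TOOLS))  # False
```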
Review cross-role conflicts
Because connector permissions are additive across roles, blocking a connector in one role has no effect on a member who also holds another role that grants it. Each connector row shows a warning when other roles grant the same connector at a different level. The warning names those roles and links to them, and the most permissive grant is the one that applies.
If you have unsaved edits when you open a linked role, you’re asked to discard them first.
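"Most permissive grant wins" amounts to taking the maximum over an ordered list of levels. This sketch also reports which roles supply the winning level. The helper name and the levels chosen for each role are assumptions for illustration.

```python
# Ordered from least to most permissive.
LEVELS = ["Blocked", "Needs approval", "Always allow"]


def winning_grant(grants: dict[str, str]) -> tuple[str, list[str]]:
    """Hypothetical helper: grants maps role name to level for one connector."""
    # Assumption: a member with no grants is treated as Blocked.
    level = max(grants.values(), key=LEVELS.index, default="Blocked")
    return level, [role for role, value in grants.items() if value == level]


grants = {"Restricted Access": "Blocked", "Engineering": "Needs approval"}
print(winning_grant(grants))  # ('Needs approval', ['Engineering'])
```

The block in "Restricted Access" changes nothing for this member, because "Engineering" still grants the connector.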
Verify enforcement
Verify connector permissions after you’ve migrated members to "Custom" roles (Step 7). See Step 11: Verify and monitor.
Important: If your organization uses Claude Code, enabling connector permissions also applies your organization-wide tool policy to Claude Code. This can only narrow tool access there, never widen it, and it affects all members. Review your organization-wide tool policy before enablement if Claude Code is widely deployed. Connector permissions and Claude Code Managed Settings compose by most-restrictive. See Claude Code settings.
Note: Whether members can set "Always allow" on write-capable connector tools in Cowork is additionally controlled by the organization setting Allow "Always allow" for connector tools, which is off by default. Role grants can't override it. Learn more about the Cowork approval setting for write tools.
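Composing by most-restrictive amounts to taking the minimum across the layers that apply. This sketch applies that to a role grant and the organization-wide tool policy; the function and parameter names are hypothetical.

```python
# Ordered from most to least restrictive.
LEVELS = ["Blocked", "Needs approval", "Always allow"]


def effective_level(role_grant: str, org_policy: str) -> str:
    """Hypothetical helper: the strictest layer decides the tool's level."""
    layers = [role_grant, org_policy]
    return min(layers, key=LEVELS.index)


print(effective_level("Always allow", "Needs approval"))  # Needs approval
print(effective_level("Always allow", "Blocked"))  # Blocked
```

Adding a layer to a minimum can only lower the result or leave it unchanged, so in this sketch the policy can narrow tool access but never widen it.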
Step 5: Configure model access (optional)
Set model access on each role to control which Claude models the role can use, cap the maximum effort level per model, and choose the model new conversations start on. This step is optional; if you don't configure it, new roles can use every model that's enabled at the organization level, at any effort level, and start on the organization default model.
For how the model access and default model settings work end to end, see Manage model access for your organization and Set a default model for your organization.
Locate the Models tab
Navigate to Organization settings > Roles.
Open an existing role, or click "Add role" to create one.
Select the Models tab, next to Connectors.
Set model access
Under Model access, turn each model on or off for this role. Models disabled at the organization level appear but can't be enabled here until you turn them on for the organization in Organization settings > Models. Haiku models are always on and can't be disabled.
To cap the effort level a role can select on a model, click the gear icon next to the model and choose a level.
Under Default model, optionally select the model new conversations start on for this role. Only models the role has access to can be selected.
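The three Models tab settings can be sketched for a single role as follows. The model names and helpers are hypothetical placeholders; check the Models tab for the real options.

```python
from typing import Optional

EFFORT_LEVELS = ["low", "medium", "high", "xhigh", "max"]
ALWAYS_ON = {"haiku"}  # stands in for the Haiku models


def available_models(org_enabled: set[str], role_enabled: set[str]) -> set[str]:
    """A model needs both switches on, except the always-on models."""
    return (org_enabled & role_enabled) | ALWAYS_ON


def selectable_efforts(cap: Optional[str]) -> list[str]:
    """Effort levels up to and including the cap; no cap allows all."""
    if cap is None:
        return list(EFFORT_LEVELS)
    return EFFORT_LEVELS[: EFFORT_LEVELS.index(cap) + 1]


def starting_model(
    role_default: Optional[str], org_default: str, available: set[str]
) -> str:
    """The role default if set, otherwise the organization default."""
    if role_default is None:
        return org_default
    if role_default not in available:
        raise ValueError("default must be a model the role can access")
    return role_default


# Hypothetical models: model-c is on for the organization but off for the role.
models = available_models({"model-a", "model-c"}, {"model-a"})
print(sorted(models))  # ['haiku', 'model-a']
print(selectable_efforts("medium"))  # ['low', 'medium']
print(starting_model("haiku", "model-a", models))  # haiku
```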
Verify enforcement
Verify model access after you've migrated members to "Custom" roles (Step 8). See Step 11: Verify and monitor.
Step 6: Create groups and assign roles
Navigate to Organization settings > Groups.
Click “Add group” to create a group for each team or tier in your plan.
Assign each group to the custom roles you created in Step 2.
Add members to the appropriate groups.
If you use SCIM directory sync, you can sync groups from your identity provider instead of creating them manually. For details on SCIM group sync, see Manage groups and group spend limits on Enterprise plans.
Multiple organizations under the same parent organization: Groups are managed at the parent organization level and propagate to all child organizations. You may see members from other organizations listed in a group—this doesn't mean they have access to your organization. Custom roles assigned to a group only grant capabilities to members who are part of your specific organization.
If you request to move an organization from one parent to another (this is rare in practice), groups and roles will become undefined and you will need to re-create them.
Important: If your organization uses Invite only or JIT provisioning, you can only use manually created groups for RBAC. SCIM-synced groups aren't supported in these modes.
Step 7: Verify group and role assignments
Before migrating members to custom roles, confirm that every member you plan to migrate is in at least one group assigned to a custom role. Members who are migrated without group or role coverage will lose access to all governed features.
Navigate to Organization settings > Members.
Use the Role and Group filters to identify members who aren't assigned to any group.
Alternatively, click "Export CSV" to download the full member list with role and group columns for review.
Add any unassigned members to the appropriate groups before continuing.
Step 8: Migrate members to custom roles
For custom role capabilities to take effect, members must have their role set to "Custom." Members with the User, Admin, or Owner roles get their permissions from those roles directly, not from custom roles.
Important: Complete this step only after you’ve created your custom roles, configured admin and connector permissions if you’re using them, created your groups, and verified all members are assigned to groups. Members moved to custom roles before setup is complete will immediately lose access to all governed features and their previous role. Switching an Owner or Admin to custom roles removes their Owner or Admin access, so don't migrate Owners or Admins unless you intend to replace that access with custom role permissions.
Choose the migration path based on whether your organization already enabled group mappings:
Path A: Group mappings (only if already in use)
Use this path only if your organization already enabled group mappings for role assignment. If you aren't already using this setting, skip to Path B.
Navigate to Organization settings > Organization and access.
In the role mappings section, assign the IdP groups you want governed by custom roles to the "Custom" role.
Save your changes. Members in those IdP groups are migrated to "Custom" roles on the next sync.
Members in IdP groups mapped to "Custom" roles follow the permissions of the custom roles assigned to their groups in Claude. Members in IdP groups mapped to User follow the organization-level capability settings. If a member is in groups across both mappings, "Custom" roles take precedence.
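The precedence rule can be sketched to preview which role each member lands on after the next sync. The IdP group names and the mapped_role helper are hypothetical, and the sketch covers only the "Custom" and User mappings.

```python
from typing import Optional

# Assumption: hypothetical IdP group names.
ROLE_MAPPINGS = {"idp-engineering": "Custom", "idp-everyone": "User"}


def mapped_role(idp_groups: list[str]) -> Optional[str]:
    """Hypothetical helper: returns None if no group is mapped."""
    roles = {ROLE_MAPPINGS[g] for g in idp_groups if g in ROLE_MAPPINGS}
    if "Custom" in roles:  # checked first, so it takes precedence over User
        return "Custom"
    if "User" in roles:
        return "User"
    return None


print(mapped_role(["idp-everyone"]))  # User
print(mapped_role(["idp-everyone", "idp-engineering"]))  # Custom
```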
Path B: Bulk assignment tool
Use this path if your organization hasn’t enabled group mappings.
Warning: If you haven’t already enabled group mappings, do not enable them during RBAC setup. Enabling them without first assigning all members to mapped groups can result in members losing access to your organization.
Navigate to Organization settings > Members.
Use the Role and Group filters to select the members you want to migrate.
Click "Update # selected."
Under Action, select "Change role."
Under Role, select "Custom."
Click "Update members."
We recommend migrating a pilot group first—one team or department—and verifying their access is correct before expanding to the rest of the organization.
Gradual rollout
Whichever path you use, we recommend migrating in stages:
Start with a pilot group of one team or department.
After migration, verify the pilot group has the correct feature access based on their group and role assignments.
If something isn't right, switch the affected members back to their previous role while you adjust.
Expand to more members once you've confirmed the setup works.
Step 9: Enable features at the organization level
Only enable organization-level features after roles, groups, and member migration are complete. This ensures custom role capabilities are already in place, with no window where unauthorized members could access a feature.
For any feature you want to control per-group:
Navigate to the feature's settings page in Organization settings (for example, Organization settings > Cowork).
Enable the feature at the organization level.
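Enabling a feature at the organization level doesn't mean everyone gets it. For members whose role is set to "Custom," the custom role permissions already in place control who can use it. Think of the organization-level toggle as making the feature "available for role-based assignment" rather than "on for everyone." Members still on the User role follow the organization-level settings, so they do get the feature once it's on.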
Step 10: Apply a group spend limit (usage-based orgs only)
To assign a per-user monthly spend limit to a group:
Navigate to Organization settings > Usage.
Select the "By group/tier" tab under Spend limits.
Click "+."
Select a group, then add a custom limit.
When you’re done, click "Add spend limit."
Note the following precedence rules:
Individual limits always override group limits, regardless of which is higher.
If a user belongs to multiple groups with different limits, the Multi-group spend limit setting under Spending defaults controls whether the higher or lower limit applies.
Org-wide limits remain the hard ceiling.
Membership changes take effect automatically: users inherit or lose limits as soon as their group membership changes. Group spend limits apply only to organizations on usage-based billing.
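The precedence rules can be sketched as a single function. The names and amounts are hypothetical.

```python
from typing import Optional


def monthly_limit(
    individual: Optional[int],
    group_limits: list[int],  # the multi-group comparison includes the seat-type default
    multi_group: str,  # "higher" or "lower"
    org_limit: int,
) -> int:
    """Hypothetical helper: the most one user could spend in a month."""
    if individual is not None:
        limit = individual  # overrides groups, whichever is higher
    elif group_limits:
        pick = max if multi_group == "higher" else min
        limit = pick(group_limits)
    else:
        limit = org_limit  # no individual or group limit is set
    # Org-wide limits remain the hard ceiling.
    return min(limit, org_limit)


print(monthly_limit(None, [200, 500], "higher", 10000))  # 500
print(monthly_limit(None, [200, 500], "lower", 10000))  # 200
print(monthly_limit(50, [200, 500], "higher", 10000))  # 50
print(monthly_limit(20000, [200], "higher", 10000))  # 10000
```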
Step 11: Verify and monitor
Spot-check access: Open the "⋮" menu on the right side of a member's row in Organization settings > Members and select "View effective role." The modal shows every capability, admin permission, and connector the member has across all their roles, with a "Granted by" label naming which role provides each one. You can do the same for a group from Organization settings > Groups. For details, see Manage custom roles on Enterprise plans.
Test the restricted state: Log in as (or ask) a member who should not have a feature like Cowork. They should see it grayed out with the message "Contact your admin to request access to this feature."
Test the granted state: Confirm a member who should have the feature sees it working normally.
Check edge cases: Test members in multiple groups, members with no group, and new members joining via SSO.
If you configured admin permissions, also check:
Group and role assignments: Owners can verify a member's access by checking their group assignments on the Members page and the roles those groups are assigned to on the Roles page.
Organization settings: In organization settings, the member only sees the sections their admin permissions cover. Everything else is hidden from their settings. Members with view access see pages as read-only, with controls disabled.
Analytics access: Members with Analytics access view analytics in Settings > Analytics, not in organization settings.
If you configured connector permissions, also check:
Connector menu: blocked connectors don’t appear, and connectors with at least one granted tool do.
Connector settings: blocked tools are grayed out with “This tool is not enabled for your role. Contact your administrator.” Tools capped at “Needs approval” show a personal approval menu limited to “Ask” and “Never.”
In a conversation: ask Claude to use a blocked tool, and it reports it has no tool for the task. Ask it to use a “Needs approval” tool, and the approval prompt appears without an “Always allow” option.
If you configured model access, also check:
Model picker: disabled models don't appear, and the effort menu stops at the role's cap.
In a conversation: ask the member to switch to a disabled model. It shouldn't be listed, and in Claude Code CLI, /model <disabled-model> returns an error.
Role changes may take up to 15 minutes to take effect across the platform. Members may need to refresh their browser to see updated access.
Using SCIM with role-based capabilities
SCIM connects to your role-based capabilities through two mechanisms that work together.
IdP group-to-role mapping
This controls which built-in role a member gets when they're provisioned. Map your IdP groups to "Custom" roles so that new members' access is automatically governed by custom role capabilities.
Navigate to Organization settings > Organization and access.
In the role mappings table, map your IdP groups to "Custom" roles.
Group sync
This pulls your IdP groups into Claude so they can be assigned to custom roles.
Navigate to Organization settings > Groups.
Click “Check for updates” in the SCIM sync section.
When prompted to sync Groups, Members, or Both, select Groups only. Syncing Members can affect provisioning and member access.
Your IdP groups appear as SCIM-sourced groups in the list.
Assign SCIM groups to custom roles just like manually created groups.
In your IdP, only push the groups you actually intend to use for RBAC or spend limits. Syncing all IdP groups can slow page loads in the Groups section.
Note: Custom role permissions only apply to members whose role is set to "Custom" in Organization settings > Members. If you map an IdP group to a different role (like User) through the group-to-role mapping but assign that same SCIM group to a custom role, the custom role's permissions have no effect. The member gets their permissions from the mapped role instead. To use custom roles, make sure the IdP group is mapped to "Custom."
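Because the two mechanisms are configured separately, it can help to cross-check them. This sketch lists SCIM groups that are assigned to a custom role but aren't mapped to "Custom." The group names and helper are hypothetical, and both tables are assumed to be copied by hand from your settings.

```python
# Assumption: hypothetical IdP group names, transcribed from your settings.
ROLE_MAPPINGS = {"idp-engineering": "Custom", "idp-marketing": "User"}
CUSTOM_ROLE_ASSIGNMENTS = {
    "idp-engineering": ["Engineering"],
    "idp-marketing": ["Business"],
}


def mismatched_groups(
    mappings: dict[str, str], assignments: dict[str, list[str]]
) -> list[str]:
    """Hypothetical helper: groups with custom roles but no Custom mapping."""
    return sorted(
        group
        for group, roles in assignments.items()
        if roles and mappings.get(group) != "Custom"
    )


print(mismatched_groups(ROLE_MAPPINGS, CUSTOM_ROLE_ASSIGNMENTS))
# ['idp-marketing']
```

Treat the result as a list to review: a member of a flagged group may still be set to "Custom" through a different mapped group.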
Ongoing management with SCIM
To grant a member access to a feature, add them to the appropriate IdP group. On the next sync, they pick up the custom role assigned to that group.
To revoke access, remove them from the IdP group. On the next sync, the permission is removed.
Click “SCIM sync” in the Groups section to force an immediate sync rather than waiting for the next scheduled sync.
Rollback plan
If you notice your role structure is misconfigured after migration:
Turn off any organization-level features that were enabled as part of the migration.
Change affected members back to their previous built-in role (for example, User). They immediately regain the static permissions from that role, and custom role permissions stop applying.
Adjust roles and groups as needed, then re-migrate.
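To find each member's previous role, you can compare the CSV you backed up before migration with a fresh export. This is a minimal sketch: each export is represented as a mapping of member to role, and the sample members and the helper are hypothetical. It only produces a checklist; you still change the roles in Organization settings > Members.

```python
# Sample members and their roles, as read from each export.
BACKUP = {
    "ana@example.com": "User",
    "ben@example.com": "Admin",
    "cy@example.com": "User",
}
CURRENT = {
    "ana@example.com": "Custom",
    "ben@example.com": "Custom",
    "cy@example.com": "User",
}


def roles_to_restore(
    backup: dict[str, str], current: dict[str, str]
) -> dict[str, str]:
    """Hypothetical helper: maps each migrated member to their earlier role."""
    restore = {}
    for member, role in current.items():
        earlier = backup.get(member)
        # Skip members who joined after the backup or were already Custom.
        if role == "Custom" and earlier not in (None, "Custom"):
            restore[member] = earlier
    return restore


print(roles_to_restore(BACKUP, CURRENT))
# {'ana@example.com': 'User', 'ben@example.com': 'Admin'}
```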
If you enabled group mappings during setup and lost admin access, follow the recovery steps in Set up JIT or SCIM provisioning under "I lost Admin/Owner access after enabling group mappings."
Frequently asked questions
Do I need to enable a feature at the organization level if I only want some members to have it?
Yes. The organization-level toggle must be on for custom roles to control per-member access. If a feature is off at the organization level, no one can access it regardless of their role. Think of it as a main switch—custom roles control who gets access underneath it.
What happens if a member whose role is set to "Custom" isn't in any groups?
They have no custom role permissions, so all features that require permissions are grayed out or hidden. Make sure every member whose role is set to "Custom" is in at least one group that's assigned to a custom role.
Why is a model missing from a member's model picker?
Either the model is disabled at the organization level (Organization settings > Models) or none of the member's custom roles grant it. Models disabled at the organization level are unavailable to everyone, including Owners and Admins.
What if a custom role doesn't grant chat access?
Members in that role won't see Claude's chat interface. They'll land on their settings page when they sign in. If their role grants other products like Cowork or Claude Code, those remain accessible from their settings page and from the relevant apps.
Chat is enabled by default in all custom roles, so you only need to worry about this if you intentionally toggled chat off for a role.
Can I use both built-in and custom roles?
Yes. Members with the User, Admin, or Owner roles are unaffected by custom role permissions because they get their permissions from those roles directly. Only members with a role set to "Custom" are controlled by the group-and-role system. This allows gradual migration.
What if a member is in two groups with different roles?
Permissions are additive. If any role assigned to any of the member's groups grants a feature, they have it. You can't use a role to remove a permission granted by another role.
Can I use SCIM groups and manual groups together?
Yes. Both types can be assigned to custom roles. The difference is that SCIM group membership is managed in your identity provider, while manual group membership is managed in Claude's organization settings.
Are Owners and Primary Owners affected by custom role permissions?
No. Owners and Primary Owners always have full access to all features that are enabled at the organization level.
How does this work across parent and child organizations?
Groups and SCIM sync are managed at the parent organization level and shared across all child organizations. Role and spend limit assignments are configured independently in each child organization—changes in one child organization don't affect others. Group membership changes and SCIM resyncs propagate across all child organizations under the same parent.
What happens to my existing custom roles when connector permissions are enabled?
Each existing role is seeded with the “All connectors” grant at “Always allow,” so members’ access doesn’t change at enablement. You narrow access from there.
What’s the default connector permission on a new role?
“Needs approval” on every connector. The create-role flow steps through the Connectors tab so you see this before saving.
What happens when I add a new connector after my roles exist?
A role whose “All connectors” row is set to “Always allow,” “Needs approval,” or “Blocked” covers the new connector at that level automatically. A role whose “All connectors” row is set to “Custom” treats the new connector as “Blocked” until you set it.
I blocked a connector in a role, but a member with that role can still use it. Why?
Check whether the member holds another role that grants it, since the most permissive grant wins across roles. The conflict warning on the connector row lists those roles. Also confirm the member’s role is set to "Custom."
My organization-wide tool policy already blocks a tool. Do I need to block it in every role?
No. The organization-wide policy is the ceiling. A tool blocked there is blocked for everyone, regardless of role grants.
A member's role and the organization-wide policy are both set to "Always allow," but "Allow for all tasks" is grayed out in Cowork. Why?
Cowork has a separate organization setting, Allow "Always allow" for connector tools, that gates write-capable connector tools. It's off by default. Until it's turned on, "Allow for all tasks" stays grayed out regardless of role grants and tool policies, and previously saved always-allow preferences aren't honored. Read-only tools are exempt only when the connector annotates them as read-only, which most custom connectors don't. For more information, see Connector tool approvals.
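The conditions can be sketched as a single check. The function and parameter names are hypothetical and only restate the rules in this answer.

```python
def allow_for_all_tasks(
    role_grant: str,
    org_policy: str,
    org_allows_always_allow: bool,  # the Cowork setting, off by default
    annotated_read_only: bool,
) -> bool:
    """Hypothetical helper: True if the option is selectable in Cowork."""
    if role_grant != "Always allow" or org_policy != "Always allow":
        return False
    # Tools annotated as read-only are exempt from the Cowork setting.
    return annotated_read_only or org_allows_always_allow


always = "Always allow"
print(allow_for_all_tasks(always, always, False, False))  # False
print(allow_for_all_tasks(always, always, True, False))  # True
print(allow_for_all_tasks(always, always, False, True))  # True
```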
Can a role grant a tool that the organization-wide policy sets to “Needs approval”?
The role can grant it, but the stricter setting wins, so members see it capped at “Needs approval.” To let members set “Always allow,” raise the organization-wide policy to “Always allow” first.
Can I grant one tool on a connector without granting the whole connector?
Yes. Set the connector to “Custom,” set the one tool to “Always allow” or “Needs approval,” and leave the rest “Blocked.”
Do connector permissions apply to built-in tools like web search or code execution?
No. Built-in features are governed on the Capabilities tab. The Connectors tab governs connectors your organization has added.
How quickly do connector permission changes take effect?
Role changes may take up to 15 minutes to take effect. Members may need to refresh their browser.
Can someone in a custom role with admin permissions give themselves more access?
Only if their role includes Identity & Access set to Manage, which covers editing roles and groups. Reserve that permission for trusted security and IT administrators, since it can be used to change role definitions, including their own.
Can I give admin permissions to a member on the User, Admin, Owner, or Primary Owner role?
No. Admin permissions only apply to members in a custom role. Members on a built-in role keep the access that role grants. To give someone specific admin permissions, change the member to a custom role and add them to a group assigned to a role with the permissions they need. Keep in mind this removes their previous built-in role access.
What does someone see when they don’t have permissions for a certain setting?
Organization settings shows only the sections their permissions cover. All other sections are hidden entirely.
How do I audit who has admin access?
Organization settings > Roles shows the admin permissions each custom role grants, and Organization settings > Groups shows which groups are assigned to each role and who belongs to them. To check a specific member, look up their groups on Organization settings > Members, then the roles those groups are assigned to.
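That lookup is a join from member to groups to roles. This sketch assumes you transcribe the three pages by hand and that the highest level wins when two roles cover the same area. The member, group names, "Auditor" role, and helper are hypothetical, and access from built-in roles such as Owner is not modeled.

```python
RANK = {"No access": 0, "Can view": 1, "Can manage": 2}

# Assumption: hypothetical data copied from Members, Groups, and Roles.
MEMBER_GROUPS = {"ana@example.com": ["Finance Team", "Auditors"]}
GROUP_ROLES = {"Finance Team": ["Finance"], "Auditors": ["Auditor"]}
ROLE_ADMIN = {
    "Finance": {"Billing": "Can manage"},
    "Auditor": {"Billing": "Can view", "Analytics": "Can view"},
}


def admin_access(member: str) -> dict[str, str]:
    """Hypothetical helper: highest level per admin area across all roles."""
    access: dict[str, str] = {}
    for group in MEMBER_GROUPS.get(member, []):
        for role in GROUP_ROLES.get(group, []):
            for area, level in ROLE_ADMIN.get(role, {}).items():
                if RANK[level] > RANK[access.get(area, "No access")]:
                    access[area] = level
    return access


print(admin_access("ana@example.com"))
# {'Billing': 'Can manage', 'Analytics': 'Can view'}
```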
What if someone needs permissions across multiple areas?
Create one role that grants access to multiple areas, or add the member to multiple groups whose roles cover the areas they need. Permissions combine additively.
