What happened to Dispatch in Claude Cowork

Dispatch was a limited beta feature that let you message Claude from your phone and have it work on your computer. Dispatch has been retired. This article explains how to keep your Dispatch memory and chats, what stopped, and where to work next.

Keep your memory and chats

For at least 30 days after the retirement notice appeared in Dispatch, you can copy your Dispatch data to a project, download it, or do both, depending on your plan and your organization's restrictions. Neither option changes or deletes the data in Dispatch, and your memory and chats don't move unless you choose to move them.

To copy or download Dispatch data:

  1. Open Claude Desktop on the computer you used with Dispatch, and sign in to the same Claude account.

  2. Go to Settings > Desktop app and find the "Dispatch is going away" card.

  3. Click "Copy to project" or "Download files."

Both options keep the same three things: your Dispatch memory, your chat history, and a list of your scheduled tasks.

  • Copy to project (Pro, Max, and Ultra plans): Creates a private project called "Claude Dispatch" and uploads the data from your computer to your Claude account. You don't need the new version of projects beforehand. Copying turns it on for you, which can take a few minutes.

  • Download files (all plans, except organizations with the HIPAA configuration applied): Saves a zip file to your Downloads folder.

On Team, Enterprise, and Free plans, and for accounts with zero data retention or other compliance restrictions, only "Download files" is available. Organizations with the HIPAA configuration applied can't use either option.
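If it helps to see these rules in one place, here is a minimal sketch that restates them as a function. The function name, its parameters, and the order of the checks are assumptions made for illustration, not how Claude Desktop decides what to show.

```python
# Plans listed as eligible for "Copy to project."
COPY_PLANS = {"Pro", "Max", "Ultra"}


def available_options(plan: str, hipaa: bool = False, restricted: bool = False) -> list[str]:
    """Hypothetical helper: return the options described for an account.

    `restricted` stands for zero data retention or another compliance restriction.
    """
    if hipaa:
        # Organizations with the HIPAA configuration can't use either option.
        return []
    if restricted or plan not in COPY_PLANS:
        # Team, Enterprise, Free, and restricted accounts can only download.
        return ["Download files"]
    return ["Copy to project", "Download files"]


print(available_options("Max"))               # ['Copy to project', 'Download files']
print(available_options("Team"))              # ['Download files']
print(available_options("Team", hipaa=True))  # []
```

The HIPAA check comes first because it overrides the plan.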

Both options stay in Settings > Desktop app for at least 30 days after your notice appears.

What happens when you copy to a project

  • Memory: Your preferences, your ongoing work, and the notes Claude kept are copied into the project's memory and its Library. A note over 100 KB goes to the Library only.

  • Chat history: Your chat history is added to the project's Library as a file that Claude can read, so you can continue where you left off. For very long chats, only the newest messages are kept, up to 20 MiB when you copy and 64 MiB when you download.

  • Scheduled tasks: A file lists what each task does, when it runs, and which folders it uses. One-time tasks aren't listed. The file is only a list, so it doesn't run the tasks.

Where your data stays

After the copy and download options are removed, the Dispatch files stay on your computer, but you can no longer copy or download them from Claude Desktop.

To find them:

  1. Open ~/Library/Application Support/Claude on macOS or ~/.config/Claude on Linux, and then open the local-agent-mode-sessions folder. On Windows, search for local-agent-mode-sessions.

  2. Inside that folder, open the folder named with your account ID, then the one named with your organization ID, then agent.

  3. Copy the files out instead of moving or deleting them. Your memory notes are in memory, and your chat logs are raw files in folders that start with local_ditto_.

Your list of scheduled tasks usually isn't in this folder.
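If you prefer to script the backup, here is a minimal sketch that copies the memory and chat log folders without touching the originals. The function names and parameters are hypothetical, and the sketch assumes that memory and the local_ditto_ folders sit directly inside agent.

```python
import shutil
import sys
from pathlib import Path


def sessions_dir() -> Path:
    """Hypothetical helper: the local-agent-mode-sessions folder on macOS or Linux."""
    if sys.platform == "darwin":
        base = Path.home() / "Library" / "Application Support" / "Claude"
    elif sys.platform.startswith("linux"):
        base = Path.home() / ".config" / "Claude"
    else:
        raise RuntimeError("Search for local-agent-mode-sessions and pass its path directly.")
    return base / "local-agent-mode-sessions"


def back_up_dispatch(sessions: Path, account_id: str, org_id: str, dest: Path) -> list[str]:
    """Hypothetical helper: copy memory and chat logs to dest, return the folder names copied."""
    agent = sessions / account_id / org_id / "agent"
    if not agent.is_dir():
        raise FileNotFoundError(agent)

    # Assumption: both kinds of folder are direct children of agent.
    sources = [agent / "memory", *sorted(agent.glob("local_ditto_*"))]
    copied = []
    for source in sources:
        if source.is_dir():
            # copytree leaves the source in place and fails if the target already exists.
            shutil.copytree(source, dest / source.name)
            copied.append(source.name)
    return copied
```

To use it, call back_up_dispatch with sessions_dir(), the two ID folder names you see on your computer, and a new or empty destination folder. On Windows, pass the path you found by searching instead of calling sessions_dir().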

What stops when Dispatch turns off

  • You can't send messages to Dispatch or pair a new phone.

  • Dispatch notifications stop.

  • Scheduled tasks you created in Dispatch that are still on your computer stop running when Dispatch turns off for your account. Tasks that already moved to the cloud keep running, so check your scheduled tasks before you set one up again to avoid creating a duplicate. Learn more in "Schedule recurring tasks in Claude Cowork."

  • Dispatch no longer appears in Claude Desktop or on the web.

  • In Claude Mobile, the Dispatch tab becomes read-only if you have chat history. You can read past chats there for now, so save what you want to keep.

Where to work next

  • Projects (beta): The new version of projects is rolling out gradually. If you have it, start a project to continue your work. You can message Claude from your phone, and Claude can work with files on your computer while the computer is awake and connected. To use your files, connect a folder on your computer, then ask Claude to run a thread there. Learn more in "What are projects?"

  • Cowork in the cloud: Start a task on the web, in Claude Desktop, or in Claude Mobile, and Claude keeps working even when your computer is off. Each task is its own session. Tasks that use files, apps, or a browser on your computer need Claude Desktop open. When you start a task in Claude Mobile, you can choose your computer under "Devices," and Claude asks before using a folder. Your computer must be awake with Claude Desktop open. On Team and Enterprise plans, "Computer access" (also called "Remote control") must also be turned on for your organization. Organizations with the HIPAA configuration applied can't use Cowork in the cloud. Learn more in "Use Claude Cowork on web, desktop, and mobile."

  • Claude Code: Remote Control for Claude Code isn't affected by this change.
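The requirements for a Cowork task that you start in Claude Mobile and run against your computer can be sketched as a checklist. The function name, parameters, and messages are assumptions for illustration only, and the sketch covers just the conditions listed in this article.

```python
def mobile_task_blockers(
    plan: str,
    awake: bool,
    desktop_open: bool,
    computer_access_on: bool = False,
    hipaa: bool = False,
) -> list[str]:
    """Hypothetical helper: list what prevents a mobile task from using your computer."""
    if hipaa:
        # The HIPAA configuration rules out Cowork in the cloud entirely.
        return ["Cowork in the cloud isn't available"]

    blockers = []
    if not awake:
        blockers.append("Wake your computer")
    if not desktop_open:
        blockers.append("Open Claude Desktop")
    # The organization setting applies to Team and Enterprise plans.
    if plan in {"Team", "Enterprise"} and not computer_access_on:
        blockers.append("Turn on Computer access for your organization")
    return blockers


print(mobile_task_blockers("Pro", awake=True, desktop_open=True))   # []
print(mobile_task_blockers("Pro", awake=True, desktop_open=False))  # ['Open Claude Desktop']
```

An empty list means the listed conditions are met. Claude still asks before using a folder.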

Note: Projects and Cowork don't match Dispatch feature for feature.
