# Custom visuals in chat and Cowork

Claude can generate custom diagrams, charts, and interactive visuals directly in your conversation. When a visual would explain something better than text, Claude builds one from scratch—shaped to your specific question, rendered inline as part of the response.

**Note:** Custom visuals are currently in beta and available to all Claude users on web and desktop, in both chat and Cowork.

## How it works

You don’t need to turn anything on. Claude decides when a visual would help based on what you’re asking. You can also ask directly—try phrases like “draw this as a diagram,” “show me how this changes over time,” or “chart this data.”

Once a visual appears, you can interact with it—click buttons, adjust sliders, expand it to full screen—and keep asking follow-up questions. Claude can update or rebuild the visual as the conversation continues.

Here are a few examples of what Claude might generate:

- “Show me how this process works” → Claude creates a flowchart.

- Upload a CSV and ask “What does the data show?” → Claude generates an interactive chart.

- “Help me decide between two different options” → Claude outputs a side-by-side comparison.

- “Visualize this system or concept” → Claude builds a diagram alongside its explanation.
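To make the CSV example concrete, here's a minimal sketch of how rows of data can become a chart with hover tooltips. It isn't the code Claude generates. The function names, the chart dimensions, the sample data, and the simple `label,value` CSV format are all assumptions made for illustration.

```typescript
// Escape characters that would otherwise be parsed as markup.
function escapeText(text: string): string {
  return text.replace(/&/g, "&amp;").replace(/</g, "&lt;").replace(/>/g, "&gt;");
}

// Hypothetical helper. Assumes a header row followed by "label,value" rows,
// non-negative numbers, and no quoted fields.
function csvToBarChart(csv: string): string {
  const chartHeight = 100; // assumed size, in pixels
  const barWidth = 40;
  const step = 50; // bar width plus a 10px gap

  // Skip the header row and split each remaining line into a label and a number.
  const rows = csv.trim().split("\n").slice(1).map((line) => {
    const [label, value] = line.split(",");
    return { label: label.trim(), value: Number(value) };
  });

  // Scale bars against the largest value (fall back to 1 if every value is 0).
  const largest = Math.max(...rows.map((row) => row.value)) || 1;

  const bars = rows.map((row, i) => {
    const h = Math.round((row.value / largest) * chartHeight);
    // Browsers typically show an SVG <title> child as a tooltip on hover.
    return (
      `<rect x="${i * step}" y="${chartHeight - h}" width="${barWidth}" height="${h}">` +
      `<title>${escapeText(row.label)}: ${row.value}</title></rect>`
    );
  });

  return (
    `<svg xmlns="http://www.w3.org/2000/svg" width="${rows.length * step}" height="${chartHeight}">` +
    bars.join("") +
    `</svg>`
  );
}

// Made-up sample data.
const chartSvg = csvToBarChart("quarter,sales\nQ1,50\nQ2,100\nQ3,75");
```

Because the chart is drawn from the data itself, a different CSV produces a different chart.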

### Custom visuals in Cowork

Custom visuals work the same way in Cowork sessions, with two differences:

- **No sharing.** Cowork sessions run locally, so visuals don't render for others via a share link.

- **No click-to-follow-up.** In chat, clicking inside a visual sends a follow-up prompt to Claude (for example, "drill into Q3"). That shortcut isn't available in Cowork yet, but you can still ask follow-up questions by typing them.

## Keep a visual

Custom visuals are ephemeral by default. They live inline as part of Claude's response and aren't saved separately when the conversation moves on. Think of a visual less as a finished file and more as a whiteboard sketch.

However, if you do want to keep a visual, you have a few options:

- **Copy as image** — grab a static snapshot for notes, slides, or a quick paste.

- **Download** — save the visual as an .svg or .html file.

- **Save as artifact** — convert it into an artifact you can keep, publish, and iterate on over time.

Persistence is the main practical difference from artifacts: artifacts are persistent and shareable from the start, while custom visuals help you think in the moment and only stick around if you choose to keep them. If you want to build something persistent, such as a tool, an app, or a document to share, ask Claude to create an artifact instead. For more information, see **[What are artifacts and how do I use them?](https://support.claude.com/en/articles/9487310-what-are-artifacts-and-how-do-i-use-them)**

## How are custom visuals built?

Custom visuals aren’t photos or illustrations. Claude builds them with HTML, the same markup language behind web pages, so each one is interactive and specific to your question rather than a static image.
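As a rough illustration of why HTML makes a visual interactive, this sketch builds a small page where a slider resizes a bar. It shows the general idea only, not the markup Claude produces. The function name, its parameters, and the element IDs are hypothetical.

```typescript
// Hypothetical helper: returns a self-contained HTML page as a string.
// "initial" and "max" are assumed to be non-negative numbers with initial <= max.
function sliderVisual(initial: number, max: number): string {
  return `<!DOCTYPE html>
<html lang="en">
<head><meta charset="utf-8"><title>Slider visual</title></head>
<body>
  <label>Value
    <input id="slider" type="range" min="0" max="${max}" value="${initial}">
  </label>
  <output id="readout">${initial}</output>
  <svg width="${max}" height="30">
    <rect id="bar" x="0" y="0" width="${initial}" height="30" fill="steelblue"></rect>
  </svg>
  <script>
    const slider = document.getElementById("slider");
    const bar = document.getElementById("bar");
    const readout = document.getElementById("readout");
    // Resize the bar and update the number each time the slider moves.
    slider.addEventListener("input", () => {
      bar.setAttribute("width", slider.value);
      readout.textContent = slider.value;
    });
  </script>
</body>
</html>`;
}

// Start the bar at 120 out of a 300-pixel range.
const sliderPage = sliderVisual(120, 300);
```

Save the returned string as an .html file and open it in a browser to try the slider. A screenshot of the same page would capture only one slider position.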

---

## Limitations

- Custom visuals are available on Claude web and desktop apps only. They don’t render on Claude for iOS or Claude for Android.

- If you share a chat, the visual renders for the recipient on web and desktop only, and they must be logged in to view it.

- Visuals aren't saved automatically. To keep one, copy it as an image, download it, or save it as an artifact.

- This feature is in beta. Visual quality and complexity will vary, and Claude may not always choose to generate a visual when you expect one.

---

## Tips

- **Ask for what you want.** If Claude gives a text output when you’d prefer a visual, try rephrasing—“show me a diagram of how this works” or “chart this for me.”

- **Smarter is better.** Opus performs best at visualization tasks, so if you’re going for something complex, we recommend choosing a more capable model.

- **Personalize your visuals.** If you tell Claude “make all my visualizations pink,” it will remember that preference.

- **Iterate in the conversation.** You can ask Claude to adjust a visual the same way you’d ask it to revise text—“make the chart show monthly instead of yearly” or “add a third option to the comparison.”
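A request like “show monthly instead of yearly” can often be met by regrouping the same data before the chart is redrawn. Here's a minimal sketch of that step, assuming dates in `YYYY-MM-DD` format and values that should be summed. The type names, the function, and the sample data are hypothetical and don't reflect how Claude implements a revision.

```typescript
type Period = "monthly" | "yearly";

// Hypothetical record shape; "date" is assumed to be "YYYY-MM-DD".
interface DatedValue {
  date: string;
  value: number;
}

// Sum values per month ("YYYY-MM") or per year ("YYYY").
function totalsBy(points: DatedValue[], period: Period): Record<string, number> {
  const keyLength = period === "monthly" ? 7 : 4;
  const totals: Record<string, number> = {};
  for (const point of points) {
    const key = point.date.slice(0, keyLength);
    totals[key] = (totals[key] || 0) + point.value;
  }
  return totals;
}

// Made-up sample data.
const sampleValues: DatedValue[] = [
  { date: "2024-01-05", value: 10 },
  { date: "2024-01-20", value: 20 },
  { date: "2024-02-03", value: 30 },
];

const yearlyTotals = totalsBy(sampleValues, "yearly"); // { "2024": 60 }
const monthlyTotals = totalsBy(sampleValues, "monthly"); // { "2024-01": 30, "2024-02": 30 }
```

The underlying values stay the same; only the grouping that feeds the chart changes.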