Notice regarding consumption tax (JCT) for Japanese customers

Updated over a month ago

Consumption tax

Effective April 1, 2026, Anthropic will charge a separate 10% consumption tax (JCT) on services provided to Japanese customers, in accordance with Japanese consumption tax law. Anthropic has completed registration as a qualified invoice issuing business.

Price impact

Starting April 1, 2026, 10% consumption tax will be added to all plan prices.
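The sketch below shows how the 10% tax changes an invoice total on either side of the April 1, 2026 start date. Only the rate and the date come from this notice. The function name `add_jct` and the sample price are placeholders for illustration.

```python
from datetime import date
from decimal import Decimal

JCT_RATE = Decimal("0.10")     # 10% rate stated in the notice
JCT_START = date(2026, 4, 1)   # start date stated in the notice


def add_jct(price, invoice_date):
    """Hypothetical helper: return (tax, total) for a pre-tax plan price."""
    if invoice_date < JCT_START:
        # Invoices dated before the start date carry no JCT.
        return Decimal("0"), price
    tax = price * JCT_RATE
    return tax, price + tax


# Hypothetical price, not an actual plan price.
tax, total = add_jct(Decimal("100"), date(2026, 4, 1))
print(f"tax {tax}, total {total}")  # prints "tax 10.00, total 110.00"
```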

Frequently asked questions

Why is sales tax added?

Under Japan's Consumption Tax Act, digital service providers from overseas are required to tax Japanese customers. Anthropic has complied with this legal obligation and has completed registration as a qualified invoice issuing business. This allows corporate customers to claim input tax credits.

We are a corporate customer. Can we recover the consumption tax?

Yes. Corporate customers that are subject to consumption tax can claim input tax credits using the qualified invoices issued by Anthropic. Please contact your tax representative for details.
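In simplified terms, an input tax credit lets a business subtract the consumption tax it paid on purchases from the consumption tax it collected on sales. The sketch below shows that arithmetic. It assumes every purchase is fully creditable and taxed at 10%, which will not hold for every business. The function name and all amounts are hypothetical.

```python
JCT_PERCENT = 10  # 10% rate stated in the notice


def net_jct_payable(sales_yen, purchases_yen):
    """Hypothetical helper: output tax minus input tax, in whole yen.

    Both arguments are pre-tax amounts.
    Assumption: all purchases are fully creditable and fractions round down.
    """
    output_tax = sales_yen * JCT_PERCENT // 100      # collected from customers
    input_tax = purchases_yen * JCT_PERCENT // 100   # paid on qualified invoices
    return output_tax - input_tax


# Hypothetical amounts: 50,000 yen collected, 10,000 yen paid to suppliers.
print(net_jct_payable(sales_yen=500_000, purchases_yen=100_000))  # prints 40000
```

Under these assumptions, the 10,000 yen paid to suppliers reduces the amount remitted rather than remaining a cost to the business.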

What is Anthropic's registration number as a qualified invoice issuing business?

The registration number is T7700150134388. You can check it on the National Tax Agency's "Qualified Invoice Issuer Publication Site."
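If you copy the number into an accounting system, a local check can catch typos. The minimal sketch below assumes the number is "T" followed by a 13-digit Japanese corporate number whose first digit is a check digit. The function name is hypothetical. Passing this check does not show that a business is registered; only the National Tax Agency site can confirm that.

```python
import re


def looks_like_registration_number(value):
    """Hypothetical helper: format and check-digit test only."""
    if not re.fullmatch(r"T[0-9]{13}", value):
        return False
    check_digit = int(value[1])
    base = value[2:]  # remaining 12 digits
    # Assumption: corporate number check-digit rule. Counting from the
    # rightmost digit, odd positions have weight 1 and even positions weight 2.
    total = sum(
        int(digit) * (1 if position % 2 == 1 else 2)
        for position, digit in enumerate(reversed(base), start=1)
    )
    return check_digit == 9 - total % 9


print(looks_like_registration_number("T7700150134388"))  # prints True
```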

Will the billing currency change?

No. Your billing currency remains unchanged. The JCT amount will be shown in Japanese yen (JPY) on your Tax Qualified Invoice (TQI).

What if I use the service for personal purposes?

Individual customers cannot claim input tax credits and bear the consumption tax themselves, as with other services in Japan.

When does this take effect?

On April 1, 2026. Consumption tax will be applied to all invoices from that date onward.

Who should I contact for inquiries?

Please use the contact below that matches the nature of your inquiry.

Inquiry details                           Contact
Regarding Tax Qualified Invoices (TQI)
Consumption tax treatment                 Your company's tax officer or accountant
