Organize your tasks with projects in Claude Cowork

Projects in Claude Cowork let you group related tasks into dedicated workspaces with their own files, context, instructions, and memory. Projects work the same way in Cowork and in Claude. New projects you create in Cowork are saved to your Claude account, so you can pick them up from your other devices. Claude Desktop also moves projects you created from a folder on your computer into your Claude account, and their folders and files stay on your computer. Learn more about local projects moved to your Claude account.

Note: This article describes classic projects. Learn more about the new version of projects.

Availability

Projects in Cowork require the latest version of Claude Desktop. Download or update at claude.com/download.

Claude Cowork is available on desktop on all paid plans (Pro, Max, Ultra, Team, and Enterprise). On web and mobile, it's available on Pro, Max, Ultra, and Team plans (in beta on Team), and on Enterprise plans when an owner enables it.

The new Claude experience, which combines chat and Cowork, is available on Pro, Max, and Ultra plans. On Team and Enterprise plans, it's available where "Chat and Cowork unified" is turned on. If your message box no longer shows "Chat" and "Cowork" options, you have the new experience, and some steps in this article may look different. Learn more in "Claude Cowork and chat are one Claude."
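
Because availability depends on plan, platform, and an organization setting, it can help to see the rules written as conditions. This is a minimal sketch of the rules in this section, not a Claude API. The function names, parameter names, and lowercase plan and platform labels are hypothetical.

```python
# Hypothetical labels and helpers that restate the availability rules above.
INDIVIDUAL_PLANS = {"pro", "max", "ultra"}
ORG_PLANS = {"team", "enterprise"}


def cowork_available(plan: str, platform: str, owner_enabled: bool = False) -> bool:
    """Return True if Cowork is available. platform: "desktop", "web", or "mobile"."""
    if plan not in INDIVIDUAL_PLANS | ORG_PLANS:
        return False  # Only paid plans are listed as supported.
    if platform == "desktop":
        return True  # Every paid plan has Cowork on desktop.
    # Web and mobile: Enterprise also needs an owner to enable it.
    return plan != "enterprise" or owner_enabled


def new_experience_available(plan: str, unified_on: bool = False) -> bool:
    """Return True if the combined chat and Cowork experience is available."""
    if plan in INDIVIDUAL_PLANS:
        return True
    # Team and Enterprise depend on the "Chat and Cowork unified" setting.
    return plan in ORG_PLANS and unified_on


print(cowork_available("enterprise", "web"))        # False
print(cowork_available("enterprise", "web", True))  # True
print(new_experience_available("team"))             # False
```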


Create a project

Find Projects in the left navigation panel. If you have the new look and don't see it, open your library and select the "Projects" tab. Then click the "+" button (or "New," if you see it) to see the three different ways to create a project:

Start from scratch

Select “Start from scratch” to set up a new folder with instructions and files.

Import from a Claude project

After selecting “Import from project,” you’ll see a “Search projects in Chat…” field.

Click the field to open a drop-down of your recent projects, or type in it to search all your projects. After you select a chat project (bulk upload is not supported), you can name the new Cowork project and choose where to save it on your computer.

Click “Create” to transfer the files and instructions from your existing Claude project into a new Cowork project.

Use an existing folder on your computer

If you select “Use an existing folder,” you’ll be prompted to pick a file to use as context for the new Cowork project:

After selecting a folder, you can name the new Cowork project, choose where to save it on your computer, add instructions, and attach any additional files. Click “Create” to start using your new project:


What's included in a project

Each project has its own:

  • Instructions — Add tone, formatting, or rules to help guide how Claude works on all tasks in the project.

  • Scheduled tasks — Set up recurring tasks that are specific to the project.

  • Context — Add a local folder, link a chat project, or paste in a URL for Claude to reference.

  • Memory — Claude remembers context from your work within the project.
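
One way to picture these four parts is as fields that belong to a single project. This is a rough sketch for illustration only: the class, its field names, and the sample values are hypothetical and don't describe how Claude stores projects.

```python
from dataclasses import dataclass, field


@dataclass
class Project:
    """Hypothetical model of what each project keeps for itself."""
    name: str
    instructions: str = ""  # Tone, formatting, or rules for all tasks.
    # default_factory gives every project its own list instead of a shared one.
    scheduled_tasks: list = field(default_factory=list)
    context: list = field(default_factory=list)  # (kind, value) pairs
    memory: list = field(default_factory=list)


# Sample values below are made up.
reports = Project("Weekly reports", instructions="Use a neutral tone.")
reports.scheduled_tasks.append("Draft the summary every Friday")
reports.context.append(("url", "https://example.com/style-guide"))

travel = Project("Travel planning")
print(len(reports.scheduled_tasks), len(travel.scheduled_tasks))  # 1 0
```

Adding a scheduled task or a context source to one project leaves the other project unchanged.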


Memory in projects

Memory is enabled for Cowork projects, so Claude can remember context from tasks you've run in a project and apply it to future tasks in the same project. What Claude learns in one project doesn’t carry over to other projects.

A project also shares memory with your chats outside of projects. To keep a project’s memory separate, turn off "Use account memory" under Memory on the project's page.
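
These scoping rules can be sketched as a filter over memory entries. This is a minimal model in which each entry is tagged with where it was learned. The function, its parameters, and the sample entries are hypothetical, not how Claude implements memory.

```python
def visible_memories(entries: list, sharing: set,
                     current: str) -> list:
    """Hypothetical helper: return the memories usable in the current project.

    entries: (origin, text) pairs; origin None means a chat outside of projects.
    sharing: projects where "Use account memory" is on.
    current: a project name.
    """
    visible = []
    for origin, text in entries:
        if origin == current:
            visible.append(text)  # Learned in this same project.
        elif origin is None and current in sharing:
            visible.append(text)  # Outside chat to a sharing project.
        # Anything else, including another project's memory, is skipped.
    return visible


# Made-up entries: "launch" shares account memory, "taxes" does not.
entries = [
    ("launch", "Use British spelling"),
    ("taxes", "Fiscal year ends in June"),
    (None, "Prefers short replies"),
]
sharing = {"launch"}

print(visible_memories(entries, sharing, "launch"))
# ['Use British spelling', 'Prefers short replies']
print(visible_memories(entries, sharing, "taxes"))
# ['Fiscal year ends in June']
```

In this model, turning off "Use account memory" corresponds to leaving a project out of the sharing set.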

For more information about how memory works, see “Use Claude’s chat search and memory to build on previous context.”


Share a project

Project sharing is available on Team and Enterprise plans. Projects on the new version (beta) can't be shared.

You share Cowork projects the same way as projects in Claude. You can give people in your organization “Can view” or “Can edit” access, and change or remove that access later. Learn more about sharing projects.

Group sharing is also available in beta on Enterprise plans. For more information, see “Manage project visibility and sharing.”
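
The per-person sharing rules can be sketched as a small access list. This is an illustrative model only, leaving out group sharing. The class, its methods, the plan labels, and the sample names are hypothetical and are not a Claude API.

```python
class ProjectSharing:
    """Hypothetical model of the sharing rules in this section."""

    LEVELS = {"Can view", "Can edit"}

    def __init__(self, plan: str, org_members: set, new_version: bool = False):
        self.plan = plan
        self.org_members = org_members
        self.new_version = new_version  # True for the new version (beta).
        self.access = {}  # Maps each person to an access level.

    def can_share(self) -> bool:
        return self.plan in {"team", "enterprise"} and not self.new_version

    def set_access(self, person: str, level: str) -> None:
        """Grant access, or change it if the person already has some."""
        if not self.can_share():
            raise PermissionError("This project can't be shared.")
        if person not in self.org_members:
            raise PermissionError("Only people in your organization can be added.")
        if level not in self.LEVELS:
            raise ValueError(f"Unknown access level: {level}")
        self.access[person] = level

    def remove_access(self, person: str) -> None:
        self.access.pop(person, None)  # Does nothing if there was no access.


# Made-up names.
project = ProjectSharing("team", {"ana", "ben"})
project.set_access("ana", "Can view")
project.set_access("ana", "Can edit")  # Change access later.
project.set_access("ben", "Can view")
project.remove_access("ben")
print(project.access)  # {'ana': 'Can edit'}
```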


Archive a project

When you archive a project in Cowork:

  • The project's metadata is removed from the UI but is kept locally.

  • Any related files or folders stored on your computer are not affected.


Local projects moved to your Claude account

Claude Desktop automatically moves projects you created from a folder on your computer into your Claude account, and each project keeps its name. On Pro, Max, and Ultra plans, this happens in Claude Desktop. On Team and Enterprise plans, it happens once "Chat and Cowork unified" is turned on for you.

What moves to your Claude account:

  • The project’s name, description, and instructions, including any Google Drive links. If the project is linked to a project in Claude, its description and instructions go into that project instead.

  • A copy of the project’s memory, if memory is on for your account.

What stays on your computer:

  • The project’s folders and files. Nothing is uploaded or deleted.

  • Earlier sessions on this computer, which stay listed under the project in Claude Desktop.

After the move, the original local project no longer appears in your projects list.
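
The move can be summarized as a lookup from each part of a project to where it ends up. This is a minimal sketch of the lists above. The function names, parameters, and labels are hypothetical and don't reflect how Claude Desktop performs the move.

```python
def move_applies(plan: str, unified_on: bool = False) -> bool:
    """Hypothetical check for whether local projects are moved on this plan."""
    if plan in {"pro", "max", "ultra"}:
        return True
    return plan in {"team", "enterprise"} and unified_on


def destinations(linked: bool, memory_on: bool) -> dict:
    """Hypothetical map from each part of a project to where it ends up."""
    # A project linked to a project in Claude sends its text there instead.
    text_target = "linked project" if linked else "Claude account"
    result = {
        "name": "Claude account",
        "description": text_target,
        "instructions": text_target,
        "folders and files": "this computer",  # Not uploaded or deleted.
        "earlier sessions": "this computer",
    }
    if memory_on:
        result["copy of memory"] = "Claude account"
    return result


moved = destinations(linked=True, memory_on=False)
print(moved["instructions"])      # linked project
print("copy of memory" in moved)  # False
print(move_applies("team"))       # False
```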


Current limitations

  • Classic projects aren't available in Claude Code. The new version of projects (beta) works in Claude Code where it's turned on.

  • On Team and Enterprise plans without “Chat and Cowork unified,” projects you create from an existing folder on your computer stay on that computer and aren’t saved to your Claude account.
