Organize your tasks with projects in Claude Cowork

Projects in Claude Cowork let you group related tasks into dedicated workspaces, each with its own files, context, instructions, and memory. Projects work the same way in Cowork and in Claude. New projects you create in Cowork are saved to your Claude account, so you can pick them up from your other devices. Claude Desktop also moves projects you created from a folder on your computer into your Claude account, while their folders and files stay on your computer. For details, see “Local projects moved to your Claude account” later in this article.

Note: This article describes classic projects. Learn more about the new version of projects.

Availability

Projects in Cowork require the latest version of Claude Desktop. Download or update at claude.com/download.

Claude Cowork is available on desktop on all paid plans (Pro, Max, Ultra, Team, and Enterprise). On web and mobile, it's available on Pro, Max, Ultra, and Team plans (in beta on Team), and on Enterprise plans when an owner enables it.

The new Claude experience, which combines chat and Cowork, is available on Pro, Max, and Ultra plans. On Team and Enterprise plans, it's available where “Chat and Cowork unified” is turned on. If your message box no longer shows “Chat” and “Cowork” options, you have the new experience, and some steps in this article may look different. Learn more in “Claude Cowork and chat are one Claude.”
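
If it helps to see the availability rules in one place, here is a minimal sketch of them as two yes/no checks. The function names, parameters, and lowercase plan labels are hypothetical and aren't part of any Claude product or API. The sketch also assumes that plans not listed above get neither feature.

```python
# Hypothetical model of the availability rules; not a Claude API.
INDIVIDUAL_PLANS = {"pro", "max", "ultra"}
ORG_PLANS = {"team", "enterprise"}


def cowork_available(plan: str, platform: str, owner_enabled: bool = False) -> bool:
    """Return True if Cowork is available for this plan on this platform."""
    if plan not in INDIVIDUAL_PLANS | ORG_PLANS:
        return False  # Assumption: unlisted plans don't get Cowork.
    if platform == "desktop":
        return True  # Desktop: all paid plans.
    if platform in {"web", "mobile"}:
        # Enterprise needs an owner to enable it; Team access here is in beta.
        return plan != "enterprise" or owner_enabled
    raise ValueError(f"unknown platform: {platform}")


def new_experience_available(plan: str, unified_on: bool = False) -> bool:
    """Return True if the combined chat and Cowork experience is available."""
    if plan in INDIVIDUAL_PLANS:
        return True
    # Team and Enterprise depend on "Chat and Cowork unified" being on.
    # Assumption: unlisted plans fall through to False.
    return plan in ORG_PLANS and unified_on
```

For example, cowork_available("enterprise", "web") is False until owner_enabled=True is passed, while cowork_available("enterprise", "desktop") is True either way.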


Create a project

Find Projects in the left navigation panel and click the “+” button (or “New,” if you see it). You can create a project in three ways:

Start from scratch

Select “Start from scratch” to set up a new folder with instructions and files.

Import from a Claude project

After selecting “Import from project,” you’ll see a “Search projects in Chat…” field.

Click into the field to open a drop-down of your recent projects, or type to search all your projects. You can import one chat project at a time (bulk upload is not supported). After you select one, name the new Cowork project and choose where to save it on your computer.

Click “Create” to transfer the files and instructions from your existing Claude project into a new Cowork project.

Use an existing folder on your computer

If you select “Use an existing folder,” you’ll be prompted to pick a file to use as context for the new Cowork project:

After selecting a folder, you can name the new Cowork project, choose where to save it on your computer, add instructions, and attach any additional files. Click “Create” to start using your new project:


What's included in a project

Each project has its own:

  • Instructions: Add tone, formatting, or rules that guide how Claude works on all tasks in the project.

  • Scheduled tasks: Set up recurring tasks that are specific to the project.

  • Context: Add a local folder, link a chat project, or paste in a URL for Claude to reference.

  • Memory: Claude remembers context from your work within the project.


Memory in projects

Memory is enabled for Cowork projects. This means Claude can remember context from tasks you've run in a project and apply it to future tasks in the same project. What Claude learns in one project doesn’t carry over to other projects.

A project does, however, share memory with your chats outside of projects. To keep a project’s memory fully separate, turn off “Use account memory” under Memory on the project’s page.
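
One way to picture these memory boundaries is the minimal sketch below. It isn't how Claude stores memory: the Project class, the helper function, and the sample notes are all hypothetical.

```python
from dataclasses import dataclass, field


@dataclass
class Project:
    """Hypothetical stand-in for a Cowork project and its memory."""
    name: str
    use_account_memory: bool = True  # Turn off to keep the project's memory fully separate.
    notes: list[str] = field(default_factory=list)


def memory_for_project(project: Project, chat_notes: list[str]) -> list[str]:
    """A project sees its own notes, plus chat notes if the setting is on."""
    shared = chat_notes if project.use_account_memory else []
    return project.notes + shared  # Other projects' notes are never included.


chat_notes = ["prefers short answers"]
launch = Project("Launch", notes=["ships Friday"])
audit = Project("Audit", use_account_memory=False, notes=["draft findings"])

print(memory_for_project(launch, chat_notes))  # ['ships Friday', 'prefers short answers']
print(memory_for_project(audit, chat_notes))   # ['draft findings']
```

In this sketch, neither project sees the other's notes, and “Audit” is also cut off from chats outside of projects because its setting is off.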

For more information about how memory works, see “Use Claude’s chat search and memory to build on previous context.”


Share a project

Project sharing is available on Team and Enterprise plans. Projects on the new version (beta) can't be shared.

You share Cowork projects the same way you share projects in Claude. You can give people in your organization “Can view” or “Can edit” access, and change or remove that access later. Learn more about sharing projects.

Group sharing is also available in beta on Enterprise plans; for more information, see “Manage project visibility and sharing.”
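
The sharing rules in this section can be sketched as a small lookup. This is only an illustration: the function name, its parameters, and the returned labels are hypothetical, and it assumes that the restriction on new-version projects applies to group sharing too.

```python
# Hypothetical summary of who a project can be shared with; not a Claude API.
def sharing_options(plan: str, new_version: bool = False) -> list[str]:
    """Return the kinds of recipients a project can be shared with."""
    if new_version or plan not in {"team", "enterprise"}:
        # Assumption: new-version (beta) projects can't use group sharing either.
        return []
    options = ["people"]  # People in your organization: "Can view" or "Can edit".
    if plan == "enterprise":
        options.append("groups")  # Group sharing is in beta on Enterprise.
    return options


print(sharing_options("team"))        # ['people']
print(sharing_options("enterprise"))  # ['people', 'groups']
```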


Archive a project

When you archive a project in Cowork:

  • The project's metadata no longer appears in the UI, but it isn't deleted from your computer.

  • Any related files or folders stored on your computer are not affected.


Local projects moved to your Claude account

Claude Desktop automatically moves projects you created from a folder on your computer into your Claude account, and each project keeps its name. On Pro, Max, and Ultra plans, this happens in Claude Desktop. On Team and Enterprise plans, it happens once “Chat and Cowork unified” is turned on for you.

What moves to your Claude account:

  • The project’s name, description, and instructions, including any Google Drive links. If the project is linked to a project in Claude, its description and instructions go into that project instead.

  • A copy of the project’s memory, if memory is on for your account.

What stays on your computer:

  • The project’s folders and files. Nothing is uploaded or deleted.

  • Earlier sessions on this computer, which stay listed under the project in Claude Desktop.

After the move, the original local project no longer appears in your projects list.
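
The split between what moves and what stays can be sketched as follows. This is a minimal illustration of the two lists in this section, not Claude Desktop's actual logic. The LocalProject class, its fields, the split_for_move function, and the sample values are hypothetical.

```python
from dataclasses import dataclass
from typing import Optional


@dataclass
class LocalProject:
    """Hypothetical stand-in for a project created from a local folder."""
    name: str
    description: str
    instructions: str
    memory: list[str]
    files: list[str]
    sessions: list[str]
    linked_project: Optional[str] = None  # Linked project in Claude, if any.


def split_for_move(project: LocalProject, memory_on: bool) -> tuple[dict, dict]:
    """Return (what goes to the account, what stays on the computer)."""
    account = {
        "name": project.name,
        # Description and instructions go to the linked project when one exists.
        "details_go_to": project.linked_project or project.name,
        "description": project.description,
        "instructions": project.instructions,
    }
    if memory_on:
        account["memory"] = list(project.memory)  # A copy, only if memory is on.
    # Files are neither uploaded nor deleted; earlier sessions stay local.
    computer = {"files": project.files, "sessions": project.sessions}
    return account, computer


report = LocalProject(
    name="Quarterly report",
    description="Numbers for the quarter",
    instructions="Use a formal tone",
    memory=["uses fiscal weeks"],
    files=["summary.xlsx"],
    sessions=["first draft"],
    linked_project="Finance",
)
account, computer = split_for_move(report, memory_on=False)
print(account["details_go_to"])  # Finance
print("memory" in account)       # False
```

Files appear only in the second result, which mirrors the rule that nothing in the project's folders is uploaded.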


Current limitations

  • Classic projects aren't available in Claude Code. The new version of projects (beta) works in Claude Code where it's turned on.

  • On Team and Enterprise plans where “Chat and Cowork unified” isn’t turned on, projects you create from an existing folder on your computer stay on that computer and aren’t saved to your Claude account.
