Claude Enterprise: Seat type migration guide

Standard and Premium seats → Claude Enterprise usage-based seats

Overview

Anthropic is retiring the Standard and Premium seat types for Claude Enterprise and replacing them with a single Claude Enterprise seat, with usage billed at API list price. Anthropic will manually migrate your organization to the new seat structure.

Warning: Expect a disruption during the transition. Your users may not be able to access Claude while Anthropic migrates your organization to the new consumption model.

Key facts for this migration

  • With a single usage-based seat type, seat tiers no longer control which tools users can access. Instead, admins manage access through role-based access controls (RBAC). If your organization needs to restrict specific users' access to tools like Claude Code or Cowork, we recommend configuring your RBAC policies before migrating.

  • Seats will convert from Standard/Premium to Claude Enterprise. No admin action is required to trigger the change.

  • Same org, same account: Your company’s Claude Enterprise org and its UUID stay the same. No new org is created.

  • If your organization uses SCIM, see the SCIM provisioning section below for important considerations prior to migrating.

  • After the migration is complete, all employees (Primary Owner, Owners, and Users) should log out and log back in to refresh the experience and ensure legacy settings are not cached.

  • Admin action recommended: Review spend limits before migration, then review SCIM group mappings and seat counts after it (see sections below).
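
Because tool access moves from seat tiers to RBAC, it can help to compare each user's access before and after the change. The sketch below is one way to plan that offline. The tool lists, role names, and email addresses are hypothetical placeholders, and it assumes a user with several roles gets the union of those roles' tools, so check that against your actual RBAC setup.

```python
# Hypothetical tables: replace with what your seat tiers and planned roles grant.
TOOLS_BY_SEAT = {
    "Standard": {"chat"},
    "Premium": {"chat", "claude_code", "cowork"},
}
TOOLS_BY_ROLE = {
    "basic": {"chat"},
    "engineer": {"chat", "claude_code"},
    "analyst": {"chat", "cowork"},
}


def access_changes(users):
    """Map each affected email to the tools it would gain or lose."""
    changes = {}
    for email, seat, roles in users:
        before = TOOLS_BY_SEAT[seat]
        # Assumption: multiple roles combine as a union of their tools.
        after = set().union(*(TOOLS_BY_ROLE[role] for role in roles))
        gained, lost = after - before, before - after
        if gained or lost:
            changes[email] = {"gained": sorted(gained), "lost": sorted(lost)}
    return changes


users = [
    ("ana@example.com", "Premium", ["engineer"]),
    ("ben@example.com", "Standard", ["analyst"]),
    ("cy@example.com", "Standard", ["basic"]),
]
print(access_changes(users))
```

With this sample data, ana loses Cowork, ben gains it, and cy is omitted because nothing changes.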


What happens on migration date

On the day of migration, Anthropic will convert all Standard and Premium seats in your Claude Enterprise org to Claude Enterprise seats. Here is what will and will not change:

What changes

• Seat type labels: Standard/Premium → Claude Enterprise

• Billing line items will use the new Claude Enterprise seat name

• SCIM group mapping labels may need updating (see below)

What stays the same

✅ Organization ID and UUID

✅ All user accounts and sessions

✅ SSO and domain verification

✅ Conversations, projects, memories

✅ Compliance API access and keys

✅ Admin roles and permissions

✅ Feature / capability toggles


Important: Review spend limits before migration

Spend limit behavior changes after migration in a few ways that admins should be aware of:

Org-level limits carry over. If your org had a spend limit on usage credits (e.g., $10,000), that limit stays in place after migration, but it now applies to all consumption, not just usage credits. You may want to raise the limit before migration, especially if it is low. When the org-level limit is hit, all users lose access, so treat it as your hard ceiling for spend controls.

A $0 org-level limit will block all access. If an admin previously set a $0 limit on usage credits, that limit persists, and users may be blocked immediately after migration. If users lose access unexpectedly, check your org-level spend limit settings first.

Per-user limits carry over and apply to all usage. Any spend limit set for an individual user stays in place after migration. On Standard and Premium seats, that limit only counts usage credits (called "extra usage" in your settings). On usage-based seats, it counts all of the user's usage. A user with a $0 limit will be blocked right after migration, and a user with a very low limit, such as $1, can be blocked soon after.

Before migrating, go to Organization settings → Usage, review the limits under Spend limits by user, and raise any that won't cover a user's full usage. Group spend limits also stay in place and apply to all usage, so review those at the same time. If you've set a spend limit for the usage-based seat type, check that too.
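
The same review applies to org, group, and per-user limits, so it can be sketched as one check. This is a minimal example that assumes you copy the limits from Organization settings → Usage and estimate total usage yourself. The `SpendLimit` record, the 20% headroom factor, and all sample figures other than the $10,000, $0, and $1 limits mentioned above are hypothetical.

```python
from dataclasses import dataclass
from typing import Optional


@dataclass
class SpendLimit:
    """Hypothetical record for one org, group, or user limit."""
    name: str
    limit: Optional[float]  # None means no limit is set
    expected_usage: float   # your estimate of ALL usage, not just usage credits


def review(entry, headroom=1.2):
    """Classify a carried-over limit. The 1.2 headroom factor is an assumption."""
    if entry.limit is None:
        return "no limit"
    if entry.limit == 0:
        return "blocked at migration"
    if entry.limit < entry.expected_usage * headroom:
        return "raise before migration"
    return "ok"


limits = [
    SpendLimit("org", 10_000, 14_000),
    SpendLimit("group:engineering", 3_000, 2_000),
    SpendLimit("user:ana@example.com", 0, 50),
    SpendLimit("user:ben@example.com", 1, 40),
]
for entry in limits:
    print(f"{entry.name}: {review(entry)}")
```

The $0 case gets its own label because it can block access as soon as seats convert, while a low limit blocks access only once usage reaches it.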


Do admins need to reissue seats?

Short answer: No.

Seats convert in place. You do not need to re-send invites or manually remove and re-add seats.

However, admins should verify the following after migration:

1. Seat counts are correct: Go to Organization settings → Billing and confirm the number of Claude Enterprise seats matches your expectations.

2. User assignments are correct: Go to Organization settings → Members and spot-check that users are assigned the Claude Enterprise seat.

3. Spend limits carried over: Go to Organization settings → Usage and verify org-level, group, and individual spend limits.

4. SCIM mappings are updated: If you use SCIM with group mappings enabled, confirm group assignments reference the new seat type. (See the SCIM provisioning section below.)
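
For larger orgs, the first two checks can be scripted rather than spot-checked. The sketch below assumes you have put your member list into a CSV with `email` and `seat_type` columns; that file layout and the sample rows are hypothetical, not a documented export format.

```python
import csv
import io

NEW_SEAT = "Claude Enterprise"


def verify_seats(csv_text, expected_count):
    """Compare assigned seats to an expected count and list anyone not converted."""
    # Assumption: the CSV has "email" and "seat_type" header columns.
    rows = list(csv.DictReader(io.StringIO(csv_text)))
    converted = sum(1 for row in rows if row["seat_type"] == NEW_SEAT)
    not_converted = sorted(row["email"] for row in rows if row["seat_type"] != NEW_SEAT)
    return {"count_matches": converted == expected_count, "not_converted": not_converted}


# Hypothetical member list.
members = """email,seat_type
ana@example.com,Claude Enterprise
ben@example.com,Premium
cy@example.com,Claude Enterprise
"""
print(verify_seats(members, expected_count=3))
```

Here `expected_count` is the number of members you expect to hold the new seat, which may be lower than the seat count in Billing if some seats are unassigned.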


Assigning seats after the migration

See the separate instructions on how to purchase and manage seats.


SCIM provisioning

Before you migrate, confirm that all of your Claude Enterprise users are listed in your identity provider (IdP). Once SCIM is enabled, the IdP is the source of truth for user accounts. Claude accounts are tied to user email addresses, so a user whose email has changed in the IdP could lose Claude access.
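
One way to run this check is to compare the two email lists directly. This minimal sketch assumes you can gather both lists yourself and that emails should be compared without regard to case or surrounding whitespace; the function name and addresses are hypothetical.

```python
def missing_from_idp(claude_emails, idp_emails):
    """Return Claude account emails that have no matching IdP entry."""
    # Assumption: matching ignores case and surrounding whitespace.
    idp = {email.strip().lower() for email in idp_emails}
    return sorted(email for email in claude_emails if email.strip().lower() not in idp)


# Hypothetical data: ben's address was changed in the IdP.
claude_emails = ["ana@example.com", "ben@example.com", "Cy@example.com"]
idp_emails = ["ana@example.com", "benjamin@example.com", "cy@example.com"]
print(missing_from_idp(claude_emails, idp_emails))  # ['ben@example.com']
```

Each address in the result belongs either to a user absent from the IdP or to one whose email changed, and both cases are worth resolving before migration.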

Additionally, make sure every group that needs seats under the new consumption model is listed in the Enable group mapping table. You can find this at Organization settings → Organization and access → User provisioning → SCIM directory sync.

If you rename a group in your IdP, you must re-sync it in Organization settings → Organization and access → User provisioning → SCIM directory sync → Sync. If the group name in your IdP no longer matches what's configured in Claude.ai, members of that group will lose access to the organization until the group mappings are updated.
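
Missing mappings and renamed groups both show up as mismatched names, so one comparison can catch them. The sketch below assumes you copy the group names from your IdP and from the Enable group mapping table by hand, and that names must match exactly; the group names shown are hypothetical.

```python
def check_group_mappings(idp_groups, groups_needing_seats, mapped_groups):
    """Find groups that lack a mapping and mappings that point at no IdP group."""
    # Assumption: group names are compared exactly, including case.
    mapped = set(mapped_groups)
    return {
        # Groups that need seats but are absent from the mapping table.
        "unmapped": sorted(set(groups_needing_seats) - mapped),
        # Mapped names that no longer exist in the IdP, e.g. after a rename.
        "stale": sorted(mapped - set(idp_groups)),
    }


# Hypothetical data: "Eng" was renamed to "Engineering" in the IdP.
report = check_group_mappings(
    idp_groups=["Engineering", "Sales", "Contractors"],
    groups_needing_seats=["Engineering", "Sales"],
    mapped_groups=["Eng", "Sales"],
)
print(report)  # {'unmapped': ['Engineering'], 'stale': ['Eng']}
```

A rename tends to appear in both lists at once: the new name as unmapped and the old name as stale.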

See the SCIM provisioning documentation for detailed instructions on enabling SCIM.


Spend limits

Claude Enterprise plans offer a hierarchical spend control system with three levels. Limits cascade: a user can never exceed the org-level limit.

Level               Scope                          Who sets it
-----------------   ----------------------------   ---------------------
1. Organization     Entire Claude Enterprise org   Primary Owner / Owner
2. Group controls   Groups with RBAC               Primary Owner / Owner
3. Individual       Specific user                  Primary Owner / Owner

Set spend limits at the organization, group, and individual levels. Be careful with the organization level, because all accounts lose access to Claude Enterprise once that limit is hit.
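
The sketch below shows why the org level deserves extra care. The org limit caps everyone, and an individual limit always overrides a group limit, regardless of which is higher. A group spend cap gives each member the same individual limit. The function name and dollar amounts are hypothetical.

```python
def remaining_spend(levels):
    """Return how much more a user can spend, or None if no level has a limit.

    `levels` maps a level name to (limit, spent); a limit of None means unset.
    """
    # An individual limit overrides the group limit; the org limit is the hard ceiling.
    member = levels["user"] if levels["user"][0] is not None else levels["group"]
    headroom = [limit - spent for limit, spent in (levels["org"], member) if limit is not None]
    if not headroom:
        return None
    return max(0, min(headroom))


# Hypothetical figures in dollars.
normal = {"org": (10_000, 6_000), "group": (3_000, 50), "user": (200, 50)}
org_exhausted = {"org": (10_000, 10_000), "group": (3_000, 50), "user": (200, 50)}
print(remaining_spend(normal))         # 150
print(remaining_spend(org_exhausted))  # 0
```

In the second case the user still has room under the individual limit but is blocked anyway, as is every other account in the org.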


End user experience

Apart from the interruption during the transition, this migration is designed to be seamless for end users. Here is what they will and will not experience:

What users will notice

  • Disruption at the time of transition. Users will not be able to access Claude while Anthropic migrates your organization to the new model

  • Logging out and back in is required after migration

  • The seat type label in their profile may say “Claude Enterprise” instead of “Standard” or “Premium”

  • No other visible changes to their Claude.ai experience

What users will NOT experience

  • Loss of conversation history

  • Changes to their projects or files

  • Changes to active Claude Code sessions


Admin capabilities quick reference

Below is a breakdown of important admin features and capabilities.

Category                Capability
---------------------   ---------------------------------
Organization            Roles & permissions
Data & Privacy          Data retention controls
Data & Privacy          Audit logs
Data & Privacy          Usage analytics
Data & Privacy          Analytics API
Data & Privacy          Analytics API reference guide
Compliance              Compliance API
Identity                SSO configuration
Identity                SCIM provisioning
Roles and permissions   RBAC
Capabilities            Web search
Capabilities            Code execution & file creation
Capabilities            Enterprise Search
Capabilities            Claude in Chrome
Capabilities            Claude for Excel
Capabilities            Claude for PowerPoint
Capabilities            Cowork
Capabilities            Cowork plugins
Capabilities            Connectors
Connectors              Custom connectors with Remote MCP


Frequently asked questions

Will users lose their conversation history or projects?

No. All data (conversations, projects, memories, and uploaded files) is preserved through the migration.

Do users need to log out and back in?

Yes. After the migration is complete, all employees should log out and log back in to refresh the experience and ensure legacy settings are not cached.

Will our Compliance API keys stop working?

No. Compliance API access and all existing API keys continue to function. The Compliance API does not reference seat types.

Will our SSO or domain verification be affected?

No. SSO configuration and domain verification are org-level settings and are unaffected by the seat type change.

How does this impact billing?

Billing line items will reflect the new seat type name (Claude Enterprise).
