Overview
Anthropic is retiring the Standard and Premium seat types for Claude Enterprise and replacing them with a single Claude Enterprise seat, with usage billed at API list price. Anthropic will manually migrate your organization to the new seat structure.
Warning: Expect a service disruption during the transition. Your users may not be able to access Claude while Anthropic migrates your organization to the new consumption model.
Key facts for this migration
Under the single-seat (single-SKU) consumption model, seat tiers no longer control which tools users can access. Instead, admins manage access through role-based access controls (RBAC). If your organization needs to restrict specific users' access to tools like Claude Code or Cowork, we recommend configuring your RBAC policies before migrating.
Seats will convert from Standard/Premium to Claude Enterprise. No admin action is required to trigger the change.
Same org, same account: your company’s Claude Enterprise org (UUID) stays the same. No new org is created.
If your organization uses SCIM, see the SCIM provisioning section below for important considerations prior to migrating.
After the migration is complete, all employees (Primary Owner, Owners, and Users) should log out and log back in to refresh their session and clear any cached legacy settings.
Admin action recommended: review spend limits before migration, then review SCIM group mappings and seat counts after the seats convert (see sections below).
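Because seat tiers stop gating tools, it can help to test a planned RBAC policy against the restrictions you need before migrating. The following is a minimal offline sketch, not a Claude API. The role names, user emails, and data layout are hypothetical, and it assumes a user receives the union of the tools granted by all of their roles, which you should confirm against the RBAC documentation.

```python
# Hypothetical planning data: role names and emails are made up for illustration.
ROLE_TOOLS = {
    "general": set(),
    "engineering": {"Claude Code", "Cowork"},
}
USER_ROLES = {
    "alice@example.com": ["engineering"],
    "bob@example.com": ["general", "engineering"],
    "carol@example.com": ["general"],
}
# Tools each user must NOT be able to reach after migration.
RESTRICTED = {
    "bob@example.com": {"Claude Code"},
    "carol@example.com": {"Claude Code", "Cowork"},
}


def allowed_tools(user, user_roles, role_tools):
    """Return the tools a user would get (assumption: union across all roles)."""
    tools = set()
    for role in user_roles.get(user, []):
        tools |= role_tools.get(role, set())
    return tools


def policy_violations(restricted, user_roles, role_tools):
    """Return sorted (user, tool) pairs where a restricted tool is still granted."""
    return sorted(
        (user, tool)
        for user, blocked in restricted.items()
        for tool in blocked & allowed_tools(user, user_roles, role_tools)
    )


print(policy_violations(RESTRICTED, USER_ROLES, ROLE_TOOLS))
# [('bob@example.com', 'Claude Code')]
```

In this sample, Bob still reaches Claude Code through his second role, which is the kind of overlap worth resolving before the seats convert.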
What happens on migration date
On the day of migration, Anthropic will convert all Standard and Premium seats in your Claude Enterprise org to Claude Enterprise seats. Here is what will and will not change:
What changes
• Seat type labels: Standard/Premium → Claude Enterprise
• Billing line items will use the new Claude Enterprise seat name
• SCIM group mapping labels may need updating (see below)
What stays the same
✅ Organization ID and UUID
✅ All user accounts and sessions
✅ SSO and domain verification
✅ Conversations, projects, memories
✅ Compliance API access and keys
✅ Admin roles and permissions
✅ Feature / capability toggles
Important: Review spend limits before migration
Spend limits behave differently after migration in the following ways:
Org-level limits carry over. If your org had a spend limit on usage credits (e.g., $10,000), that limit stays in place after migration, but it now applies to all consumption, not just usage credits. The same usage therefore reaches the limit sooner, so consider increasing it before migration, especially if it was set low. When the org-level limit is hit, all users lose access, so treat it as your hard ceiling on spend.
A $0 org-level limit will block all access. If an admin previously set a $0 limit on usage credits, that $0 limit persists, and users may be blocked immediately after migration. If users lose access unexpectedly, check your org-level spend limit first.
Per-user limits carry over and apply to all usage. Any spend limit set for an individual user stays in place after migration. On Standard and Premium seats, that limit only counts usage credits (called "extra usage" in your settings). On usage-based seats, it counts all of the user's usage. A user with a $0 limit will be blocked right after migration, and a user with a very low limit, such as $1, can be blocked soon after. Before migrating, go to Organization settings → Usage, review the limits under Spend limits by user, and raise any that won't cover a user's full usage. Group spend limits also stay in place and apply to all usage, so review those at the same time. If you've set a spend limit for the usage-based seat type, check that too.
Manage settings in Organization settings → Usage.
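One way to run this review is to compare each carried-over limit with the total usage it will now have to cover. The following is a minimal sketch with hypothetical names and dollar amounts. It assumes you copy the limits from Organization settings → Usage by hand, estimate total usage yourself for the same period as the limit, and treat a limit as hit once usage reaches it.

```python
def review_limit(limit, projected_total):
    """Classify a carried-over limit against projected total usage (in dollars)."""
    if limit is None:
        return "no limit"
    if limit == 0:
        return "blocked immediately"
    # Assumption: access stops once usage reaches the limit.
    if projected_total >= limit:
        return "raise before migration"
    return "ok"


# Hypothetical data: scope -> (carried-over limit, projected total usage).
LIMITS = {
    "organization": (10_000, 12_500),
    "alice@example.com": (0, 80),
    "bob@example.com": (1, 45),
    "carol@example.com": (200, 120),
}

report = {scope: review_limit(*values) for scope, values in LIMITS.items()}
for scope, status in report.items():
    print(f"{scope}: {status}")
# organization: raise before migration
# alice@example.com: blocked immediately
# bob@example.com: raise before migration
# carol@example.com: ok
```

The projection should reflect all usage, not only past usage credits, since that is what the limit counts after migration. Group and seat-type limits can be added as extra rows.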
Do admins need to reissue seats?
Short answer: No.
Seats convert in place. You do not need to re-send invites or manually remove and re-add seats.
However, admins should verify the following after the seats convert:
1. Seat counts are correct: Go to Organization settings → Billing and confirm the number of Claude Enterprise seats matches your expectations.
2. User assignments are correct: Go to Organization settings → Members and spot-check that users are assigned the Claude Enterprise seat.
3. Spend limits carried over: Go to Organization settings → Usage and verify org-level, group, and individual spend limits.
4. SCIM mappings are updated: If you use SCIM with group mappings enabled, confirm group assignments reference the new seat type. (See the SCIM provisioning section below.)
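For larger orgs, the user assignment check can be scripted instead of spot-checked. The following is a minimal sketch that assumes you have assembled a CSV of members yourself; the `email` and `seat_type` column names and the sample rows are hypothetical, not an official export format.

```python
import csv
import io

NEW_SEAT = "Claude Enterprise"

# Hypothetical CSV layout: column names and rows are assumptions.
MEMBERS_CSV = """email,seat_type
alice@example.com,Claude Enterprise
bob@example.com,Premium
carol@example.com,Claude Enterprise
"""


def check_seats(csv_text):
    """Return (number of members on the new seat, emails on any other seat type)."""
    rows = list(csv.DictReader(io.StringIO(csv_text)))
    not_converted = [row["email"] for row in rows if row["seat_type"] != NEW_SEAT]
    return len(rows) - len(not_converted), not_converted


converted, not_converted = check_seats(MEMBERS_CSV)
print(converted, not_converted)  # 2 ['bob@example.com']
```

The first value counts assigned seats only, so it may be lower than the seat count shown under Billing if some seats are unassigned.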
Assigning seats after the migration
See the instructions on how to purchase and manage seats.
SCIM provisioning
Before you migrate, confirm that all of your Claude Enterprise users are listed in your identity provider (IdP). Once SCIM is enabled, the IdP is the source of truth for user accounts. Claude accounts are tied to user email addresses, so a user whose email has changed in the IdP could lose access to Claude.
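A set difference between the two email lists surfaces both missing users and changed emails. The following is a minimal sketch with hypothetical addresses. It assumes you have collected both lists yourself.

```python
def missing_from_idp(claude_emails, idp_emails):
    """Return Claude account emails that have no matching IdP entry."""
    known = set(idp_emails)
    return sorted(
        email for email in claude_emails if email not in known
    )


# Hypothetical data: Bob's address changed in the IdP, and Dana is not listed there.
CLAUDE_EMAILS = ["alice@example.com", "bob@example.com", "dana@example.com"]
IDP_EMAILS = ["alice@example.com", "robert@example.com"]

print(missing_from_idp(CLAUDE_EMAILS, IDP_EMAILS))
# ['bob@example.com', 'dana@example.com']
```

The check cannot tell a renamed address from an absent user, so each result needs a manual look in the IdP.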
Additionally, make sure every group that needs seats under the new consumption model is listed in the Enable group mapping table. You can find this at Organization settings → Organization and access → User provisioning → SCIM directory sync.
If you rename a group in your IdP, you must re-sync it in Organization settings → Organization and access → User provisioning → SCIM directory sync → Sync. If the group name in your IdP no longer matches what's configured in Claude.ai, members of that group will lose access to the organization until the group mappings are updated.
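Both group checks (unmapped groups and stale names after a rename) can be expressed as set differences. The following is a minimal sketch with hypothetical group names. It assumes you copy the names from your IdP and from the Enable group mapping table by hand.

```python
def audit_group_mappings(groups_needing_seats, mapped_groups, idp_groups):
    """Return (groups with no mapping, mappings whose name is not in the IdP)."""
    unmapped = sorted(set(groups_needing_seats) - set(mapped_groups))
    stale = sorted(set(mapped_groups) - set(idp_groups))
    return unmapped, stale


# Hypothetical data: "Eng" was renamed to "Engineering" in the IdP.
IDP_GROUPS = ["Engineering", "Sales", "Support"]
NEEDS_SEATS = ["Engineering", "Sales", "Support"]
MAPPED = ["Eng", "Sales"]

unmapped, stale = audit_group_mappings(NEEDS_SEATS, MAPPED, IDP_GROUPS)
print(unmapped)  # ['Engineering', 'Support']
print(stale)     # ['Eng']
```

A renamed group appears twice: its new name in the unmapped list and its old name in the stale list.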
See the detailed instructions on enabling SCIM.
Spend limits
Claude Enterprise plans offer a hierarchical spend control system with three levels. Limits cascade: a user can never exceed the org-level limit.
Level | Scope | Who sets it |
1. Organization | Entire Claude Enterprise org | Primary Owner / Owner |
2. Group | Groups with RBAC | Primary Owner / Owner |
3. Individual | Specific user | Primary Owner / Owner |
Set spend limits at the organization, group, and individual levels. Take particular care with the organization-level limit, because all accounts lose access to Claude Enterprise once it is hit.
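The cascade can be pictured as the smallest remaining allowance across the levels that apply to a user. The following is a minimal sketch with hypothetical amounts. The org-level limit is never exceeded; an individual limit always overrides the group limit, regardless of which is higher, and a group spend cap gives each member the same individual limit.

```python
def remaining_headroom(org, group, individual):
    """Return how many more dollars a user could spend, or None if uncapped.

    Each argument is a (limit, spent) pair; a limit of None means no limit is set.
    An individual limit overrides the group limit; the org limit is the hard ceiling.
    """
    user = individual if individual[0] is not None else group
    remaining = [
        max(limit - spent, 0)
        for limit, spent in (org, user)
        if limit is not None
    ]
    return min(remaining) if remaining else None


# Hypothetical amounts: the user has $180 left, but the org has only $50 left.
print(remaining_headroom((10_000, 9_950), (2_000, 20), (200, 20)))  # 50

# Once the org limit is hit, headroom is zero regardless of the other levels.
print(remaining_headroom((10_000, 10_000), (None, 0), (200, 20)))  # 0
```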
End user experience
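Apart from the disruption during the transition itself, this migration is designed to be seamless for end users. Here is what they will and will not experience:
What users will notice | What users will NOT experience |
Possible loss of access to Claude while the migration is in progress | Loss of conversations, projects, memories, or uploaded files |
A need to log out and log back in once the migration is complete | New invites, a new org, or changes to SSO |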
Admin capabilities quick reference
Below is a breakdown of important admin features and capabilities.
Category | Capability | Documentation |
Organization | Roles & permissions | |
Data & Privacy | Data retention controls | |
Data & Privacy | Audit logs | |
Data & Privacy | Usage analytics | |
Data & Privacy | Analytics API | |
Data & Privacy | Analytics API reference guide | |
Compliance | Compliance API | |
Identity | SSO configuration | |
Identity | SCIM provisioning | |
Roles and permissions | RBAC | |
Capabilities | Web search | |
Capabilities | Code execution & file creation | |
Capabilities | Enterprise Search | |
Capabilities | Claude in Chrome | |
Capabilities | Claude for Excel | |
Capabilities | Claude for PowerPoint | |
Capabilities | Cowork | |
Capabilities | Cowork plugins | |
Capabilities | Connectors | |
Connectors | Custom connectors with Remote MCP | |
Frequently asked questions
Will users lose their conversation history or projects?
No. All data (conversations, projects, memories, and uploaded files) is preserved through the migration.
Do users need to log out and back in?
Yes. After the migration is complete, all employees should log out and log back in to refresh their session and clear any cached legacy settings.
Will our Compliance API keys stop working?
No. Compliance API access and all existing API keys continue to function. The Compliance API does not reference seat types.
Will our SSO or domain verification be affected?
No. SSO configuration and domain verification are org-level settings, so the seat type change does not affect them.
How does this impact billing?
Billing line items will reflect the new seat type name (Claude Enterprise), and usage is billed at API list price.