Claude Code on Console to Enterprise migration

Claude Console (API) → Claude Enterprise

Overview

This guide is for teams migrating from Console-based Claude Code access to Claude Enterprise. Individual users don’t need to migrate their CLI session history, because it is stored locally. You only need to provision a Claude Enterprise account for each user; each user then switches their login method from Console to Claude Enterprise.

Why migrate to Claude Enterprise

Claude Code on the Console API is a fast way to get developers started, but it leaves governance up to each individual machine. Claude Enterprise puts the same Claude Code your developers already use behind the controls that security, IT, and finance teams need to run it at scale. You get centralized identity and access through your existing IdP, server-managed settings that enforce tool, file, and MCP policies on every client without MDM, and granular spend caps that cascade from the org down to individual users.

Claude Enterprise adds rich analytics (including contribution metrics like PRs and lines committed), audit logs, custom data retention controls, and product surfaces that aren't available on Console: Claude Code on the web, mobile, and Slack (Claude Tag), plus Code Review. And because Claude Enterprise is available via AWS Marketplace, procurement can run through the channel you already have.


Claude Enterprise compared to Console

| Capability | Claude Console/API | Claude Enterprise |
| --- | --- | --- |
| Claude Code on the web and mobile app | ❌ | ✅ |
| Claude Tag | ❌ | ✅ |
| Code Review | ❌ | ✅ |
| Enforce which tools Claude Code can use | ❌ No native UI* | ✅ Native UI to set managed-settings.json allow/deny rules |
| Block specific bash commands | ❌ No native UI* | ✅ Bash(curl:*), Bash(sudo:*), etc. |
| Prevent access to sensitive files | ❌ No native UI* | ✅ Read(.env), Read(./secrets/**) |
| Control which MCP servers are allowed | ❌ No native UI* | ✅ allowedMcpServers / deniedMcpServers |
| Deploy pre-approved MCP servers org-wide | ❌ No native UI* | ✅ managed-mcp.json |
| Force sandbox mode | ❌ No native UI* | ✅ sandbox.enabled |
| Disable --dangerously-skip-permissions | ❌ No native UI* | ✅ permissions.disableBypassPermissionsMode: disable |
| Disable auto mode | ❌ No native UI* | ✅ disableAutoMode: disable |
| Custom roles (RBAC) | | ✅ Scope feature access by group and delegate specific admin areas like billing, user management, and identity without granting the Owner role. See Manage custom roles on Enterprise plans. |
| Model governance | ❌ No native UI* | ✅ Set an organization default model for chat and Cowork from the admin console, and restrict Claude Code model selection with availableModels in managed settings. See Set a default model for your organization. |
| Audit logs | ❌ No audit log support; 🟡 Claude Code does support OpenTelemetry | 🟡 Audit logs and the Compliance API, which includes audit log events. Transcripts of local CLI and Desktop sessions are available through the Compliance API for Enterprise plans. |
| Usage analytics | ✅ Lines of code written, acceptance rate, daily active users, and daily spend | ✅ Lines of code written, acceptance rate, daily active users, and month-to-date spend per member in Organization settings → Usage |
| Programmatic usage and cost reporting | | ✅ The Claude Enterprise Analytics API returns per-user engagement and Claude Code metrics (commits, pull requests, lines of code) plus usage and cost endpoints. The Admin API covers programmatic org management. |
| Contribution metrics | ✅ Via the Claude Code Analytics API | ✅ PRs created and lines of code committed with Claude Code assistance |
| Granular spend controls | ✅ Org and workspace limits, plus per-developer limits in Claude Code workspaces | ✅ Org → Group → Individual, integrated with RBAC groups |

*Settings can be pushed to developer machines via MDM (Jamf, Intune) or config management (Ansible, Puppet, etc.).
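
To see how several of these controls fit together, here is a minimal sketch that renders them as one managed-settings.json document. The keys and rule strings come from the comparison above. The nesting is an assumption: dotted names such as sandbox.enabled are read as nested objects, the block rules are placed under permissions.deny, and disableAutoMode is placed at the top level because it is listed without a prefix.

```python
import json

# Assumption: dotted names become nested objects, undotted names stay top-level.
managed_settings = {
    "permissions": {
        # Block specific bash commands and reads of sensitive files.
        "deny": [
            "Bash(curl:*)",
            "Bash(sudo:*)",
            "Read(.env)",
            "Read(./secrets/**)",
        ],
        # Disable --dangerously-skip-permissions.
        "disableBypassPermissionsMode": "disable",
    },
    "disableAutoMode": "disable",
    "sandbox": {"enabled": True},
}

# json.dumps converts Python's True into JSON's lowercase true.
rendered = json.dumps(managed_settings, indent=2)
print(rendered)
```

Check the structure against the Claude Code settings documentation before you deploy it.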


SCIM provisioning

Here’s what your identity team needs to do:

  1. Update IdP group mappings: Create or repurpose IdP groups to map users to the Claude Enterprise organization. Enable group mappings to assign seats automatically.

  2. Ensure sufficient seats are purchased: Before triggering a SCIM sync, verify that the Claude Enterprise org has enough seats available. Users for whom no seat is available are set to “Unassigned” status.

  3. Confirm Claude Code access is enabled: Check that Claude Code is enabled for the Enterprise organization in admin settings. If you scope features with custom roles or groups, also check that your developer groups are granted Claude Code access.

  4. Trigger a sync: Navigate to Organization settings → Organization and access, find Directory sync (SCIM), and click “Sync.” A large sync may take a while to complete.

  5. Verify seat assignments: After the sync, check Organization settings → Organization and access to confirm users received the correct seat type.

  6. Optional: Adjust Console org mappings. If some users should retain Console API access, keep their group mapped to the Console organization. Users can belong to both orgs simultaneously.
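
The seat check in step 2 is easy to get wrong when a user belongs to more than one mapped group. A minimal sketch, assuming you can export group membership from your IdP as lists of email addresses and that none of those users already holds a seat. The function name, group names, and addresses are hypothetical.

```python
def seat_shortfall(mapped_groups: dict[str, list[str]], available_seats: int) -> int:
    """Hypothetical helper: how many more seats are needed before syncing."""
    users: set[str] = set()
    for members in mapped_groups.values():
        # Assumption: a user in several groups needs one seat, so deduplicate by email.
        users.update(email.lower() for email in members)
    return max(0, len(users) - available_seats)


# Hypothetical IdP export; ben@example.com appears in both groups.
groups = {
    "eng-backend": ["ana@example.com", "ben@example.com"],
    "eng-platform": ["ben@example.com", "chi@example.com"],
}
print(seat_shortfall(groups, available_seats=2))  # 1
```

Any result above zero is the number of users who could end up “Unassigned” if you sync without adding seats first.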

Note: Microsoft Entra syncs SCIM changes roughly every 40 minutes. Use the “Sync” button to trigger an on-demand sync after group changes.

If your Enterprise organization's SSO is configured as login-only, signing in does not create accounts, so users must be invited manually. Enable JIT or SCIM provisioning before directing developers to log in. See Set up JIT or SCIM provisioning.


Spend limits

Claude Enterprise plans offer hierarchical spend controls. Limits cascade, so a user can never exceed the organization limit.

| Level | Scope | Who sets it | What it controls |
| --- | --- | --- | --- |
| 1. Organization | Entire Enterprise org | Primary Owner / Owner | Maximum monthly spend across all seats and usage |
| 2. Group controls | Groups with RBAC | Primary Owner / Owner | Spend limit for a group using RBAC |
| 3. Individual | Specific user | Primary Owner / Owner | Spend limit for a single team member |

How to set and edit spend limits

  1. Sign in as an Owner or Primary Owner.

  2. Set the organization-level limit. This is the global ceiling for all monthly spend.

  3. Set group-level limits under the “By group” tab. See Manage groups and group spend limits on Enterprise plans.

  4. Set individual limits by finding specific users in the Spending defaults section under the “By member” tab.

Owners can set limits to "unlimited," but all consumption is still billed. If a user on a consumption seat hits their limit, they cannot use Claude or Claude Code until the next billing period or until an admin increases their limit.
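
One way to reason about the cascade is to compute how much a user can still spend this month. This is a sketch, not the billing logic itself. The article only states that the organization limit is never exceeded; treating the group limit as a per-member cap that an individual limit overrides is an assumption, and the function name and dollar amounts are hypothetical.

```python
import math

UNLIMITED = math.inf  # models a limit set to "unlimited"; None means "not set"


def remaining_budget(user_spend, org_spend, org_limit,
                     group_limit=None, individual_limit=None):
    """Hypothetical helper: spend left for one user in the billing period."""
    # Assumption: the most specific limit that is set applies to the user.
    if individual_limit is not None:
        user_limit = individual_limit
    elif group_limit is not None:
        user_limit = group_limit
    else:
        user_limit = UNLIMITED
    # The organization ceiling caps the result regardless of the user's limit.
    return max(0, min(user_limit - user_spend, org_limit - org_spend))


print(remaining_budget(40, 900, 1000, group_limit=100))  # 60
print(remaining_budget(40, 990, 1000, individual_limit=UNLIMITED))  # 10
```

The second call shows the cascade: even an “unlimited” user is bounded by what is left of the organization limit.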


Issuing new seats and re-authentication

Adding seats

  1. Log in as Primary Owner or Owner.

  2. Click the pencil icon under Seats.

  3. Enter the new seat counts.

  4. Review and click “Upgrade” to confirm. New seats are prorated.

Assigning users to seats

  1. Click “Add member” (or “Bulk add” for multiple).

  2. Enter the user’s email address.

  3. Set the role (User, Admin, or Owner) and send the invite.

For SCIM-provisioned users, seat assignment happens automatically based on group mappings. Users default to the highest-available seat tier if no group mapping is configured.

Re-authentication for Claude Code users

Developers currently authenticated against the Console org need to re-authenticate against the Claude Enterprise organization:

  1. Remove any leftover Console credentials before logging in. Check shell profiles, dotfiles, and CI configs for the ANTHROPIC_API_KEY or ANTHROPIC_AUTH_TOKEN environment variables, and remove any apiKeyHelper setting. Also check for CLAUDE_CODE_OAUTH_TOKEN, ANTHROPIC_BASE_URL, and the CLAUDE_CODE_USE_BEDROCK, CLAUDE_CODE_USE_VERTEX, and CLAUDE_CODE_USE_FOUNDRY flags, which also override or bypass /login. Credentials can also hide in the env block of Claude Code's own settings files (~/.claude/settings.json and the .claude/settings*.json files in repos). Leftover Console credentials silently take precedence over the new login: /login appears to succeed, but usage continues billing to the old Console organization.

  2. In the terminal, run claude and then run /login to switch authentication method.

  3. Select “Claude account with subscription” as the login method.

  4. Choose the Claude Enterprise organization (not the Console org or a personal account).

  5. Authorize, return to the terminal, and run /status to confirm Claude Code shows your Enterprise organization.
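
Part of the cleanup in step 1 can be scripted. The sketch below reports, without deleting anything, the variables and settings named in that step. It assumes the settings files are plain JSON with a top-level env object; the function names are hypothetical. It only inspects the current process environment and the settings files, so review shell profiles, dotfiles, and CI configs separately.

```python
import json
import os
from pathlib import Path

# Variables listed in step 1 that override or bypass /login.
SUSPECT_VARS = (
    "ANTHROPIC_API_KEY",
    "ANTHROPIC_AUTH_TOKEN",
    "CLAUDE_CODE_OAUTH_TOKEN",
    "ANTHROPIC_BASE_URL",
    "CLAUDE_CODE_USE_BEDROCK",
    "CLAUDE_CODE_USE_VERTEX",
    "CLAUDE_CODE_USE_FOUNDRY",
)


def scan_settings(settings):
    """Hypothetical helper: leftover entries in one parsed settings file."""
    env = settings.get("env", {})  # assumption: env is a top-level object
    found = [f"env.{name}" for name in SUSPECT_VARS if name in env]
    if "apiKeyHelper" in settings:
        found.append("apiKeyHelper")
    return found


def find_leftovers(environ, home, repo):
    """Hypothetical helper: report names only, never secret values."""
    findings = [f"environment: {name}" for name in SUSPECT_VARS if name in environ]
    paths = [home / ".claude" / "settings.json"]
    paths += sorted((repo / ".claude").glob("settings*.json"))
    for path in dict.fromkeys(paths):  # drop duplicates, keep order
        if path.is_file():
            settings = json.loads(path.read_text(encoding="utf-8"))
            findings += [f"{path}: {item}" for item in scan_settings(settings)]
    return findings


if __name__ == "__main__":
    for finding in find_leftovers(os.environ, Path.home(), Path.cwd()):
        print(finding)
```

Run it from each repository root. An empty report does not replace the /status check in step 5.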

CI and automation

Pipelines and scripts don't use /login. Either keep a Console org (and its API keys) for automation and migrate only interactive developer seats, or switch CI to an Enterprise credential: run claude setup-token while signed in to the Enterprise organization and set the printed token as CLAUDE_CODE_OAUTH_TOKEN in your CI environment. Don't remove CI credentials until one of these is in place.
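
A preflight step can show which of the two options a pipeline is actually set up for. This is a minimal sketch with a hypothetical function name and status labels. It assumes the variable name indicates the organization (it cannot tell which org issued a value), and it flags the case where both kinds are set rather than guessing which one wins.

```python
import os


def ci_credential_status(environ):
    """Hypothetical helper: classify the credentials present in a CI job."""
    # Assumption: these two variables carry Console credentials.
    console = any(environ.get(name)
                  for name in ("ANTHROPIC_API_KEY", "ANTHROPIC_AUTH_TOKEN"))
    # Token printed by `claude setup-token`.
    enterprise = bool(environ.get("CLAUDE_CODE_OAUTH_TOKEN"))
    if console and enterprise:
        return "ambiguous"
    if console:
        return "console"
    if enterprise:
        return "enterprise"
    return "missing"


if __name__ == "__main__":
    print(ci_credential_status(os.environ))
```

Failing the job on “ambiguous” or “missing” surfaces a half-finished cutover early.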

Tip for IT: As a standard part of every migration, deploy managed settings with forceLoginOrgUUID set to your Enterprise organization UUID. Deliver this pin as an endpoint-managed file or MDM policy, because server-managed settings only arrive after a user signs in and can't catch a wrong first login. If you also use server-managed settings, set forceLoginOrgUUID there too: the two channels don't merge. The pin blocks login to any other organization, and it turns the leftover-credential failure above from silent misbilling into a visible error: Claude Code refuses to start and tells the user that a leftover credential (ANTHROPIC_API_KEY, ANTHROPIC_AUTH_TOKEN, or apiKeyHelper) must be removed.
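
Because the two channels don't merge, it helps to add the pin to both payloads from one place. A minimal sketch, assuming you generate both JSON documents with a script; the helper name is hypothetical and the all-zero UUID is a placeholder for your own organization UUID.

```python
import json
import uuid

# Placeholder value: replace with your Enterprise organization UUID.
ORG_UUID = "00000000-0000-0000-0000-000000000000"


def with_org_pin(settings, org_uuid):
    """Hypothetical helper: return a copy of settings with the login pin added."""
    uuid.UUID(org_uuid)  # raises ValueError if the value is not a valid UUID
    return {**settings, "forceLoginOrgUUID": org_uuid}


# The endpoint copy catches a wrong first login; the server copy keeps the pin
# in force once server-managed settings are the active source.
endpoint_managed = with_org_pin({}, ORG_UUID)
server_managed = with_org_pin({"sandbox": {"enabled": True}}, ORG_UUID)

print(json.dumps(endpoint_managed, indent=2))
print(json.dumps(server_managed, indent=2))
```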

After validating the migration

Remove migrated developers from the Console org (or rotate their keys). Removal revokes their Console login tokens and disables their Claude Code workspace key, which stops further Console billing from interactive use. Removal does not disable API keys they created in other Console workspaces, so review and disable those separately. Don't remove members until you've confirmed Enterprise access works; there is no automated rollback.
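
The manual review amounts to a filter over your key inventory. The sketch below assumes you have already compiled that inventory yourself; the ApiKey record, its fields, the workspace names, and the addresses are all hypothetical and do not reflect a Console export format.

```python
from dataclasses import dataclass


@dataclass(frozen=True)
class ApiKey:
    """Hypothetical inventory record, not a Console API object."""
    creator: str
    workspace: str
    active: bool


def keys_to_review(keys, removed_users, claude_code_workspace):
    """Active keys that member removal leaves enabled."""
    return [
        key for key in keys
        if key.active
        and key.creator in removed_users
        # Removal already disables the Claude Code workspace key.
        and key.workspace != claude_code_workspace
    ]


inventory = [
    ApiKey("ana@example.com", "claude-code", True),
    ApiKey("ana@example.com", "batch-jobs", True),
    ApiKey("ben@example.com", "batch-jobs", True),
]
review = keys_to_review(inventory, {"ana@example.com"}, "claude-code")
print([key.workspace for key in review])  # ['batch-jobs']
```

Check whether any listed key still backs a CI pipeline before disabling it.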


Improvements in reporting

Moving from Console API to Claude Enterprise unlocks richer analytics for Claude Code usage:

| Metric | Console API | Claude Enterprise |
| --- | --- | --- |
| Token consumption | | |
| Lines of code accepted | | |
| Suggestion acceptance rate | ✅ | ✅ |
| PRs created with Claude Code assistance | ✅ Via the Claude Code Analytics API | ✅ |
| Lines of code committed with Claude Code assistance | ✅ Via the Claude Code Analytics API | ✅ |
| Spend limit notifications | ✅ Notify-at-limit emails with configurable recipients | Threshold alerts |
| Month-to-date spend per member | | Admin settings → Usage |
| Compliance audit trail | ❌ | ✅ The Compliance API includes audit log events. Transcripts of local CLI and Desktop sessions are available through the Compliance API for Enterprise plans. |

All reporting is accessible from Analytics in the Claude admin panel. For programmatic access, the Claude Enterprise Analytics API returns per-user engagement metrics, Claude Code activity (commits, pull requests, lines of code), and usage and cost data.

Analytics do not migrate. The Enterprise organization starts with fresh reporting history, and its Analytics/Admin API requires a new API key created in the Enterprise organization, because Console keys don't carry over. Export any Console analytics you need for historical dashboards before cutover. Traffic that remains on Console API keys (for example, CI) continues to appear only in Console reporting.


Managed policy settings: deep dive

This is the most significant upgrade for security and IT teams. Managed settings provide centralized, enforceable control over what Claude Code can and cannot do on every developer’s machine. There are two ways to deliver them, and the first (server-managed settings) doesn't require MDM.

How it works

Claude Code reads configuration from a hierarchy of settings sources. Managed settings sit at the top and cannot be overridden by user or project settings:

| Priority | Source | Scope | Who controls it |
| --- | --- | --- | --- |
| 1 (Highest) | Managed settings (server-managed or endpoint-managed) | Enterprise-wide | Owner / Primary Owner (when pushed from the claude.ai admin console) or your IT/MDM team (when deployed as a file) |
| 2 | Command-line arguments | Session | Developer |
| 3 | .claude/settings.local.json | Project (personal) | Developer |
| 4 | .claude/settings.json | Project (shared, in Git) | Team |
| 5 (Lowest) | ~/.claude/settings.json | User (global) | Developer |
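
For a single-valued setting, this hierarchy can be modeled as “the highest-priority source that defines the key wins.” The sketch below illustrates that rule and is not Claude Code's own resolver; the source labels, function name, and values are hypothetical. It deliberately ignores list-valued settings such as deny lists, which can merge across sources.

```python
# Hypothetical labels for the five sources, highest priority first.
PRIORITY = ("managed", "cli", "project_local", "project_shared", "user")


def resolve(key, sources):
    """Hypothetical helper: return (source, value) for a single-valued key."""
    for name in PRIORITY:
        settings = sources.get(name, {})
        if key in settings:
            return name, settings[key]
    return None  # not set anywhere, so the built-in default would apply


sources = {
    "user": {"cleanupPeriodDays": 90},
    "project_shared": {"cleanupPeriodDays": 14},
    "managed": {"cleanupPeriodDays": 7},
}
print(resolve("cleanupPeriodDays", sources))  # ('managed', 7)
```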

Two ways to deliver managed settings

Server-managed settings (no MDM required): An Owner or Primary Owner defines settings in Organization settings → Claude Code → Managed settings in the admin console. Every Claude Code client signed in to the organization fetches them automatically at startup and polls hourly for updates. This is the right choice for organizations without device management infrastructure or with users on unmanaged devices. Learn more about server-managed settings.

Endpoint-managed settings: IT deploys settings directly to devices, either through native OS policies (macOS managed preferences or the Windows registry, via Jamf, Intune, Group Policy, etc.) or as a managed-settings.json file pushed to the system paths below. Protect the file with OS-level permissions so end users cannot modify it. On enrolled devices, this provides stronger guarantees than server-managed delivery because the OS prevents user tampering.

Note: Both channels occupy the same highest-priority tier and use the same JSON format, but they don't merge. The first source that delivers a non-empty configuration wins: server-managed settings are checked first, and if they deliver any keys at all, endpoint-managed settings are ignored entirely. Run /status to see which managed source is active.
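
The no-merge rule has a practical consequence: one key from the server is enough to drop every endpoint-managed key. A minimal sketch of the selection described in the note, using a hypothetical function name, labels, and sample settings:

```python
def active_managed_settings(server, endpoint):
    """Hypothetical helper: first non-empty source wins; nothing is merged."""
    if server:  # checked first; any key at all makes it the active source
        return "server-managed", server
    if endpoint:
        return "endpoint-managed", endpoint
    return "none", {}


endpoint = {"permissions": {"deny": ["Read(.env)"]}}
server = {"cleanupPeriodDays": 7}

source, settings = active_managed_settings(server, endpoint)
print(source)  # server-managed
print("permissions" in settings)  # False
```

In this case the endpoint's deny rule is lost, so any policy you depend on should be present in whichever channel ends up active.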

File locations (endpoint-managed)

| OS | Path |
| --- | --- |
| macOS | /Library/Application Support/ClaudeCode/managed-settings.json |
| Linux | /etc/claude-code/managed-settings.json |
| Windows | C:\Program Files\ClaudeCode\managed-settings.json |
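
A cross-platform deployment script needs to pick the right path for each machine. The sketch below uses the three paths listed above and the standard library's platform.system(), which reports macOS as Darwin; the function name is hypothetical.

```python
import platform

# Keys are the values returned by platform.system().
MANAGED_SETTINGS_PATHS = {
    "Darwin": "/Library/Application Support/ClaudeCode/managed-settings.json",
    "Linux": "/etc/claude-code/managed-settings.json",
    "Windows": r"C:\Program Files\ClaudeCode\managed-settings.json",
}


def managed_settings_path(system=None):
    """Hypothetical helper: path for the given OS, or for the current machine."""
    system = system or platform.system()
    if system not in MANAGED_SETTINGS_PATHS:
        raise ValueError(f"No listed managed-settings path for {system}")
    return MANAGED_SETTINGS_PATHS[system]


print(managed_settings_path("Linux"))  # /etc/claude-code/managed-settings.json
```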

Key settings reference

These are the settings most relevant to a Console-to-Enterprise migration. Claude Code supports many more; for the complete, current list, see Claude Code settings.

| Setting | Purpose | Example |
| --- | --- | --- |
| permissions.deny | Block specific tools/commands org-wide | Bash(curl:*), Read(.env) |
| permissions.allow | Explicitly allow trusted commands | Bash(npm run test:*) |
| permissions.ask | Require user approval each time | Bash(rm:*) |
| permissions.disableBypassPermissionsMode | Prevent --dangerously-skip-permissions | "disable" |
| forceLoginOrgUUID | Restrict login to specific Enterprise org(s). Accepts one org UUID or an array; login to any other org is blocked. A single UUID also auto-selects that org at login. | "298e7cb2…" |
| forceLoginMethod | Force the login method (claudeai, console, or gateway). Recommended alongside forceLoginOrgUUID so users skip the account-type chooser, but not required for the org restriction to apply. | "claudeai" |
| allowedMcpServers | Allow only approved MCP servers, matched by name, command, or URL pattern | [{"serverName": "github"}] |
| deniedMcpServers | Block specific MCP servers | [{"serverName": "filesystem"}] |
| allowManagedPermissionRulesOnly | Only permission rules from managed settings apply; users and projects can't add their own | true |
| allowManagedMcpServersOnly | Only the managed MCP allowlist applies; deny lists still merge from all sources | true |
| allowManagedHooksOnly | Only managed and admin-approved hooks run | true |
| enforceAvailableModels | Extend the availableModels allowlist to the Default model option | true |
| sandbox.enabled | Force sandbox mode | true |
| sandbox.allowUnsandboxedCommands | Block unsandboxed execution when set to false | false |
| cleanupPeriodDays | Retention period for local session data (transcripts and other application files). Default: 30 days | 7 |
| companyAnnouncements | Display messages to all Claude Code users | Array of strings |
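
The reference lists settings by dotted name, while the file itself is JSON. A minimal sketch that expands those names into a settings document, assuming each dot marks one level of nesting. The values are the examples above; the nest helper and the announcement text are hypothetical.

```python
import json


def nest(flat):
    """Hypothetical helper: turn {"a.b": 1} into {"a": {"b": 1}}."""
    result = {}
    for dotted_key, value in flat.items():
        *parents, leaf = dotted_key.split(".")
        node = result
        for part in parents:
            node = node.setdefault(part, {})  # create the parent object if absent
        node[leaf] = value
    return result


policy = nest({
    "permissions.allow": ["Bash(npm run test:*)"],
    "permissions.ask": ["Bash(rm:*)"],
    "forceLoginMethod": "claudeai",
    "allowedMcpServers": [{"serverName": "github"}],
    "deniedMcpServers": [{"serverName": "filesystem"}],
    "allowManagedPermissionRulesOnly": True,
    "allowManagedMcpServersOnly": True,
    "allowManagedHooksOnly": True,
    "sandbox.enabled": True,
    "sandbox.allowUnsandboxedCommands": False,
    "cleanupPeriodDays": 7,
    # Hypothetical announcement text.
    "companyAnnouncements": ["Sign in with your Enterprise account."],
})
print(json.dumps(policy, indent=2))
```

This is a strict policy: with the three allowManaged…Only settings on, review the managed rules with your developers before rollout.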

Deployment (endpoint-managed): Use your MDM or configuration management tool (Intune, Jamf, SCCM, Puppet, etc.) to push managed-settings.json to all developer machines. Protect the file with OS-level permissions so end users cannot modify it.
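
On macOS and Linux, you can verify that protection after deployment. A minimal sketch, assuming “protected” means owned by root and not writable by group or others; the function names are hypothetical, and Windows needs an ACL check instead.

```python
import stat
from pathlib import Path


def is_locked_down(uid, mode):
    """Assumption: root-owned (uid 0) with no group or world write bit."""
    return uid == 0 and not (mode & (stat.S_IWGRP | stat.S_IWOTH))


def unprotected_paths(path):
    """Hypothetical helper: check the file and its parent directory."""
    # A writable directory could let a user replace the file outright.
    problems = []
    for candidate in (path, path.parent):
        info = candidate.stat()
        if not is_locked_down(info.st_uid, info.st_mode):
            problems.append(candidate)
    return problems


if __name__ == "__main__":
    target = Path("/etc/claude-code/managed-settings.json")  # Linux path
    if target.exists():
        print(unprotected_paths(target))
```

File permissions do not stop a user who has root or administrator rights on the machine.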
