# Set up Code Review for Claude Code

Code Review analyzes your GitHub pull requests and posts findings as inline comments on the lines of code where it found issues. A fleet of specialized agents examines the code changes in the context of your full codebase, looking for logic errors, security vulnerabilities, broken edge cases, and regressions.

This article covers how to enable Code Review, configure review triggers, customize what gets flagged, and troubleshoot common setup issues.

**Note:** Code Review is available on Team and Enterprise plans. It isn’t available for organizations with zero data retention enabled. Code Review usage is billed separately through usage credits and doesn’t count against your plan’s included usage.

---

## How Code Review works

Once an organization enables Code Review, it can trigger automatically when a pull request opens, on every push, or only when someone manually requests a review. When a review runs, multiple agents analyze the diff and surrounding code in parallel. Each agent looks for a different class of issue, then a verification step checks results against actual code behavior to filter out false positives.

Findings are deduplicated, ranked by severity, and posted as inline comments on the specific lines where issues were found. If no issues are found, Claude posts a short confirmation comment on the PR. Reviews don’t approve or block your PR, so existing review workflows stay intact.
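The flow described above (parallel agents, verification, deduplication, ranking) can be sketched as follows. This is a minimal illustration, not how Code Review is actually built: `Finding`, `run_review`, the two agents, the verifier, and the comment wording are all hypothetical, and deduplicating only exact matches is a simplifying assumption.

```python
from concurrent.futures import ThreadPoolExecutor
from dataclasses import dataclass

# Assumed ordering: lower rank sorts first.
SEVERITY_RANK = {"normal": 0, "nit": 1, "pre-existing": 2}


@dataclass(frozen=True)
class Finding:
    """Hypothetical record for one issue on one line."""
    path: str
    line: int
    severity: str
    message: str


def run_review(diff, agents, verify):
    # Run every agent on the same diff in parallel.
    with ThreadPoolExecutor() as pool:
        batches = list(pool.map(lambda agent: agent(diff), agents))
    # Keep only the findings the verification step confirms.
    confirmed = [f for batch in batches for f in batch if verify(diff, f)]
    # A set removes exact duplicates; sorting ranks by severity, then location.
    return sorted(
        set(confirmed),
        key=lambda f: (SEVERITY_RANK[f.severity], f.path, f.line, f.message),
    )


def format_comments(findings):
    # Hypothetical wording for the comments posted to the PR.
    if not findings:
        return ["No issues found."]
    return [f"{f.path}:{f.line} [{f.severity}] {f.message}" for f in findings]


# Hypothetical agents that return canned findings instead of analyzing code.
def logic_agent(diff):
    return [
        Finding("app.py", 3, "nit", "Shadowed variable"),
        Finding("app.py", 12, "normal", "Off-by-one in loop bound"),
    ]


def edge_case_agent(diff):
    return [
        Finding("app.py", 12, "normal", "Off-by-one in loop bound"),
        Finding("db.py", 40, "normal", "Possible None dereference"),
    ]


def verify(diff, finding):
    # Stand-in verifier that treats the db.py finding as a false positive.
    return finding.path != "db.py"


results = run_review("<diff>", [logic_agent, edge_case_agent], verify)
print("\n".join(format_comments(results)))
# app.py:12 [normal] Off-by-one in loop bound
# app.py:3 [nit] Shadowed variable
```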

Review cost scales with PR size and complexity. A review takes 20 minutes on average.

### Severity levels

Each finding is tagged with a severity level:

| **Marker** | **Severity** | **Meaning**                                                        |
| ---------- | ------------ | ------------------------------------------------------------------ |
| 🔴          | Normal       | A bug that should be fixed before merging                          |
| 🟡          | Nit          | A minor issue, worth fixing but not blocking                       |
| 🟣          | Pre-existing | A bug that exists in the codebase but wasn’t introduced by this PR |

Each finding includes a collapsible extended reasoning section that shows why Claude flagged the issue and how it verified the problem.

### What Code Review checks

By default, Code Review focuses on correctness: bugs that would break production, not formatting preferences or missing test coverage. You can expand what it checks by adding guidance files (CLAUDE.md and REVIEW.md) to your repository.

---

## Set up Code Review

The steps below cover setup for repositories on github.com. If your repositories are on a self-hosted GitHub Enterprise Server (GHES) instance, see **[Claude Code with GitHub Enterprise Server](https://code.claude.com/docs/en/github-enterprise-server)** for the full setup guide.

Owners and Primary Owners of Team and Enterprise plans can enable Code Review once for the organization and select which repositories to include. In addition to an owner role within your Claude organization, you’ll need permission to install GitHub Apps in your GitHub organization.

1. Go to **[Organization settings > Claude Ship](https://claude.ai/admin-settings/claude-ship)**.

2. Turn on the switch under **Review**, then click **Turn on**. If a **Connect GitHub** window opens, click **Connect** and authorize Claude on GitHub. If Code Review turns on right away and no other window opens, your organization has already linked the Claude GitHub App or added repositories. To add repositories, click **Add** above the repositories table.

3. Follow the prompts to install the Claude GitHub App in your GitHub organization. The app requests read and write permissions for contents, issues, and pull requests.

4. Choose which repositories to enable for Code Review. If you don’t see a repository, confirm you gave the Claude GitHub App access to it during installation.

5. Set a review trigger for each repository using the **Review Behavior** dropdown (see the next section for details on each option).

To verify setup, open a test PR. If you chose an automatic trigger, a check run named **Claude Code Review** should appear within a few minutes. If you chose Manual, comment `@claude review` on the PR to start the first review.
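If you prefer to check from a terminal, the sketch below looks for that check run through GitHub’s REST endpoint for listing check runs on a commit. It assumes a repository on github.com and a `GITHUB_TOKEN` environment variable that can read its checks; the helper names and the script name are hypothetical.

```python
import json
import os
import sys
from urllib.parse import urlencode
from urllib.request import Request, urlopen

CHECK_NAME = "Claude Code Review"


def check_runs_url(repo, sha):
    # Hypothetical helper: repo is "owner/name", sha is the PR's head commit.
    query = urlencode({"check_name": CHECK_NAME})
    return f"https://api.github.com/repos/{repo}/commits/{sha}/check-runs?{query}"


def summarize(payload):
    # Return (status, conclusion) for each matching run; empty means none yet.
    return [
        (run["status"], run["conclusion"])
        for run in payload["check_runs"]
        if run["name"] == CHECK_NAME
    ]


if __name__ == "__main__" and len(sys.argv) == 3:
    request = Request(
        check_runs_url(sys.argv[1], sys.argv[2]),
        headers={
            "Accept": "application/vnd.github+json",
            # Assumption: the token is provided through this variable.
            "Authorization": f"Bearer {os.environ['GITHUB_TOKEN']}",
        },
    )
    with urlopen(request) as response:
        print(summarize(json.load(response)) or "No check run yet")
```

Run it as `python check_review.py OWNER/REPO COMMIT_SHA`, using the head commit of your test PR.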

---

## Choose a review trigger

After setup, the **Code Review** section shows your repositories in a table. For each repository, choose when reviews run:

- **Once after PR creation:** The review runs once when a PR is opened or marked ready for review.

- **After every push:** The review runs on every push to the PR branch, catching new issues as the PR evolves. Claude auto-resolves threads when you fix previously flagged issues. This option runs the most reviews and costs the most.

- **Manual:** Reviews start only when someone comments `@claude review` on a PR. This option suits high-traffic repos where you want to choose which PRs get reviewed.
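The three options above can be compared as a small lookup table. This is a rough model rather than the service’s logic: the event names and `starts_review` are hypothetical, and per-PR opt-ins to push-triggered reviews are left out.

```python
from enum import Enum


class Trigger(Enum):
    ONCE = "Once after PR creation"
    EVERY_PUSH = "After every push"
    MANUAL = "Manual"


# Hypothetical event names mapped to the triggers that react to them.
AUTOMATIC_EVENTS = {
    Trigger.ONCE: {"opened", "ready_for_review"},
    Trigger.EVERY_PUSH: {"opened", "push"},
    Trigger.MANUAL: set(),
}


def starts_review(trigger, event, is_draft=False):
    """Return True if this event would start a review in this model."""
    if is_draft:
        return False  # Draft PRs are not reviewed.
    if event == "review_comment":
        return True  # A review comment works under any configured trigger.
    return event in AUTOMATIC_EVENTS[trigger]


for trigger in Trigger:
    print(trigger.value, "reviews on push:", starts_review(trigger, "push"))
```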

The repositories table also shows the average cost per review for each repo based on recent activity.

---

## Manually trigger reviews

Comment `@claude review` on a pull request to start a single review without opting that PR into push-triggered reviews. This works regardless of the repository’s configured trigger.

Comment `@claude review always` to start a review and opt that PR into push-triggered reviews going forward. Comment `@claude review stop` to turn them off.
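To see how the three commands interact over the life of a PR, here is a minimal sketch for a repository set to Manual. The function names are hypothetical. The stop command doesn’t start a review, and a plain review request doesn’t opt the PR into push-triggered reviews.

```python
def apply_command(command, push_reviews_on):
    """Hypothetical model: return (start_review_now, push_reviews_on)."""
    if command == "@claude review always":
        return True, True
    if command == "@claude review stop":
        return False, False  # Stopping does not start a review.
    if command == "@claude review":
        return True, push_reviews_on  # Single review, without opting in.
    return False, push_reviews_on


def count_reviews(events):
    """Count reviews for one PR in a repository set to Manual."""
    reviews, push_reviews_on = 0, False
    for event in events:
        if event == "push":
            started = push_reviews_on
        else:
            started, push_reviews_on = apply_command(event, push_reviews_on)
        if started:
            reviews += 1
    return reviews


history = [
    "push",                   # no review: not opted in
    "@claude review",         # review 1
    "push",                   # no review: still not opted in
    "@claude review always",  # review 2, opts in
    "push",                   # review 3
    "push",                   # review 4
    "@claude review stop",    # opts out
    "push",                   # no review
]
print(count_reviews(history))  # 4
```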

For the comment to trigger a review:

- Post it as a top-level PR comment, not an inline comment on a diff line.

- Put `@claude review` at the start of the comment.

- You must have write access to the repository.

- The PR must be open and not a draft.

If a review is already running, the request is queued until the in-progress review completes.
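If you script review requests, note that GitHub’s REST API creates top-level PR comments through the issue comments endpoint, while inline comments use a separate endpoint. The sketch below checks the PR state and then posts the command. It assumes a `GITHUB_TOKEN` belonging to a user with write access; the helper names and script name are hypothetical.

```python
import json
import os
import sys
from urllib.request import Request, urlopen

API = "https://api.github.com"


def auth_headers(token):
    return {
        "Accept": "application/vnd.github+json",
        "Authorization": f"Bearer {token}",
    }


def can_trigger(pr):
    # The PR must be open and not a draft.
    return pr["state"] == "open" and not pr["draft"]


def comment_request(repo, number, token, command="@claude review"):
    # Posting to the issue comments endpoint creates a top-level PR comment.
    return Request(
        f"{API}/repos/{repo}/issues/{number}/comments",
        data=json.dumps({"body": command}).encode("utf-8"),
        headers={**auth_headers(token), "Content-Type": "application/json"},
        method="POST",
    )


if __name__ == "__main__" and len(sys.argv) == 3:
    repo, number = sys.argv[1], sys.argv[2]
    token = os.environ["GITHUB_TOKEN"]  # Assumption: user has write access.
    pr_request = Request(
        f"{API}/repos/{repo}/pulls/{number}", headers=auth_headers(token)
    )
    with urlopen(pr_request) as response:
        pr = json.load(response)
    if can_trigger(pr):
        with urlopen(comment_request(repo, number, token)) as response:
            print("Posted:", json.load(response)["html_url"])
    else:
        print("Skipped: the PR is closed or still a draft")
```

Run it as `python request_review.py OWNER/REPO PR_NUMBER`.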

---

## Customize reviews

Code Review reads two kinds of files from your repository to guide what it flags: CLAUDE.md and REVIEW.md. Both add to the default correctness checks rather than replacing them.

### CLAUDE.md

Code Review reads your repository’s CLAUDE.md files and treats newly introduced violations as nit-level findings. If your PR changes code in a way that makes a CLAUDE.md statement outdated, Claude flags that the docs need updating too.

Claude reads CLAUDE.md files at every level of your directory hierarchy. Rules in a subdirectory’s CLAUDE.md apply only to files under that path.
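That scoping rule can be sketched as a check on ancestor directories. The paths and the `applicable_claude_md` helper are hypothetical, and the root-first ordering is only for readability; it isn’t a claim about precedence.

```python
from pathlib import PurePosixPath


def applicable_claude_md(changed_file, claude_md_paths):
    """Hypothetical helper: list CLAUDE.md files whose directory contains the file."""
    # Every directory above the changed file, including the repo root (".").
    ancestors = set(PurePosixPath(changed_file).parents)
    matches = [p for p in claude_md_paths if PurePosixPath(p).parent in ancestors]
    # Sort from the repository root downward for display.
    return sorted(matches, key=lambda p: len(PurePosixPath(p).parts))


# Hypothetical repository layout.
guides = ["CLAUDE.md", "api/CLAUDE.md", "web/CLAUDE.md"]
print(applicable_claude_md("api/routes/users.py", guides))
# ['CLAUDE.md', 'api/CLAUDE.md']
```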

### REVIEW.md

Add a REVIEW.md file to your repository root for review-specific rules. Use it to encode:

- Company or team style guidelines

- Language- or framework-specific conventions not covered by linters

- Things Claude should always flag (for example, “any new API route must have an integration test”)

- Things Claude should skip (for example, “don’t comment on generated code”)

Claude auto-discovers REVIEW.md at the repository root. No configuration is needed.
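As a starting point, the sketch below writes a REVIEW.md covering the four kinds of rules listed above. The headings and the style and convention rules are placeholder assumptions rather than a required format, and `write_starter` is a hypothetical helper; replace the content with your team’s own guidelines.

```python
import sys
from pathlib import Path

# Placeholder content: the headings and the first two rules are assumptions.
STARTER = """# Review guidelines

## Style
- Prefer early returns over deeply nested conditionals.

## Framework conventions
- Database migrations must be reversible.

## Always flag
- Any new API route must have an integration test.

## Skip
- Don't comment on generated code.
"""


def write_starter(repo_root):
    """Create REVIEW.md at the repo root; return False if one already exists."""
    target = Path(repo_root) / "REVIEW.md"
    if target.exists():
        return False  # Never overwrite existing guidelines.
    target.write_text(STARTER, encoding="utf-8")
    return True


if __name__ == "__main__" and len(sys.argv) == 2:
    print("Created" if write_starter(sys.argv[1]) else "REVIEW.md already exists")
```

Pass the path to your repository root as the only argument, then edit and commit the generated file.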

---

## Pricing and usage

Code Review is billed based on token usage. Each review costs $15–25 on average, and the cost scales with PR size, codebase complexity, and how many issues require verification.

Code Review usage is billed separately through usage credits and doesn’t count against your plan’s included usage. The review trigger you choose affects total cost:

- **Once after PR creation** runs once per PR.

- **After every push** runs on each push, multiplying cost by the number of pushes.

- **Manual** incurs no cost until someone comments `@claude review`. That comment runs one review. Additional pushes to the PR trigger reviews automatically only after someone comments `@claude review always`.
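For a back-of-the-envelope comparison, you can multiply the number of reviews each trigger produces by the $15–25 average. The PR, push, and request counts below are hypothetical, and actual costs vary with the size and complexity of your PRs.

```python
# Average cost range per review, in US dollars.
LOW, HIGH = 15, 25


def cost_range(reviews):
    """Return the (low, high) estimate for a number of reviews."""
    return reviews * LOW, reviews * HIGH


# Hypothetical month of activity for one repository.
prs = 40
pushes_per_pr = 4
manual_requests = 10

estimates = {
    "Once after PR creation": cost_range(prs),
    "After every push": cost_range(prs * pushes_per_pr),
    "Manual": cost_range(manual_requests),
}
for trigger, (low, high) in estimates.items():
    print(f"{trigger}: ${low} to ${high}")
# Once after PR creation: $600 to $1000
# After every push: $2400 to $4000
# Manual: $150 to $250
```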

Costs appear on your Anthropic bill even if your organization uses Amazon Bedrock or Google Vertex AI for other Claude Code features.

To set a monthly spend cap, go to **[Organization settings > Usage](https://claude.ai/admin-settings/usage)** and configure the limit for the Claude Code Review service.

Monitor spend via the weekly cost chart in the analytics dashboard or the per-repo average cost column in admin settings.

### View usage

Go to the **[Code Review analytics dashboard](https://claude.ai/analytics/code-review)** to see activity across your organization. The dashboard shows:

- **PRs reviewed:** Daily count of pull requests reviewed over the selected time range.

- **Cost weekly:** Weekly spend on Code Review.

- **Feedback:** Count of review comments that were auto-resolved because someone addressed the issue.

- **Repository breakdown:** Per-repo counts of PRs reviewed and comments resolved.

---

## Troubleshooting

### Repositories don’t appear after installing the GitHub App

If you’ve installed the Claude GitHub App but your repositories don’t appear in the admin panel:

1. Confirm the Claude GitHub App has access to the repositories you expect. Go to your GitHub organization’s settings, find the Claude GitHub App under **Installed GitHub Apps**, and check whether it has access to all repositories or only selected ones.

2. If your organization uses GitHub Enterprise Cloud with Enterprise Managed Users (EMU), authorize Claude while you're signed in with your managed account and have an active SSO session. There's no separate enterprise-level approval step.

3. Try disconnecting and reconnecting your GitHub account in Claude. Go to **[your connectors](https://claude.ai/customize/connectors/yours)**, disconnect GitHub, and connect it again. The app’s repository access is managed in GitHub, as described in step 1.

4. If the issue persists, **[contact our Support team](https://support.claude.com/en/articles/9015913-how-to-get-support)** with your organization name and GitHub organization name so we can investigate.
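The check in step 1 can also be done through GitHub’s REST endpoint for listing an organization’s app installations. This is a minimal sketch, assuming a `GITHUB_TOKEN` from an organization owner with permission to read installations and no more than 100 installed apps; the helper name and script name are hypothetical.

```python
import json
import os
import sys
from urllib.request import Request, urlopen


def access_by_app(payload):
    # Map each app to "all" or "selected" repository access.
    return {
        item["app_slug"]: item["repository_selection"]
        for item in payload["installations"]
    }


if __name__ == "__main__" and len(sys.argv) == 2:
    request = Request(
        # Assumption: one page of 100 results covers every installation.
        f"https://api.github.com/orgs/{sys.argv[1]}/installations?per_page=100",
        headers={
            "Accept": "application/vnd.github+json",
            "Authorization": f"Bearer {os.environ['GITHUB_TOKEN']}",
        },
    )
    with urlopen(request) as response:
        for app, selection in access_by_app(json.load(response)).items():
            print(f"{app}: {selection}")
```

Run it as `python list_installations.py ORG_NAME`. If the Claude GitHub App shows `selected`, check that the missing repositories are in its list on GitHub.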

### Code Review doesn’t start on a new PR

If no check run appears after opening a PR:

- Confirm the repository is listed and enabled in your admin settings.

- Check the review trigger setting. If it’s set to Manual, you’ll need to comment `@claude review` on the PR to start a review.

- Make sure the PR isn’t a draft. Code Review doesn’t run on draft PRs.

- Verify the Claude GitHub App still has access to the repository in your GitHub organization’s settings.

### GitHub Enterprise Cloud with IP restrictions

If your GitHub Enterprise Cloud organization restricts access by IP address, the Claude GitHub App may be unable to access your repositories. To fix this, **[enable IP allow list inheritance for installed GitHub Apps](https://docs.github.com/en/enterprise-cloud@latest/organizations/keeping-your-organization-secure/managing-security-settings-for-your-organization/managing-allowed-ip-addresses-for-your-organization#allowing-access-by-github-apps)** in your GitHub enterprise settings. The Claude GitHub App registers its IP ranges, so enabling this setting allows access without manual configuration. To **[add the ranges to your allow list manually](https://docs.github.com/en/enterprise-cloud@latest/organizations/keeping-your-organization-secure/managing-security-settings-for-your-organization/managing-allowed-ip-addresses-for-your-organization#adding-an-allowed-ip-address)** instead, or to configure other firewalls, see the **[Anthropic API IP addresses](https://platform.claude.com/docs/en/api/ip-addresses)**.
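If you maintain the allow list by hand, a quick check like the one below can show which required ranges are still missing. The addresses are reserved documentation ranges used as placeholders, not Anthropic’s actual ranges, and `uncovered` is a hypothetical helper; substitute the values from the page linked above.

```python
from ipaddress import ip_network


def uncovered(required, allowed):
    """Return required ranges that no single allow list entry contains."""
    allowed_nets = [ip_network(cidr) for cidr in allowed]
    missing = []
    for cidr in required:
        net = ip_network(cidr)
        # subnet_of only compares networks of the same IP version.
        if not any(net.version == a.version and net.subnet_of(a) for a in allowed_nets):
            missing.append(cidr)
    return missing


# Placeholder values from documentation ranges, not real Anthropic addresses.
required = ["192.0.2.0/25", "198.51.100.0/24"]
allowed = ["192.0.2.0/24", "203.0.113.7/32"]
print(uncovered(required, allowed))  # ['198.51.100.0/24']
```

The check is conservative: a range covered only by several smaller entries combined is still reported as missing.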

### GitHub Enterprise Server (self-hosted)

Self-hosted GitHub Enterprise Server (GHES) is supported through a separate setup flow. See **[Claude Code with GitHub Enterprise Server](https://code.claude.com/docs/en/github-enterprise-server)** for full instructions.

Common GHES setup issues:

- **"Public cannot be private" error during setup:** Your GHES hostname must resolve to a publicly routable IP address. Code Review reaches your server over the internet, so internal or private network addresses won't work. Update DNS or your network configuration so the hostname resolves to a public IP, then retry.

- **GitHub Enterprise Cloud with data residency:** This product (`.ghe.com`) is different from GHES, but it’s also supported. An Owner follows the GitHub Enterprise Server admin setup and enters the `ghe.com` hostname.
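To diagnose the "Public cannot be private" error, you can check what your GHES hostname resolves to. This is a minimal sketch that assumes Python’s `is_global` test is a reasonable stand-in for “publicly routable”; it may not match the exact check Code Review performs, and the helper names and script name are hypothetical.

```python
import socket
import sys
from ipaddress import ip_address


def resolve(hostname):
    # Collect the unique IPv4 and IPv6 addresses returned for the hostname.
    infos = socket.getaddrinfo(hostname, 443, proto=socket.IPPROTO_TCP)
    return sorted({info[4][0] for info in infos})


def non_public(addresses):
    # Assumption: is_global approximates "publicly routable".
    return [addr for addr in addresses if not ip_address(addr).is_global]


if __name__ == "__main__" and len(sys.argv) == 2:
    addresses = resolve(sys.argv[1])
    print("Resolved to:", addresses)
    print("Not publicly routable:", non_public(addresses) or "none")
```

Run it as `python check_ghes_dns.py YOUR_GHES_HOSTNAME` from outside your corporate network, since internal DNS can return different addresses than public DNS.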

---

## Frequently asked questions

### Is Code Review available as a capability when creating a custom role?

No, you can’t add Code Review to a **[custom role](https://support.claude.com/en/articles/13930452-manage-custom-roles-on-enterprise-plans)** at this time.

---

## Related resources

- **[Plugins](https://code.claude.com/docs/en/discover-plugins):** Browse the plugin marketplace, including a code-review plugin for running on-demand reviews locally before pushing.

- **[GitHub Actions](https://code.claude.com/docs/en/github-actions):** Run Claude in your own GitHub Actions workflows for custom automation beyond Code Review.

- **[GitLab CI/CD](https://code.claude.com/docs/en/gitlab-ci-cd):** Self-hosted Claude integration for GitLab pipelines.