# Buy usage bundles

You can pre-purchase usage credits in bundles and save up to 30% compared to standard usage credit rates. Larger bundles come with bigger discounts, and your balance works across Claude, Claude Code, Claude Cowork, and third-party products.

Usage bundles are available on Pro, Max, Ultra, and Team plans.

---

## Where your balance works

Your usage bundle balance is a single pool that applies across Claude, Claude Desktop, Claude Mobile (iOS and Android), Claude Code, Claude Cowork, and third-party products that use your Claude account.

## Available bundles

Your discount depends on the bundle size you purchase: the larger the bundle, the higher the discount.

| **Bundle value** | **Discount** | **You pay** |
| ---------------- | ------------ | ----------- |
| $50              | 10%          | $45         |
| $250             | 20%          | $200        |
| $1000            | 30%          | $700        |
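
If you want to check the math, each price in the table is the bundle's value minus its discount. Here is a minimal sketch of that arithmetic, assuming US dollar amounts and no taxes or fees. The names `DISCOUNT_PERCENT` and `bundle_price` are hypothetical and aren't part of any Anthropic API.

```python
# Bundle value (USD) -> discount percent, taken from the bundle table.
DISCOUNT_PERCENT = {50: 10, 250: 20, 1000: 30}


def bundle_price(value_usd: int) -> float:
    """Hypothetical helper: price paid for a bundle.

    Assumption: no taxes or fees are added.
    """
    # Pay the share of the value that remains after the discount.
    return value_usd * (100 - DISCOUNT_PERCENT[value_usd]) / 100


for value in DISCOUNT_PERCENT:
    print(f"${value} bundle costs ${bundle_price(value):.0f}")
# $50 bundle costs $45
# $250 bundle costs $200
# $1000 bundle costs $700
```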

Individual Pro, Max, and Ultra plan subscribers can purchase up to $2000 worth of discounted bundles per month. Any usage beyond this limit is billed at standard rates.

On Team plans, Owners and Primary Owners can purchase up to $3000 worth of discounted bundles per month. Any usage beyond this limit is billed at standard rates.

Prices and plans are subject to change at Anthropic's discretion.

---

## How to buy usage bundles

You'll need usage credits enabled before you can purchase bundles. If you haven't set up usage credits yet, see the relevant guide for your plan:

- **[Manage usage credits for paid Claude plans](https://support.claude.com/en/articles/12429409-manage-extra-usage-for-paid-claude-plans)** (Pro, Max, and Ultra)

- **[Manage usage credits for Team and seat-based Enterprise plans](https://support.claude.com/en/articles/12005970-manage-extra-usage-for-team-and-seat-based-enterprise-plans)** (Team)

Once usage credits are enabled:

1. Navigate to **[Settings > Usage](https://claude.ai/settings/usage)**.

2. Click "Buy usage."

3. Select a bundle size.

4. Confirm your purchase. The discount is applied automatically at checkout.

Your bundle balance appears in your usage dashboard and draws down as you use Claude beyond your plan's included limits.

## Expiration and refunds

Bundle purchases are non-refundable. A bundle's expiration date depends on your plan and where you live. For more information, see **[usage credit expiration and refunds](https://support.claude.com/en/articles/12429409)** for Pro, Max, and Ultra plans, or **[managing usage credits for Team and seat-based Enterprise plans](https://support.claude.com/en/articles/12005970)** for Team plans.

---

## Frequently asked questions

### What happens if I reach the monthly purchase cap?

You can still use usage credits beyond the cap, but any additional usage is billed at standard usage credit rates without a discount.
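
To see how the cap can affect a month's cost, here is a rough sketch that covers usage with bundles up to the cap and prices the rest at standard rates. It assumes $1 of bundle value covers $1 of standard-rate usage, ignores taxes, and buys the largest bundles first. The names `MONTHLY_CAP`, `BUNDLES`, and `estimated_cost` are hypothetical, and this isn't Anthropic's billing logic.

```python
# Monthly cap on bundle value (USD) for each plan.
MONTHLY_CAP = {"pro": 2000, "max": 2000, "ultra": 2000, "team": 3000}

# (bundle value, price paid), largest bundle first.
BUNDLES = [(1000, 700), (250, 200), (50, 45)]


def estimated_cost(plan: str, usage_usd: int) -> int:
    """Hypothetical helper: estimate one month's usage credit cost.

    Assumption: usage_usd is measured at standard rates, and $1 of
    bundle value covers $1 of that usage.
    """
    # Only usage up to the plan's cap can be covered by bundles.
    discountable = min(usage_usd, MONTHLY_CAP[plan])
    covered = paid = 0
    for value, price in BUNDLES:
        # Buy as many of this size as fit in the uncovered, discountable amount.
        count = (discountable - covered) // value
        covered += count * value
        paid += count * price
    # Anything bundles didn't cover is billed at standard rates.
    return paid + (usage_usd - covered)


print(estimated_cost("pro", 2500))   # 1900
print(estimated_cost("team", 2500))  # 1800
```

In the Pro case, two $1000 bundles cost $1400 and the remaining $500 has no discount. The sketch never buys more bundle value than you use, so it won't always find the cheapest combination.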

### Can I buy multiple bundles in the same month?

Yes. You can purchase as many bundles as you'd like, up to your monthly limit ($2000 in bundle value for Pro, Max, and Ultra plans, or $3000 in bundle value for Team plans).
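
As a minimal sketch of how the limit adds up, the check below sums the value of this month's bundles (not the discounted price you paid) and compares it to the plan's limit. It assumes a purchase that lands exactly on the limit is allowed. The names `MONTHLY_LIMIT` and `fits_monthly_limit` are hypothetical.

```python
# Monthly limit on bundle value (USD) for each plan.
MONTHLY_LIMIT = {"pro": 2000, "max": 2000, "ultra": 2000, "team": 3000}


def fits_monthly_limit(plan: str, bought: list[int], next_bundle: int) -> bool:
    """Hypothetical helper: does one more bundle fit under this month's limit?

    bought holds the values of bundles already purchased this month.
    """
    # Assumption: reaching the limit exactly is allowed.
    return sum(bought) + next_bundle <= MONTHLY_LIMIT[plan]


print(fits_monthly_limit("pro", [1000, 250, 250, 250], 250))  # True
print(fits_monthly_limit("pro", [1000, 1000], 50))            # False
print(fits_monthly_limit("team", [1000, 1000], 1000))         # True
```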

### Do usage bundles replace my plan's included usage?

No. Buying a bundle doesn't change your plan's included usage. Bundle credits apply only after you've exceeded your plan's limits and started using usage credits.
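
That order can be sketched as follows: included usage is spent first, then the bundle balance. For simplicity, the sketch assumes usage, included usage, and bundle balance share one abstract unit, which may not match how your plan's limits are actually measured. The function `split_usage` and the sample numbers are hypothetical.

```python
def split_usage(
    usage: int, included_left: int, bundle_balance: int
) -> tuple[int, int, int]:
    """Hypothetical helper: split usage into (plan, bundle, uncovered) amounts.

    Assumption: all three inputs are measured in the same abstract unit.
    """
    # Included plan usage is consumed first.
    from_plan = min(usage, included_left)
    # The bundle balance covers only what exceeds the plan's limits.
    from_bundle = min(usage - from_plan, bundle_balance)
    # Whatever remains is covered by neither.
    uncovered = usage - from_plan - from_bundle
    return from_plan, from_bundle, uncovered


print(split_usage(30, 100, 50))   # (30, 0, 0): bundle untouched
print(split_usage(120, 100, 50))  # (100, 20, 0): bundle covers the excess
```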