MCP Tunnels

What is it?

Securely connect Claude to MCP servers running in your private network without opening inbound ports or exposing services to the internet. MCP Tunnels is currently in private beta and relies on Cloudflare’s Tunnel service.

How it works

MCP Tunnels creates a connection between Claude and your internal MCP servers that is encrypted in transit and protected by multiple security layers.

When Claude needs to reach an MCP server in your private network, the request travels through a secure tunnel. You deploy two components on your side:

  • cloudflared (Cloudflare's tunnel agent)

  • MCP Gateway (provided by Anthropic)

cloudflared initiates an outbound-only connection to Cloudflare's edge, so you don't need to open any inbound ports in your firewall. The MCP Gateway terminates an inner TLS layer, validates upstream IPs to help prevent server-side request forgery (SSRF), and routes each request to the correct MCP server based on its subdomain.
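
Subdomain routing can be pictured with a minimal sketch: strip the tunnel domain from the requested hostname, then look up the remaining prefix in the route table. This only illustrates the idea and is not the gateway's implementation. The function name is hypothetical, and the domain and upstream URLs are this guide's sample values.

```shell
# Sample tunnel domain; yours is assigned at provisioning time.
TUNNEL_DOMAIN="abcd1234.tunnel.anthropic.com"

# Hypothetical helper: print the upstream URL for a hostname, or fail.
resolve_upstream() {
  # Keep only hostnames under the tunnel domain and extract their prefix.
  case $1 in
    *."$TUNNEL_DOMAIN") prefix=${1%."$TUNNEL_DOMAIN"} ;;
    *) return 1 ;;
  esac

  # Stand-in for the routes map in the gateway config.
  case $prefix in
    docs)   echo "http://docs-mcp.internal:8080" ;;
    search) echo "http://search-mcp.internal:8080" ;;
    *)      return 1 ;;
  esac
}

resolve_upstream "docs.$TUNNEL_DOMAIN"   # prints http://docs-mcp.internal:8080
```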

The connection is secured with three independent layers:

  • Outer mTLS between Anthropic and Cloudflare, with IP validation

  • Inner TLS that encrypts payloads end-to-end from Anthropic's backend to your gateway, designed so Cloudflare doesn't have access to MCP payloads

  • OAuth authentication at the application layer on each MCP server

What you deploy

cloudflared

Cloudflare's tunnel agent. Initiates outbound-only connections, so no inbound ports are needed.

MCP Gateway

Anthropic-provided component that terminates inner TLS, validates IPs, and routes requests to your MCP servers.

Key security properties

  • No inbound ports required. cloudflared initiates outbound connections only, so your firewall stays closed to inbound traffic.

  • End-to-end encryption. Traffic is encrypted in transit from Anthropic's backend to your gateway. Cloudflare cannot read MCP payloads.

  • Defense in depth. Three independent layers protect each request: outer mTLS, inner TLS, and OAuth at the application layer.

  • SSRF protection. The gateway validates upstream IPs to help prevent server-side request forgery attacks.

This guide provides reference deployments via Helm (for Kubernetes) and Docker Compose. You are responsible for adapting them to meet your organization's security requirements.

Shared responsibility

Keeping this system secure is a shared responsibility between Anthropic and your organization.

Anthropic is responsible for:

  • Ensuring only Anthropic can access tunnels

  • Validating your CA certificate before connecting to your gateway

  • Ensuring Claude only sends requests to tunnels owned by your organization

You are responsible for:

  • Following the guidance in this document and any subsequent guidance

  • Securing the tunnel token and TLS private keys

  • Configuring your MCP servers to use OAuth authentication as described in the MCP spec

  • Restricting access to your gateway hosts and MCP servers to appropriate personnel

  • Notifying Anthropic if you suspect the system has been compromised (see Responding to a suspected breach)

⚠️ Credential risk. An attacker who obtains your tunnel token and either of your TLS private keys (CA or server) could impersonate your gateway and read MCP request payloads, including OAuth tokens. Protect these credentials according to your organization's security requirements, including file permissions, encryption at rest, and secrets management.


Prerequisites

  • A deployment target: a Kubernetes cluster (for Helm) or a VM with Docker and Docker Compose.

  • An Anthropic API token for the Tunnels API: generate one from claude.ai → Organization Settings → Connectors → Tunnels API. Setup uses this token to provision the tunnel and register your CA certificate. The gateway does not need it at runtime, so revoke it once you finish setup.

  • Network access: outbound connectivity per the table below.

  • MCP servers: one or more MCP servers in your private network that the gateway can reach.

Network requirements

Component          Destination                                                              Purpose
----------------   ----------------------------------------------------------------------   -------------------
Setup (one-time)   api.anthropic.com:443                                                    Tunnel provisioning
cloudflared        Cloudflare edge, port 7844 TCP/UDP (198.41.192.0/19, 2606:4700:a0::/44)  Tunnel connection
MCP Gateway        Your MCP servers                                                         Upstream traffic

See Cloudflare's tunnel firewall documentation for the authoritative IP list. Helm users can enforce these egress restrictions by setting networkPolicy.enabled: true in the chart values.
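
To catch firewall problems before installing, you can probe each destination from the deployment host. This is a rough sketch that assumes bash and the timeout utility are available. The function names are hypothetical, region1.v2.argotunnel.com is assumed to be a current Cloudflare edge hostname (confirm it against Cloudflare's documentation), and docs-mcp.internal:8080 stands in for your own MCP server.

```shell
# Hypothetical helper: try to open a TCP connection within 5 seconds.
check_tcp() {
  if timeout 5 bash -c 'exec 3<>"/dev/tcp/$1/$2"' _ "$1" "$2" 2>/dev/null; then
    echo "ok $1:$2"
  else
    echo "fail $1:$2"
    return 1
  fi
}

# Probe every destination and return non-zero if any probe failed.
preflight() {
  rc=0
  check_tcp api.anthropic.com 443 || rc=1
  check_tcp region1.v2.argotunnel.com 7844 || rc=1   # assumed edge hostname
  check_tcp docs-mcp.internal 8080 || rc=1           # replace with your server
  return "$rc"
}

# Usage: preflight
```

This covers TCP only. A passing run says nothing about UDP on port 7844, so verify that rule in your firewall configuration.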


Choose your deployment method

MCP Tunnels can be deployed via Helm (Kubernetes) or Docker Compose. Choose the method that fits your infrastructure.

⎈ Helm / Kubernetes

Recommended for most customers. Automates tunnel provisioning and certificate renewal. Stores credentials as Secrets.

🐳 Docker Compose

For single-host or VM deployments.


Helm / Kubernetes deployment

1. Fetch the chart values

Download the default values file. It includes comments explaining each field.

Shell

helm show values \
  oci://us-docker.pkg.dev/anthropic-public-registry/charts/mcp-tunnel \
  --version 0.1.0 > values.yaml

2. Configure your routes

Edit values.yaml and add at least one route under gateway.config.routes. Each route maps a subdomain prefix to an upstream MCP server URL.
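
As a sketch of the expected shape, the snippet here writes two routes to a scratch file that you can copy into values.yaml. It assumes the map uses the same prefix-to-URL form as the gateway config file. The file name is hypothetical and the URLs are sample values.

```shell
# Hypothetical scratch file; copy the routes into values.yaml.
cat > routes.example.yaml <<'EOF'
gateway:
  config:
    routes:
      # Reachable as docs.<tunnel-domain>
      docs: http://docs-mcp.internal:8080
      # Reachable as search.<tunnel-domain>
      search: http://search-mcp.internal:8080
EOF
```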

3. Review the rendered manifests

Render the chart with a placeholder token to inspect the Kubernetes resources before installing. The chart requires api.token to render, but helm template does not call the API.

Shell

helm template mcp-tunnel \
  oci://us-docker.pkg.dev/anthropic-public-registry/charts/mcp-tunnel \
  --version 0.1.0 \
  -n mcp-tunnel \
  -f values.yaml \
  --set api.token=placeholder > rendered.yaml

Review rendered.yaml according to your organization's practices for vetting third-party manifests.
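
Two quick summaries can help focus that review: which resource kinds the chart creates, and which images are not pinned by digest. This is a text-matching sketch with hypothetical function names. It assumes block-style YAML and does not replace a full review.

```shell
# Hypothetical helper: list each top-level resource kind once.
list_kinds() {
  awk '/^kind:/ { print $2 }' "$1" | sort -u
}

# Hypothetical helper: print image lines that lack a SHA256 digest.
unpinned_images() {
  grep -E '^[[:space:]]*(- )?image:' "$1" | grep -v '@sha256:' || true
}

# Usage:
#   list_kinds rendered.yaml
#   unpinned_images rendered.yaml
```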

4. Install the chart

Store your API token in an environment variable, then install. A dedicated namespace is recommended for isolation.

Shell

# Paste your API token (input is hidden)
read -rs API_TOKEN && export API_TOKEN

helm install mcp-tunnel \
  oci://us-docker.pkg.dev/anthropic-public-registry/charts/mcp-tunnel \
  --version 0.1.0 \
  --namespace mcp-tunnel --create-namespace \
  -f values.yaml \
  --set api.token="$API_TOKEN"

⚠️ Important: Revoke the API token once install completes. Passing the token via --set keeps it out of your values file, but Helm still records it in the release history (sh.helm.release.v1.* Secrets). Kubernetes Secrets are not encrypted at rest by default, so the token remains recoverable from the cluster until you revoke it.
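
One way to confirm the revocation took effect is to replay the old token against the list-tunnels endpoint. This sketch assumes the API rejects a revoked token with HTTP 401 or 403, which you should confirm in your environment. The function name is hypothetical.

```shell
# Hypothetical helper: succeed only if the API rejects $API_TOKEN.
token_is_revoked() {
  code=$(curl -s -o /dev/null -w '%{http_code}' \
    https://api.anthropic.com/v1/tunnels \
    -H "Authorization: Bearer $API_TOKEN" \
    -H "anthropic-version: 2023-06-01" \
    -H "anthropic-beta: mcp-tunnels-2026-02-24")
  # Assumption: revoked tokens yield 401 or 403.
  [ "$code" = "401" ] || [ "$code" = "403" ]
}

# Usage: token_is_revoked && unset API_TOKEN
```

A network failure produces status 000, so the check fails rather than reporting a false revocation.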

5. Retrieve your tunnel domain

The setup Job writes the tunnel domain to a Secret. You'll need this to configure MCP servers in Claude.

Shell

kubectl get secret mcp-tunnel -n mcp-tunnel \
  -o jsonpath='{.data.tunnel-domain}' | base64 -d

Once the tunnel is up and running, connect to Claude.

Optional: Enable NetworkPolicy

Set networkPolicy.enabled: true in your values file to restrict the tunnel pod's egress at the network level. Configure networkPolicy.mcpServers with pod label selectors or CIDR ranges for your upstream MCP servers; see the values file for an example. The policy already includes egress rules that let cloudflared reach Cloudflare's edge. Your cluster's CNI must support NetworkPolicy.
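
After changing these values, it can help to re-run the helm template command from step 3 and read only the resulting policy. The sketch here filters a multi-document manifest by kind. The function name is hypothetical, and it assumes documents are separated by --- lines, as in helm template output.

```shell
# Hypothetical helper: print only documents of the given kind from stdin.
show_kind() {
  awk -v want="$1" '
    # Print the buffered document if it matched, then reset the buffer.
    function emit() { if (hit) printf "---\n%s", doc; doc = ""; hit = 0 }
    /^---/ { emit(); next }
    { doc = doc $0 "\n" }
    /^kind:/ && $2 == want { hit = 1 }
    END { emit() }
  '
}

# Usage: show_kind NetworkPolicy < rendered.yaml
```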

Optional: Gateway configuration

Fields under gateway.config.* are passed through to the gateway's config file. See Appendix: Gateway configuration for the full list. Common adjustments include upstream.allowed_ips, log_level, and upstream.tls for https:// routes. To mount additional files the config references (such as a CA bundle for upstream.tls.ca_file), use gateway.extraVolumes and gateway.extraVolumeMounts.
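
For example, trusting a private CA for https:// routes might look like the following sketch. It assumes extraVolumes and extraVolumeMounts accept standard Kubernetes volume and volumeMount entries. The ConfigMap name, mount path, function name, and scratch file are all hypothetical.

```shell
# Hypothetical helper: store a CA bundle in a ConfigMap named upstream-ca.
create_upstream_ca() {
  kubectl create configmap upstream-ca -n mcp-tunnel --from-file=ca.crt="$1"
}

# Hypothetical scratch file; copy these keys into values.yaml.
cat > upstream-ca.example.yaml <<'EOF'
gateway:
  config:
    upstream:
      tls:
        ca_file: /etc/upstream-ca/ca.crt
  # Assumption: standard Kubernetes volume syntax.
  extraVolumes:
    - name: upstream-ca
      configMap:
        name: upstream-ca
  extraVolumeMounts:
    - name: upstream-ca
      mountPath: /etc/upstream-ca
      readOnly: true
EOF

# Usage: create_upstream_ca ./internal-ca.crt
```

The ca_file value is the mount path joined with the ConfigMap key, so the two must change together.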

Upgrades

Always specify --version on helm upgrade. Without it, Helm pulls the latest chart version from the registry, which may not be what you reviewed.

For config changes (routes, replicas, NetworkPolicy, etc.), no API token is needed. The setup Job is skipped on upgrades unless you pass api.token:

Shell

helm upgrade mcp-tunnel \
  oci://us-docker.pkg.dev/anthropic-public-registry/charts/mcp-tunnel \
  --version 0.1.0 \
  -n mcp-tunnel \
  -f values.yaml

For tunnel token rotation, increment tunnel.tokenVersion in your values file, generate a fresh API token, and upgrade:

Shell

# Paste your API token (input is hidden)
read -rs API_TOKEN && export API_TOKEN

helm upgrade mcp-tunnel \
  oci://us-docker.pkg.dev/anthropic-public-registry/charts/mcp-tunnel \
  --version 0.1.0 \
  -n mcp-tunnel \
  -f values.yaml \
  --set api.token="$API_TOKEN"

Revoke the API token once the upgrade completes.

Maintain a complete values file rather than relying on --reuse-values. Helm deep-merges map fields, so with --reuse-values a route you delete from your file silently stays in the release.
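
A toy model shows why a merge cannot express a deletion. This sketch stands in for Helm's merge logic using key=value lines for the routes map alone, and the function name is hypothetical.

```shell
# Hypothetical model of a map merge: keys in $2 override keys in $1,
# and keys present only in $1 are kept.
merge_routes() {
  printf '%s\n%s\n' "$1" "$2" | awk -F= '
    NF { key = $1; sub(/^[^=]*=/, ""); merged[key] = $0 }
    END { for (k in merged) print k "=" merged[k] }
  ' | sort
}

previous="docs=http://docs-mcp.internal:8080
search=http://search-mcp.internal:8080"
updated="docs=http://docs-mcp.internal:8080"   # search was deleted

# Both routes are printed: search survives the merge.
merge_routes "$previous" "$updated"
```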

Using helm template with kubectl or kustomize

If you prefer to render manifests and apply them yourself (via kubectl apply or kustomize overlays), use external mode (setup.enabled: false). Provision the tunnel separately (see Appendix: Tunnels API) and supply the credentials as pre-created Secrets referenced by external.tunnelTokenSecretName and external.serverCertSecretName. If you issue your own certificates rather than using the setup binary, see Appendix: Certificate requirements.
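
A minimal sketch of external mode follows. The Secret names, function name, and scratch file are hypothetical. The token Secret must contain the key tunnel-token, and the certificate Secret must contain the keys tls.crt and tls.key.

```shell
# Hypothetical helper: create both Secrets from files in directory $1.
create_external_secrets() {
  # The token Secret must contain the key "tunnel-token".
  kubectl create secret generic mcp-tunnel-token -n mcp-tunnel \
    --from-file=tunnel-token="$1/tunnel-token" &&
  # The certificate Secret must contain the keys tls.crt and tls.key.
  kubectl create secret generic mcp-tunnel-cert -n mcp-tunnel \
    --from-file=tls.crt="$1/tls.crt" --from-file=tls.key="$1/tls.key"
}

# Hypothetical scratch file; copy these keys into values.yaml.
cat > external.example.yaml <<'EOF'
setup:
  enabled: false
external:
  tunnelTokenSecretName: mcp-tunnel-token
  serverCertSecretName: mcp-tunnel-cert
EOF

# Usage: create_external_secrets ./credentials
```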

Docker Compose deployment

1. Prepare the deployment directory

Shell

mkdir -p mcp-gateway/{config,tunnel-data}
cd mcp-gateway
sudo chown 65532:65532 tunnel-data

The chown lets the container (which runs as UID 65532) write to the bind-mounted directory.

2. Create docker-compose.yaml

YAML

services:
  # One-time provisioning. Run with: docker compose run --rm setup
  setup:
    image: us-docker.pkg.dev/anthropic-public-registry/images/mcp-gateway@sha256:62ddf0897778c80997ca789189a8a0bd63df241659d661ff9d5b0e06b5ee1dcd
    entrypoint: ["/setup"]
    command:
      - init
      - --api-url=https://api.anthropic.com
      - --output=dir:/data
      - --token-version=1
    environment:
      - API_TOKEN
    volumes:
      - ./tunnel-data:/data
    user: "65532:65532"
    read_only: true
    security_opt:
      - no-new-privileges:true
    cap_drop:
      - ALL
    profiles: ["setup"]

  cloudflared:
    # Verify digest at https://hub.docker.com/r/cloudflare/cloudflared/tags
    image: cloudflare/cloudflared@sha256:6b599ca3e974349ead3286d178da61d291961182ec3fe9c505e1dd02c8ac31b0
    command: tunnel --no-autoupdate --config /etc/cloudflared/config.yaml run
    environment:
      - TUNNEL_TOKEN
    volumes:
      - ./config/cloudflared-config.yaml:/etc/cloudflared/config.yaml:ro
    restart: unless-stopped
    user: "65532:65532"
    read_only: true
    security_opt:
      - no-new-privileges:true
    cap_drop:
      - ALL
    stop_grace_period: 30s
    logging:
      options:
        max-size: "10m"
        max-file: "3"

  mcp-gateway:
    image: us-docker.pkg.dev/anthropic-public-registry/images/mcp-gateway@sha256:62ddf0897778c80997ca789189a8a0bd63df241659d661ff9d5b0e06b5ee1dcd
    volumes:
      - ./config/mcp-gateway.yaml:/etc/mcp-gateway/config.yaml:ro
      - ./tunnel-data:/data:ro
    restart: unless-stopped
    user: "65532:65532"
    read_only: true
    security_opt:
      - no-new-privileges:true
    cap_drop:
      - ALL
    # Should match shutdown_timeout in mcp-gateway config
    stop_grace_period: 30s
    logging:
      options:
        max-size: "10m"
        max-file: "3"

Every service runs as a non-root user (UID 65532) with a read-only filesystem, no privilege escalation, all Linux capabilities dropped, and an image pinned by SHA256 digest.

3. Provision the tunnel

Shell

# Paste your API token (input is hidden)
read -rs API_TOKEN && export API_TOKEN

docker compose run --rm setup

The setup command creates a tunnel via the Tunnels API, generates a CA and server certificate, registers the CA with Anthropic, and writes all outputs to ./tunnel-data/.

Retrieve your tunnel domain for the next step:

Shell

sudo cat tunnel-data/tunnel-domain

⚠️ Important: Revoke the API token before proceeding.

4. Configure the gateway

Create config/mcp-gateway.yaml:

YAML

listen_addr: ":8080"
log_level: info
shutdown_timeout: 30s

# Your tunnel domain from Step 3
tunnel_domain: abcd1234.tunnel.anthropic.com

tls:
  cert_file: /data/tls.crt
  key_file: /data/tls.key

routes:
  # Replace with your actual MCP servers.
  # With tunnel_domain set, keys are subdomain prefixes.
  docs: http://docs-mcp.internal:8080
  search: http://search-mcp.internal:8080

upstream:
  allowed_ips:
    - 10.0.0.0/8

See Appendix: Gateway configuration for all available fields.

Create config/cloudflared-config.yaml:

YAML

ingress:
  - service: http://mcp-gateway:8080

5. Deploy

Shell

export TUNNEL_TOKEN=$(sudo cat tunnel-data/tunnel-token)
docker compose up -d
docker compose logs -f

Directory structure:

mcp-gateway/
├── docker-compose.yaml
├── config/
│   ├── cloudflared-config.yaml
│   └── mcp-gateway.yaml
└── tunnel-data/
    ├── tunnel-id
    ├── tunnel-domain
    ├── tunnel-token
    ├── token-version
    ├── ca.crt
    ├── ca.key
    ├── tls.crt
    └── tls.key

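Consider moving the CA private key (ca.key) and tunnel token (tunnel-token) to secure storage. Certificate renewal signs with the stored CA, so restore ca.key to tunnel-data/ before you renew.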

For multi-VM deployments: copy the mcp-gateway/ directory to each host. The same tunnel token and certificates work across all replicas.
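
One possible refinement is to leave the CA private key out of the copy, so fewer hosts hold it. This sketch assumes replicas only serve traffic (the gateway config references tls.crt and tls.key, not ca.key) and that renewal runs on a single host. It assumes GNU tar, and the function and archive names are hypothetical.

```shell
# Hypothetical helper: run from the parent of mcp-gateway/.
bundle_replica() (
  # The archive holds the tunnel token and tls.key, so keep it owner-only.
  umask 077
  # Record numeric IDs so UID 65532 ownership survives extraction as root.
  sudo tar --numeric-owner \
    --exclude='mcp-gateway/tunnel-data/ca.key' \
    -czf - mcp-gateway > "$1"
)

# Usage:
#   bundle_replica replica.tgz
#   On each replica: sudo tar --numeric-owner -xpzf replica.tgz
```

With this layout, copy the renewed tls.crt and tls.key to every replica after each renewal.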

Once the tunnel is up and running, connect to Claude.

Certificate renewal (Compose)

The server certificate is valid for 90 days. Renew it before it expires:

Shell

docker compose run --rm setup renew-cert --output=dir:/data

The gateway polls the certificate file every 30 seconds and reloads it automatically when it changes. See Appendix: Setup CLI reference for flags that make this command safe to run on a schedule.
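
To alert on an approaching expiry independently of the renewal command, a small OpenSSL check may be enough. The function name and the 14-day threshold in the usage line are assumptions.

```shell
# Hypothetical helper: read a PEM certificate on stdin and succeed if it
# expires within $1 days. Unparseable input also counts as needing renewal.
needs_renewal() {
  ! openssl x509 -noout -checkend "$(( $1 * 86400 ))" >/dev/null 2>&1
}

# Usage (14 days is an arbitrary example threshold):
#   sudo cat tunnel-data/tls.crt | needs_renewal 14 && echo "renew soon"
```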

Tunnel token rotation (Compose)

Edit docker-compose.yaml to increment --token-version, re-run setup with a fresh API token, then recreate cloudflared with the new tunnel token:

Shell

# Paste your API token (input is hidden)
read -rs API_TOKEN && export API_TOKEN

docker compose run --rm setup

export TUNNEL_TOKEN=$(sudo cat tunnel-data/tunnel-token)
docker compose up -d cloudflared

Revoke the API token once rotation completes.
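
If you script rotations, the version bump can be automated. This sketch assumes --token-version appears once in the file and holds a plain integer without leading zeros, as in the sample. The function name is hypothetical.

```shell
# Hypothetical helper: increment --token-version in $1 and print the new value.
bump_token_version() {
  current=$(sed -n 's/.*--token-version=\([0-9][0-9]*\).*/\1/p' "$1" | head -n 1)
  [ -n "$current" ] || return 1   # no numeric version found
  next=$((current + 1))
  # Edit in place, keeping the previous file as $1.bak.
  sed -i.bak "s/--token-version=$current/--token-version=$next/" "$1"
  echo "$next"
}

# Usage: bump_token_version docker-compose.yaml
```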


Connect to Claude

Once the tunnel is running, register your MCP servers in Claude so they're available to users.

1. Add MCP servers

An organization admin navigates to Organization Settings → Connectors → Add → Custom → Web in claude.ai.

Enter each MCP server using its tunnel hostname, for example docs.abcd1234.tunnel.anthropic.com. The subdomain prefix (docs) matches the route key in your gateway config.
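
To list every hostname you need to register, you can join each route key with the tunnel domain. This sketch assumes a Compose-style config/mcp-gateway.yaml with unquoted, block-style keys like the sample in this guide, and the function name is hypothetical.

```shell
# Hypothetical helper: print <route-key>.<tunnel_domain> for each route in $1.
list_hostnames() {
  awk '
    /^tunnel_domain:/ { domain = $2 }
    /^routes:/        { in_routes = 1; next }
    /^[^ \t#]/        { in_routes = 0 }   # next top-level key ends the map
    in_routes && /^[ \t]+[^ \t#]/ {
      key = $1; sub(/:$/, "", key); keys[++n] = key
    }
    END { for (i = 1; i <= n; i++) print keys[i] "." domain }
  ' "$1"
}

# Usage: list_hostnames config/mcp-gateway.yaml
```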

2. Users connect

Individual users navigate to Settings → Connectors and click Connect for each MCP server they want to use.

Adding more servers later? Add a new route to your config, apply the change (helm upgrade or docker compose restart mcp-gateway), and register the new hostname in Claude. No certificate or cloudflared changes are needed, because the wildcard certificate covers all route subdomains.

Security best practices

  1. Require OAuth on your MCP servers. The tunnel and TLS layers protect the transport, but if those are ever compromised, OAuth at the application layer still prevents unauthorized tool invocation. Configure each MCP server to require OAuth authentication as described in the MCP spec.

  2. Enable SSO for your claude.ai organization. Tunnel tokens are generated from the claude.ai Console. With SSO enforced, your identity provider's session controls govern admin sessions.

  3. Restrict allowed_ips. Use the smallest CIDR ranges that cover your MCP servers.

  4. Monitor logs. Set up alerting on warnings, errors, and unusual patterns.

  5. Rotate credentials. Rotate certificates on a regular schedule, or immediately if compromise is suspected.

  6. Keep images updated. Apply gateway updates promptly. Pin images by SHA256 digest.

  7. Limit network access. The gateway and cloudflared should have only the required network access.

  8. Limit MCP server scope. MCP servers should only expose necessary functionality.

  9. Protect credentials at rest. Apply appropriate file permissions, encryption at rest, and secrets management to the tunnel-data/ directory (Compose) or the credentials Secret (Helm).
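
For the file-permission part of item 9, a periodic audit can flag secrets that other users can access. This sketch assumes GNU find and an owner-only policy for the keys and tunnel token, which you should adapt to your own requirements. The function name is hypothetical.

```shell
# Hypothetical helper: list keys and tokens with any group or other permission bit.
exposed_secrets() {
  sudo find "$1" -type f \( -name '*.key' -o -name tunnel-token \) -perm /077
}

# Usage (no output means nothing is exposed):
#   exposed_secrets tunnel-data
```

Mode 0600 with owner 65532 still lets the containers read these files, because they run as that UID.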

Responding to a suspected breach

If you suspect that your tunnel credentials, TLS keys, or any other part of the system has been compromised:

  1. Stop the deployment immediately (helm uninstall or docker compose down --timeout 0).

  2. Remove the MCP servers from Claude (Organization Settings → Connectors).

  3. Archive the tunnel via the API (see Teardown, step 3).

  4. Contact Anthropic so they can investigate.

  5. Rotate credentials: provision a fresh tunnel and rotate OAuth tokens on your MCP servers.

  6. Review logs before restoring service.
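
For Compose, steps 1 and 3 can be scripted ahead of time. This sketch adds one assumption of its own: it stops the containers and saves their logs before removing them, because docker compose down deletes the containers whose logs step 6 needs. The function and log file names are hypothetical, and API_TOKEN must hold a fresh API token.

```shell
# Hypothetical helper: run from the mcp-gateway/ directory.
contain_breach() {
  # Cut traffic first, without a grace period.
  docker compose stop --timeout 0
  # Save logs while the stopped containers still exist.
  docker compose logs --no-color > incident-logs.txt
  docker compose down --timeout 0

  tunnel_id=$(sudo cat tunnel-data/tunnel-id) || return 1
  # -f makes curl return non-zero on an HTTP error response.
  curl -fsS -X POST "https://api.anthropic.com/v1/tunnels/${tunnel_id}/archive" \
    -H "Authorization: Bearer $API_TOKEN" \
    -H "anthropic-version: 2023-06-01" \
    -H "anthropic-beta: mcp-tunnels-2026-02-24"
}

# Usage: contain_breach
```

The remaining steps are manual, and the API token should be revoked afterward.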


Troubleshooting

IP validation failures

"IP validation failed" in gateway logs means the upstream resolved to an IP outside allowed_ips. Check the resolved IP:

Shell

dig +short docs-mcp.internal

If the IP is legitimate, update allowed_ips in your gateway config to include the correct CIDR range.
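
To test a resolved address against a candidate range before editing the config, a small IPv4 membership check can help. This is an illustrative sketch with hypothetical function names, not the gateway's validator, and it assumes well-formed IPv4 input and 64-bit shell arithmetic.

```shell
# Hypothetical helper: convert a dotted IPv4 address to an integer.
ip_to_int() {
  IFS=. read -r a b c d <<EOF
$1
EOF
  echo $(( (a << 24) | (b << 16) | (c << 8) | d ))
}

# Hypothetical helper: succeed if address $1 is inside CIDR range $2.
ip_in_cidr() {
  bits=${2#*/}
  mask=$(( (0xFFFFFFFF << (32 - bits)) & 0xFFFFFFFF ))
  # Compare the network portions of the address and the range.
  [ $(( $(ip_to_int "$1") & mask )) -eq $(( $(ip_to_int "${2%/*}") & mask )) ]
}

ip_in_cidr 10.1.2.3 10.0.0.0/8 && echo "allowed"      # prints allowed
ip_in_cidr 172.18.0.5 10.0.0.0/8 || echo "rejected"   # prints rejected
```

Run the DNS lookup from the gateway's network, since a different resolver may return a different address.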

Tunnel not connecting

Check cloudflared logs for errors. Common causes:

  • Invalid tunnel token

  • Firewall blocking outbound port 7844 TCP/UDP to Cloudflare edge

Verify outbound connectivity to Cloudflare's IP ranges: 198.41.192.0/19 and 2606:4700:a0::/44.

UDP buffer size warnings

cloudflared may log "failed to sufficiently increase receive buffer size". This is a QUIC transport tuning issue. See the quic-go UDP buffer documentation for how to raise the limits.
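
On a Linux host, the adjustment typically means raising the kernel's maximum socket buffer sizes. In this sketch the function name and file name are hypothetical, and 7500000 bytes is an assumed value to check against the current quic-go guidance.

```shell
# Hypothetical helper: print sysctl settings for a maximum buffer size in bytes.
quic_buffer_settings() {
  printf 'net.core.rmem_max = %s\nnet.core.wmem_max = %s\n' "$1" "$1"
}

# Usage on the host running cloudflared (7500000 is an assumed value):
#   quic_buffer_settings 7500000 | sudo tee /etc/sysctl.d/99-quic-buffers.conf
#   sudo sysctl --system
```

Restart cloudflared afterward so its sockets can request the larger buffers.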

Certificate errors

If the TLS handshake fails, check that:

  • The server certificate hasn't expired (90-day validity)

  • The certificate's SAN matches *.<tunnel-domain>

  • The CA certificate is registered with Anthropic via the API

  • For Compose, certificate files are readable by UID 65532
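
The expiry and SAN checks can be run locally with OpenSSL, along with a check that the certificate chains to your local CA. This sketch assumes the Compose file layout and a user that can read the directory. The function name is hypothetical, and it cannot tell whether the CA is registered with Anthropic.

```shell
# Hypothetical helper: check $1/tls.crt against $1/ca.crt and tunnel domain $2.
check_server_cert() {
  rc=0
  openssl x509 -in "$1/tls.crt" -noout -checkend 0 >/dev/null ||
    { echo "expired or unreadable"; rc=1; }

  # Split the SAN list into one entry per line and require an exact match.
  openssl x509 -in "$1/tls.crt" -noout -text | tr ',' '\n' | sed 's/^ *//' |
    grep -qxF "DNS:*.$2" ||
    { echo "SAN does not include *.$2"; rc=1; }

  openssl verify -CAfile "$1/ca.crt" "$1/tls.crt" >/dev/null 2>&1 ||
    { echo "chain verification failed"; rc=1; }
  return "$rc"
}

# Usage: check_server_cert tunnel-data abcd1234.tunnel.anthropic.com
```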

Routing OAuth through the tunnel (auth server behind IP allowlist)

Problem: Your auth server sits behind a source IP allowlist. Claude's backend needs to reach it for OAuth discovery, client registration, and token exchange, but you'd rather not add Anthropic's egress IP ranges to the allowlist.

Solution: Use a split-endpoint configuration. Route the backend-to-backend OAuth calls through the tunnel, and keep the browser-facing /authorize endpoint on your existing allowlisted hostname. This works because Claude reads authorization_endpoint from your discovery metadata and redirects the user's browser there. Claude's backend doesn't need to reach that URL itself.

Step 1: Add a gateway route for your auth server

YAML (mcp-gateway.yaml)

routes:
  mcp: http://your-mcp-server:8080
  auth: http://your-auth-server:8080

Step 2: Serve split-endpoint discovery metadata

Your auth server's /.well-known/oauth-authorization-server must return:

JSON

{
  "issuer": "https://auth.<tunnel-id>.tunnel.anthropic.com",
  "authorization_endpoint": "https://<your-allowlisted-host>/authorize",
  "token_endpoint": "https://auth.<tunnel-id>.tunnel.anthropic.com/token",
  "registration_endpoint": "https://auth.<tunnel-id>.tunnel.anthropic.com/register",
  "code_challenge_methods_supported": ["S256"]
}

Only authorization_endpoint points at your existing hostname. Everything else uses the tunnel URL.

Step 3: Point your MCP server at the tunnel issuer

Your MCP server's /.well-known/oauth-protected-resource must return:

JSON

{
  "resource": "https://mcp.<tunnel-id>.tunnel.anthropic.com",
  "authorization_servers": [
    "https://auth.<tunnel-id>.tunnel.anthropic.com"
  ]
}
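
Because only Anthropic can access the tunnel, verify the split from inside your network by fetching the step 2 metadata directly from the auth server. This sketch assumes jq is installed and the route key is auth. The function name and the login.example.com host in the usage line are hypothetical.

```shell
# Hypothetical helper: read authorization server metadata on stdin.
# $1 = tunnel domain, $2 = allowlisted browser-facing host.
check_split_metadata() {
  # -e makes jq exit non-zero when the result is false.
  jq -e --arg base "https://auth.$1" --arg browser "https://$2/" '
    .issuer == $base
    and (.token_endpoint | startswith($base + "/"))
    and (.registration_endpoint | startswith($base + "/"))
    and (.authorization_endpoint | startswith($browser))
    and (.code_challenge_methods_supported | index("S256") != null)
  ' >/dev/null
}

# Usage:
#   curl -fsS http://your-auth-server:8080/.well-known/oauth-authorization-server |
#     check_split_metadata abcd1234.tunnel.anthropic.com login.example.com
```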


Teardown

Follow these steps to decommission a tunnel you no longer need.

1. Get the tunnel ID

Helm

TUNNEL_ID=$(kubectl get secret mcp-tunnel -n mcp-tunnel \
  -o jsonpath='{.data.tunnel-id}' | base64 -d)

Compose

TUNNEL_ID=$(sudo cat tunnel-data/tunnel-id)

2. Stop the deployment

Helm: helm uninstall mcp-tunnel -n mcp-tunnel (note: the credentials Secret was created by the setup Job, not Helm, so it survives uninstall)
Compose: docker compose down

3. Archive the tunnel

Generate a fresh API token first and revoke it when finished.

Shell

# Paste your API token (input is hidden)
read -rs API_TOKEN && export API_TOKEN

curl -X POST "https://api.anthropic.com/v1/tunnels/${TUNNEL_ID}/archive" \
  -H "Authorization: Bearer $API_TOKEN" \
  -H "anthropic-version: 2023-06-01" \
  -H "anthropic-beta: mcp-tunnels-2026-02-24"

4. Remove stored credentials

Helm: kubectl delete secret mcp-tunnel -n mcp-tunnel
Compose: sudo rm -rf tunnel-data

Getting help

Contact your Anthropic account team for assistance.


Appendix: Gateway configuration

The gateway reads its configuration from a YAML file. In Docker Compose, you write this file directly as config/mcp-gateway.yaml. In Helm, set these fields under gateway.config.* in your values file; the chart manages listen_addr, tls, and tunnel_domain for you.

Field                             Description                                                 Default
-------------------------------   ---------------------------------------------------------   -----------------------
listen_addr                       Address and port to listen on                               Required
log_level                         Logging verbosity: debug, info, warn, error                 info
shutdown_timeout                  Wait time for in-flight requests during graceful shutdown   30s
tunnel_domain                     Base domain for prefix route resolution                     None
tls.cert_file                     Path to TLS certificate                                     Required
tls.key_file                      Path to TLS private key                                     Required
routes                            Hostname (or prefix) to upstream URL mapping                Required
upstream.allowed_ips              CIDR ranges the gateway may connect to                      RFC 1918 private ranges
upstream.disable_ip_validation    Disable IP validation entirely                              false
upstream.tls.ca_file              CA bundle for validating upstream TLS                       None
upstream.tls.include_system_cas   Trust the system CA bundle for upstream TLS                 false

For https:// routes, set at least one of upstream.tls.ca_file or upstream.tls.include_system_cas.
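
That rule can be checked before a restart with a rough lint. This sketch uses text matching rather than a YAML parser, so it assumes block-style keys with one value per line. The function name is hypothetical.

```shell
# Hypothetical helper: fail if $1 has an https:// route but no upstream trust setting.
check_upstream_tls() {
  # No indented key with an https:// value means there is nothing to check.
  grep -Eq '^[[:space:]]+[^#[:space:]]+:[[:space:]]+"?https://' "$1" || return 0
  # Otherwise require a non-empty ca_file or include_system_cas: true.
  grep -Eq '^[[:space:]]+(ca_file:[[:space:]]+[^[:space:]]|include_system_cas:[[:space:]]+true)' "$1"
}

# Usage: check_upstream_tls config/mcp-gateway.yaml || echo "set upstream.tls"
```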


Appendix: Tunnels API

For custom provisioning workflows, you can call the Tunnels API directly. All requests require these headers:

Shell

-H "Authorization: Bearer $API_TOKEN"
-H "anthropic-version: 2023-06-01"
-H "anthropic-beta: mcp-tunnels-2026-02-24"

Create a tunnel:

curl -X POST https://api.anthropic.com/v1/tunnels \
  -H "Authorization: Bearer $API_TOKEN" \
  -H "anthropic-version: 2023-06-01" \
  -H "anthropic-beta: mcp-tunnels-2026-02-24" \
  -H "Content-Type: application/json" \
  -d '{}'

List tunnels:

curl https://api.anthropic.com/v1/tunnels \
  -H "Authorization: Bearer $API_TOKEN" \
  -H "anthropic-version: 2023-06-01" \
  -H "anthropic-beta: mcp-tunnels-2026-02-24"

Register a CA certificate:

curl -X POST "https://api.anthropic.com/v1/tunnels/${TUNNEL_ID}/certificates" \
  -H "Authorization: Bearer $API_TOKEN" \
  -H "anthropic-version: 2023-06-01" \
  -H "anthropic-beta: mcp-tunnels-2026-02-24" \
  -H "Content-Type: application/json" \
  -d "{\"ca_certificate_pem\": $(jq -Rs . < ca.crt)}"

See Appendix: Certificate requirements for what the CA and server certificates must contain.

List CA certificates:

curl "https://api.anthropic.com/v1/tunnels/${TUNNEL_ID}/certificates" \
  -H "Authorization: Bearer $API_TOKEN" \
  -H "anthropic-version: 2023-06-01" \
  -H "anthropic-beta: mcp-tunnels-2026-02-24"

Revoke a CA certificate:

curl -X POST "https://api.anthropic.com/v1/tunnels/${TUNNEL_ID}/certificates/${CERT_ID}/revoke" \
  -H "Authorization: Bearer $API_TOKEN" \
  -H "anthropic-version: 2023-06-01" \
  -H "anthropic-beta: mcp-tunnels-2026-02-24"

Reveal the tunnel token:

curl -X POST "https://api.anthropic.com/v1/tunnels/${TUNNEL_ID}/reveal_token" \
  -H "Authorization: Bearer $API_TOKEN" \
  -H "anthropic-version: 2023-06-01" \
  -H "anthropic-beta: mcp-tunnels-2026-02-24"

Rotate the tunnel token:

curl -X POST "https://api.anthropic.com/v1/tunnels/${TUNNEL_ID}/rotate_token" \
  -H "Authorization: Bearer $API_TOKEN" \
  -H "anthropic-version: 2023-06-01" \
  -H "anthropic-beta: mcp-tunnels-2026-02-24"

Archive a tunnel:

curl -X POST "https://api.anthropic.com/v1/tunnels/${TUNNEL_ID}/archive" \
  -H "Authorization: Bearer $API_TOKEN" \
  -H "anthropic-version: 2023-06-01" \
  -H "anthropic-beta: mcp-tunnels-2026-02-24"
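
Since every call shares the same base URL and headers, a provisioning script might wrap them once. This is a minimal sketch with a hypothetical function name; the endpoints in the usage lines are the ones listed in this appendix.

```shell
# Hypothetical wrapper: tunnels_api METHOD ENDPOINT [extra curl args...]
# ENDPOINT is relative to /v1/tunnels and may be empty.
tunnels_api() {
  method=$1
  endpoint=$2
  shift 2
  # -f fails on HTTP errors; -sS hides progress but still shows errors.
  curl -fsS -X "$method" "https://api.anthropic.com/v1/tunnels${endpoint}" \
    -H "Authorization: Bearer $API_TOKEN" \
    -H "anthropic-version: 2023-06-01" \
    -H "anthropic-beta: mcp-tunnels-2026-02-24" \
    "$@"
}

# Usage:
#   tunnels_api GET ""
#   tunnels_api POST "" -H "Content-Type: application/json" -d '{}'
#   tunnels_api POST "/${TUNNEL_ID}/rotate_token"
```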


Appendix: Certificate requirements

If you use the setup binary (setup init / setup renew-cert), it generates compliant certificates automatically and you can skip this section. These requirements apply if you issue certificates through your own PKI.

CA certificate: upload via POST /v1/tunnels/{id}/certificates. A tunnel holds at most two active CA certificates at a time, which allows rotation without downtime.

  • PEM-encoded, single certificate, at most 8 KB

  • BasicConstraints extension with CA:TRUE, marked critical

  • SubjectKeyIdentifier extension present

  • KeyUsage includes keyCertSign

  • Within validity period

  • RSA 2048-bit or larger, or ECDSA P-256 or larger; SHA-256 or stronger signature

Server certificate: presented by the gateway during the inner TLS handshake. It is not uploaded to Anthropic.

  • Signed directly by a CA registered on the tunnel

  • AuthorityKeyIdentifier extension present, matching the CA's SubjectKeyIdentifier

  • SAN includes a DNS name matching <route>.<tunnel-domain> (a wildcard *.<tunnel-domain> covers all routes)

  • If an ExtendedKeyUsage extension is present, it includes serverAuth

  • Within validity period

  • RSA 2048-bit or larger, or ECDSA P-256 or larger; SHA-256 or stronger signature

Reference: the setup binary generates an ECDSA P-256 CA (5-year validity) and an RSA 4096-bit server certificate with a wildcard SAN (90-day validity).
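
As a starting point for your own PKI, the following OpenSSL sketch issues a pair with the same key types and validity periods and the extensions listed in this appendix. It is not the setup binary's implementation. The function name, subject names, and keyUsage values beyond keyCertSign are assumptions.

```shell
# Hypothetical helper: issue_certs TUNNEL_DOMAIN OUTPUT_DIR
# The subshell keeps cd, umask, and set -e local to the function.
issue_certs() (
  set -e
  umask 077
  mkdir -p "$2"
  cd "$2"

  cat > openssl.cnf <<EOF
[req]
distinguished_name = dn
[dn]
[ca_ext]
basicConstraints = critical,CA:TRUE
keyUsage = critical,keyCertSign,cRLSign
subjectKeyIdentifier = hash
[server_ext]
basicConstraints = critical,CA:FALSE
keyUsage = critical,digitalSignature,keyEncipherment
extendedKeyUsage = serverAuth
authorityKeyIdentifier = keyid:always
subjectAltName = DNS:*.$1
EOF

  # Self-signed ECDSA P-256 CA, valid for about 5 years.
  openssl ecparam -name prime256v1 -genkey -noout -out ca.key
  openssl req -x509 -new -sha256 -config openssl.cnf -extensions ca_ext \
    -key ca.key -days 1825 -subj "/CN=mcp-tunnel-ca" -out ca.crt

  # RSA 4096-bit server key and signing request.
  openssl req -new -newkey rsa:4096 -nodes -config openssl.cnf \
    -keyout tls.key -subj "/CN=mcp-gateway" -out tls.csr

  # 90-day server certificate signed directly by the CA, with a random serial.
  openssl x509 -req -sha256 -in tls.csr -CA ca.crt -CAkey ca.key \
    -set_serial "0x$(openssl rand -hex 16)" -days 90 \
    -extfile openssl.cnf -extensions server_ext -out tls.crt
)

# Usage: issue_certs abcd1234.tunnel.anthropic.com ./pki
```

The files are created owner-only, so for Compose change the owner of tls.crt and tls.key to UID 65532 before the gateway reads them.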


Appendix: Setup CLI reference

The setup binary runs inside the gateway container via docker compose run --rm setup <subcommand> (Compose) or as a Helm hook and CronJob (Kubernetes).

setup init — creates a tunnel via the Tunnels API, generates a CA and server certificate, registers the CA, and writes all outputs.

Flag              Description                                                           Default
---------------   -------------------------------------------------------------------   ----------------------
--api-url         Anthropic API base URL. Also read from API_URL.                       Required
--api-token       API token with tunnel scope. Also read from API_TOKEN.                Required
--output          Output destination: dir:/path or k8s-secret:NAME                      k8s-secret:mcp-gateway
--cert-duration   Server certificate validity period                                    2160h (90 days)
--token-version   Change-detection string; a new value triggers tunnel token rotation   None

setup renew-cert: issues a new server certificate signed by the stored CA. No API call is required.

Flag              Description                                                             Default
---------------   ---------------------------------------------------------------------   ----------------------
--output          Output destination: dir:/path or k8s-secret:NAME                        k8s-secret:mcp-gateway
--cert-duration   New certificate validity period                                         2160h (90 days)
--renew-before    Skip if the existing certificate has more than this long until expiry   0 (always renew)

Setting --renew-before=720h makes the command a no-op when more than 30 days remain, so it is safe to run on a schedule.
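
For Compose, a daily cron entry is one way to schedule it. This sketch assumes cron is available, the crontab owner can run Docker, and ca.key is present in tunnel-data/. The function name, the 03:00 schedule, and the /opt/mcp-gateway path are hypothetical.

```shell
# Hypothetical helper: print a daily 03:00 crontab entry for deployment dir $1.
# -T disables pseudo-TTY allocation, since cron has no terminal.
renewal_cron_line() {
  echo "0 3 * * * cd $1 && docker compose run --rm -T setup renew-cert --output=dir:/data --renew-before=720h"
}

# Usage: append the entry to the current user's crontab.
#   (crontab -l 2>/dev/null; renewal_cron_line /opt/mcp-gateway) | crontab -
```

Running daily with a 30-day window leaves many retries before expiry if a single run fails.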
