Browse skills, connectors, and plugins in one directory

Our unified directory brings skills, connectors, and plugins together in one place so you can find and install everything that customizes Claude without switching between separate menus. On Team and Enterprise plans, the directory is also where skills and plugins published to your organization appear.


Access the directory

  1. Open Claude or Claude Desktop.

  2. Click "Customize" or "Plugins" in the left sidebar. On the web, you can also go to the Customize page (claude.ai/customize).

  3. Click the tab you want to view: Skills, Connectors, or Plugins.

  4. Open the Discover tab.

Skills

To open the Skills directory, go to Customize > Skills, click the "+" button, then click "Browse skills." Click the "Add" button on any skill to add it to your skills list. Once installed, the skill appears in Customize > Skills and is enabled by default, so Claude can use it automatically when relevant. You can toggle it off at any time; the skill stays in the directory, so you can re-enable it later.

Skills you install from the directory are view-only. You can use them, but you can't edit their contents. If you want to change how a skill works, download a copy, modify it, and upload it as your own.
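
You can modify the copy in any text editor, but if you prefer to script it, here is a minimal sketch of that step. It works on a copy packaged as a ZIP file with the skill folder at the top level and SKILL.md inside that folder, which is the layout you use to upload a skill. The function name, file names, and sample text are hypothetical.

```python
import tempfile
import zipfile
from pathlib import Path, PurePosixPath


def edit_skill_copy(src_zip: Path, dst_zip: Path, old: str, new: str) -> int:
    """Copy src_zip to dst_zip, replacing `old` with `new` in SKILL.md.

    Hypothetical helper. Returns the number of replacements made.
    """
    replacements = 0
    with zipfile.ZipFile(src_zip) as src, zipfile.ZipFile(dst_zip, "w") as dst:
        for item in src.infolist():
            data = src.read(item)
            # Only SKILL.md is edited.
            if PurePosixPath(item.filename).name == "SKILL.md":
                text = data.decode("utf-8")
                replacements += text.count(old)
                data = text.replace(old, new).encode("utf-8")
            # Files other than SKILL.md are written back unchanged.
            dst.writestr(item, data)
    return replacements


if __name__ == "__main__":
    with tempfile.TemporaryDirectory() as tmp:
        # Build a stand-in for a packaged skill (hypothetical name and text).
        original = Path(tmp) / "example-skill.zip"
        with zipfile.ZipFile(original, "w") as z:
            z.writestr("example-skill/SKILL.md", "Reply in a formal tone.")

        mine = Path(tmp) / "my-skill.zip"
        print(edit_skill_copy(original, mine, "formal", "casual"))  # prints 1
```

Writing to a new archive leaves the original untouched, so you can compare the two versions before uploading yours.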

On Team and Enterprise plans, the "Your organization" tab lists skills available to your entire organization. This includes skills that owners have provisioned centrally and skills that colleagues have published to the organization. You can't fully delete these skills from your list. Only an organization owner can remove them from the directory.

Note: Skills and plugins that a colleague shares with you directly don't appear in the directory; they go straight to your skills list. See Use skills in Claude and Use plugins in Claude for details on how shared skills and plugins work.
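
Where a skill shows up depends on how it reached you. The sketch below restates the rules from this section as a small model. It is an illustration only, not a Claude API, and all type and function names are hypothetical.

```python
from enum import Enum, auto


class Source(Enum):
    """Hypothetical labels for how a skill reaches you."""
    GENERAL_DIRECTORY = auto()  # listed in the directory, not specific to your organization
    ORG_PROVISIONED = auto()    # provisioned centrally by an owner
    ORG_PUBLISHED = auto()      # published to the organization by a colleague
    SHARED_DIRECTLY = auto()    # shared with you directly by a colleague


ORG_SOURCES = {Source.ORG_PROVISIONED, Source.ORG_PUBLISHED}


def appears_in_directory(source: Source) -> bool:
    # Directly shared skills skip the directory and go to your skills list.
    return source is not Source.SHARED_DIRECTLY


def in_your_organization_tab(source: Source) -> bool:
    # Team and Enterprise plans list both organization sources in this tab.
    return source in ORG_SOURCES


def can_remove_org_skill(source: Source, is_owner: bool) -> bool:
    # Only owners can remove organization skills from the directory.
    return source in ORG_SOURCES and is_owner


if __name__ == "__main__":
    print(appears_in_directory(Source.SHARED_DIRECTLY))       # False
    print(in_your_organization_tab(Source.ORG_PUBLISHED))     # True
    print(can_remove_org_skill(Source.ORG_PUBLISHED, False))  # False
```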

Connectors

The Connectors tab shows the same catalog of services you could already connect Claude to, now in the unified view. Click "Connect" on any service to start the authentication flow. For more on connecting and managing services, see Use connectors to extend Claude's capabilities.

Plugins

The Discover tab in Customize > Plugins shows available plugins, including any your organization has distributed through a marketplace. Plugins a colleague has shared with you directly are listed under "Shared with you" in Customize > Plugins.

Select a plugin, then click "Add." The plugin is saved to your account. Its skills and commands are available in chat (on the web and the Chat tab in Claude Desktop), in Cowork, and in Claude Code sessions signed in with the same Claude account. To take a plugin off your account later, open it and select "Remove."

For organization owners

Whether people can publish to the directory depends on your Publishing setting. To let people in your organization publish skills to the directory, go to the "Policy" tab in Organization settings > Plugins & skills and set Publishing to Open or Requires review. The separate Skill sharing setting lets people share skills and plugins with specific colleagues without publishing to the directory.
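
Because the two settings are separate, it can help to see them side by side. This minimal sketch models them as independent switches. It is not a Claude API: the class and method names are hypothetical, and it assumes that Skill sharing is an on/off setting and that any Publishing value other than Open or Requires review blocks publishing.

```python
from dataclasses import dataclass

# The two Publishing values that let people publish to the directory.
PUBLISHING_ALLOWED = {"Open", "Requires review"}


@dataclass(frozen=True)
class OrgPolicy:
    """Hypothetical model of the two organization settings."""
    publishing: str
    skill_sharing: bool  # Assumption: Skill sharing is a simple on/off setting.

    def can_publish_to_directory(self) -> bool:
        # Assumption: any other Publishing value blocks publishing.
        return self.publishing in PUBLISHING_ALLOWED

    def can_share_with_colleagues(self) -> bool:
        # Depends only on Skill sharing, regardless of Publishing.
        return self.skill_sharing


if __name__ == "__main__":
    # "Some other value" is a placeholder, not a real setting name.
    policy = OrgPolicy(publishing="Some other value", skill_sharing=True)
    print(policy.can_publish_to_directory())   # False
    print(policy.can_share_with_colleagues())  # True
```

Under these assumptions, an organization could keep directory publishing off while still letting people share skills and plugins with specific colleagues.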

For full details on configuring sharing and provisioning skills centrally, see Provision and manage skills for your organization.
