Identity verification on Claude

Being responsible with powerful technology starts with knowing who is using it. Identity verification helps us prevent abuse, enforce our usage policies, and comply with legal obligations.

We are rolling out identity and business verification for a few use cases. You might see a verification prompt when accessing certain capabilities, during our routine platform integrity checks, or as part of other safety and compliance measures.

We use your verification data only to confirm who you are, not for any other purpose.

How are we verifying?

We selected Persona Identities as our verification partner based on the strength of its technology, privacy controls, and security safeguards. Review the requirements below to complete your identity or business verification.

What you'll need

If you are verifying as an individual, have these ready:

  • A valid government-issued photo ID: the physical document, in hand

  • A phone with a camera: you may be asked to take a live selfie with your phone

If you are verifying on behalf of an organization, have these ready:

  • Identifying information about your organization: legal name, address, and business registration number

  • A valid government-issued photo ID: the physical document, in hand

  • A phone with a camera: you may be asked to take a live selfie with your phone

Accepted ID types

Original, physical government-issued photo IDs from most countries are acceptable. Common examples include:

  • Passport

  • Driver's license or state/provincial ID card

  • National identity card

Your ID must be government-issued, clearly legible, undamaged, and unexpired, and it must include a photo of you.

The following are not acceptable:

  • Photocopies, screenshots, scans, or photos of a photo

  • Digital or mobile IDs (such as mobile driver's licenses)

  • Non-government IDs: student IDs, employee badges, library cards, bank cards

  • Temporary paper IDs

How your data is protected

We know that verifying your identity is a lot to ask, and we've designed this process to protect your information at every step.

  • Anthropic is the data controller for your verification data. That means we set the rules for how it's used and how long it's kept.

  • Our fraud prevention partners are contractually limited to using your data only to provide and support verification and fraud prevention, and they must protect it with industry-standard security controls.

  • Your ID and selfie are collected and held by Persona, not stored on Anthropic's systems. Anthropic can access verification records through Persona's platform when needed (for example, to review an appeal), but we don't copy or store those images ourselves. All data sent to or passing through Persona is encrypted in transit and at rest.

For full details on how we handle personal data, see our Privacy Policy.

What we're not doing

  • We are not using your identity data to train our models. Verification data is used solely to confirm who you are and to meet our legal and safety obligations.

  • We are not collecting more than we need. We ask for the minimum information required to verify your identity.

  • We are not sharing your identity data with anyone else. Verification data stays between you, Anthropic, and our fraud prevention partners, except where we are legally required to respond to valid legal process. Your verification data is never shared with third parties for marketing, advertising, or any purpose unrelated to verification and compliance.

What if my verification fails?

Verification can fail for a number of reasons: a blurry photo, an unreadable document, an expired ID, an incorrect registration number, or a technical issue.

If your verification is unsuccessful:

  1. Try again. You'll have multiple attempts within the verification flow. Most failures are resolved by retaking the photo in better lighting or using a different government-issued photo ID.

  2. Check your document. Make sure your ID is undamaged and clearly legible.

  3. Contact us. If you've used your attempts and still can't verify, reach out to us via this help form and we'll take a look.

Why did my account get banned after verification?

As part of our safety processes, we may ban an account for a variety of reasons, including repeated violations of our Usage Policy or Terms of Service.

If you believe your account was wrongly banned, please fill out the appeal form with your account information so our Safeguards team can investigate why it was disabled.

Questions?

If you have questions about the verification process or your data, reach out to us via this help form.
