# Configure a custom OpenTelemetry collector for Office agents

You can route full audit telemetry from Office agents to your own OpenTelemetry (OTEL) collector. This gives your organization complete control over retention, encryption, and integration with your SIEM or observability platform.

This guide covers how to enable a custom collector, what data you'll receive, and the full span schema reference.

Custom OTEL collectors are available to Claude Enterprise organizations and to direct-provider deployments (Amazon Bedrock, Google Vertex AI, or a gateway).

## What you'll receive

When you configure a custom collector, Office agents send trace data covering every user turn. Each turn produces a tree of spans capturing the prompt, model calls, tool executions, file uploads, and context compaction events.

Your collector receives all span attributes, including those carrying user-generated content (prompt text, tool inputs and outputs, document URLs, and filenames). No attributes are redacted or filtered. Assistant response text is not included in the emitted span data. Your organization owns this data.

**Important:** Metrics aren't sent to custom collectors. The `office_agent.*` counter namespace routes to Anthropic only. However, every counter increment also appears as a span event on the active span, so the same signals are available in your traces.

Telemetry is sent via OTLP/HTTP to your endpoint at `{your_url}/v1/traces`. gRPC isn't supported because the add-in runs in an Office WebView.
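If you want to inspect the exported data in a script, it helps to flatten the nested OTLP structure first. The following is a minimal sketch, assuming you have the traces as OTLP/JSON (for example, written out by your collector); this guide doesn't specify which OTLP encoding the add-in sends. The function names and the flat record layout are hypothetical.

```python
def decode_value(value):
    """Convert a scalar OTLP/JSON AnyValue into a plain Python value."""
    if "intValue" in value:
        return int(value["intValue"])  # OTLP/JSON may encode 64-bit integers as strings
    for key in ("stringValue", "boolValue", "doubleValue"):
        if key in value:
            return value[key]
    return value  # arrays and key-value lists are returned undecoded


def decode_attributes(attributes):
    """Turn a list of {key, value} entries into a dict."""
    return {item["key"]: decode_value(item["value"]) for item in attributes}


def flatten_spans(payload):
    """Flatten an OTLP/JSON trace export into one record per span (hypothetical layout)."""
    records = []
    for resource_spans in payload.get("resourceSpans", []):
        resource = resource_spans.get("resource", {})
        resource_attrs = decode_attributes(resource.get("attributes", []))
        for scope_spans in resource_spans.get("scopeSpans", []):
            for span in scope_spans.get("spans", []):
                records.append({
                    "trace_id": span["traceId"],
                    "span_id": span["spanId"],
                    # Root spans have an empty or missing parentSpanId.
                    "parent_span_id": span.get("parentSpanId") or None,
                    "name": span["name"],
                    "start": int(span["startTimeUnixNano"]),
                    "resource": resource_attrs,
                    "attributes": decode_attributes(span.get("attributes", [])),
                })
    return records
```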

---

## Enable a custom collector

Setup differs depending on how your organization authenticates with Claude.

**Important:** When a custom endpoint is configured, telemetry goes exclusively to your collector. Spans aren't dual-sent to Anthropic.

### Claude Enterprise (OAuth) organizations

An organization administrator sets the collector endpoint in the Claude.ai admin console under **[Organization settings > Office agents](https://claude.ai/admin-settings/office-agents)**. The setting applies organization-wide.

| **Setting**     | **Description**                                                                                  |
| --------------- | ------------------------------------------------------------------------------------------------ |
| `otlp_endpoint` | Base URL of your OTLP collector. The add-in appends `/v1/traces`. HTTPS is strongly recommended. |
| `otlp_headers`  | Optional authentication headers, formatted per the OpenTelemetry spec: `key1=value1,key2=value2` |

The protocol must be HTTP-based OTLP. gRPC is rejected at configuration time.

### Direct provider deployments (Amazon Bedrock, Google Vertex AI, gateway)

For deployments that authenticate against your own model provider rather than Claude.ai, the collector endpoint is supplied through one of three configuration channels. All three use the same two keys.

**Recommended:** Use the **[claude-for-msft-365-install plugin](https://github.com/anthropics/financial-services/tree/main/claude-for-msft-365-install)** for Claude Code. It walks you through generating the manifest, registering Entra extension attributes, and standing up a bootstrap endpoint with `otlp_endpoint` and `otlp_headers` pre-wired. The three channels below are documented for reference and manual setup.

| **Key**         | **Format**                | **Description**                                                                                                      |
| --------------- | ------------------------- | -------------------------------------------------------------------------------------------------------------------- |
| `otlp_endpoint` | HTTPS URL                 | Base URL of your OTLP collector. The add-in strips any trailing slash and appends `/v1/traces`.                      |
| `otlp_headers`  | `key1=value1,key2=value2` | Optional authentication headers. Same format as the OpenTelemetry `OTEL_EXPORTER_OTLP_HEADERS` environment variable. |

If `otlp_endpoint` is unset or empty, no custom collector is configured and the add-in falls back to default behavior.
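To check your values before rolling them out, you can approximate how the two keys resolve into a request URL and a set of headers. This is a sketch of the rules described above, not the add-in's code. The function names are hypothetical.

```python
def traces_url(otlp_endpoint):
    """Return the export URL, or None when no custom collector is configured."""
    if not otlp_endpoint:
        return None
    return otlp_endpoint.removesuffix("/") + "/v1/traces"


def parse_otlp_headers(otlp_headers):
    """Parse 'key1=value1,key2=value2' into a dict."""
    headers = {}
    for pair in (otlp_headers or "").split(","):
        # Split on the first '=' only, so values such as base64 padding survive.
        key, separator, value = pair.partition("=")
        if separator and key.strip():
            headers[key.strip()] = value.strip()
    return headers


print(traces_url("https://otel-collector.your-domain.com/"))
# https://otel-collector.your-domain.com/v1/traces
```

Because the path is appended for you, an `otlp_endpoint` that already ends in `/v1/traces` would, under these rules, produce a doubled path.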

**Note:** These configuration channels apply to Microsoft Office deployments only. Google Workspace add-ins are configured separately.

**Channel 1: Manifest URL parameter**

Append the keys as query string parameters to the taskpane URL in your custom add-in manifest:

`https://<addin-host>/taskpane.html?otlp_endpoint=https://otel-collector.your-domain.com&otlp_headers=Authorization=Bearer%20<token>`

URL-encode the values. This applies the configuration to every user who installs the manifest.
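One way to produce a fully encoded taskpane URL is to generate it rather than edit it by hand. In this sketch, the host name, token, and function name are hypothetical placeholders, and the final escaping step assumes your manifest is XML.

```python
from urllib.parse import quote, urlencode
from xml.sax.saxutils import escape


def taskpane_url(addin_host, params):
    """Build the taskpane URL with every query value percent-encoded."""
    # quote_via=quote encodes spaces as %20 rather than '+'.
    query = urlencode(params, quote_via=quote)
    return f"https://{addin_host}/taskpane.html?{query}"


# Hypothetical host and token; substitute your own.
url = taskpane_url("addin.example.com", {
    "otlp_endpoint": "https://otel-collector.your-domain.com",
    "otlp_headers": "Authorization=Bearer example-token",
})

# Assumption: an XML manifest, where '&' must be written as '&amp;'.
manifest_value = escape(url)
print(manifest_value)
```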

**Channel 2: Azure Entra ID directory extension**

For per-user configuration, register the keys as Entra ID directory extension attributes and assign them via Microsoft Graph. The add-in reads them from the user's ID token using Nested App Authentication (NAA).

The claim names in the issued ID token follow Azure's directory extension format:

| **Claim**            | **Maps to**     |
| -------------------- | --------------- |
| `extn.otlp_endpoint` | `otlp_endpoint` |
| `extn.otlp_headers`  | `otlp_headers`  |

Set these per-user with a Graph PATCH against the user object. Azure encodes directory extension values as single-element arrays in the ID token; the add-in unwraps them automatically. This channel requires `entra_sso=1` in the manifest URL parameters to enable NAA token acquisition.
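The two halves of this channel (writing the attributes, then reading them back as claims) can be sketched as follows. It assumes the extension attributes are already registered on an Entra application, that Graph names them `extension_{appId without hyphens}_{name}`, and that you hold an access token permitted to update users. The function names are hypothetical, and `read_claim` only illustrates the unwrapping described above.

```python
import json
from urllib.request import Request


def extension_name(app_id, key):
    """Graph property name for a directory extension registered on app_id (assumed format)."""
    return f"extension_{app_id.replace('-', '')}_{key}"


def build_user_patch(user_id, app_id, settings, access_token):
    """Build, but don't send, the PATCH request that sets the per-user values."""
    body = {extension_name(app_id, key): value for key, value in settings.items()}
    return Request(
        f"https://graph.microsoft.com/v1.0/users/{user_id}",
        data=json.dumps(body).encode("utf-8"),
        headers={
            "Authorization": f"Bearer {access_token}",
            "Content-Type": "application/json",
        },
        method="PATCH",
    )


def read_claim(claims, key):
    """Read extn.<key> from decoded ID token claims, unwrapping a single-element array."""
    value = claims.get(f"extn.{key}")
    if isinstance(value, list):
        return value[0] if value else None
    return value
```

Pass the request to `urllib.request.urlopen` to apply it. Building and sending are kept separate so you can review the payload first.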

**Channel 3: Bootstrap endpoint response**

If your deployment uses a bootstrap endpoint (a JSON endpoint your organization hosts that the add-in calls at startup), include the keys in the response body:

```
{
  "otlp_endpoint": "https://otel-collector.your-domain.com",
  "otlp_headers": "Authorization=Bearer <token>"
}
```

The bootstrap endpoint URL itself is configured via `bootstrap_url` in either the manifest URL parameters or an Entra `extn.bootstrap_url` claim. If an Entra ID token was acquired, it is passed to the bootstrap endpoint as a Bearer authorization header so your endpoint can authenticate the user before returning per-user configuration.
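A minimal sketch of the endpoint's core logic, independent of any web framework, might look like this. The `verify_token` callback, the `per_user` mapping keyed by the Entra `oid` claim, and the choice to return 401 for unauthenticated calls are all assumptions; this guide doesn't specify how the add-in treats error responses.

```python
DEFAULT_CONFIG = {
    "otlp_endpoint": "https://otel-collector.your-domain.com",
    "otlp_headers": "Authorization=Bearer example-token",  # hypothetical token
}


def bootstrap_response(authorization, verify_token, per_user):
    """Return (status, body) for a bootstrap request.

    verify_token is a hypothetical callback you supply. It should validate the
    ID token (signature, issuer, audience, expiry) and return its claims, or
    None if the token is invalid.
    """
    scheme, _, token = (authorization or "").partition(" ")
    if scheme.lower() != "bearer" or not token:
        return 401, {"error": "missing bearer token"}

    claims = verify_token(token)
    if claims is None:
        return 401, {"error": "invalid token"}

    # Assumption: overrides are keyed by the user's Entra object ID (oid claim).
    overrides = per_user.get(claims.get("oid"), {})
    return 200, {**DEFAULT_CONFIG, **overrides}
```

Since the response can contain a collector credential, rejecting unauthenticated callers is the safer default.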

**Precedence**

When multiple channels supply a value, later channels override earlier ones: manifest parameters are read first, then Entra claims, then the bootstrap response. The bootstrap response wins.
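The override order can be modeled as a left-to-right merge. The function name and URLs are hypothetical.

```python
KEYS = ("otlp_endpoint", "otlp_headers")


def resolve_config(manifest, entra_claims, bootstrap):
    """Merge the three channels; later channels override earlier ones."""
    resolved = {}
    for channel in (manifest, entra_claims, bootstrap):
        for key in KEYS:
            if key in channel:
                resolved[key] = channel[key]
    return resolved


config = resolve_config(
    manifest={"otlp_endpoint": "https://a.example.com", "otlp_headers": "team=all"},
    entra_claims={"otlp_endpoint": "https://b.example.com"},
    bootstrap={"otlp_endpoint": "https://c.example.com", "otlp_headers": "team=finance"},
)
print(config)
# {'otlp_endpoint': 'https://c.example.com', 'otlp_headers': 'team=finance'}
```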

If you haven't configured a channel yet, the fastest path is the **[claude-for-msft-365-install plugin](https://github.com/anthropics/financial-services/tree/main/claude-for-msft-365-install)**.

---

## Deployment modes

Custom collector export is available in both deployment modes:

- Claude Enterprise (OAuth): full audit trail, including user identity (`user.email`, `user.account_uuid`, `organization.id`), MCP server metadata, and file upload records.

- Direct provider (Bedrock, Vertex AI, gateway): core audit trail (prompts, tool inputs and outputs, document URLs) but no user identity, no MCP metadata, and no file upload spans. User attribution requires correlating `session.id` against your own identity provider logs.

The core audit payload is identical in both modes. Direct provider deployments lack Claude.ai account context, so attributes derived from the Claude.ai user or organization profile are absent. See the `[claude.ai-only]` tags in the span schema below for the complete list.

## Surface and vendor labels

Every span includes two labels identifying which Office application and platform generated it. Use these as your primary dimensions for filtering and dashboards.

| **Label**       | **Values**                                                            |
| --------------- | --------------------------------------------------------------------- |
| `agent.surface` | `sheet` (Excel), `doc` (Word), `slide` (PowerPoint), `mail` (Outlook) |
| `agent.vendor`  | `m` (Microsoft)                                                       |
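As a small illustration of using these labels as a dashboard dimension, the sketch below counts user turns per Office application. It assumes each span is a dict with `name` and `attributes` keys; that layout and the function name are hypothetical.

```python
from collections import Counter

SURFACE_NAMES = {"sheet": "Excel", "doc": "Word", "slide": "PowerPoint", "mail": "Outlook"}


def turns_by_application(spans):
    """Count user turns per application (assumed span layout: name, attributes)."""
    counts = Counter()
    for span in spans:
        # One agent.query span equals one turn, so child spans are skipped.
        if span["name"] == "agent.query":
            surface = span["attributes"].get("agent.surface")
            counts[SURFACE_NAMES.get(surface, "unknown")] += 1
    return counts
```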

---

## Span reference

Each user turn produces a parent/child tree of up to five span types. Attributes marked `[content]` carry user-generated data; these form your audit payload. Attributes marked `[claude.ai-only]` are populated only when the user signs in with a Claude account; they are absent on Bedrock, Vertex AI, and gateway deployments. Absent attributes are omitted from the span entirely (no key with a null value).

The `file.upload` span and all `mcp.*` attributes are also `[claude.ai-only]`, since file upload and MCP server connections are Claude platform features.

For direct provider deployments, establish user identity by joining `session.id` and `document.url` against your identity provider's session logs.
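The two tags suggest two common processing steps: dropping `[content]` attributes before forwarding spans to a system that shouldn't hold user data, and checking for key presence rather than null values. A minimal sketch, assuming span attributes are available as a plain dict; the function names and the `account:`/`session:` prefixes are hypothetical.

```python
# Every attribute tagged [content] in the span reference.
CONTENT_ATTRIBUTES = frozenset({
    "user.message",
    "document.url",
    "mcp.servers",
    "tool.input",
    "tool.output",
    "file.upload.filename",
})


def without_content(attributes):
    """Return a copy of the attributes with user-generated content removed."""
    return {k: v for k, v in attributes.items() if k not in CONTENT_ATTRIBUTES}


def actor_key(attributes):
    """Pick a grouping key that works in both deployment modes (hypothetical prefixes)."""
    # Absent attributes are omitted entirely, so test for the key itself.
    if "user.account_uuid" in attributes:
        return f"account:{attributes['user.account_uuid']}"
    return f"session:{attributes.get('session.id', 'unknown')}"
```

Note that `without_content` keeps identity attributes such as `user.email`, which aren't tagged `[content]`; extend the set if the destination shouldn't receive those either.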

### Resource attributes

These attributes appear on every span:

| **Attribute**     | **Description**             |
| ----------------- | --------------------------- |
| `service.name`    | Fixed value: `office-agent` |
| `service.version` | Fixed value: `1.0.0`        |
| `git.sha`         | Build commit identifier     |

### agent.query (root span)

One span per user turn. This is the root of the span tree and carries session identity, document context, and MCP server status. SpanKind: INTERNAL.

| **Attribute**                                 | **Description**                                                    |
| --------------------------------------------- | ------------------------------------------------------------------ |
| `agent.surface`                               | sheet \| doc \| slide \| mail                                      |
| `agent.vendor`                                | m                                                                  |
| `user.message [content]`                      | The user's prompt (first 4000 characters)                          |
| `session.id`                                  | Opaque session identifier                                          |
| `user.email [claude.ai-only]`                 | User's email address                                               |
| `user.bucket [claude.ai-only]`                | Deterministic hash bucket (SHA-256 of email, mod 30)               |
| `user.account_uuid [claude.ai-only]`          | Claude account UUID                                                |
| `document.url [content]`                      | URL of the open Office document                                    |
| `organization.id [claude.ai-only]`            | Claude organization UUID                                           |
| `org.rate_limit_tier [claude.ai-only]`        | Claude subscription tier                                           |
| `org.type [claude.ai-only]`                   | Claude organization type                                           |
| `agent.selected_model`                        | Model selected by the user for this session                        |
| `office.platform`                             | PC \| Mac \| OfficeOnline \| iOS \| Android \| Universal           |
| `office.version`                              | Office build number                                                |
| `mcp.configured_count [claude.ai-only]`       | Number of MCP servers configured                                   |
| `mcp.connected_count [claude.ai-only]`        | Number of MCP servers successfully connected                       |
| `mcp.failed_count [claude.ai-only]`           | Number of MCP servers that failed to connect                       |
| `mcp.fetch_status [claude.ai-only]`           | success \| error \| timeout \| no\_auth \| not\_attempted          |
| `mcp.fetch_duration_ms [claude.ai-only]`      | MCP registry fetch duration, in milliseconds                       |
| `mcp.fetch_http_status [claude.ai-only]`      | MCP registry fetch HTTP status code                                |
| `mcp.servers [content] [claude.ai-only]`      | Serialized MCP server details (names, tool counts, error messages) |
| `file.upload.count [claude.ai-only]`          | Number of files attached to this turn                              |
| `file.upload.total_bytes [claude.ai-only]`    | Total bytes uploaded                                               |
| `file.upload.image_count [claude.ai-only]`    | Number of image attachments                                        |
| `file.upload.document_count [claude.ai-only]` | Number of document attachments                                     |
| `file.upload.other_count [claude.ai-only]`    | Number of other attachments                                        |
| `error.name`                                  | Exception class name (present on failure)                          |
| `agent.query_phase`                           | Phase at which the query failed (present on failure)               |

### agent.stream

One span per API call to Claude, as a child of the query span. SpanKind: CLIENT.

| **Attribute**           | **Description**                                                 |
| ----------------------- | --------------------------------------------------------------- |
| `model`                 | Model ID used for this call                                     |
| `max_tokens`            | Maximum output tokens requested                                 |
| `agent.message_count`   | Number of messages in the conversation at stream start          |
| `input_tokens`          | Input tokens billed (from API response)                         |
| `output_tokens`         | Output tokens billed (from API response)                        |
| `cache_read_tokens`     | Tokens served from prompt cache                                 |
| `cache_creation_tokens` | Tokens written to prompt cache                                  |
| `stop_reason`           | end\_turn \| tool\_use \| max\_tokens \| etc.                   |
| `request_id`            | Anthropic API request-id header, usable for support correlation |

**Note on prompt caching:** The add-in always requests prompt caching. The `cache_read_tokens` and `cache_creation_tokens` attributes are set from the provider's API response and are omitted when the response doesn't include them. Prompt caching is available on the Claude Platform; as of this writing, Amazon Bedrock and Google Vertex AI don't yet return these fields through the client the add-in uses. Once your provider supports them, these attributes will appear automatically.
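Because the cache attributes can be missing, a dashboard should distinguish "not reported" from "zero cache hits". This sketch computes the share of prompt tokens served from cache for one `agent.stream` span. It assumes `input_tokens` excludes cached tokens, so the three counts add up to the full prompt; the function name is hypothetical.

```python
def cache_read_share(attributes):
    """Fraction of prompt tokens read from cache, or None if not reported."""
    if "cache_read_tokens" not in attributes and "cache_creation_tokens" not in attributes:
        return None  # the provider response didn't include cache fields

    read = attributes.get("cache_read_tokens", 0)
    created = attributes.get("cache_creation_tokens", 0)
    # Assumption: input_tokens counts only tokens not read from or written to cache.
    total = attributes.get("input_tokens", 0) + read + created
    return read / total if total else 0.0


print(cache_read_share(
    {"input_tokens": 200, "cache_read_tokens": 700, "cache_creation_tokens": 100}
))
# 0.7
```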

### agent.tool_execution

One span per tool call, as a child of the stream span. SpanKind: INTERNAL. This is the primary record of what actions the model took against the document.

| **Attribute**           | **Description**                                                                 |
| ----------------------- | ------------------------------------------------------------------------------- |
| `tool_name`             | Tool identifier (e.g. get\_cell\_ranges, execute\_office\_js, edit\_slide\_xml) |
| `tool.id`               | Unique ID of this tool invocation                                               |
| `tool.caller`           | server \| client                                                                |
| `tool.owner`            | first\_party \| mcp \| server                                                   |
| `tool.read_write`       | read \| write \| read\_write                                                    |
| `tool.accept_decision`  | manual \| auto\_accept \| deferred                                              |
| `tool.input [content]`  | Serialized tool input (first 4000 characters)                                   |
| `tool.success`          | Boolean                                                                         |
| `tool.output [content]` | Serialized tool output (first 4000 characters)                                  |
| `tool.output_chars`     | Full output length in characters (use to detect truncation)                     |
| `tool.error_type`       | Error classification (present on failure)                                       |
| `sheet.cells_read`      | Cells read (sheet surface only)                                                 |
| `sheet.cells_written`   | Cells written (sheet surface only)                                              |
| `sheet.cells_copied`    | Cells copied (sheet surface only)                                               |

**Note:** The `tool.accept_decision` attribute records how the permission decision was made: `manual` (the user approved this specific action), `auto_accept` (the user had previously granted standing approval), or `deferred` (the action was queued for later review). Use this to audit approval patterns across your organization.
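An approval audit might tally how each document-modifying call was authorized and flag records whose output was cut off. A minimal sketch, assuming you have the attributes of each `agent.tool_execution` span as a dict; the function names are hypothetical.

```python
from collections import Counter

CONTENT_LIMIT = 4000  # tool.input and tool.output keep the first 4000 characters


def write_approvals(tool_spans):
    """Count accept decisions for tool calls that can modify the document."""
    return Counter(
        attrs.get("tool.accept_decision", "not_recorded")  # hypothetical fallback label
        for attrs in tool_spans
        if attrs.get("tool.read_write") in ("write", "read_write")
    )


def output_truncated(attrs):
    """True when the full output was longer than the exported tool.output value."""
    return attrs.get("tool.output_chars", 0) > CONTENT_LIMIT
```

Comparing `tool.output_chars` against the fixed limit, rather than against the length of `tool.output`, avoids depending on how your language counts characters.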

### agent.compaction

One span per conversation auto-summarization, fired when context approaches the window limit. SpanKind: CLIENT.

| **Attribute**             | **Description**                                         |
| ------------------------- | ------------------------------------------------------- |
| `compaction.pre_tokens`   | Token count before summarization                        |
| `compaction.post_tokens`  | Token count after summarization                         |
| `compaction.tokens_saved` | `compaction.pre_tokens` minus `compaction.post_tokens`  |
| `compaction.success`      | Boolean                                                 |
| `compaction.trigger`      | Currently always `reactive`                             |

This span also carries `agent.surface`, `agent.vendor`, `session.id`, `user.email [claude.ai-only]`, `user.bucket [claude.ai-only]`, `office.platform`, and `office.version`, duplicated from the root span so you can query compaction events independently.

### file.upload [claude.ai-only]

One span per individual file upload, as a child of the query span. SpanKind: CLIENT. This span type only appears when users sign in with a Claude.ai account. File upload isn't available on direct provider deployments.

| **Attribute**                    | **Description**                |
| -------------------------------- | ------------------------------ |
| `file.upload.filename [content]` | Original filename              |
| `file.upload.size_bytes`         | File size, in bytes            |
| `file.upload.mime_type`          | MIME type                      |
| `file.upload.file_id`            | Anthropic Files API identifier |
| `file.upload.success`            | Boolean                        |

---

## Span events

Span events are timestamped markers attached to the spans above. They capture lifecycle transitions and counter-equivalent signals. Event attributes are shown in braces.

- `agent.query`: `exception {exception.type}`; `file_upload {file_id, mime_type, content_category}`

- `agent.stream`: `first_token`; `stream_complete`; `stream_error {exception.type}`

- `agent.tool_execution`: `tool_init`; `tool_run`; `tool_result`; `tool_error {error_type}`

- `agent.compaction`: `compaction_start`; `compaction_complete`; `compaction_error {exception.type}`

- `file.upload`: `exception {exception.type}`

Every internal product counter also records a span event with the same name on the currently active span, providing the equivalent of the metrics stream within your trace data.

The `office_agent.token.usage` event is emitted on each `agent.stream` span, once per non-zero token type, with the attributes `token_usage.type` (`input`, `output`, `cacheRead`, or `cacheCreation`), `token_usage.model`, and `token_usage.token_count`. This mirrors the `*.token.usage` counter shape emitted by other Anthropic products, so a single collector can aggregate token cost across products by grouping on `service.name`.
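The aggregation could be sketched as below. It assumes each span is a dict with `resource` and `events` keys (a hypothetical layout), and that any other product's usage data has been normalized to events with the same attribute names.

```python
from collections import Counter


def token_totals(spans):
    """Sum token counts by (service.name, model, token type)."""
    totals = Counter()
    for span in spans:
        service = span["resource"]["service.name"]
        for event in span.get("events", []):
            # Matches office_agent.token.usage and other *.token.usage names.
            if event["name"].endswith(".token.usage"):
                attrs = event["attributes"]
                key = (service, attrs["token_usage.model"], attrs["token_usage.type"])
                totals[key] += attrs["token_usage.token_count"]
    return totals
```

The events appear to report the same usage as the token attributes on `agent.stream`, so aggregate from one source or the other to avoid double counting.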

---

## Surface-specific behavior

The telemetry schema is the same across all surfaces, with these differences:

- Sheets (Excel): `agent.tool_execution` spans include `sheet.cells_read`, `sheet.cells_written`, and `sheet.cells_copied` attributes. `office_agent.cell_edit_collision_total` span events appear when a user is mid-cell-edit while a tool tries to write.

- Documents (Word): document-edit funnel events track the edit lifecycle: `office_agent.doc_edit_received_total`, `office_agent.doc_edit_parsed_total`, `office_agent.doc_edit_applied_total`, `office_agent.doc_proposed_edit_reviewed_total`. No `sheet.cells_*` attributes.

- Slides (PowerPoint): no surface-specific attributes or events beyond the common schema.

- Mail (Outlook): no surface-specific attributes or events beyond the common schema.
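The Word events lend themselves to a funnel view showing where edits drop off. This sketch assumes the stages run in the order listed above and that each span event represents one counter increment; the function name is hypothetical.

```python
from collections import Counter

# Assumption: the edit lifecycle follows this order.
FUNNEL_STAGES = (
    "office_agent.doc_edit_received_total",
    "office_agent.doc_edit_parsed_total",
    "office_agent.doc_edit_applied_total",
    "office_agent.doc_proposed_edit_reviewed_total",
)


def edit_funnel(event_names):
    """Return (stage, count, share of received edits) for each stage."""
    counts = Counter(event_names)  # assumption: one event per counter increment
    received = counts[FUNNEL_STAGES[0]]
    return [
        (stage, counts[stage], counts[stage] / received if received else None)
        for stage in FUNNEL_STAGES
    ]
```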

---

## Reconstructing a user session

### Claude.ai deployments

- Filter spans by `user.email` (or `user.account_uuid`) and `session.id`.

- Order `agent.query` spans by start timestamp; each is one user turn.

- For each turn, `user.message` is the prompt and `document.url` is the file being worked on.

- The turn's `agent.tool_execution` spans (nested under its `agent.stream` spans), ordered by timestamp, are the actions taken: `tool.input` is what was attempted, `tool.output` is the result, and `tool.accept_decision` records how the action was approved.
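The steps above can be sketched as follows. This version filters the root spans and attaches tool calls by trace ID. The span layout (`trace_id`, `name`, `start`, `attributes`) and the function name are hypothetical.

```python
from collections import defaultdict


def reconstruct_session(spans, user_email, session_id):
    """Return one record per user turn, with tool calls in execution order."""
    tools_by_trace = defaultdict(list)
    queries = []
    for span in sorted(spans, key=lambda s: s["start"]):
        attrs = span["attributes"]
        if span["name"] == "agent.tool_execution":
            tools_by_trace[span["trace_id"]].append(attrs)
        elif (span["name"] == "agent.query"
              and attrs.get("session.id") == session_id
              and attrs.get("user.email") == user_email):
            queries.append(span)

    return [
        {
            "prompt": query["attributes"].get("user.message"),
            "document": query["attributes"].get("document.url"),
            # Follow the agent.query span's trace ID to its tool calls.
            "actions": [
                {
                    "tool": tool.get("tool_name"),
                    "input": tool.get("tool.input"),
                    "output": tool.get("tool.output"),
                    "decision": tool.get("tool.accept_decision"),
                }
                for tool in tools_by_trace[query["trace_id"]]
            ],
        }
        for query in queries
    ]
```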

### Direct provider deployments

The add-in has no Claude.ai user identity in this mode, so spans carry no `user.email` or `user.account_uuid`. To attribute activity to a user:

- Filter spans by `session.id` to isolate one continuous add-in session.

- Use `document.url` to identify the file being worked on.

- Correlate the session against your identity provider's logs: Entra sign-in events, gateway access logs, or your bootstrap endpoint's request log (which receives the user's Entra ID token as a Bearer header).

- Once a session is attributed to a user, the per-turn reconstruction is identical: `agent.query` spans ordered by timestamp, with `user.message`, `tool.input`, `tool.output`, and `tool.accept_decision` providing the audit trail.

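In both deployment modes, this produces an ordered record of each prompt and tool action. The record doesn't include assistant response text, and `user.message`, `tool.input`, and `tool.output` are limited to their first 4000 characters.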
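For direct provider deployments, the correlation step depends on what your logs contain. One heuristic, sketched below, matches a session's first turn to bootstrap requests made shortly before it, then narrows the candidates to users known to have opened the document. The log layout, the 30-minute window, the `document_users` set, and the function name are all hypothetical.

```python
from datetime import datetime, timedelta


def attribute_session(first_turn, bootstrap_log, document_users=None,
                      window=timedelta(minutes=30)):
    """Return the single matching user, or None if the match is absent or ambiguous."""
    # Assumption: each log entry has a "time" and the "user" from the ID token.
    candidates = {
        entry["user"]
        for entry in bootstrap_log
        if timedelta(0) <= first_turn - entry["time"] <= window
    }
    if document_users is not None:
        # Hypothetical: users who opened document.url, from your file audit logs.
        candidates &= set(document_users)
    return candidates.pop() if len(candidates) == 1 else None


log = [
    {"time": datetime(2025, 1, 6, 9, 0), "user": "alice"},
    {"time": datetime(2025, 1, 6, 9, 5), "user": "bob"},
]
start = datetime(2025, 1, 6, 9, 10)
print(attribute_session(start, log))             # None (two candidates)
print(attribute_session(start, log, {"alice"}))  # alice
```

Returning `None` for ambiguous matches is deliberate: in an audit trail, an unattributed session is preferable to a wrongly attributed one.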