# Monitor Claude Cowork activity with OpenTelemetry

This article explains how to use OpenTelemetry (OTel) to monitor Claude Cowork activity across your organization. With OTel, your security and operations teams can stream Cowork events into the observability tools you already use to track usage, investigate incidents, and analyze performance.

## Availability

OpenTelemetry monitoring for Claude Cowork is available on Team and Enterprise plans. It covers Cowork sessions that run in the cloud (on desktop, web, and mobile) as well as local desktop sessions. Monitoring sessions in the cloud requires Claude Desktop version 1.22209.3 or later, and monitoring local desktop sessions requires Claude Desktop version 1.1.4173 or later.
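
If you export installed Claude Desktop versions from your device inventory, you can check them against these minimums. This is a minimal sketch, assuming versions are plain dot-separated numbers. The function names and the `cloud` and `local` labels are hypothetical; only the two minimum versions come from this article.

```python
# Minimum Claude Desktop versions for each session type.
# The "cloud" and "local" labels are hypothetical names for this example.
MIN_VERSIONS = {
    "cloud": "1.22209.3",
    "local": "1.1.4173",
}


def parse_version(version: str) -> tuple[int, ...]:
    """Split a dot-separated version into integers so it compares numerically."""
    return tuple(int(part) for part in version.split("."))


def monitored_session_types(version: str) -> list[str]:
    """Return the session types whose minimum version this install meets."""
    installed = parse_version(version)
    return [
        kind
        for kind, minimum in MIN_VERSIONS.items()
        if installed >= parse_version(minimum)
    ]


print(monitored_session_types("1.1.4173"))   # ['local']
print(monitored_session_types("1.22209.3"))  # ['cloud', 'local']
```

Compare the parts as numbers rather than as text: a string comparison would rank `1.3000.0` above `1.22209.3`.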

The new Claude experience, which combines chat and Cowork, is rolling out to Pro, Max, and Ultra plans. On Team and Enterprise plans, it's available where **Chat and Cowork unified** is turned on. Organizations that haven't turned it on keep chat and Cowork as separate options, so this article still applies. Owners can learn more in the article for their plan:

- **[Set up and manage the new unified Claude experience for your Team organization](https://support.claude.com/en/articles/18342806)**

- **[Set up and manage the new unified Claude experience for your Enterprise organization](https://support.claude.com/en/articles/17444462)**

---

## What you can monitor

When you connect Claude Cowork to an OpenTelemetry collector, Cowork streams events covering:

- **User prompts.** When content capture includes user prompts, the full text of prompts users submit to Cowork. Otherwise, each prompt is recorded without its text.

- **Tool and MCP invocations.** Every tool call Claude makes during a session, including the tool name, success or failure, and execution time. When content capture includes tool details, events also carry the tool's parameters (for MCP tools, including the MCP server and tool names) and the error message when a tool fails.

- **File access.** The folders users connect to a session. When content capture includes tool details, events also carry the file paths Claude reads, modifies, or otherwise touches, including files accessed through MCPs.

- **Skills and plugins.** Which skills and plugins Claude uses within a session. Unless content capture includes tool details, skills and plugins that don't come from Anthropic appear under a placeholder name.

- **Human approval decisions.** Whether each tool action was approved by the user, rejected by the user, or initiated automatically based on existing permissions.

- **API requests and errors.** Per-request model, token counts, estimated cost, duration, and any errors returned.

A shared `prompt.id` attribute links every event triggered by a single user prompt, so you can reconstruct everything Claude did in response to one input.
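
For example, you could rebuild a per-prompt timeline by grouping on that attribute. This is a minimal sketch, assuming your pipeline has already flattened each event into a dictionary. `prompt.id` comes from this article, and `event.timestamp` and `event.sequence` come from the Cowork monitoring reference; the `event` labels and the sample values are this example's own placeholders.

```python
from collections import defaultdict

# Made-up sample events. "event" is this example's own label.
events = [
    {"prompt.id": "p-1", "event.timestamp": "2027-01-05T10:00:03Z", "event.sequence": 3, "event": "tool_call"},
    {"prompt.id": "p-2", "event.timestamp": "2027-01-05T10:00:04Z", "event.sequence": 4, "event": "prompt"},
    {"prompt.id": "p-1", "event.timestamp": "2027-01-05T10:00:01Z", "event.sequence": 1, "event": "prompt"},
    {"prompt.id": "p-1", "event.timestamp": "2027-01-05T10:00:02Z", "event.sequence": 2, "event": "approval"},
]


def timelines_by_prompt(events: list[dict]) -> dict[str, list[dict]]:
    """Group events by prompt.id and sort each group chronologically."""
    grouped = defaultdict(list)
    for event in events:
        prompt_id = event.get("prompt.id")
        if prompt_id is not None:  # skip events that carry no prompt.id
            grouped[prompt_id].append(event)
    return {
        prompt_id: sorted(items, key=lambda e: (e["event.timestamp"], e["event.sequence"]))
        for prompt_id, items in grouped.items()
    }


timelines = timelines_by_prompt(events)
print([e["event"] for e in timelines["p-1"]])  # ['prompt', 'approval', 'tool_call']
```

Sorting by `event.timestamp`, then by `event.sequence` for events that share a timestamp, keeps the timeline correct even if your pipeline stores events out of order.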

For the full list of event types and attributes, see the **[Cowork monitoring reference](https://claude.com/docs/cowork/monitoring#events)** on **claude.com/docs**.

---

## When to use OpenTelemetry

OpenTelemetry gives you a real-time stream of structured Cowork events that you can route into your existing SIEM and observability tools. It's the right choice for:

- Security monitoring and incident investigation

- Tracking tool and file access patterns across your organization

- Cost and performance analysis

- Building dashboards and alerts in your existing pipeline
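
To illustrate cost analysis and alerting, here is a minimal sketch that totals estimated cost per model and flags tools that fail often. It assumes events are already flattened into dictionaries. The `api_request` event name and its `model` and `cost_usd` attributes come from the Cowork monitoring reference. The `type`, `tool_call`, `tool`, and `success` names, the sample values, and the 50% threshold are this example's own placeholders, so map those names to the ones in the reference.

```python
from collections import Counter, defaultdict

# Made-up sample events. "type", "tool_call", "tool", and "success" are this example's own names.
events = [
    {"type": "api_request", "model": "model-a", "cost_usd": 0.25},
    {"type": "api_request", "model": "model-a", "cost_usd": 0.50},
    {"type": "tool_call", "tool": "search", "success": True},
    {"type": "tool_call", "tool": "upload", "success": False},
    {"type": "tool_call", "tool": "upload", "success": True},
]


def cost_by_model(events: list[dict]) -> dict[str, float]:
    """Sum the estimated cost of API requests for each model."""
    totals = defaultdict(float)
    for event in events:
        if event["type"] == "api_request":
            totals[event["model"]] += event["cost_usd"]
    return dict(totals)


def failing_tools(events: list[dict], threshold: float = 0.5) -> list[str]:
    """Return tools whose failure rate is at or above the threshold."""
    calls, failures = Counter(), Counter()
    for event in events:
        if event["type"] == "tool_call":
            calls[event["tool"]] += 1
            if not event["success"]:
                failures[event["tool"]] += 1
    return sorted(t for t in calls if failures[t] / calls[t] >= threshold)


print(cost_by_model(events))  # {'model-a': 0.75}
print(failing_tools(events))  # ['upload']
```

In practice, you would likely express the same aggregations as queries or alert rules in your destination tool.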

## Compatible destinations

Cowork's OpenTelemetry output works with any standard OTel collector. Common destinations include:

- **SIEM platforms and telemetry pipelines** like Splunk and Cribl

- **Log aggregation systems** like Elasticsearch and Loki

- **Columnar stores** like ClickHouse

- **Observability platforms** like Honeycomb and Datadog

You can route events to multiple destinations at once by adding an exporter for each destination to your collector's configuration.
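
The sketch below generates an OpenTelemetry Collector configuration that receives OTLP over HTTP and sends each event to two destinations. It assumes that Cowork events arrive as OTLP log records and that both destinations accept OTLP over HTTP. The destination names and URLs are placeholders, and component names can differ between collector versions.

```python
import json


def collector_config(destinations: dict[str, str]) -> dict:
    """Build a collector config with one OTLP/HTTP exporter per destination."""
    exporters = {
        f"otlphttp/{name}": {"endpoint": url}
        for name, url in destinations.items()
    }
    return {
        # 4318 is the default port for OTLP over HTTP.
        "receivers": {
            "otlp": {"protocols": {"http": {"endpoint": "0.0.0.0:4318"}}}
        },
        "processors": {"batch": {}},
        "exporters": exporters,
        "service": {
            "pipelines": {
                # Assumption: Cowork events are exported as log records.
                "logs": {
                    "receivers": ["otlp"],
                    "processors": ["batch"],
                    # The pipeline sends its data to every exporter listed here.
                    "exporters": list(exporters),
                }
            }
        },
    }


# Placeholder destinations for illustration only.
config = collector_config({
    "siem": "https://siem.example.com",
    "observability": "https://o11y.example.com",
})
print(json.dumps(config, indent=2))
```

The collector reads YAML, and JSON is valid YAML, so the printed output can serve as a starting point. The sketch leaves out TLS and authentication on the receiver, which you should add before exposing the endpoint.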

---

## Set up OpenTelemetry monitoring

To configure Cowork to export events to your collector:

1. Go to **Organization settings > Cowork**.

2. Enter your **OTLP endpoint** (your OpenTelemetry collector URL).

3. Select the **OTLP protocol** your collector uses: HTTP/JSON or HTTP/protobuf.

4. Add any **OTLP headers** required for authentication, such as a bearer token.

5. Save your settings.

Events begin flowing to your collector immediately. Authentication headers are encrypted at rest on Anthropic servers.
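
To confirm that your endpoint and headers work independently of Cowork, you can send the collector a test log record yourself. This is a minimal sketch, assuming the HTTP/JSON protocol, bearer token authentication, and the standard OTLP `/v1/logs` path. The environment variable names, the service name, and the function names are hypothetical.

```python
import json
import os
import time
import urllib.request


def build_test_request(endpoint: str, token: str) -> urllib.request.Request:
    """Build an OTLP HTTP/JSON request that carries one test log record."""
    payload = {
        "resourceLogs": [{
            "resource": {"attributes": [{
                "key": "service.name",
                # Hypothetical name that makes the record easy to find.
                "value": {"stringValue": "otlp-connectivity-check"},
            }]},
            "scopeLogs": [{"logRecords": [{
                "timeUnixNano": str(time.time_ns()),
                "body": {"stringValue": "test event"},
            }]}],
        }]
    }
    return urllib.request.Request(
        # Assumption: the collector uses the default OTLP logs path.
        endpoint.rstrip("/") + "/v1/logs",
        data=json.dumps(payload).encode("utf-8"),
        headers={
            "Content-Type": "application/json",
            "Authorization": f"Bearer {token}",
        },
        method="POST",
    )


# Hypothetical variable names. Nothing is sent unless both are set.
endpoint = os.environ.get("OTLP_TEST_ENDPOINT")
token = os.environ.get("OTLP_TEST_TOKEN")
if endpoint and token:
    request = build_test_request(endpoint, token)
    # urlopen raises HTTPError for responses such as 401 or 404.
    with urllib.request.urlopen(request, timeout=10) as response:
        print(response.status)
```

A 200 response means the collector accepted the request. A 401 or 403 error usually points to the headers, and a 404 usually points to the endpoint path.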

---

## Security and privacy considerations

A few things to be aware of before you turn on OpenTelemetry export:

- **Prompt text, Claude's responses, and tool inputs are excluded by default in current versions of Claude Desktop.** Events carry only metadata unless you turn on content capture with the `otlpContentCapture` device policy, which you deploy with your device management tool. If you turn it on, route events through a collector that meets your organization's policies for logging that content. Learn more about **[content capture in the Cowork monitoring reference](https://claude.com/docs/cowork/monitoring#content-capture)**.

- **Some older versions of Claude Desktop send content when the policy isn't set.** That content can include prompt text, Claude's responses, and tool inputs. After they update, these versions send metadata only. On versions that support the policy, you can turn content off before they update by setting `otlpContentCapture` to an empty list, written as the two characters `[]`.

- **The policy applies to Cowork sessions started from Claude Desktop, whether they run on the user's computer or in the cloud.** It doesn't apply to scheduled tasks that run in the cloud, to Cowork sessions started on the web or in the mobile app, or (where chat and Cowork are unified) to chats that Claude moves into the cloud. Those sessions carry metadata only, regardless of the policy.

- **Tool parameters may include sensitive values.** When content capture includes tool details, file paths, command arguments, and other tool inputs are exported in the `tool_input` and `tool_parameters` fields. Plan your retention and access policies accordingly.

- **User email addresses, the paths of connected folders, and API error messages are included regardless of the content capture setting.** An API error message can sometimes repeat part of the request that caused it, so filter or redact these fields at your collector if that's a concern.

- **Events are exported only after an admin configures an OTLP endpoint.** No data flows by default.
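
The redaction described above could look like the following minimal sketch, which assumes events are flattened into dictionaries. The `tool_input` and `tool_parameters` fields come from this article; check `user.email` and `error` against the Cowork monitoring reference.

```python
import hashlib
import hmac

DROP_FIELDS = {"tool_input", "tool_parameters"}


def redact(event: dict, key: bytes) -> dict:
    """Return a copy of the event with sensitive fields removed or masked."""
    cleaned = {k: v for k, v in event.items() if k not in DROP_FIELDS}
    # Replace the address with a keyed hash (HMAC-SHA256)
    # so events from the same user still share one identifier.
    if "user.email" in cleaned:
        email = cleaned["user.email"].lower().encode("utf-8")
        cleaned["user.email"] = hmac.new(key, email, hashlib.sha256).hexdigest()
    # Keep the fact that an error occurred, not its text.
    if "error" in cleaned:
        cleaned["error"] = "[redacted]"
    return cleaned


# Made-up sample event. Load the real key from a secrets manager.
sample = {
    "prompt.id": "p-1",
    "user.email": "user@example.com",
    "tool_input": "/home/user/report.txt",
    "error": "invalid request: ...",
}
safe = redact(sample, key=b"example-key")
print(sorted(safe))  # ['error', 'prompt.id', 'user.email']
```

A keyed hash is harder to reverse than a plain hash, because someone without the key can't hash a list of known addresses and look for matches. In production, you would typically apply these rules in a collector processor so the raw values never reach your destinations.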

---

## Join OpenTelemetry data with the Compliance API

The Compliance API covers Cowork (via Claude, Claude Desktop, and Claude Mobile) and Claude Code (via CLI and Claude Desktop) alongside Claude chats, giving you one audit trail with every session attributable to an individual user. Organizations already using OpenTelemetry can run it in parallel with the Compliance API, and OTel coverage also includes Cowork on web and mobile. Learn more about **[retrieving remote sessions in the Compliance API](https://platform.claude.com/docs/en/manage-claude/compliance-content-data)**.