SCIM provisioning keeps your Enterprise organization's membership and groups in sync with your identity provider. This article covers what gets synced, how syncs are triggered, how to preview a sync before it applies, and what to watch for when resyncing.
Available on the Enterprise plan. For setup instructions, see Set up JIT or SCIM provisioning.
What gets synced
When you connect your identity provider (IdP) to your Enterprise organization through the WorkOS integration, two things sync from your IdP:
Members from your SCIM directory
SCIM groups that you've pushed from your IdP to WorkOS
Group membership in your organization determines which capabilities members with custom roles can access and which group spend limits apply.
Automatic syncing
Your Enterprise organization receives changes from your IdP automatically whenever your IdP pushes member or group updates (adds, removes, or edits) to WorkOS.
Behind the scenes, your organization polls WorkOS for update events every minute and processes them in a queue. This method is eventually consistent: syncs typically complete within minutes but can take several hours during periods of high system traffic.
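The sketch below illustrates why a poll-and-queue design is eventually consistent. It is a simplified model, not the actual sync service. The function names, the event format, the sample emails, and the per-cycle processing limit are all assumptions made for illustration.

```python
from collections import deque


def poll_once(fetch_events, queue):
    """Append newly published update events to the queue (hypothetical helper)."""
    queue.extend(fetch_events())


def drain(queue, members, max_events):
    """Apply up to max_events queued events in arrival order (hypothetical helper)."""
    for _ in range(min(max_events, len(queue))):
        action, email = queue.popleft()
        if action == "add":
            members.add(email)
        elif action == "remove":
            members.discard(email)


# Assumption: events are (action, email) pairs; each inner list is one poll's result.
batches = iter([
    [("add", "ana@example.com"), ("add", "ben@example.com"), ("remove", "cy@example.com")],
    [],
])

members = {"cy@example.com"}
queue = deque()
history = []

# Each loop iteration stands in for one poll, which happens once per minute.
for _ in range(2):
    poll_once(lambda: next(batches), queue)
    drain(queue, members, max_events=2)  # Assumed limit that simulates a backlog.
    history.append(sorted(members))
```

In this model, the removal is still waiting in the queue after the first cycle, so membership briefly lags behind the IdP. It catches up on the second cycle.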
Manual syncing
Some actions trigger a manual sync immediately, and you can also run one on demand.
Actions that trigger a manual sync
Changing the provisioning mode to SCIM. Any member not in your IdP directory is removed, and any member in your IdP directory is added. Wait for this initial resync to finish before configuring group mappings.
Enabling group mappings. The full list of members and groups is updated. The group mapping enforces roles and seat tiers for new and existing members, and you can't override them manually. After saving a new mapping, click "Sync" to recompute roles and seat tiers for existing members.
Using the "Check for updates" button at Organization settings > Groups.
Using the "Sync" button at Organization settings > Organization and access under User provisioning.
Note: When you update seat provisioning or seat roles through group mappings, existing members aren't resynced automatically. Trigger a manual sync to apply the changes.
When you disable group mappings, you can assign member roles and seat tiers manually again. Existing members keep their current roles. New members are assigned the User role; change their role to "Custom" if you want to enable custom role permissions.
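The role rules above can be summarized as a small decision function. This is a minimal sketch of the described behavior, not product code. The function and parameter names are hypothetical, and it assumes that a new member receives the mapped role on joining while group mappings are enabled.

```python
def resolve_role(current_role, mapped_role, mappings_enabled, synced):
    """Return the role a member ends up with (hypothetical helper).

    current_role is None for a new member. synced is True once a manual
    sync has run after the latest mapping change.
    """
    if mappings_enabled:
        # Assumption: new members get the mapped role as they join.
        if current_role is None or synced:
            return mapped_role
        # Existing members aren't resynced until a manual sync runs.
        return current_role
    # Mappings disabled: existing members keep their role, new members get User.
    return current_role if current_role is not None else "User"


before_sync = resolve_role("User", "Custom", mappings_enabled=True, synced=False)
after_sync = resolve_role("User", "Custom", mappings_enabled=True, synced=True)
new_without_mappings = resolve_role(None, "Custom", mappings_enabled=False, synced=False)
```

In this example, the existing member stays a User until the manual sync runs and then becomes Custom. A new member who joins with mappings disabled starts as a User.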
How to manually trigger a sync
You can trigger a manual sync from two places in your admin settings.
From the Groups page
Go to Organization settings > Groups.
Click "Check for updates" under SCIM sync.
Select whether to sync members, groups, or both.
From the Manage SCIM page
Go to Organization settings > Organization and access and scroll to the User provisioning section.
Click "Sync."
Select whether to sync members, groups, or both.
Note: If you trigger a manual sync while background changes are processing, your organization applies the most recent change for each member or group. If multiple changes are queued for the same member or group, you may need to run another sync to make sure everything applies correctly.
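One way to read the note above is as a last-write-wins rule, sketched below. This is an interpretation, not a description of the real implementation. The function name, the change fields, the sequence numbers, and the seat tier label are hypothetical.

```python
def latest_changes(queued):
    """Keep only the most recent queued change per member or group (hypothetical helper)."""
    latest = {}
    # Assumption: a higher "seq" value means a more recent change.
    for change in sorted(queued, key=lambda c: c["seq"]):
        latest[change["target"]] = change  # A later change overwrites an earlier one.
    return latest


queued = [
    {"seq": 1, "target": "ana@example.com", "field": "role", "value": "Admin"},
    {"seq": 2, "target": "ben@example.com", "field": "role", "value": "User"},
    {"seq": 3, "target": "ana@example.com", "field": "seat_tier", "value": "tier-b"},
]

applied = latest_changes(queued)
```

Under this reading, only the seat tier change is kept for ana@example.com and the earlier role change is skipped, which is the kind of gap another sync would close.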
Preview a sync before it applies
When you run a sync, either by resyncing manually or by saving a mapping change, the admin console shows a preview of what the sync will do before anything applies. The preview appears automatically in the sync flow and shows how many members the sync will add, remove, or modify, along with how recent the directory data is.
Review the preview before you confirm. If the numbers don't match what you expect (for example, far more removals than people who actually left), cancel the sync and check your IdP directory and group mappings before continuing.
If a sync would remove an unusually large share of your members, the preview shows a warning. This helps you catch a misconfigured mapping before it removes people who should keep access. When you see this warning, stop and confirm the change is intentional before continuing.
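The preview counts can be thought of as a comparison between current membership and the directory. The sketch below shows one way to compute them and is not the admin console's actual logic. All names and sample data are hypothetical.

```python
from dataclasses import dataclass


@dataclass
class Preview:
    add: int
    remove: int
    modify: int
    share_removed: float


def preview_sync(current, directory):
    """Compare two email-to-role dicts without changing either (hypothetical helper)."""
    add = directory.keys() - current.keys()
    remove = current.keys() - directory.keys()
    # Members present on both sides whose role would change.
    modify = {e for e in current.keys() & directory.keys() if current[e] != directory[e]}
    share_removed = len(remove) / len(current) if current else 0.0
    return Preview(len(add), len(remove), len(modify), share_removed)


current = {
    "ana@example.com": "User",
    "ben@example.com": "User",
    "cy@example.com": "Admin",
    "dee@example.com": "User",
}
directory = {
    "ana@example.com": "Custom",
    "ben@example.com": "User",
    "eli@example.com": "User",
}

preview = preview_sync(current, directory)
```

With this sample data, the sync would add one member, remove two, and modify one. The two removals are half of the organization's current members.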
Member sync vs. group sync
When you trigger a manual sync, you can choose to sync members, groups, or both. Here's what each does:
Member sync updates your organization's record of which members are mapped to seats, seat tiers, and seat roles (Custom, User, Admin, Owner). This can affect members' login access to Claude.
Group sync updates your organization's record of which SCIM groups exist and who belongs to them. Group membership determines which capabilities members with custom roles can use and which group spend limits apply.
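The two options update separate records, which the sketch below models as two keys in a dictionary. It is a rough illustration. The function name, data layout, group name, and seat tier labels are hypothetical.

```python
from copy import deepcopy


def manual_sync(org, directory, members=True, groups=True):
    """Return a copy of org with the selected records refreshed (hypothetical helper)."""
    result = deepcopy(org)
    if members:
        # Member record: who holds a seat, with which seat tier and role.
        result["members"] = deepcopy(directory["members"])
    if groups:
        # Group record: which SCIM groups exist and who belongs to them.
        result["groups"] = deepcopy(directory["groups"])
    return result


# Sample records with placeholder tier and group names.
org = {
    "members": {"ana@example.com": {"tier": "tier-a", "role": "User"}},
    "groups": {"engineering": set()},
}
directory = {
    "members": {"ana@example.com": {"tier": "tier-a", "role": "Custom"}},
    "groups": {"engineering": {"ana@example.com"}},
}

groups_only = manual_sync(org, directory, members=False)
both = manual_sync(org, directory)
```

In this model, a group-only sync adds ana@example.com to the group but leaves the User role in place. The role changes to Custom only when members are synced as well.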
How long manual syncs take
Manual syncs rescan WorkOS for the full list of members and groups to establish an up-to-date baseline. Expect roughly one minute per 100 members in your organization, so a 1,000-member organization takes about 10 minutes to fully resync.
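The rule of thumb above translates into a quick estimate for planning. The function name is hypothetical, and rounding up to a whole minute is an assumption; treat the result as approximate.

```python
import math

MEMBERS_PER_MINUTE = 100  # Roughly one minute per 100 members.


def estimated_sync_minutes(member_count):
    """Approximate manual sync duration in minutes (hypothetical helper)."""
    # Assumption: round up so a partial batch of members counts as a full minute.
    return math.ceil(member_count / MEMBERS_PER_MINUTE)


print(estimated_sync_minutes(1000))  # prints 10
print(estimated_sync_minutes(250))   # prints 3
```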
Verifying your sync status
To check whether your organization's membership and groups are current, you have two options:
Export your member list. Go to Organization settings > Members and click "Export CSV" to download the current view of your membership.
View the WorkOS integration's record. Go to Organization settings > Organization and access and click "Manage SCIM" to see what WorkOS currently holds for your organization.
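One way to combine the two options above is to compare the exported member list with the emails you see in the directory. This is a minimal sketch that takes both as plain lists of emails. The function name and sample data are hypothetical.

```python
def compare_membership(exported_emails, directory_emails):
    """Return (only_in_export, only_in_directory) as sorted lists (hypothetical helper)."""
    exported = {email.strip().lower() for email in exported_emails}
    directory = {email.strip().lower() for email in directory_emails}
    return sorted(exported - directory), sorted(directory - exported)


# A stand-in for the emails in your exported member list.
sample_export = ["ana@example.com", "Ben@example.com"]

only_in_export, only_in_directory = compare_membership(
    sample_export, ["ben@example.com", "cy@example.com"]
)
```

Two empty lists suggest that membership is current. Emails are lowercased before comparison so that capitalization differences don't show up as mismatches.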
Risks to watch for when resyncing
Before you trigger a manual resync, keep these in mind:
Changing the provisioning mode to SCIM removes members not in your IdP directory. Confirm that all existing members are in your IdP directory before changing provisioning mode.
Updating a member's email creates a new member record. The member with the old email is removed, and a new member with the new email is created.
Resyncing cascades to child organizations. If you have multiple organizations with SCIM provisioning under the same parent organization, resyncing one triggers resyncing in the others. This includes sandbox organizations sharing the same parent.
Incomplete group mappings remove members from the organization. When enabling group mapping for SCIM, finish assigning all groups before saving. Any member not included in a role group mapping is removed from the organization. If you enable seat tier mapping, any member not in a seat tier group mapping is also removed.
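The group mapping risk above lends itself to a check before you save. The sketch below lists members who fall outside your planned mappings, assuming you can assemble each member's IdP groups yourself. The function name, group names, and emails are hypothetical.

```python
def members_at_risk(member_groups, role_mapped_groups, tier_mapped_groups=None):
    """List members a planned mapping would leave out (hypothetical helper).

    member_groups maps each email to a set of IdP group names.
    Pass tier_mapped_groups=None when seat tier mapping is disabled.
    """
    at_risk = []
    for email, groups in member_groups.items():
        missing_role = groups.isdisjoint(role_mapped_groups)
        # The seat tier check applies only when seat tier mapping is enabled.
        missing_tier = tier_mapped_groups is not None and groups.isdisjoint(tier_mapped_groups)
        if missing_role or missing_tier:
            at_risk.append(email)
    return sorted(at_risk)


# Assumption: sample groups for illustration only.
member_groups = {
    "ana@example.com": {"engineering", "seats-a"},
    "ben@example.com": {"engineering"},
    "cy@example.com": {"sales"},
}

roles_only = members_at_risk(member_groups, {"engineering"})
roles_and_tiers = members_at_risk(member_groups, {"engineering"}, {"seats-a"})
```

With role mapping alone, only cy@example.com is left out. Enabling seat tier mapping also flags ben@example.com, who belongs to no seat tier group.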


