Available beta and research preview features

Claude offers some features in beta or research preview before they become generally available. This article explains what those labels mean, which features they apply to, and what to expect when you use them.

What the labels mean

Some Claude features are marked as beta or research preview. Both labels signal that a feature is still evolving, but they describe different stages of development.

Research preview

Research preview features are earlier in development. They give you a first look at something we're exploring, and they're more likely to change significantly before they become generally available.

Beta

Beta features are further along in development. They're stable enough for regular use, but we're still refining how they work based on what we learn from the people who use them.

What to expect

When you use a beta or research preview feature, keep the following in mind:

  • The experience may change. We iterate on these features based on how people use them and the feedback they share.

  • Performance and reliability may vary. These features haven't gone through the same level of polish as generally available features.

  • Not every feature graduates. Some beta and research preview features become a permanent part of Claude. Others don't, and we sometimes remove features that don't work out.


Current beta and research preview features

The table below lists the beta and research preview features currently available across our products. Click a feature name to learn more.

Feature    Category             Status
           API and developer    Beta
           Claude Code          Beta
           Artifacts            Beta
           Artifacts            Beta
           Artifacts            Beta
           Artifacts            Beta
           Artifacts            Beta
           Artifacts            Beta
           Enterprise admin     Beta
           Enterprise admin     Beta
           Enterprise admin     Beta
           Enterprise admin     Beta
           Enterprise admin     Beta
           Enterprise admin     Beta
           Connectors           Beta
           Connectors           Beta
           Projects             Beta
           Meetings             Beta

Note: Availability varies by plan. Check each linked article to confirm which plans support the feature.


Share feedback

Feedback on beta and research preview features helps inform our decisions. You can share feedback with our Support team.