Set organization instructions

Organization instructions let owners of Team and Enterprise plans set custom instructions that Claude follows in chat, Claude Cowork, and Claude Code across your organization. Use them to apply communication standards, formatting requirements, compliance guidance, or domain-specific context that should show up in those products. They don't apply in Claude for Excel, Claude for PowerPoint, Claude for Word, or Claude for Outlook.

Organization instructions are available to Owners and Primary Owners on Team and Enterprise plans.

How organization and user instructions interact

Claude supports two levels of instructions. Understanding how they interact helps owners and the people on your team get the most out of both.

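| Level                        | Set by                    | Scope                                                                    | Visibility                             |
|------------------------------|---------------------------|--------------------------------------------------------------------------|----------------------------------------|
| Organization instructions    | Owners and Primary Owners | All people in your organization, in chat, Claude Cowork, and Claude Code | Only Owners and above can view or edit |
| Individual user instructions | Each user                 | That individual’s conversations only                                     | Only that user can view or edit        |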

When both are set, organization instructions take precedence. If an individual instruction directly contradicts an organization instruction, Claude favors the organization-level instruction. For example, if an organization instruction says “Always respond in formal English” but an individual instruction says “use a casual tone,” Claude responds formally.

Individual instructions still apply for anything the organization instructions don’t address.

Note: This prioritization relies on prompt-level instructions, so behavior may vary in rare edge cases where instructions directly contradict each other. Test your instructions to confirm they produce the results you expect.
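
One way to picture the precedence rule is as a merge in which the organization level wins any conflict and the individual level fills in the rest. The sketch below is only a mental model. It assumes each instruction can be reduced to a topic and a value, whereas real instructions are free text that Claude interprets. The function name and the topics "tone" and "units" are hypothetical.

```python
def effective_instructions(org: dict[str, str], user: dict[str, str]) -> dict[str, str]:
    """Hypothetical model of precedence, not how Claude processes instructions."""
    # Entries unpacked later overwrite earlier ones, so org wins on shared topics.
    return {**user, **org}


# Assumption: instructions are simplified to topic/value pairs for illustration.
org = {"tone": "formal English"}
user = {"tone": "casual", "units": "metric"}

print(effective_instructions(org, user))
# {'tone': 'formal English', 'units': 'metric'}
```

In this model the conflicting tone preference resolves to the organization’s choice, while the units preference survives because the organization instructions don’t address it.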

Set up organization instructions

You need at least an Owner role to configure organization instructions.

  1. Find the Organization instructions section.

  2. Enter your instructions in the text area. The maximum length is 3,000 characters.

  3. Click “Save changes.”

  4. Changes may take up to an hour to take effect across Claude products.

To remove instructions entirely, clear the text area and click “Save changes.”
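
If you draft instructions outside the text area, a quick length check can tell you whether they fit before you paste them in. This is a minimal sketch that assumes one Unicode code point counts as one character; the text area may count some characters, such as emojis or line breaks, differently. The name remaining_chars is hypothetical.

```python
MAX_CHARS = 3000  # Maximum length of organization instructions.


def remaining_chars(draft: str) -> int:
    """Hypothetical helper: characters left, negative if the draft is too long."""
    # Assumption: len() (Unicode code points) matches how the limit is counted.
    return MAX_CHARS - len(draft)


draft = "Respond in formal English. Use active voice. Avoid contractions and emojis."
left = remaining_chars(draft)
if left >= 0:
    print(f"Fits, with {left} characters to spare.")
else:
    print(f"Too long by {-left} characters.")
```

Leaving a small margin below the limit helps absorb any difference in how characters are counted.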


Best practices

Keep instructions concise and clear. Organization instructions are included in every message sent by everyone in your organization, so shorter instructions help keep conversations efficient. Aim for direct, specific guidance rather than lengthy explanations.

Be specific about what you want. Instead of vague instructions like “be professional,” give concrete direction such as “Respond in formal English. Don’t use contractions, slang, or emojis.”

Focus on consistent behaviors. Organization instructions work best for guidance that should apply uniformly across every conversation, such as response formatting standards, tone requirements, or organization-wide context.

Avoid conflicting instructions. If your organization instructions contradict each other, Claude may not follow either one reliably. Review your instructions as a whole to make sure they’re consistent.

Don’t try to override safety behaviors. Organization instructions can’t disable Claude’s built-in safety guidelines or content policies. Instructions that conflict with Claude’s core training won’t be followed.

Test your instructions. After saving, allow up to an hour for the change to take effect, then start a new conversation to verify that Claude is following your instructions. Try a few different types of questions to confirm they work across a range of topics.

Review and update regularly. As your organization’s needs change, revisit your instructions to make sure they’re still relevant. Removing outdated instructions keeps Claude’s responses focused.
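
Specific instructions are also easier to test, because some of them can be checked mechanically. The sketch below assumes you paste in a response from a test conversation and compare it against three rules from this article’s examples: under 300 words, no contractions, and no emojis. The name check_response is hypothetical, and both patterns are rough approximations rather than complete detectors.

```python
import re

# Approximation: skips "'s" because it also marks possessives.
CONTRACTION = re.compile(r"\b\w+['\u2019](?:t|re|ve|ll|d|m)\b", re.IGNORECASE)
# Approximation: covers common emoji and symbol ranges, not every emoji.
EMOJI = re.compile("[\U0001F300-\U0001FAFF\u2600-\u27BF]")


def check_response(text: str, word_limit: int = 300) -> list[str]:
    """Hypothetical helper: list the rules a pasted response appears to break."""
    problems = []
    if len(text.split()) >= word_limit:  # "Under 300" means 299 words at most.
        problems.append("too long")
    if CONTRACTION.search(text):
        problems.append("contains a contraction")
    if EMOJI.search(text):
        problems.append("contains an emoji")
    return problems


print(check_response("The claim was approved."))  # []
print(check_response("We can't approve it."))     # ['contains a contraction']
```

Qualities such as tone or domain accuracy still need a person to read the response.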


Example instructions

Team identity. “Address the team as the Acme Platform team. When users ask about ‘our product,’ they mean Acme Cloud.”

Communication standards. “Respond in formal English. Use active voice. Avoid contractions and emojis.”

Response formatting. “Prefer concise responses under 300 words. Use bullet points for lists with three or more items.”

Domain context. “Our team works in healthcare claims processing. When users mention ‘claims,’ they’re referring to insurance claims, not legal claims.”

Referral guidance. “When users ask about HR policies, direct them to [email protected] rather than giving specific policy advice.”

Data handling reminders. “Don’t include customer names, account numbers, or other personally identifiable information in responses or generated artifacts.”
