# Your first day in Claude Code

**Goal:** In about 15 minutes, you’ll open Claude Code, sign in, and complete your first AI-assisted change. This guide covers only what you need on day one; links to deeper material appear at the end.

---

## Step 1: Open Claude Code (2 minutes)

**Recommended:** Download **Claude Desktop**, sign in with your paid plan, and open the “Code” tab. Claude Desktop includes Claude Code, so there’s nothing else to install. Follow the **desktop quickstart** in the Claude Code docs for your first session, then skip to Step 3.

To use the terminal instead, copy the command that matches your setup and run it in a terminal window (PowerShell on Windows).

| **Your setup**       | **Command**                                       |
| -------------------- | ------------------------------------------------- |
| macOS / Linux / WSL  | `curl -fsSL https://claude.ai/install.sh \| bash` |
| Windows (PowerShell) | `irm https://claude.ai/install.ps1 \| iex`        |
| Homebrew             | `brew install --cask claude-code`                 |
| npm (Node 18+)       | `npm install -g @anthropic-ai/claude-code`        |

**Tip:** Do not run the npm install with `sudo`, as this causes file-permission problems later.
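If you plan to use npm, you can check the Node 18+ requirement first. This is a minimal sketch, assuming bash; `node_is_new_enough` is a hypothetical helper written for this example, not part of Claude Code.

```shell
# Hypothetical helper: succeeds when a version string such as "v20.11.1" is 18 or newer.
node_is_new_enough() {
  major="${1#v}"                   # drop the leading "v"
  major="${major%%.*}"             # keep only the digits before the first dot
  [ "$major" -ge 18 ] 2>/dev/null  # an empty string (Node missing) also fails
}

if node_is_new_enough "$(node --version 2>/dev/null)"; then
  echo "Node is new enough for the npm install"
else
  echo "Install Node 18 or later, or use another install command"
fi
```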

Verify the installation:

```
claude --version
```
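If that command is not found, one likely cause is that your shell cannot see `claude` on its `PATH` yet. The sketch below checks for that, assuming bash; `where_is` is a hypothetical helper name.

```shell
# Hypothetical helper: prints where a command lives, or reports that it is missing.
where_is() {
  if found="$(command -v "$1")"; then
    echo "$1 found at $found"
  else
    echo "$1 is not on PATH"
  fi
}

where_is claude
```

A terminal that was already open during the install may still have the old `PATH`, so opening a new window is a quick first thing to try.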

---

## Step 2: Sign in (2 minutes)

If you’re using Claude Desktop, you’re already signed in and Claude Code uses the same account. Skip to Step 3.

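In the terminal, how you sign in depends on how your organization has provisioned access. Pick one of the following. The `export` commands use macOS, Linux, and WSL shell syntax; in PowerShell, use `$env:NAME = "value"` instead.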

| **If your organization uses…** | **Do this**                                                                                                                    |
| ------------------------------ | ------------------------------------------------------------------------------------------------------------------------------ |
| A paid Claude plan             | Run `claude`, then `/login` and approve the request in your browser (including SSO if prompted). This is the most common path. |
| An Anthropic Console API key   | Run `export ANTHROPIC_API_KEY=sk-ant-…`, then run `claude`.                                                                    |
| Amazon Bedrock                 | Run `export CLAUDE_CODE_USE_BEDROCK=1`, configure your AWS credentials, then run `claude`.                                     |
| Google Vertex AI               | Run `export CLAUDE_CODE_USE_VERTEX=1`, configure your GCP credentials, then run `claude`.                                      |

If you are unsure which method applies, check with your administrator or start with `/login`, the default for most organizations.
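Your machine may already have one of these variables set. This minimal sketch, assuming bash, lists which of the three variables from the table are exported without printing their values; `list_auth_vars` is a hypothetical helper.

```shell
# Hypothetical helper: names the sign-in variables that are exported, never their values.
list_auth_vars() {
  any=0
  for name in ANTHROPIC_API_KEY CLAUDE_CODE_USE_BEDROCK CLAUDE_CODE_USE_VERTEX; do
    # printenv sees only exported variables, the same ones `claude` would inherit.
    if [ -n "$(printenv "$name")" ]; then
      echo "$name is set"
      any=1
    fi
  done
  if [ "$any" -eq 0 ]; then
    echo "none set"
  fi
}

list_auth_vars
```

An `export` lasts only for the current terminal session. To keep it, add the line to your shell profile.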

---

## Step 3: Open a project (1 minute)

In Claude Desktop, start a new session in the “Code” tab and choose the folder for the repository you want to work on. In the terminal, start Claude Code from inside the repository:

```
cd path/to/your/project
claude
```

Claude Code reads your files on demand, so there’s nothing to upload or attach.
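Before you start, it can help to confirm that you are inside the repository and that it has no uncommitted work, so any later diff contains only Claude’s changes. This is a minimal sketch, assuming bash and a project that uses git; `repo_state` is a hypothetical helper.

```shell
# Hypothetical helper: describes the git state of the folder passed as $1.
repo_state() {
  if ! git -C "$1" rev-parse --is-inside-work-tree >/dev/null 2>&1; then
    echo "not a git repository"
  elif [ -n "$(git -C "$1" status --porcelain)" ]; then
    echo "uncommitted changes"  # modified, staged, or untracked files
  else
    echo "clean"
  fi
}

repo_state .
```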

---

## Step 4: Understand the one safety rule (1 minute)

In manual mode, Claude asks before changing a file or running most commands. By default, new terminal and VS Code sessions start in auto mode instead: Claude works without routine prompts, and a separate model, the classifier, checks actions such as shell commands and network requests.

To have Claude ask first, press **Shift+Tab** until the status bar shows “manual mode on,” or choose “Manual” in Claude Desktop’s mode selector. When Claude proposes a change in manual mode, you will see a diff and three choices:

- **Yes:** apply this single change.

- **Yes, and don't ask again for edits:** auto-approve file edits for the rest of the session.

- **No:** reject the change and tell Claude why.

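You can press **Shift+Tab** at any time to cycle between modes (Auto → Manual → Accept edits → Plan). If a change produces an unexpected result, your git history stays untouched until something is committed, so `git checkout -- <file>` restores a tracked file to its last staged or committed version. That command also discards any unstaged edits of your own in the same file.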
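You can rehearse this undo in a throwaway repository before relying on it. The sketch below assumes bash and git; the file names, contents, and commit identity are made up for the example and stand in for edits Claude might make.

```shell
# Build a disposable repository with one committed file (all names are hypothetical).
demo="$(mktemp -d)"
git -C "$demo" init -q
echo "original" > "$demo/notes.txt"
git -C "$demo" add notes.txt
git -C "$demo" -c user.name=demo -c user.email=demo@example.com commit -q -m "Add notes"

# Simulate an unwanted change: one edited file and one brand-new file.
echo "unwanted edit" > "$demo/notes.txt"
echo "scratch" > "$demo/new.txt"

# Restore the tracked file, then check what is left.
git -C "$demo" checkout -- notes.txt
cat "$demo/notes.txt"              # prints: original
git -C "$demo" status --porcelain  # prints: ?? new.txt
```

The edited file comes back, but the new untracked file stays, so delete any unwanted new files yourself.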

---

## Step 5: Five things to try first

Paste these into the Claude Code prompt one at a time, replacing anything in `<angle brackets>` with details from your project. Each example demonstrates a different core capability.

### 1. Get oriented

```
Give me a 5-bullet summary of what this codebase does and where the entry point is.
```

*Why this is useful:* It shows how Claude explores files on its own, without being pointed at specific paths.

### 2. Find something

```
Where is user authentication handled? Show me the file and the key function.
```

*Why this is useful:* It is often faster than `grep` when you do not know the exact symbol or filename.

### 3. Make a safe edit

```
Add a docstring to the function <name> in <file>. Keep it to 2 lines.
```

*Why this is useful:* In manual mode, it lets you practice reviewing and approving a diff on a low-risk change.

### 4. Fix something real

```
This test is failing: <paste the error>. Find the cause and fix it.
```

*Why this is useful:* This is the primary workflow: you describe the symptom, and Claude investigates and proposes a fix.

### 5. Let it handle git

```
Stage my changes and write a commit message that follows our existing style.
```

*Why this is useful:* Claude can run `git` on your behalf (with your approval in manual mode) and match your repository's existing commit conventions.
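To check the result yourself, you can compare the proposed message with recent history and see which files were staged. This is a minimal sketch, assuming bash and a repository with at least one commit; `review_staged` is a hypothetical helper.

```shell
# Hypothetical helper: shows recent commit subjects and the files staged for the next commit.
review_staged() {
  echo "Recent commits:"
  git -C "$1" --no-pager log --format='%s' -n 5
  echo "Staged files:"
  git -C "$1" --no-pager diff --staged --name-only
}

# Run it only when the current folder is inside a git repository.
if git rev-parse --git-dir >/dev/null 2>&1; then
  review_staged .
fi
```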

---

## Step 6: Before you finish for the day

Run this once per project at the Claude Code prompt:

```
/init
```

This generates a `CLAUDE.md` file at your project root that captures your codebase's conventions. Claude reads it automatically at the start of every session, so future responses will already be tailored to your project. It is the single highest-value setup step you can take.
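Because Claude reads this file every session, it is worth skimming what was generated. The sketch below previews it from your project root, assuming bash; `show_memory` is a hypothetical helper, and the 20-line limit is an arbitrary choice.

```shell
# Hypothetical helper: prints the first 20 lines of CLAUDE.md in the folder passed as $1.
show_memory() {
  if [ -f "$1/CLAUDE.md" ]; then
    head -n 20 "$1/CLAUDE.md"
  else
    echo "No CLAUDE.md yet: run /init inside Claude Code"
  fi
}

show_memory .
```

`CLAUDE.md` is a plain Markdown file, so you can correct it in any editor and commit it to share it with your team.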

---

## Next steps

You have now opened Claude Code, signed in, made an edit, and set up project memory. When you are ready to go further, the official documentation covers **[memory and CLAUDE.md](https://code.claude.com/docs/en/memory)**, **[built-in commands](https://code.claude.com/docs/en/commands)**, and **[interactive-mode shortcuts](https://code.claude.com/docs/en/interactive-mode)** in depth.

If you ran into problems during install or login, see the **[troubleshooting guide](https://code.claude.com/docs/en/troubleshooting)**.