Troubleshoot Claude Code installation and authentication

These ten issues account for the large majority of installation and authentication support tickets related to Claude Code. Each entry includes the most reliable fix.

Note: If you’re using Claude Code in Claude Desktop, there’s nothing to install. Sign in to the app with your paid Claude plan and open the “Code” tab. If a terminal install is giving you trouble, Claude Desktop is also the quickest way to get unblocked.

1. claude: command not found right after installing.

The installer added claude to your PATH, but your current shell has not picked it up yet. Open a new terminal, or run source ~/.zshrc (or ~/.bashrc). On Windows, close and reopen PowerShell.
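
To see whether your current shell can find the binary, you can try a quick check like this minimal sketch. The check_on_path helper is a hypothetical name used for illustration, not part of Claude Code.

```shell
# Hypothetical helper: report where a command resolves in this shell, if anywhere.
check_on_path() {
  if resolved=$(command -v "$1"); then
    echo "found: $resolved"
  else
    echo "missing: $1 is not on PATH in this shell"
  fi
}

check_on_path claude
```

Run it before and after reloading your profile. If claude is still missing in a brand-new terminal, the PATH entry probably went into a profile file your shell does not read.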

2. npm install fails with EACCES / permission denied.

This usually means an earlier install was run with sudo, or your global npm directory is owned by root. Do not use sudo. Instead, use the native installer (curl -fsSL https://claude.ai/install.sh | bash), or change npm's prefix with npm config set prefix ~/.npm-global and add ~/.npm-global/bin to your PATH.
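
The npm prefix fix can be sketched as follows, assuming a bash or zsh profile file. Both function names are hypothetical helpers for illustration.

```shell
# Hypothetical helper: append a line to a file only if it is not already there.
append_once() {
  grep -qxF -e "$1" "$2" 2>/dev/null || printf '%s\n' "$1" >> "$2"
}

# Hypothetical helper: move npm's global prefix to a directory you own,
# then record its bin directory in the profile file passed as $1.
use_user_npm_prefix() {
  mkdir -p "$HOME/.npm-global"
  npm config set prefix "$HOME/.npm-global" || return 1
  # Single quotes keep $HOME and $PATH literal so they expand at shell startup.
  append_once 'export PATH="$HOME/.npm-global/bin:$PATH"' "$1"
}

# Usage (assumes zsh; pass ~/.bashrc for bash):
# use_user_npm_prefix ~/.zshrc
```

Skip this if you manage Node with nvm: nvm already keeps global packages in your home directory and is not compatible with a custom npm prefix.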

3. "Node version not supported" or silent crash on launch.

Claude Code requires Node 18 or later. Check your version with node -v. If it is older, install a current version via nvm install --lts, or use the native installer, which bundles its own runtime and avoids this issue entirely.
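
If you want to script the check, a minimal sketch compares the major version from node -v against 18. The node_version_ok helper is hypothetical.

```shell
# Hypothetical helper: succeed if a version string like "v20.11.0" is 18 or later.
node_version_ok() {
  major=${1#v}          # drop the leading "v"
  major=${major%%.*}    # keep only the part before the first dot
  case $major in
    ''|*[!0-9]*) return 1 ;;   # empty (Node not installed) or not a number
  esac
  [ "$major" -ge 18 ]
}

if node_version_ok "$(node -v 2>/dev/null)"; then
  echo "Node version is supported"
else
  echo "Node is missing or too old: run nvm install --lts or use the native installer"
fi
```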

4. WSL: claude runs the Windows Node instead of Linux Node.

The Windows PATH leaks into WSL and overrides nvm. Prepend your Linux Node to PATH in ~/.bashrc, placing this line after the lines that load nvm (nvm current only works once nvm is loaded): export PATH="$HOME/.nvm/versions/node/$(nvm current)/bin:$PATH"
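
To confirm which side each tool comes from, you can inspect the resolved paths. This sketch assumes WSL's default of mounting Windows drives under /mnt; the origin_of helper is hypothetical.

```shell
# Hypothetical helper: classify a resolved path.
# Assumption: Windows drives are mounted under /mnt (the WSL default).
origin_of() {
  case $1 in
    '')     echo "not found" ;;
    /mnt/*) echo "windows" ;;
    *)      echo "linux" ;;
  esac
}

for tool in node npm claude; do
  echo "$tool: $(origin_of "$(command -v "$tool" || true)")"
done
```

After the PATH change and a new shell, all three should report linux.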

5. Installer hangs or fails behind a corporate network.

The download host (storage.googleapis.com) is likely blocked. Set your proxy first with export HTTPS_PROXY=http://proxy.example.com:port (substituting your proxy's host and port), then re-run the installer. If that is not possible, ask your IT team for the offline package.
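
A minimal sketch that sets the proxy and tests the download host before retrying, so a blocked host fails fast instead of hanging. The helper names, the 10-second timeout, and port 8080 are assumptions for illustration.

```shell
# Hypothetical helper: export HTTPS_PROXY from a host and a numeric port.
set_proxy() {
  case ${2:-} in
    ''|*[!0-9]*) echo "port must be a number" >&2; return 1 ;;
  esac
  export HTTPS_PROXY="http://$1:$2"
}

# Hypothetical helper: succeed if the host returns any HTTP response within 10 seconds.
# -f is omitted on purpose: an HTTP error status still proves the host is reachable.
can_reach() {
  curl -sS --max-time 10 -o /dev/null "https://$1/"
}

# Usage (proxy host and port 8080 are placeholders):
# set_proxy proxy.example.com 8080 &&
#   can_reach storage.googleapis.com &&
#   curl -fsSL https://claude.ai/install.sh | bash
```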

6. SELF_SIGNED_CERT_IN_CHAIN or other TLS errors.

Your company's network injects its own certificate into TLS connections. Point Node at the corporate CA bundle with export NODE_EXTRA_CA_CERTS=/path/to/company-ca.pem, and add that line to your shell profile so it persists.
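
One way to set the variable and persist it is sketched here, with a basic check that the file looks like a PEM certificate (the format Node expects). The trust_corporate_ca helper is hypothetical, and it assumes you pass an absolute path.

```shell
# Hypothetical helper: $1 = absolute path to the CA bundle, $2 = shell profile file.
trust_corporate_ca() {
  if ! grep -q 'BEGIN CERTIFICATE' "$1" 2>/dev/null; then
    echo "not a readable PEM certificate file: $1" >&2
    return 1
  fi
  export NODE_EXTRA_CA_CERTS="$1"   # applies to this shell
  line="export NODE_EXTRA_CA_CERTS=\"$1\""
  # Append to the profile only if the exact line is not already there.
  grep -qxF -e "$line" "$2" 2>/dev/null || printf '%s\n' "$line" >> "$2"
}

# Usage (assumes zsh; pass ~/.bashrc for bash):
# trust_corporate_ca /path/to/company-ca.pem ~/.zshrc
```

Node reads NODE_EXTRA_CA_CERTS only when a process starts, so restart claude after setting it.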

7. /login opens a browser but the terminal never finishes ("Waiting for authentication…").

This usually means the localhost callback is blocked, which is common over remote SSH, in devcontainers, or behind a strict firewall. Use the manual flow instead: copy the URL printed in the terminal, complete login in any browser, then paste the returned code back into the terminal.
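
If you are unsure whether you are in one of these environments, a rough check like this sketch can help. The login_hint helper is hypothetical, and the signals it uses (SSH_CONNECTION and /.dockerenv) are heuristics that will not detect a firewall.

```shell
# Hypothetical helper: guess whether the browser can reach this machine's localhost.
login_hint() {
  if [ -n "${SSH_CONNECTION:-}" ]; then
    # OpenSSH sets SSH_CONNECTION in remote sessions.
    echo "ssh session: use the manual flow"
  elif [ -f /.dockerenv ]; then
    # Assumption: Docker-based containers have this marker file.
    echo "container: use the manual flow"
  else
    echo "looks local: check your firewall if login still hangs"
  fi
}

login_hint
```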

8. "Not authenticated" even though you set ANTHROPIC_API_KEY.

There are three common causes. First, the key may have been exported in a different shell (run echo $ANTHROPIC_API_KEY to check). Second, you may not have approved the key yet: Claude Code prompts once on first use, and ANTHROPIC_API_KEY takes precedence over any OAuth session only after you approve it. Third, the key may be a Console key while your organization requires SSO login instead.
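
For the first cause, this minimal sketch checks the variable without printing the secret. It also catches a key that is set but not exported, which echo shows but claude cannot see. The key_status helper is hypothetical; paste it into the same shell you launch claude from.

```shell
# Hypothetical helper: report the key's state without revealing its value.
key_status() {
  if [ -n "$(printenv ANTHROPIC_API_KEY)" ]; then
    # printenv is a child process, so it sees only exported variables.
    echo "exported"
  elif [ -n "${ANTHROPIC_API_KEY:-}" ]; then
    echo "set but not exported: run export ANTHROPIC_API_KEY"
  else
    echo "not set in this shell"
  fi
}

key_status
```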

9. Bedrock / Vertex: "Could not load credentials."

Claude Code uses the standard provider SDKs, so the fix is the same as for any AWS/GCP CLI tool. For Bedrock, confirm aws sts get-caller-identity works and AWS_REGION is set to a region where your model is enabled. For Vertex, confirm gcloud auth application-default login has been run and that ANTHROPIC_VERTEX_PROJECT_ID and CLOUD_ML_REGION are set.
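
These checks can be sketched as a small preflight, assuming the aws or gcloud CLI is installed. The function names are hypothetical, and gcloud auth application-default print-access-token is used here as a stand-in test that the login step was completed.

```shell
# Hypothetical helper: print each named variable that is unset, empty, or not exported.
missing_vars() {
  for name in "$@"; do
    [ -n "$(printenv "$name")" ] || echo "missing: $name"
  done
}

# Hypothetical helper: Bedrock needs a region and working AWS credentials.
check_bedrock() {
  missing_vars AWS_REGION
  aws sts get-caller-identity >/dev/null && echo "AWS credentials OK"
}

# Hypothetical helper: Vertex needs a project, a region, and default credentials.
check_vertex() {
  missing_vars ANTHROPIC_VERTEX_PROJECT_ID CLOUD_ML_REGION
  # The token is discarded; only success or failure matters.
  gcloud auth application-default print-access-token >/dev/null &&
    echo "GCP credentials OK"
}

# Usage: run check_bedrock or check_vertex in the shell you launch claude from.
```

A passing check confirms credentials only, not that your model is enabled in that region.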

10. It installed and authenticated, but every request errors with 403 / "model not available."

Your account exists but does not have access to the model Claude Code is requesting. On an Enterprise plan, confirm that your seat is active in your organization's admin settings. On Bedrock or Vertex, confirm that the specific Claude model is enabled in that region or project. As a quick workaround, run /model and select a model you know you have access to.
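
On Bedrock, a minimal sketch like this lists the Anthropic model IDs offered in a region, assuming the aws CLI is configured and your role may list foundation models. The helper name and the example region are assumptions.

```shell
# Hypothetical helper: print Anthropic model IDs offered in region $1, one per line.
list_anthropic_models() {
  aws bedrock list-foundation-models \
    --by-provider anthropic \
    --region "$1" \
    --query 'modelSummaries[].modelId' \
    --output text | tr '\t' '\n'   # text output is tab-separated
}

# Usage (us-east-1 is a placeholder region):
# list_anthropic_models us-east-1
```

A model missing from this list points to the wrong region. A model that is listed may still need access enabled for your account.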

Still stuck?

Run claude doctor from your normal shell (not from inside a Claude session). It prints a diagnostic report you can attach to a support ticket. For the full list of known issues, see the troubleshooting guide.
