# Models, usage, and limits in Claude Code

This guide explains which model you are using, how usage is metered, and how to keep long sessions within their context and usage limits.

---

## How usage is metered

How you signed in determines how usage is metered. Everything else about Claude Code behaves the same way regardless.

| **You signed in with…**                                                                | **You get**                                                                      | **What "running out" looks like**                      |
| -------------------------------------------------------------------------------------- | -------------------------------------------------------------------------------- | ------------------------------------------------------ |
| Claude Enterprise seat (signed in through Claude Desktop, or `/login` in the terminal) | A pool of usage included in your organization's plan, reset on a rolling window. | A "limit reached, resets at *time*" message.           |
| API key (Console, Bedrock, Vertex, or Microsoft Foundry)                               | Pay-as-you-go, billed per token to that cloud or Console account.                | No hard stop; the account is charged for what it uses. |

If you signed in with an Enterprise seat, you generally do not need to think about tokens until you reach a limit. If you are using an API key, the **`/cost`** command shows your running spend for the current session.
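
To make per-token billing concrete, here is a minimal sketch of how a session's spend adds up. The `session_cost` helper, the token counts, and the rates are hypothetical. It ignores prompt caching and is not how `/cost` is implemented.

```python
def session_cost(turns, input_rate, output_rate):
    """Return dollars spent; rates are dollars per million tokens."""
    total_in = sum(sent for sent, _ in turns)
    total_out = sum(received for _, received in turns)
    return (total_in * input_rate + total_out * output_rate) / 1_000_000


# Hypothetical (input_tokens, output_tokens) for three turns.
turns = [(10_000, 1_000), (15_000, 2_000), (25_000, 2_000)]

# Placeholder rates, not real prices; check your provider's pricing page.
print(f"${session_cost(turns, input_rate=2.0, output_rate=10.0):.2f}")  # $0.15
```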

---

## Choosing a model

Run **`/model`** at any time to see which model you're using, check which models are available to your account, and switch between them. Your default model depends on how you signed in and on your organization's settings. As a rough guide:

- **Opus** is the recommended starting point for most coding. It offers deeper reasoning for harder problems such as large cross-cutting refactors, difficult debugging, or architectural decisions. It also consumes more of your quota per turn than Sonnet, so consider switching to Sonnet for routine work.

- **Sonnet** is a good choice for lighter, well-scoped tasks. It is fast, capable, and cost-efficient.

- **Haiku** is the fastest and cheapest option, well suited to quick lookups, simple edits, or high-volume scripted runs.

You can change models mid-session without losing your conversation. A common pattern is to plan with Opus and execute with Sonnet.

**Note:** Exact model names, versions, and availability change over time. The `/model` command is always the source of truth for your account.

---

## What actually consumes tokens

Every turn sends three things to the model:

1. **The conversation so far:** every previous message in this session.

2. **Project context:** your `CLAUDE.md` and any files Claude has read.

3. **Your new prompt.**

Of these, the conversation grows the fastest. A long debugging session in which Claude has read twenty files and produced fifteen diffs resends all of that material with every subsequent message. This accumulation is what drives up cost and fills the context window.
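
The sketch below models those three parts to show how resending history compounds. It is a simplification: the `input_tokens_per_turn` helper and all token counts are hypothetical, project context is held constant, and caching is ignored.

```python
def input_tokens_per_turn(turns, project_context):
    """Return the input size of each turn: history + project context + prompt."""
    history = 0
    sent = []
    for prompt, reply in turns:
        sent.append(history + project_context + prompt)
        history += prompt + reply  # both join the history for later turns
    return sent


# Assumption: 200-token prompts, 1,800-token replies, 3,000 tokens of context.
short = input_tokens_per_turn([(200, 1_800)] * 10, project_context=3_000)
long = input_tokens_per_turn([(200, 1_800)] * 20, project_context=3_000)

print(short[0], short[-1])    # 3200 21200
print(sum(short), sum(long))  # 122000 444000
```

Each turn grows linearly, so the session total grows roughly quadratically: with these numbers, doubling the turns more than triples the input sent.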

---

## Managing the context window

The **context window** is the maximum amount of text the model can consider at once. Claude Code shows a live indicator of how full it is. As it fills up, Claude recalls the oldest parts of the conversation less reliably, and response quality drops.

Two commands keep it under control:

- **`/clear`** wipes the conversation and starts fresh. Your `CLAUDE.md` and project files remain available; only the chat history is removed. Use this whenever you switch tasks, as it is the single most effective lever for both quality and cost.

- **`/compact`** summarizes the conversation so far into a short recap, freeing up space while preserving the essential context. Use this when you are mid-task and need to keep going. Claude Code also auto-compacts when you get close to the limit, so you will rarely hit a hard wall.

**Rule of thumb:** use `/clear` when starting a new task, and `/compact` when continuing a long one.
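
One way to picture the difference between the two commands is a toy model that tracks only token counts. The `Session` class, its methods, and the sizes are hypothetical stand-ins, not Claude Code internals.

```python
from dataclasses import dataclass, field


@dataclass
class Session:
    """Hypothetical model of context usage, measured in tokens."""

    project_context: int
    history: list = field(default_factory=list)

    def context_used(self):
        return self.project_context + sum(self.history)

    def compact(self, recap_tokens):
        # Replace the history with one recap, never larger than the original.
        self.history = [min(recap_tokens, sum(self.history))]

    def clear(self):
        # Drop the history entirely; project context is untouched.
        self.history = []


session = Session(project_context=3_000, history=[40_000, 35_000, 25_000])
print(session.context_used())  # 103000
session.compact(recap_tokens=2_000)  # assumed recap size
print(session.context_used())  # 5000
session.clear()
print(session.context_used())  # 3000
```

Both operations recover most of the space. The difference is whether a recap of the task survives.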

---

## Five habits that stretch your usage furthest

Almost every "I burned through my limit by lunchtime" report traces back to skipping one of these five habits.

### 1. Clear between tasks

Every previous message is resent on every turn, so a session that has wandered through three unrelated problems pays for all three on each new message.

**In practice:** you just finished debugging a login redirect and now want to write a database migration. Run `/clear` first. A simple test: if your next prompt would make perfect sense in a brand-new session, clear before sending it. Your `CLAUDE.md` and project files stay put; only the chat history goes.

**One warning:** `/clear` cannot be undone. If you might still need something from the history, copy it out first or run `/compact` instead, which preserves a summary rather than wiping everything.
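
A rough estimate of what clearing saves, assuming three unrelated tasks of ten turns each. The `total_input` helper and the token figures are hypothetical, and caching is ignored.

```python
def total_input(tasks, growth_per_turn, fixed_per_turn, clear_between):
    """Sum the input tokens sent across consecutive tasks in one session."""
    history = total = 0
    for turns in tasks:
        if clear_between:
            history = 0  # models running /clear before each task
        for _ in range(turns):
            total += fixed_per_turn + history
            history += growth_per_turn
    return total


# Assumption: each turn adds 2,000 tokens of history, and project context
# plus the new prompt come to 3,200 tokens per turn.
tasks = [10, 10, 10]
print(total_input(tasks, 2_000, 3_200, clear_between=False))  # 966000
print(total_input(tasks, 2_000, 3_200, clear_between=True))   # 366000
```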

### 2. Match the model to the job

Opus costs several times more per turn than Sonnet, and Sonnet more than Haiku. Spending Opus on routine work is the fastest way to drain a daily limit.

**Reasonable defaults:** Opus for most coding (features, debugging, refactors, architecture calls); Sonnet for lighter, well-scoped tasks; Haiku for quick mechanical work (renames, log lines, regex explanations, boilerplate).
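
To see why matching matters, this sketch compares running a day's turns entirely on Opus with following the defaults above. The relative weights, the task mix, and the `usage` helper are made-up assumptions that only preserve the ordering Opus > Sonnet > Haiku.

```python
# Assumption: illustrative relative cost per turn, not real pricing.
WEIGHT = {"opus": 6, "sonnet": 2, "haiku": 1}

# The defaults from this section, keyed by kind of work.
DEFAULT_MODEL = {"coding": "opus", "well_scoped": "sonnet", "mechanical": "haiku"}


def usage(turns_by_kind, model_for):
    """Return total relative usage, given a function mapping work to a model."""
    return sum(n * WEIGHT[model_for(kind)] for kind, n in turns_by_kind.items())


day = {"coding": 10, "well_scoped": 20, "mechanical": 30}  # hypothetical mix
print(usage(day, lambda kind: "opus"))  # 360
print(usage(day, DEFAULT_MODEL.get))    # 130
```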

### 3. Point at files instead of pasting them

Anything you paste sits in context, in full, for the rest of the session. Referencing a file by path lets Claude read selectively and focus on the part you care about.

**In practice:** instead of pasting `auth.ts`, write "look at the `validateToken` function in `src/auth.ts`". (Note that the `@` prefix injects the entire file plus its `CLAUDE.md` tree into context, so use a bare path when you are trying to *save* tokens.) Trim logs and stack traces to the relevant 20 or 30 lines before pasting. Put anything large (lockfiles, build logs, data dumps) on disk and reference the path.
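
Trimming a log can be scripted. This minimal sketch keeps a window of lines around the first apparent error. The `trim_log` helper, its keyword pattern, the window sizes, and the sample log are all assumptions to adapt to your own output.

```python
import re


def trim_log(text, pattern=r"error|exception|traceback", before=5, after=20):
    """Return the lines around the first match, or the tail if none matches."""
    lines = text.splitlines()
    for i, line in enumerate(lines):
        if re.search(pattern, line, re.IGNORECASE):
            return "\n".join(lines[max(0, i - before) : i + after + 1])
    return "\n".join(lines[-(before + after + 1) :])


# Synthetic log: 500 lines, one error, then 500 more lines.
log = "\n".join(
    [f"step {n} ok" for n in range(500)]
    + ["ERROR: token expired"]
    + [f"cleanup {n}" for n in range(500)]
)
print(len(trim_log(log).splitlines()))  # 26
```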

### 4. Keep `CLAUDE.md` lean

This file is prepended to *every* turn. Prompt caching means turns after the first are billed at the much cheaper cache-read rate, so the dollar cost is lower than the raw line count suggests, but it still occupies context-window space on every message.
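
A back-of-the-envelope sketch of that effect, assuming the cache stays valid for the whole session. The `billed_equivalent` helper and the file size are illustrative. The two multipliers (relative to the base input price) are the 5-minute cache write rate (1.25x) and the cache read rate on Claude Opus 5.6 and Claude Sonnet 5.6 (0.05x); the read rate ranges from 0.025x to 0.1x depending on the model.

```python
def billed_equivalent(size, turns, write_mult=1.25, read_mult=0.05):
    """Return the file's cost expressed in base-price input tokens."""
    if turns < 1:
        return 0
    # First turn writes the cache, later turns read it.
    return round(size * write_mult + size * read_mult * (turns - 1))


size, turns = 2_000, 41  # hypothetical file size in tokens, and turn count
print(size * turns)                    # 82000 (no caching)
print(billed_equivalent(size, turns))  # 6500 (with caching)
```

The discount applies only to billing. In this example the file still takes up 2,000 tokens of the context window on each of the 41 turns.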

**The rule: two strikes, keep it tight.** Only add a note the second time you have to correct Claude on the same thing (first-time issues are usually one-offs). Keep the file under roughly 200 lines; if something new needs to go in and there's no room, something old has to come out.

**When to update it:** right after a session where you had to correct Claude twice on the same thing. That's when the fix is fresh and takes a minute to write down. Every few weeks, read the whole file and delete anything that is no longer true or whose purpose you can't remember. Stale notes are worse than missing notes because they actively misdirect Claude.
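
Both halves of the rule are easy to check mechanically. In this sketch, the helper names and the list of corrections are hypothetical, and it assumes `CLAUDE.md` sits in the current directory.

```python
from collections import Counter
from pathlib import Path


def notes_to_add(corrections):
    """Return topics corrected at least twice (the two-strikes rule)."""
    return sorted(topic for topic, n in Counter(corrections).items() if n >= 2)


def lines_over_budget(text, budget=200):
    """Return how many lines must come out to meet the budget."""
    return max(0, len(text.splitlines()) - budget)


# Hypothetical corrections jotted down during a session.
print(notes_to_add(["test runner", "date format", "test runner"]))  # ['test runner']

path = Path("CLAUDE.md")  # assumption: run from the project root
if path.exists():
    print(lines_over_budget(path.read_text(encoding="utf-8")), "lines over budget")
```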

### 5. Ask for a plan before big changes

A plan costs a few hundred tokens. A wrong 400-line diff costs thousands of tokens to generate and thousands more to regenerate after you revert it, plus the turns spent explaining what went wrong.

**In practice:** for anything touching more than two or three files, switch to Plan Mode or just ask: "Before changing anything, list the files you'll touch and what you'll do in each." Read the list, correct it in plain English ("skip `legacy/`, and don't touch the tests yet"), then let Claude execute.
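
The trade-off can be framed as a break-even point: a plan pays for itself once the chance of a wrong first diff, times the cost of the redo, exceeds the cost of the plan. The sketch below optimistically assumes the plan prevents the redo entirely; the `break_even` helper and all token figures are hypothetical.

```python
def break_even(plan_tokens, diff_lines, tokens_per_line, explain_tokens):
    """Return the failure probability above which planning saves tokens."""
    redo_cost = diff_lines * tokens_per_line + explain_tokens
    return plan_tokens / redo_cost


# Assumption: 300-token plan, about 10 tokens per diff line,
# and 1,000 tokens spent explaining what went wrong.
print(f"{break_even(300, 400, 10, 1_000):.0%}")  # 6%
```

Under these numbers, planning wins if the unplanned diff would be wrong more than about 6% of the time.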

**Pro tip: plan with Opus, execute with Sonnet.** The highest-value use of Opus is writing the plan itself, where deeper reasoning actually pays off. Once a good plan exists, execution is mostly mechanical and Sonnet handles it at a fraction of the cost. This pattern is built in as `/model opusplan`, which uses Opus while planning and Sonnet for execution. Switching models doesn't clear the conversation, so Sonnet still sees everything Opus produced.

---

## What to do when you reach a limit

- **Enterprise seat users:** the message tells you when your window resets. In the meantime you can switch to a lighter model with `/model`, or, if your organization allows it, temporarily fall back to an API key.

- **API key users:** there is no usage cap, but check `/cost` and your Console or cloud-provider dashboard if spend is a concern. Unexpectedly high numbers almost always trace back to very long sessions that were never cleared.

- **Context window full** (which is different from a usage limit): run `/compact` to keep going, or `/clear` if the older history is no longer needed.

---

## Quick reference

| **Command** | **What it does**                                          |
| ----------- | --------------------------------------------------------- |
| `/model`    | See and switch available models.                          |
| `/cost`     | Show this session's token and dollar usage (API billing). |
| `/clear`    | Start a fresh conversation (project memory stays).        |
| `/compact`  | Summarize history to free up context.                     |
| `/context`  | Inspect what is currently loaded into context.            |