# Give Claude context: CLAUDE.md and better prompts

Claude Code works well out of the box, but it becomes noticeably more effective once it knows your project's conventions and once you adopt a few prompting habits. This guide covers both.

---

## Part 1 — CLAUDE.md: your project's memory

### What it is

`CLAUDE.md` is a plain markdown file that Claude automatically reads at the start of **every** session launched in the directory that contains it (or in a directory below it). Think of it as the briefing you would give a capable new teammate on their first morning: how the team does things, what to avoid, and where the important pieces live.

You do not need to reference it in prompts or attach it manually. If the file exists at or above your working directory, Claude has already read it.

### Where it lives

Claude looks in a few places and merges what it finds, from broad to specific:

| **Location**            | **Scope**                                                                                            | **Good for**                                                                         |
| ----------------------- | ---------------------------------------------------------------------------------------------------- | ------------------------------------------------------------------------------------ |
| `~/.claude/CLAUDE.md`   | Every project on your machine                                                                        | Personal preferences (for example, "I use pnpm, not npm" or "always suggest tests"). |
| `<repo-root>/CLAUDE.md` | This project                                                                                         | Architecture, conventions, and commands. **This is the main one.**                   |
| `<subdir>/CLAUDE.md`    | That subdirectory (loaded on demand when Claude reads files in that directory, not at session start) | Module-specific rules (for example, different conventions in `frontend/` vs `api/`). |

Most teams only need the project-root file. Commit it to git so the whole team benefits.
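
The broad-to-specific order in the table can be sketched as a small lookup. This is an illustration, not Claude Code's actual loader: the function name `memory_files_for`, the example paths, and the `on_disk` set (standing in for the file system) are all hypothetical, and the sketch assumes every directory between the repo root and the file being read can contribute a `CLAUDE.md`.

```python
from pathlib import PurePosixPath


def memory_files_for(target, repo_root, home, on_disk):
    """Hypothetical helper: list the CLAUDE.md files relevant to `target`, broadest first."""
    target, repo_root = PurePosixPath(target), PurePosixPath(repo_root)

    # Personal preferences come first, then the project-root file.
    candidates = [
        PurePosixPath(home) / ".claude" / "CLAUDE.md",
        repo_root / "CLAUDE.md",
    ]

    # Assumption: each directory on the way down to the target may add its own file.
    directory = repo_root
    for part in target.parent.relative_to(repo_root).parts:
        directory = directory / part
        candidates.append(directory / "CLAUDE.md")

    # Keep only the files that exist.
    return [str(path) for path in candidates if str(path) in on_disk]


# Hypothetical layout used only for this example.
on_disk = {
    "/home/dev/.claude/CLAUDE.md",
    "/work/app/CLAUDE.md",
    "/work/app/frontend/CLAUDE.md",
    "/work/app/api/CLAUDE.md",
}
print(memory_files_for("/work/app/api/routes.ts", "/work/app", "/home/dev", on_disk))
```

In this layout, reading a file under `api/` brings in the personal, project, and `api/` files, while the `frontend/` rules stay out of context.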

### How it's loaded (and what it costs)

The files at and above your working directory are read at session start and delivered to Claude as a user message immediately after the system prompt (not embedded inside the system prompt itself). Subdirectory `CLAUDE.md` files are loaded later, on demand, when Claude reads files in that subdirectory. The contents are neither summarized nor truncated, and they are not re-read from disk on each turn. If you edit a file mid-session, the change is picked up the next time you run `/compact` or open the file via `/memory`; otherwise it takes effect in your next session.
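
One way to picture this timing is as a snapshot that only refreshes at specific moments. The sketch below is a simplified model under stated assumptions, not the real implementation: `SessionMemory`, its methods, and the `disk` dictionary (standing in for the file system) are hypothetical, and the personal `~/.claude/CLAUDE.md` file is left out for brevity.

```python
from pathlib import PurePosixPath


class SessionMemory:
    """Hypothetical model of when CLAUDE.md contents enter a session."""

    def __init__(self, disk, cwd):
        self.disk = disk    # assumption: path -> file contents
        self.loaded = {}    # the snapshot Claude currently sees
        cwd = PurePosixPath(cwd)
        # Session start: files at and above the working directory, broadest first.
        for directory in [*reversed(list(cwd.parents)), cwd]:
            self._load(directory)

    def _load(self, directory):
        path = str(directory / "CLAUDE.md")
        if path in self.disk and path not in self.loaded:
            self.loaded[path] = self.disk[path]

    def on_file_read(self, path):
        # On demand: reading a file pulls in the CLAUDE.md beside it, if any.
        self._load(PurePosixPath(path).parent)

    def refresh(self):
        # Stands in for /compact or opening the file via /memory.
        for path in self.loaded:
            self.loaded[path] = self.disk[path]


disk = {"/app/CLAUDE.md": "use npm", "/app/api/CLAUDE.md": "auth on every route"}
session = SessionMemory(disk, "/app")

disk["/app/CLAUDE.md"] = "use pnpm"      # edit the file mid-session
print(session.loaded["/app/CLAUDE.md"])  # prints "use npm": the snapshot is unchanged
session.refresh()
print(session.loaded["/app/CLAUDE.md"])  # prints "use pnpm"
```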

For Claude for Enterprise customers, the cost picture is better than "loaded on every request" might suggest. Claude Code applies Anthropic's prompt caching to `CLAUDE.md`. The first request in a session pays the full input-token price for the file; subsequent requests within roughly five minutes of each other hit the cache and are billed at the much lower cache-read rate. The cache is content-addressed, so any change to `CLAUDE.md` invalidates it and the next request pays full price again.
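
The hit-or-miss behavior can be approximated with a toy model. This is a minimal sketch, assuming an exact five-minute window that restarts on each request and a cache key derived from the file's contents alone; the SHA-256 key and the name `classify_requests` are illustrative choices, not details of Anthropic's caching system.

```python
import hashlib

CACHE_TTL_MINUTES = 5  # assumption: "roughly five minutes" treated as exactly five


def classify_requests(requests):
    """Hypothetical helper: label each (minute, file_contents) request by how it is billed."""
    last_used = {}  # content hash -> minute of the most recent request
    labels = []
    for minute, contents in requests:
        # Content-addressed: different contents produce a different key.
        key = hashlib.sha256(contents.encode("utf-8")).hexdigest()
        hit = key in last_used and minute - last_used[key] <= CACHE_TTL_MINUTES
        labels.append("cache-read" if hit else "full-price")
        last_used[key] = minute  # each request restarts the window
    return labels


timeline = [
    (0, "v1"),   # first request: full price
    (2, "v1"),   # within the window: cache read
    (6, "v1"),   # four minutes after the previous request: cache read
    (20, "v1"),  # long idle gap: full price
    (21, "v2"),  # file changed: full price
    (22, "v2"),  # within the window again: cache read
]
print(classify_requests(timeline))
```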

In practice, a sizeable `CLAUDE.md` is billed at the full input rate once per session, plus once after any idle gap long enough for the cache to expire or any edit that Claude picks up, rather than once per message. It is still worth keeping the file lean to save context-window space and preserve signal-to-noise, but you do not need to ration lines purely to control per-message spend. In the Enterprise usage dashboard, the file's footprint will show up almost entirely as cache-read tokens rather than standard input tokens.
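
A rough back-of-the-envelope comparison shows the size of the effect. All symbols here are introduced for illustration: $T$ is the file's size in tokens, $n$ the number of requests in a session, $m$ the number of those that miss the cache, $p_{\text{in}}$ and $p_{\text{read}}$ the per-token input and cache-read prices, and $r = p_{\text{read}} / p_{\text{in}}$. The sketch bills misses at the plain input rate and ignores any separate charge for writing to the cache.

$$
\frac{C_{\text{cached}}}{C_{\text{uncached}}}
= \frac{T\left(m\,p_{\text{in}} + (n - m)\,p_{\text{read}}\right)}{T\,n\,p_{\text{in}}}
= \frac{m}{n} + \left(1 - \frac{m}{n}\right) r
$$

With assumed values $n = 40$, $m = 2$, and $r = 0.1$ (check current pricing for the real ratio), this gives $0.05 + 0.95 \times 0.1 = 0.145$, so the file would cost about 15% of what per-message billing at the full rate would imply.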

### Getting started: run `/init`

In any project, type `/init`. Claude will explore the codebase and draft a `CLAUDE.md` for you, covering build commands, test commands, a structure overview, and any conventions it detects. Review the draft, remove anything inaccurate, and commit it. This takes about five minutes and pays off in every session that follows.

### What actually belongs in it

Aim for a file that is short and signal-dense: under roughly 200 lines. Every line occupies context-window space on every request, even when caching keeps the price low, so each one should earn its place.
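
If you want a quick check against that guideline, a short script is enough. This is a minimal sketch: `size_report` is a hypothetical helper, and the 2.5-characters-per-token figure is a rough estimate (1M tokens is roughly 2.5M Unicode characters on the current tokenizer) rather than a real tokenizer.

```python
from pathlib import Path

LINE_BUDGET = 200      # the rough guideline, not a hard limit
CHARS_PER_TOKEN = 2.5  # rough estimate for the current tokenizer, not a real tokenizer


def size_report(text):
    """Hypothetical helper: summarize how large a CLAUDE.md is."""
    lines = len(text.splitlines())
    return {
        "lines": lines,
        "approx_tokens": int(len(text) / CHARS_PER_TOKEN),
        "within_budget": lines < LINE_BUDGET,
    }


# Report on the file in the current directory, if there is one.
memory_file = Path("CLAUDE.md")
if memory_file.exists():
    print(size_report(memory_file.read_text(encoding="utf-8")))
```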

**Worth including:**

- **Commands** — how to build, test, lint, and run locally. Claude will execute these, so accuracy matters.

- **Conventions** — naming, error handling, file layout, and "we use X, not Y" decisions.

- **Architecture in three sentences** — what the major pieces are and how they communicate.

- **Hard constraints** — for example, "never write to the production database from tests," "all API routes need auth middleware," or "do not edit `generated/`."

- **Known gotchas** — the issues every new engineer trips on.

**Not worth including:**

- Full API documentation (Claude can read the code directly).

- Changelogs or history.

- Anything that is already obvious from the file tree.

- Aspirational rules the team does not actually follow.
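
Putting those categories together, a lean file might look something like the sketch below. The project is hypothetical: the `pnpm` script names, the directory roles, the conventions, and the gotcha are placeholders to replace with your own.

```markdown
<!-- Hypothetical example: commands, layout, and rules are placeholders. -->
# Project notes

## Commands
- Build: `pnpm build`
- Test: `pnpm test`
- Lint: `pnpm lint`
- Run locally: `pnpm dev`

## Conventions
- Use pnpm, not npm.
- Keep each test file next to the module it covers.

## Architecture
`frontend/` is the web client. `api/` serves the HTTP endpoints and owns all
database access. The client talks to the API only over HTTP.

## Hard constraints
- Never write to the production database from tests.
- All API routes need auth middleware.
- Do not edit `generated/`.

## Known gotchas
- The API tests fail unless the local database is running.
```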

### How often to update it

Treat `CLAUDE.md` like a living onboarding doc, not a spec.

- **After `/init`** — review once to clean up the generated draft.

- **When Claude gets something wrong twice** — that is the signal a rule is missing. Add one line to address it.

- **When conventions change** — for example, a new framework, test runner, or set of lint rules.

- **Quarterly skim** — delete anything stale, since outdated instructions are worse than none.
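
Part of that skim can be automated by looking for paths the file mentions that no longer exist. The sketch below assumes paths are written in backticks relative to the repo root and contain a slash; `stale_paths` is a hypothetical helper, and its results are hints to review rather than lines to delete blindly.

```python
import re
from pathlib import Path


def stale_paths(markdown, repo_root):
    """Hypothetical helper: return backticked relative paths missing from the repo."""
    spans = re.findall(r"`([^`\n]+)`", markdown)
    # Assumption: a relative path has a slash and no spaces. Skip URLs,
    # slash commands, absolute paths, @-references, and home-directory paths.
    candidates = [
        span for span in spans
        if "/" in span
        and " " not in span
        and "://" not in span
        and not span.startswith(("/", "@", "~"))
    ]
    return sorted({span for span in candidates if not (Path(repo_root) / span).exists()})


# Check the file in the current directory, if there is one.
memory_file = Path("CLAUDE.md")
if memory_file.exists():
    print(stale_paths(memory_file.read_text(encoding="utf-8"), "."))
```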

You can also add rules mid-session: open `/memory` to edit the file directly, or ask Claude to "remember" a rule and Claude will append that rule to the right `CLAUDE.md` for you.

---

## Part 2 — Prompting habits that pay off in Claude Code

These are not generic prompt-engineering tips; they are the habits that matter most when Claude is reading and editing a real codebase.

### 1. State the outcome, not the steps

Claude can explore the codebase itself. Tell it *what* you want and *why*, and let it figure out *where*.

❌ "Open `userService.ts`, find the `validate` function, add a null check on line 42."

✅ "Users with no email are crashing the validation step. Make it handle that gracefully and add a test."

### 2. Give it the error, verbatim

Paste the full stack trace rather than summarizing it. The exact filename, line number, and message are what allow Claude to find the right location quickly.
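
To see what a summary throws away, compare an error's message with its full trace. This small sketch uses Python's standard `traceback` module and a hypothetical `validate` function that crashes on a missing email.

```python
import traceback


def validate(user):
    # Hypothetical bug: assumes the email is always a string.
    return user["email"].lower()


try:
    validate({"email": None})
except AttributeError as exc:
    summary = str(exc)                   # the message only
    full_trace = traceback.format_exc()  # adds files, line numbers, and call chain

print(summary)
print(full_trace)
```

The message alone says that something was `None` but not where; the trace names the file, the line, and the function, which is the part worth pasting.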

### 3. Scope big tasks with Plan Mode first

For anything touching more than a couple of files, press **Shift+Tab** twice to cycle into Plan Mode (the first press enters `acceptEdits` mode) and ask:

*"Plan how you'd add rate limiting to the public API. Don't change anything yet."*

Review the plan, adjust it in conversation, then switch modes and say "do step 1." This catches misunderstandings before they turn into a twelve-file diff.

### 4. Point at files when you already know them

Claude can search the codebase on its own, but if you already know the relevant file, say so — it is faster and uses fewer tokens. Use `@` to reference paths, for example `@src/auth/login.ts`.

### 5. Say what "done" looks like

Give Claude concrete acceptance criteria, such as "tests pass," "matches the style of the other handlers," or "no new dependencies." Stating them up front is more efficient than several rounds of revision.
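
The most useful criteria are ones you can verify mechanically. As a minimal sketch, assuming a project with a `package.json`, "no new dependencies" can be checked by comparing the manifest before and after the change; `new_dependencies` and the package names are hypothetical.

```python
import json


def new_dependencies(before, after):
    """Hypothetical helper: list packages in `after` that were absent from `before`."""

    def names(manifest_text):
        manifest = json.loads(manifest_text)
        # Assumption: only these two sections matter for the check.
        return set(manifest.get("dependencies", {})) | set(manifest.get("devDependencies", {}))

    return sorted(names(after) - names(before))


# Placeholder manifests for illustration.
before = '{"dependencies": {"example-http": "1.0.0"}}'
after = '{"dependencies": {"example-http": "1.1.0", "example-limiter": "2.0.0"}}'
print(new_dependencies(before, after))  # prints ['example-limiter']
```

For a real check, the "before" text could come from `git show HEAD:package.json`; an empty list means the criterion is met.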

### 6. One task per conversation; `/clear` between them

Long sessions accumulate noise. When you switch from "fix the login bug" to "refactor the billing module," run `/clear` and start fresh. Your `CLAUDE.md` carries the durable context forward, so the chat history does not need to.

### 7. Correct it like a colleague, not a search engine

If the first answer is off, you do not need to rephrase the whole request. Just say what is wrong, for example, *"That changes the public API; keep the signature the same."* Claude can then keep the rest of its work and adjust only that point.

---

## Quick reference

| **Want to…**                          | **Do this**                                          |
| ------------------------------------- | ---------------------------------------------------- |
| Generate a starting `CLAUDE.md`       | `/init`                                              |
| See what memory Claude is using       | `/memory`                                            |
| Add a rule mid-session                | Open `/memory`, or ask Claude to "remember" the rule |
| Start fresh but keep project memory   | `/clear`                                             |
| Reference a specific file in a prompt | `@path/to/file`                                      |