# Claude Code cheatsheet

This page collects the vocabulary, commands, and keyboard shortcuts worth committing to muscle memory. Keep it open in a browser tab (or printed beside your keyboard) during your first few weeks with Claude Code. Most of the friction new users hit comes from not knowing that a command already exists for the task at hand, so a quick scan here before reaching for a workaround usually pays off.

---

## Glossary

| **Term**                         | **Definition**                                                                                                                                                                                                                                                                                                                                                                                                                     |
| -------------------------------- | ---------------------------------------------------------------------------------------------------------------------------------------------------------------------------------------------------------------------------------------------------------------------------------------------------------------------------------------------------------------------------------------------------------------------------------- |
| **Session**                      | One run of `claude` in a directory, from launch to exit. Each session has its own conversation history, while project memory (`CLAUDE.md`) persists across sessions.                                                                                                                                                                                                                                                               |
| **Context window**               | The total amount of text — your prompts, Claude's replies, and any files it has read — that the model can hold in mind at once. When it fills up, older content is compacted or dropped. It is managed with `/clear` and `/compact`.                                                                                                                                                                                               |
| **Token**                        | The unit models use to measure text (roughly ¾ of a word). Usage limits and API billing are counted in tokens. You will mostly encounter this via `/cost` or the context indicator.                                                                                                                                                                                                                                                |
| **CLAUDE.md**                    | A markdown file (project root, home directory, or subfolder) that Claude reads automatically at the start of every session. It holds your project's conventions, commands, and constraints so you do not have to repeat them.                                                                                                                                                                                                      |
| **Plan mode**                    | A read-only mode in which Claude explores, explains, and proposes but will not edit files or run commands. Use it to review an approach before letting Claude execute. Cycle to it with **Shift+Tab** or enter it directly with `/plan`.                                                                                                                                                                                           |
| **Accept Edits mode**            | A mode that auto-approves file edits for the rest of the session, while other actions such as shell commands still prompt for approval. It is useful once you trust the direction of the work and no longer want to confirm every diff. Cycle to it with **Shift+Tab**.                                                                                                                                                            |
| **Permissions**                  | The rules governing which actions Claude can take without asking. In manual mode, Claude asks before most actions that edit files, run commands, or reach the network. In auto mode, where new terminal and VS Code sessions start by default, Claude works without routine prompts, and a classifier checks actions such as shell commands and network requests. Adjust the rules per project with `/permissions` or in settings. |
| **Tool**                         | A capability Claude can invoke, such as reading a file, editing, running bash, or searching the web. Each tool call appears in the transcript so you can see exactly what happened.                                                                                                                                                                                                                                                |
| **MCP (Model Context Protocol)** | An open standard for plugging external systems — such as GitHub, Jira, databases, or internal APIs — into Claude as tools. If your team has MCP servers configured, Claude can query and act on those systems directly.                                                                                                                                                                                                            |
| **Subagent**                     | A secondary Claude instance that the main session can spawn to handle a focused subtask, such as running tests, searching a large codebase, or reviewing code, in its own context window before reporting back. Subagents are configured via `/agents`.                                                                                                                                                                            |
| **Hook**                         | A shell command that runs automatically at a defined point in Claude's lifecycle, such as before a tool runs, after an edit, or on session start. Hooks are commonly used for auto-formatting, linting, or blocking unsafe commands.                                                                                                                                                                                               |
| **Skill**                        | A packaged set of instructions and helper files that teaches Claude a specific workflow, such as generating a PDF report, scaffolding a component, or following a deploy runbook. Skills are invoked with `/` like built-in commands and can also load automatically when relevant.                                                                                                                                                |
| **Command**                      | Any input starting with `/`. Built-in commands control the session (see the table below); custom ones are skills your team defines in `.claude/skills/<name>/SKILL.md` (the legacy `.claude/commands/` path still works).                                                                                                                                                                                                          |
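
The "roughly ¾ of a word" rule from the **Token** entry gives a quick way to guess how much of the context window a file will take before Claude reads it. This is a minimal sketch of that arithmetic, not a real tokenizer: the helper names and the 200,000-token window size are hypothetical, so substitute your model's actual limit.

```python
import math

WORDS_PER_TOKEN = 0.75  # Rule of thumb from the glossary, not an exact ratio


def estimate_tokens(text: str) -> int:
    """Hypothetical helper: approximate tokens from a whitespace word count."""
    return math.ceil(len(text.split()) / WORDS_PER_TOKEN)


def share_of_window(text: str, window_tokens: int) -> float:
    """Hypothetical helper: fraction of the window the text would occupy."""
    return estimate_tokens(text) / window_tokens


doc = "word " * 3000  # Stand-in for a 3,000-word file
print(estimate_tokens(doc))  # 4000
# Assumption: 200,000 is an illustrative window size
print(f"{share_of_window(doc, 200_000):.0%}")  # 2%
```

Source code often splits into more tokens per word than prose does, so treat the result as a ballpark and use `/context` or `/cost` for real numbers.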
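
To make the **Hook** entry concrete, here is a minimal sketch of a script that blocks an unsafe command before it runs. It assumes the hook is registered to fire before a tool call, receives a JSON event on stdin with `tool_name` and `tool_input.command` fields, and blocks the call by exiting with code 2; check those details against the hooks reference for your version. The file name `block_rm.py`, the `check` function, and the `--hook` flag are hypothetical.

```python
import json
import re
import sys

# Matches `rm -rf` and `rm -fr` style flags; illustrative, not exhaustive
BLOCKED = re.compile(r"\brm\s+-[a-zA-Z]*(rf|fr)")


def check(event: dict) -> tuple[int, str]:
    """Hypothetical helper: return (exit_code, message) for one tool event."""
    # Assumption: shell calls arrive with tool_name == "Bash"
    if event.get("tool_name") != "Bash":
        return 0, ""
    command = event.get("tool_input", {}).get("command", "")
    if BLOCKED.search(command):
        # Assumption: exit code 2 blocks the call and stderr explains why
        return 2, f"Blocked unsafe command: {command}"
    return 0, ""


# `--hook` is a hypothetical flag so stdin is read only when it is passed
if __name__ == "__main__" and "--hook" in sys.argv:
    code, message = check(json.load(sys.stdin))
    if message:
        print(message, file=sys.stderr)
    sys.exit(code)
```

You can try it outside a session with `echo '{"tool_name": "Bash", "tool_input": {"command": "rm -rf build"}}' | python3 block_rm.py --hook`. A pattern match like this misses variants such as `rm -r -f`, so treat it as a guardrail alongside permissions rather than a replacement for them.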

---

## Commands

Type `/` on an empty prompt to see every command available in your setup, including custom, plugin, and MCP-provided ones. The list below covers the built-in defaults (and the bundled skills that ship with every install) you will reach for most often while learning the tool. A few entries vary by platform and plan.

| **Command**          | **What it does**                                                                                               |
| -------------------- | -------------------------------------------------------------------------------------------------------------- |
| `/help`              | List all available commands.                                                                                   |
| `/init`              | Explore the codebase and generate a starter `CLAUDE.md`.                                                       |
| `/clear`             | Wipe conversation history and start fresh (project memory stays). Aliases: `/reset`, `/new`.                   |
| `/compact`           | Summarize the conversation so far to free up context. Accepts optional focus instructions.                     |
| `/btw`               | Ask a quick side question without adding it to the main conversation or consuming context.                     |
| `/rewind`            | Roll the conversation and/or your code back to an earlier checkpoint.                                          |
| `/model`             | View or switch the active model.                                                                               |
| `/cost`              | Show token usage and spend for this session.                                                                   |
| `/usage`             | Show your plan's usage limits and current rate-limit status.                                                   |
| `/context`           | Visualize what is loaded into the context window and how much space each part takes up.                        |
| `/memory`            | View or edit the `CLAUDE.md` files in scope.                                                                   |
| `/add-dir`           | Grant Claude file access to an additional directory for this session.                                          |
| `/permissions`       | View or change which tools require approval.                                                                   |
| `/config`            | Open configuration settings (theme, defaults, editor mode). Alias: `/settings`.                                |
| `/plan`              | Drop straight into Plan mode, optionally with a task description.                                              |
| `/diff`              | Open an interactive viewer of uncommitted changes and per-turn diffs.                                          |
| `/copy`              | Copy the last response (or a selected code block) to your clipboard.                                           |
| `/export`            | Save the current conversation to a file or the clipboard.                                                      |
| `/mcp`               | Manage MCP server connections and authentication.                                                              |
| `/agents`            | List, create, or edit subagents.                                                                               |
| `/hooks`             | View hook configuration for tool events.                                                                       |
| `/skills`            | List the skills available in this session.                                                                     |
| `/simplify`          | Bundled skill: review your recently changed files for reuse, quality, and efficiency issues, then apply fixes. |
| `/status`            | Show account, model, working directory, and version.                                                           |
| `/doctor`            | Diagnose install and environment issues.                                                                       |
| `/feedback`          | Report an issue to Anthropic with session context attached. Alias: `/bug`.                                     |
| `/resume`            | Reopen a previous session and continue where you left off. Alias: `/continue`.                                 |
| `/login` / `/logout` | Authenticate, switch accounts, or sign out.                                                                    |
| `/exit`              | Quit the CLI. Alias: `/quit`.                                                                                  |
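
Custom commands are skills stored at `.claude/skills/<name>/SKILL.md`. The sketch below scaffolds one, assuming the file starts with YAML frontmatter containing `name` and `description` fields followed by Markdown instructions. The `scaffold_skill` helper and the `release-notes` skill are hypothetical.

```python
import json
import tempfile
from pathlib import Path


def scaffold_skill(root: Path, name: str, description: str, body: str) -> Path:
    """Hypothetical helper: write .claude/skills/<name>/SKILL.md under root."""
    skill_dir = root / ".claude" / "skills" / name
    skill_dir.mkdir(parents=True, exist_ok=True)
    skill_file = skill_dir / "SKILL.md"
    # Assumption: frontmatter uses `name` and `description` keys.
    # json.dumps double-quotes the description so colons do not break the YAML.
    frontmatter = f"---\nname: {name}\ndescription: {json.dumps(description)}\n---\n"
    skill_file.write_text(f"{frontmatter}\n{body}\n", encoding="utf-8")
    return skill_file


# Demo in a throwaway directory; point `project` at your repo root for real use
project = Path(tempfile.mkdtemp())
skill = scaffold_skill(
    project,
    "release-notes",  # Hypothetical skill name
    "Draft release notes from recent commits",
    "Read the commits since the last tag and group them by feature, fix, and chore.",
)
print(skill.read_text(encoding="utf-8"))
```

With the file in a real project, `/skills` is the quickest way to confirm the session picked it up.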
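
`/permissions` edits approval rules interactively, but the same rules can live in project settings. This is a minimal sketch, assuming those settings are stored in `.claude/settings.json` under `permissions.allow` and `permissions.deny`, with rules written as `Tool(specifier)`. The `add_rules` helper and the two example rules are hypothetical.

```python
import json
import tempfile
from pathlib import Path


def add_rules(root: Path, kind: str, rules: list[str]) -> dict:
    """Hypothetical helper: merge rules into one permissions list and save."""
    # Assumption: project settings live at .claude/settings.json
    path = root / ".claude" / "settings.json"
    settings = json.loads(path.read_text(encoding="utf-8")) if path.exists() else {}
    existing = settings.setdefault("permissions", {}).setdefault(kind, [])
    for rule in rules:
        if rule not in existing:  # Skip duplicates so reruns change nothing
            existing.append(rule)
    path.parent.mkdir(parents=True, exist_ok=True)
    path.write_text(json.dumps(settings, indent=2) + "\n", encoding="utf-8")
    return settings


# Demo in a throwaway directory; the rule strings are illustrative assumptions
repo = Path(tempfile.mkdtemp())
add_rules(repo, "allow", ["Bash(npm run lint)"])
result = add_rules(repo, "deny", ["Read(./.env)"])
print(json.dumps(result, indent=2))
```

Merging instead of overwriting keeps any other keys already in the file. Run `/permissions` afterward to check which rules are actually in effect.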

---

## Keyboard shortcuts

| **Key**         | **Action**                                                                                                                |
| --------------- | ------------------------------------------------------------------------------------------------------------------------- |
| **Shift + Tab** | Cycle permission mode: `auto → manual → acceptEdits → plan`. Also includes `bypassPermissions` when that mode is enabled. |
| **Esc**         | Interrupt Claude mid-response so you can type again.                                                                      |
| **Esc, Esc**    | Open the rewind/checkpoint menu to roll back to an earlier point in the session.                                          |
| **Ctrl + C**    | Cancel the current input, or exit on an empty prompt.                                                                     |
| **Ctrl + R**    | Reverse search through your prompt history.                                                                               |
| **Ctrl + O**    | Expand the transcript to its full, verbose view.                                                                          |
| **↑ / ↓**       | Scroll through your prompt history.                                                                                       |
| **`@` + path**  | Reference a file or directory in your prompt.                                                                             |
| **`/`**         | Open the command menu.                                                                                                    |
| **`?`**         | Show shortcuts for your current terminal or IDE.                                                                          |

Shortcuts vary slightly by terminal and IDE. Press **`?`** inside a session for the exact list in your environment.
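
Because **Shift + Tab** cycles through modes, the number of presses depends on where you start. This small sketch counts them from the order in the table, assuming the cycle wraps from the last mode back to `auto` and that `bypassPermissions` comes after `plan` when enabled. The `presses_needed` helper is hypothetical.

```python
BASE_CYCLE = ["auto", "manual", "acceptEdits", "plan"]  # Order from the table


def presses_needed(current: str, target: str, bypass_enabled: bool = False) -> int:
    """Hypothetical helper: Shift + Tab presses to get from current to target."""
    # Assumption: bypassPermissions is appended after plan when enabled
    cycle = BASE_CYCLE + (["bypassPermissions"] if bypass_enabled else [])
    # Modulo models the assumed wrap from the last mode back to the first
    return (cycle.index(target) - cycle.index(current)) % len(cycle)


print(presses_needed("auto", "plan"))  # 3
print(presses_needed("plan", "auto"))  # 1
print(presses_needed("plan", "auto", bypass_enabled=True))  # 2
```

From the default `auto` mode, `/plan` reaches Plan mode in one step instead of three presses.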