# Claude Code: Common developer use cases

Claude Code is a coding agent that reads your repository, edits files, runs commands, and asks for confirmation before performing potentially destructive actions. It’s built into Claude Desktop and also runs in your terminal and supported IDEs. It assists at every stage of the software development lifecycle, from exploring an unfamiliar codebase to shipping and maintaining production code.

The table below summarizes where Claude Code fits across the development lifecycle. The remainder of this article walks through the ten tasks developers most frequently use it for, with a sample prompt and expected result for each.

| **1. Discover**              | **2. Design**       | **3. Build**            | **4. Deploy**          | **5. Support and scale**      |
| ---------------------------- | ------------------- | ----------------------- | ---------------------- | ----------------------------- |
| Explore codebase and history | Plan project        | Implement code          | Automate CI/CD         | Debug errors                  |
| Search documentation         | Develop tech specs  | Write and execute tests | Configure environments | Refactor at scale             |
| Onboard and learn            | Define architecture | Create commits and PRs  | Manage deployments     | Monitor usage and performance |

## How to use this guide

Each use case below includes when to use it, an example prompt, and the expected result. No configuration is required for any of them except §9 (issue-tracker integration), which requires a one-time MCP connector setup.

Use cases are ordered roughly by how early most developers encounter them. Select the one that matches your current task.

---

## Use cases

### 1. Fix a failing test

**When to use this:** A test is failing and the cause is not obvious. Claude Code can locate the root cause and propose a fix, so you do not need to identify the source file first.

**Example prompt:**

```
> the tests in tests/auth.test.ts are failing, can you figure out why and fix them
```

**Expected result:** Claude Code reads the test file, traces the code path through the modules under test, identifies the mismatch, and proposes an edit. After you approve the change, it re-runs the test suite to confirm the fix.
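
**Illustration:** A minimal sketch of the kind of mismatch such a prompt might surface, assuming a token that stores its expiry in seconds while the caller passes milliseconds. `Token`, `isExpiredBuggy`, and `isExpired` are hypothetical names, not the contents of `tests/auth.test.ts`.

```typescript
// Hypothetical auth code: every name here is illustrative.
interface Token {
  expiresAt: number; // Assumption: Unix time in seconds
}

// Before: compares seconds with milliseconds, so a valid token looks expired.
function isExpiredBuggy(token: Token, nowMs: number): boolean {
  return token.expiresAt <= nowMs;
}

// After: converts the expiry to milliseconds before comparing.
function isExpired(token: Token, nowMs: number): boolean {
  return token.expiresAt * 1000 <= nowMs;
}

const nowMs = 1_700_000_000_000;
const freshToken: Token = { expiresAt: 1_700_003_600 }; // one hour ahead

console.log(isExpiredBuggy(freshToken, nowMs)); // true (the failing case)
console.log(isExpired(freshToken, nowMs)); // false
```

When you review the proposed edit, check that it changes the code under test, as it does here, unless the test’s expectation is what was wrong.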

### 2. Understand unfamiliar code

**When to use this:** You need to understand how a module, function, or subsystem works before changing it, for example when inheriting code or reviewing an unfamiliar area.

**Example prompt:**

```
> walk me through how the payment retry logic works
```

**Expected result:** Claude Code locates the relevant files, reads the implementation, and explains the control flow in plain language: entry points, decision branches, edge cases, and how the code connects to the rest of the system. Ask follow-up questions (e.g., “where does X get set”) to drill deeper.
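
**Illustration:** A small sketch of what payment retry logic could look like, with comments marking the parts a walkthrough would cover. `chargeWithRetry`, the result values, and the exponential backoff policy are assumptions for this example. Delays are recorded instead of slept so the sketch runs instantly.

```typescript
// Hypothetical retry logic: names and policy are illustrative.
type ChargeResult = "ok" | "transient_error" | "declined";

interface RetryOutcome {
  status: ChargeResult;
  attempts: number;
  delaysMs: number[];
}

// Entry point: callers pass in the function that attempts the charge.
function chargeWithRetry(
  charge: () => ChargeResult,
  maxAttempts = 3,
  baseDelayMs = 100,
): RetryOutcome {
  const delaysMs: number[] = [];
  for (let attempt = 1; ; attempt++) {
    const status = charge();
    // Decision branch: only transient errors are retried.
    // Edge case: stop once the attempt limit is reached.
    if (status !== "transient_error" || attempt >= maxAttempts) {
      return { status, attempts: attempt, delaysMs };
    }
    // The delay doubles after each failed attempt.
    delaysMs.push(baseDelayMs * 2 ** (attempt - 1));
  }
}

// Simulate two transient failures followed by a success.
const responses: ChargeResult[] = ["transient_error", "transient_error", "ok"];
const outcome = chargeWithRetry(() => responses.shift() ?? "declined");
console.log(outcome.status, outcome.attempts); // ok 3
```

A useful follow-up for code like this is “where does `maxAttempts` get set”.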

### 3. Find where something happens

**When to use this:** You know a behavior exists in the codebase but cannot locate it via filename or simple text search.

**Example prompt:**

```
> where do we validate email addresses in this codebase? I want to add a new rule
```

**Expected result:** Claude Code searches the repository, opens candidate files, and returns file paths and line numbers with enough surrounding context to identify the correct match. If multiple locations exist, it indicates which one is the source of truth.
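
**Illustration:** A minimal sketch of why the source of truth matters, assuming a layout where call sites delegate to one shared validator. `emailRules`, `validateEmail`, `canSignUp`, and the blocked domain are hypothetical, and the format check is deliberately loose.

```typescript
// Hypothetical validation module: all names are illustrative.
type EmailRule = (email: string) => string | null; // error message, or null if valid

// Source of truth: a new rule belongs in this list.
const emailRules: EmailRule[] = [
  (e) => (/^[^\s@]+@[^\s@]+\.[^\s@]+$/.test(e) ? null : "malformed address"),
  // Newly added rule (assumed domain).
  (e) => (/@blocked\.example$/i.test(e) ? "domain not allowed" : null),
];

// Runs every rule and returns the messages of those that fail.
function validateEmail(email: string): string[] {
  return emailRules
    .map((rule) => rule(email))
    .filter((message): message is string => message !== null);
}

// Call site: deals with email validation too, but only delegates.
function canSignUp(email: string): boolean {
  return validateEmail(email).length === 0;
}

console.log(canSignUp("ada@example.com")); // true
console.log(canSignUp("ada@blocked.example")); // false
```

Adding the rule to `canSignUp` instead would leave every other caller of `validateEmail` unchanged.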

### 4. Triage an error or stack trace

**When to use this:** You have a runtime error, stack trace, or log output and need to map it back to the responsible code.

**Example prompt:**

```
<table class="prompt"> <colgroup> <col style="width: 100%" /> </colgroup>
<tbody> <tr class="odd"> <td>&gt; getting this in production:<br />
TypeError: Cannot read properties of undefined (reading 'sessionId')<br />
at validateSession (src/auth/session.ts:47)<br />     at middleware
(src/auth/middleware.ts:12)<br /> what's going on?</td> </tr> </tbody>
</table>
```

**Expected result:** Claude Code reads the files referenced in the trace, explains which value is undefined and why, and proposes a fix. If you do not have a clean stack trace, paste any available log output and Claude Code will work from that context to reconstruct the failure.
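
**Illustration:** The message means the object that should hold `sessionId` is undefined, not `sessionId` itself. A minimal sketch of one possible cause and fix, assuming a request whose `session` can be missing. Only `validateSession` and `sessionId` come from the trace; `AuthRequest`, `validateSessionBefore`, and the function bodies are hypothetical.

```typescript
// Hypothetical request shape: session is assumed to be optional.
interface AuthRequest {
  session?: { sessionId: string };
}

// Before: the non-null assertion hides the missing session from the compiler,
// so this throws a TypeError at runtime when session is undefined.
function validateSessionBefore(req: AuthRequest): boolean {
  return req.session!.sessionId.length > 0;
}

// After: a missing session is treated as invalid instead of crashing.
function validateSession(req: AuthRequest): boolean {
  const sessionId = req.session?.sessionId;
  return sessionId !== undefined && sessionId.length > 0;
}

try {
  validateSessionBefore({});
} catch (err) {
  console.log(err instanceof TypeError); // true
}
console.log(validateSession({})); // false
```

A guard stops the crash but may hide the root cause, so also ask why the caller in `middleware.ts` passed a request without a session.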

### 5. Refactor with a plan

**When to use this:** A change spans multiple files and you want to review the full scope before any edits are made.

**Prerequisite:** Press **Shift+Tab** until the mode indicator shows “plan.”

**Example prompt:**

```
> refactor the auth module to use the new session store instead of SessionCache
```

**Expected result:** Claude Code analyzes the code and produces a numbered plan listing every file it will modify and the change in each. You can approve the plan as-is or amend it (e.g., “don’t touch the logout route”). No files are edited until you approve.
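
**Illustration:** One possible end state for this refactor, sketched under the assumption that the auth module stops referring to `SessionCache` and depends on an injected store interface instead. `SessionStore`, `InMemorySessionStore`, `AuthService`, and their methods are hypothetical; your plan may take a different shape.

```typescript
// Hypothetical post-refactor structure: all names are illustrative.
interface Session {
  userId: string;
}

// The contract the auth module depends on in place of SessionCache.
interface SessionStore {
  get(id: string): Session | undefined;
  set(id: string, session: Session): void;
}

// Stand-in for the new session store.
class InMemorySessionStore implements SessionStore {
  private readonly sessions = new Map<string, Session>();

  get(id: string): Session | undefined {
    return this.sessions.get(id);
  }

  set(id: string, session: Session): void {
    this.sessions.set(id, session);
  }
}

// The store is passed in, so it can be swapped without editing this class.
class AuthService {
  private readonly store: SessionStore;

  constructor(store: SessionStore) {
    this.store = store;
  }

  login(sessionId: string, userId: string): void {
    this.store.set(sessionId, { userId });
  }

  currentUser(sessionId: string): string | null {
    return this.store.get(sessionId)?.userId ?? null;
  }
}

const auth = new AuthService(new InMemorySessionStore());
auth.login("s1", "u42");
console.log(auth.currentUser("s1")); // u42
```

With a change like this, check that the plan lists every file that constructs the service, since each one must now supply a store.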

**Reference:** **[Permissions](https://code.claude.com/docs/en/permissions)**

### 6. Write tests for existing code

**When to use this:** A source file lacks coverage, or you need additional edge-case tests that match your project’s existing test conventions.

**Example prompt:**

```
> add tests for @src/billing/invoice.ts — cover the edge cases around partial refunds. match the style of the existing tests in tests/billing/
```

**Expected result:** Claude Code reads both the source file and the reference test directory, generates a new test file in the existing style, and runs it to confirm the tests pass. If obvious coverage gaps remain, it flags them and asks whether to address them.
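
**Illustration:** A sketch of the partial-refund edge cases you might expect the generated tests to cover. `Invoice`, `applyRefund`, and the refund rules are assumptions, not the contents of `src/billing/invoice.ts`. A plain table of cases stands in for your project’s test framework.

```typescript
// Hypothetical billing code: names and rules are illustrative.
interface Invoice {
  totalCents: number;
  refundedCents: number;
}

function applyRefund(invoice: Invoice, amountCents: number): Invoice {
  if (!Number.isInteger(amountCents) || amountCents <= 0) {
    throw new RangeError("refund must be a positive whole number of cents");
  }
  if (amountCents > invoice.totalCents - invoice.refundedCents) {
    throw new RangeError("refund exceeds remaining balance");
  }
  return { ...invoice, refundedCents: invoice.refundedCents + amountCents };
}

type Expected = number | "rejected";

// Fixture: 2,500 of 10,000 cents already refunded, leaving 7,500.
const invoice: Invoice = { totalCents: 10_000, refundedCents: 2_500 };

const cases: { label: string; amountCents: number; expected: Expected }[] = [
  { label: "second partial refund", amountCents: 2_500, expected: 5_000 },
  { label: "exact remaining balance", amountCents: 7_500, expected: 10_000 },
  { label: "one cent over", amountCents: 7_501, expected: "rejected" },
  { label: "zero amount", amountCents: 0, expected: "rejected" },
  { label: "fractional cent", amountCents: 0.5, expected: "rejected" },
];

// Returns the new refunded total, or "rejected" if validation fails.
function run(amountCents: number): Expected {
  try {
    return applyRefund(invoice, amountCents).refundedCents;
  } catch (err) {
    if (err instanceof RangeError) return "rejected";
    throw err;
  }
}

const failures = cases.filter((c) => run(c.amountCents) !== c.expected);
console.log(failures.length); // 0
```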

### 7. Review a pull request

**When to use this:** You need to review or summarize a PR, particularly in an area of the codebase you do not know well.

**Prerequisite:** GitHub CLI authenticated (run `gh auth login` once).

**Example prompt:**

```
> /pr https://github.com/example/api/pull/4471
> is the error handling solid?
```

**Expected result:** Claude Code fetches the diff, review comments, and CI status, then reads the changed files in their full repository context. It can produce a focused review, draft review comments, verify a specific concern, or summarize the PR.
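
**Illustration:** A sketch of the kind of finding an error-handling question might produce. The code is invented for this example and does not come from the PR in the prompt; `Order`, `parseOrderBefore`, and `parseOrder` are hypothetical.

```typescript
// Hypothetical code under review: all names are illustrative.
interface Order {
  id: string;
}

// Before: discards the parse error and trusts the shape of the payload.
function parseOrderBefore(body: string): Order | null {
  try {
    return JSON.parse(body) as Order;
  } catch {
    return null;
  }
}

type ParseResult = { ok: true; order: Order } | { ok: false; reason: string };

// After: keeps the failure reason and validates the required field.
function parseOrder(body: string): ParseResult {
  let data: unknown;
  try {
    data = JSON.parse(body);
  } catch (err) {
    return { ok: false, reason: `invalid JSON: ${(err as Error).message}` };
  }
  const id =
    typeof data === "object" && data !== null
      ? (data as { id?: unknown }).id
      : undefined;
  if (typeof id !== "string") {
    return { ok: false, reason: "missing string id" };
  }
  return { ok: true, order: { id } };
}

console.log(parseOrderBefore("{}") !== null); // true: accepted with no id
console.log(parseOrder("{}").ok); // false
```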

### 8. Onboard to a new repository

**When to use this:** You are working in a repository for the first time and need a structured overview of its architecture, build commands, and conventions.

**Example prompt:**

```
> /init
> give me a tour of this codebase: where's the entry point, how is it structured, what should I read first
```

**Expected result:** `/init` scans the project and writes a `CLAUDE.md` file summarizing build commands, architecture, and conventions. The follow-up prompt produces a guided walkthrough of the project structure. Project context remains loaded for the rest of the session, and Claude Code reads `CLAUDE.md` again at the start of later sessions.
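
**Illustration:** A rough sketch of the kind of `CLAUDE.md` you might end up with, assuming an npm-based TypeScript project. The section names, scripts, entry point, and conventions are assumptions; actual `/init` output depends on your repository.

```markdown
<!-- Hypothetical example: commands, paths, and conventions are illustrative. -->
# Project notes

## Commands
- Build: `npm run build`
- Test: `npm test`
- Lint: `npm run lint`

## Architecture
- `src/index.ts`: entry point
- `src/auth/`: session handling and middleware
- `src/billing/`: invoices and refunds

## Conventions
- Tests live in `tests/` and mirror the layout of `src/`
```

The file is plain Markdown, so you can correct or extend it by hand.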

**Reference:** **[Memory and CLAUDE.md](https://code.claude.com/docs/en/memory)**

### 9. Work an issue end to end

**When to use this:** You want to read a ticket, implement the fix, and validate it in a single conversation without switching tools.

**Prerequisite:** Issue tracker connected via MCP (one-time `.mcp.json` configuration).
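
A minimal sketch of that file, assuming your tracker offers a remote MCP server over HTTP. The server name `example-tracker` and the URL are placeholders (JSON does not allow comments, so they are not marked inline). Use the values and authentication steps your provider documents, and check the field names against the MCP reference.

```json
{
  "mcpServers": {
    "example-tracker": {
      "type": "http",
      "url": "https://mcp.example.com/mcp"
    }
  }
}
```

The file goes in the project root. If you commit it to share the setup, keep tokens and other secrets out of it.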

**Example prompt:**

```
> what's the top-priority issue assigned to me?
> go ahead and fix it
```

**Expected result:** Claude Code queries the issue tracker, reads the ticket, locates the relevant code, proposes a fix, and runs the tests. The session ends with a reviewable diff and the context needed to close the ticket.

**Reference:** **[MCP](https://code.claude.com/docs/en/mcp)**

### 10. Turn a recurring task into a skill

**When to use this:** You repeat the same multi-step prompt regularly (pre-commit checks, standup summaries, PR descriptions, release notes) and want to make it reusable for the whole team.

**Example prompt:**

```
> make me a /ship skill that runs the tests, runs the linter, looks at git diff, and drafts a conventional-commit message — then shows me the message without committing
```

**Expected result:** Claude Code writes a `SKILL.md` file to `.claude/skills/ship/`. The `/ship` command is available immediately, with no restart required. Once you commit the file, it is shared with anyone who clones the repository. (The legacy `.claude/commands/` path is still supported, but skills are the recommended form.)
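
**Illustration:** A sketch of what `.claude/skills/ship/SKILL.md` could contain. The steps follow the example prompt, while the wording and the `npm` scripts are assumptions. Verify the frontmatter fields against the Skills reference for your version.

```markdown
---
name: ship
description: Run tests and lint, review the diff, and draft a commit message without committing.
disable-model-invocation: true
---

<!-- Hypothetical example: replace the npm scripts with your project's commands. -->

1. Run `npm test`. If any test fails, stop and report the failures.
2. Run `npm run lint`. If it reports errors, stop and list them.
3. Run `git diff HEAD` and read the changes.
4. Draft a Conventional Commits message that describes the changes.
5. Show the message. Do not run `git commit`.
```

Setting `disable-model-invocation: true` is meant to keep the skill manual, so it runs only when you type `/ship`.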

**Reference:** **[Skills](https://code.claude.com/docs/en/skills)**

## Appendix: Quick reference

| **#** | **Use case**                 | **Sample prompt**                                               |
| ----- | ---------------------------- | --------------------------------------------------------------- |
| 1     | Fix a failing test           | `the tests in [file] are failing — figure out why and fix them` |
| 2     | Understand unfamiliar code   | `walk me through how [module] works`                            |
| 3     | Find where something happens | `where do we [action] in this codebase?`                        |
| 4     | Triage an error              | Paste the stack trace, then ask: `what's going on?`             |
| 5     | Refactor with a plan         | Shift+Tab → plan mode → describe the refactor                   |
| 6     | Write tests                  | `add tests for @[file] — match the style in [dir]`              |
| 7     | Review a PR                  | `/pr [URL]` then ask your question                              |
| 8     | Onboard to a repo            | `/init` then `give me a tour`                                   |
| 9     | Work an issue end to end     | `what's my top-priority issue?` → `go ahead and fix it`         |
| 10    | Create a skill               | `make me a /[name] skill that [steps]`                          |

## Appendix: Resource directory

| **Resource**           | **Link**                                                                                         |
| ---------------------- | ------------------------------------------------------------------------------------------------ |
| Quickstart             | **[code.claude.com/docs/en/quickstart](https://code.claude.com/docs/en/quickstart)**             |
| Common workflows       | **[code.claude.com/docs/en/common-workflows](https://code.claude.com/docs/en/common-workflows)** |
| Permissions            | **[code.claude.com/docs/en/permissions](https://code.claude.com/docs/en/permissions)**           |
| Memory and `CLAUDE.md` | **[code.claude.com/docs/en/memory](https://code.claude.com/docs/en/memory)**                     |
| MCP connectors         | **[code.claude.com/docs/en/mcp](https://code.claude.com/docs/en/mcp)**                           |
| Skills                 | **[code.claude.com/docs/en/skills](https://code.claude.com/docs/en/skills)**                     |
| Built-in commands      | **[code.claude.com/docs/en/commands](https://code.claude.com/docs/en/commands)**                 |

For details on `/init`, @-references, permission modes, skills, MCP, and hooks, see **[code.claude.com/docs](https://code.claude.com/docs)**. Claude Code ships frequently, so verify version-specific details there before distributing this guide internally.