# Claude Code power user tips

This article collects workflow tips from the Claude Code team at Anthropic. These practices cover parallel execution, planning, automation, verification, and customization—the patterns the team uses every day to ship code faster. Everyone’s setup is different, so experiment to see what works for you.

**Important:** The single most impactful tip in this guide is **verification**—giving Claude a way to check its own output. If you only adopt one practice, make it that one. See the **[Verification](#h_7dd53c5c29)** section below.

**Before you start: scope of this guide**

These are power-user patterns collected from individual engineers on the Claude Code team. As a result:

- Most commands shown here ship with Claude Code: `/color` and `/btw` are **built-in commands**, and `/simplify` and `/loop` are **bundled skills** that ship with the CLI. See the **[commands reference](https://code.claude.com/docs/en/commands)** and **[skills](https://code.claude.com/docs/en/skills)**. You can build your own skills by adding a `SKILL.md` file under `.claude/skills/<name>/`.

- The iMessage plugin ships in the official `claude-plugins-official` marketplace. Community plugins (for example the “ralph-wiggum” plugin) are not reviewed or sanctioned by Anthropic; check with your administrator before installing third-party plugins in a managed environment.

- Some capabilities—sandboxing, remote control, scheduled cloud jobs, voice—are **off by default** and may be disabled by your organization's policy. If a command or flag here returns "not available," your admin has likely not enabled it for your workspace.

Everything else in this guide works on a stock Claude Code install. When in doubt, run `/help` to see what is actually available in your session.

## Contents

| **Section**                     | **Covers**                                               |
| ------------------------------- | -------------------------------------------------------- |
| Working in Parallel             | Worktrees, subagent isolation, `/batch`                  |
| Planning Before Building        | Plan mode, model choice, effort levels                   |
| Prompting Effectively           | Pushback prompts, `/btw`                                 |
| Learning With Claude            | Explanatory output, diagrams, spaced repetition          |
| CLAUDE.md and Memory            | `/init`, `@claude` in PRs, auto-memory, auto-dream       |
| Verification                    | Chrome extension, Desktop app, `/simplify`               |
| Commands, Skills, and Subagents | Custom commands, agent definitions, code-review agents   |
| Hooks                           | Lifecycle events and patterns                            |
| Permissions and Safety          | Pre-approvals, auto mode, sandboxing, long-running tasks |
| Scheduled and Recurring Tasks   | `/loop`, `/schedule`                                     |
| Mobile and Remote Control       | Mobile app, teleport, remote control                     |
| Tool Integrations (MCP)         | Data analytics, bug fixing, plugins                      |
| Customizing Your Environment    | Terminal, status line, voice, output styles              |
| SDK and Multi-Repo Work         | `--bare`, `--add-dir`, forking, setup scripts            |

---

## Working in parallel

### Run multiple sessions at once

The biggest productivity unlock is running 3–5 Claude sessions in parallel, each in its own git worktree so their edits don’t collide. Claude Code supports worktrees natively.

- From the CLI, run `claude --worktree` (or `claude --worktree my_worktree`) to start a session in an isolated worktree. Add `--tmux` to launch it in its own tmux session.

- From the Desktop app, open the Code tab and check the worktree checkbox.

- For non-git VCS (Mercurial, Perforce, SVN), define `WorktreeCreate` and `WorktreeRemove` hooks in your `settings.json` to get the same isolation.

To stay oriented across many sessions, name your worktrees, set up shell aliases (`za`, `zb`, `zc`) to jump between them, color-code your terminal tabs, and enable terminal notifications so you know when any Claude needs your attention. Many engineers keep a dedicated “analysis” worktree just for reading logs and running queries.
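
A minimal sketch of those jump aliases for your `.bashrc` or `.zshrc`. The repo path, the `.claude/worktrees` location, and the worktree names are assumptions for illustration.

```shell
# Assumption: worktrees live under <repo>/.claude/worktrees/ (hypothetical repo path).
WORKTREES="$HOME/src/my-repo/.claude/worktrees"

# Single quotes defer expanding $WORKTREES until the alias is used.
alias za='cd "$WORKTREES/feature-a"'   # hypothetical worktree name
alias zb='cd "$WORKTREES/feature-b"'   # hypothetical worktree name
alias zc='cd "$WORKTREES/analysis"'    # for reading logs and running queries
```

Run `git worktree list` to see the real paths on your machine and adjust the aliases to match.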

### Subagents with worktree isolation

Subagents can also run in isolated worktrees, which is especially powerful for large batched changes. Add `isolation: worktree` to your agent’s frontmatter, for example in `.claude/agents/worktree-worker.md`:

```
---
name: worktree-worker
description: Makes batched code changes in an isolated git worktree
model: haiku
isolation: worktree
---
```

Then prompt naturally: *“Migrate all sync IO to async. Batch the changes and launch 10 parallel agents with worktree isolation. Each agent should test its changes end to end, then put up a PR.”*

### /batch for large migrations

The `/batch` command interviews you about a migration, then fans the work out to as many worktree agents as needed — dozens, hundreds, or more. Each agent works in isolation, tests its own changes, and creates a PR independently.

```
> /batch migrate src/ from JavaScript to TypeScript
```

---

## Planning before building

### Start complex tasks in plan mode

Press **Shift+Tab** to cycle into plan mode. Pour your effort into the plan so Claude can one-shot the implementation. The typical flow is: enter plan mode → refine the plan → switch to auto-accept edits → Claude executes.

A few patterns from the team:

- Have one Claude write a plan, then spin up a second Claude to review it as a staff engineer.

- The moment something goes sideways, switch back to plan mode and re-plan rather than course-correcting mid-stream.

- After plan mode, Claude **automatically names your session** based on what you’re working on—you can also set a name upfront with `claude --name "auth-refactor"`.

### Use Opus with thinking for everything

Claude Code team’s reasoning: *“It’s the best coding model I’ve ever used, and even though it’s bigger & slower than Sonnet, since you have to steer it less and it’s better at tool use, it is almost always faster than using a smaller model in the end.”*

**The math:** less steering + better tool use = faster overall results, even with a larger model.
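
One rough way to see this is to model total time as rounds × (generation time + steering time). The model, the `total_minutes` helper, and every number here are made-up assumptions, not measurements.

```shell
# Hypothetical model: total = rounds * (minutes generating + minutes steering).
total_minutes() {
  echo $(( $1 * ($2 + $3) ))
}

# Illustrative inputs only, not benchmarks.
total_minutes 2 6 3   # larger model: slower rounds, fewer of them -> 18
total_minutes 4 3 3   # smaller model: faster rounds, more of them -> 24
```

Under these assumptions the larger model wins because every extra round also costs your time reviewing and redirecting.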

### Effort level

Run `/effort` to choose your effort level. The available levels are **low** (fewer tokens, faster), **medium**, **high** (more tokens, more intelligence), **xhigh**, **max**, and **auto** (Claude chooses per request).

For complex coding and agentic work, switch to **xhigh** for deeper reasoning than **high** without the full token cost of **max**. Switch to **max** for hard debugging or architecture decisions where you want Claude to reason for as long as it needs. **Max** burns through usage limits faster, so activate it per session.

---

## Prompting effectively

Don’t accept the first solution—push Claude to do better. A few prompts that work well:

- **“Grill me on these changes and don’t make a PR until I pass your test.”** Forces Claude to validate your understanding before shipping.

- **“Prove to me this works.”** Have Claude diff behavior between `main` and your feature branch.

- **“Knowing everything you know now, scrap this and implement the elegant solution.”** Useful after a mediocre first attempt.
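
The “prove it” check could look like this sketch, which runs one command in two checkouts and diffs the output. The `compare_behavior` helper is hypothetical, not a Claude Code feature.

```shell
# Hypothetical helper: compare_behavior BASE_DIR FEATURE_DIR COMMAND [ARGS...]
# Returns 0 when both checkouts print identical output, non-zero otherwise.
compare_behavior() {
  base="$1"
  feature="$2"
  shift 2
  tmp=$(mktemp -d)

  # Capture stdout and stderr from each checkout, even if the command fails.
  (cd "$base" && "$@") > "$tmp/base.txt" 2>&1 || true
  (cd "$feature" && "$@") > "$tmp/feature.txt" 2>&1 || true

  rc=0
  diff -u "$tmp/base.txt" "$tmp/feature.txt" || rc=$?
  rm -rf "$tmp"
  return "$rc"
}
```

For example, create a second checkout with `git worktree add --detach ../main-checkout main`, then run `compare_behavior ../main-checkout . ./run-demo.sh` (the checkout path and script name are placeholders).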

Write detailed specs to reduce ambiguity before handing work off. The more specific you are, the better the output.

### /btw for side questions

While Claude is actively working, use `/btw` to ask a quick question without interrupting it. It’s single-turn with no tool calls, but has full context of the conversation.

```
> /btw what does the retry logic do?
```

---

## Learning with Claude

Claude Code isn’t just for writing code—it’s a powerful learning tool when you configure it to explain and teach.

- **Enable “Explanatory” or “Learning” output style** in `/config` to have Claude explain the *why* behind changes.

- **Generate visual HTML presentations** explaining unfamiliar code.

- **Ask for ASCII diagrams** of new protocols and codebases.

- **Build a spaced-repetition skill:** explain your understanding, Claude asks follow-ups to fill gaps.

---

## CLAUDE.md and memory

### Invest in your CLAUDE.md

Share a single `CLAUDE.md` file at your repo root, checked into git, with the whole team contributing. The key practice: **anytime Claude does something incorrectly, add it to CLAUDE.md** so it knows not to repeat the mistake.

After every correction, end with: *“Update your CLAUDE.md so you don’t make that mistake again.”* Claude is very good at writing rules for itself.
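
If you sometimes record rules by hand, a small sketch like this keeps the file free of duplicates. The `add_rule` helper and the one-bullet-per-rule layout are assumptions; run it from the repo root.

```shell
# Hypothetical helper: append a rule to CLAUDE.md unless that exact line exists.
add_rule() {
  rule="- $1"
  touch CLAUDE.md
  # -x matches whole lines, -F treats the rule as a literal string.
  grep -qxF -- "$rule" CLAUDE.md || printf '%s\n' "$rule" >> CLAUDE.md
}

add_rule "Never use TypeScript enums; prefer literal unions."
```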

### @claude in code reviews

Install the GitHub Action with `/install-github-app`, then tag `@claude` in PR comments to add learnings to `CLAUDE.md` as part of the review:

```
nit: use a string literal, not ts enum

@claude add to CLAUDE.md to never use enums, always prefer literal unions
```

This is “Compounding Engineering”—each correction makes every future session better.

### Auto-memory

Run `/memory` to configure Claude Code’s built-in memory system.

**Auto-memory** automatically saves preferences, corrections, and patterns between sessions. Memories are written to `~/.claude/projects/<project>/memory/` (one directory per git repo root). This is separate from your user-level `~/.claude/CLAUDE.md` and project-level `./CLAUDE.md` files, which you maintain by hand.

The related **auto-dream** feature (`/dream`) takes its name from how REM sleep consolidates short-term memory into long-term storage.

### Advanced: Notes directory

One engineer on the team tells Claude to maintain a notes directory for every task and project, updated after every PR — then points `CLAUDE.md` at it.
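
One possible way to set this up is sketched here. The `notes/` directory name and the wording of the rules are assumptions, not that engineer’s actual configuration.

```shell
# Assumption: notes live in notes/, one Markdown file per task.
mkdir -p notes

# Append (>>) so existing CLAUDE.md content is preserved.
cat >> CLAUDE.md <<'EOF'

## Notes
- Keep one file per task at notes/<task>.md.
- Read the matching notes file before starting work on a task.
- Update the notes file after every PR.
EOF
```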

---

## Verification: the #1 tip

Giving Claude a way to verify its work will markedly improve the quality of the final result. If Claude can close the feedback loop on its own, it will iterate until the output is right.

Verification looks different per domain—bash commands, test suites, simulators, browser testing—but the principle is the same. Invest in domain-specific verification.
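
As a starting point, here is a minimal sketch of a single entry point Claude can run after each change. The `scripts/verify.sh` path and the default `bun` checks are assumptions; substitute your project’s own commands.

```shell
mkdir -p scripts
cat > scripts/verify.sh <<'EOF'
#!/bin/sh
# Hypothetical default checks, used when no arguments are given.
[ "$#" -gt 0 ] || set -- "bun run lint" "bun run typecheck" "bun test"

failed=0
for check in "$@"; do
  # Run every check even after a failure so the report is complete.
  if sh -c "$check"; then
    echo "PASS: $check"
  else
    echo "FAIL: $check"
    failed=1
  fi
done

# Non-zero exit status signals that more work is needed.
exit "$failed"
EOF
chmod +x scripts/verify.sh
```

Mention the script in `CLAUDE.md` so Claude knows to run it before calling a task done.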

### The Chrome extension

For frontend work, install the Claude Code Chrome extension. Think of Claude like any other engineer: if you ask someone to build a website but don’t let them use a browser, will it look good? Probably not. With a browser, they’ll iterate until it does.

The team uses the Chrome extension every time they work on web code. Download it for Chrome or Edge at **[code.claude.com/docs/en/chrome](https://code.claude.com/docs/en/chrome)**.

### Desktop app for web servers

The Claude Desktop app can **automatically start and test web servers** in a built-in browser. You can set up something similar in the CLI or VS Code using the Chrome extension, or just use the Desktop app directly.

### /simplify for code quality

Append `/simplify` to any prompt after making changes. It runs parallel agents that review changed code for reuse, quality, efficiency, and `CLAUDE.md` compliance—all in one pass.

```
> hey claude make this code change then run /simplify
```

---

## Commands, skills, and subagents

### Skills for repeated workflows

If you do something more than once a day, turn it into a skill. Skills are checked into `.claude/skills/<name>/SKILL.md` and shared with the team (the legacy `.claude/commands/` path still works, but skills are the recommended approach). A few ideas:

- A `/techdebt` command that runs at the end of every session to find duplicated code.

- A command that syncs 7 days of Slack, GDrive, Asana, and GitHub into one context dump.

- Analytics-engineer agents that write dbt models, review code, and test in dev.

Slash commands can include **inline Bash** to pre-compute info (like `git status`) without extra model calls.
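
A minimal sketch of the `/techdebt` idea with inline Bash. The frontmatter fields, the ``!`command` `` syntax, and the prompt wording are assumptions to check against the skills reference for your version.

```shell
mkdir -p .claude/skills/techdebt

# The quoted 'EOF' stops this shell from running the backticks itself.
# Assumption: Claude Code runs the !`...` line and substitutes its output.
cat > .claude/skills/techdebt/SKILL.md <<'EOF'
---
name: techdebt
description: Find duplicated code in the files changed this session
allowed-tools: Bash(git status *)
---

Current working tree:

!`git status --short`

Review the files listed and report any duplicated code worth extracting.
EOF
```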

### Subagents for PR workflows

Think of subagents as automations for your most common PR workflows. Drop `.md` files into `.claude/agents/`:

```
.claude/agents/
  build-validator.md
  code-architect.md
  code-simplifier.md
  verify-app.md
```

Each agent can have a custom name, color, tool set, allowed/disallowed tools, permission mode, and model. Set the **default agent for your main conversation** by adding `"agent"` to `settings.json` or using `claude --agent <name>`. Run `/agents` to get started.

### --agent for custom system prompts

Custom agents are a powerful primitive that often gets overlooked. Define a new agent in `.claude/agents`, then run `claude --agent=<name>`. Example of a read-only agent, saved as `.claude/agents/ReadOnly.md`:

```
---
name: ReadOnly
description: Read-only agent restricted to the Read tool only
color: blue
tools: Read
---

You are a read-only agent that cannot edit files or run bash.
```

### Leveraging subagents at runtime

- **Append “use subagents”** to any request where you want Claude to throw more compute at the problem.

- **Offload individual tasks to subagents** to keep your main agent’s context window clean and focused.

- **Route permission requests to Opus via a hook** — let it scan for attacks and auto-approve the safe ones.

### Code review agents

When a PR opens, Claude can dispatch a team of agents that each focus on a different concern (logic errors, security issues, performance regressions) and post inline comments. The Anthropic team built this for themselves first: as code output per engineer increased significantly, reviews became the bottleneck.

---

## Hooks

Hooks let you deterministically run logic at points in the agent lifecycle. Ask Claude to add a hook to get started.

### Common hook patterns

| **Event**           | **Use case**                                                          |
| ------------------- | --------------------------------------------------------------------- |
| `SessionStart`      | Dynamically load context each time you start Claude                   |
| `PreToolUse`        | Log every bash command the model runs                                 |
| `PostToolUse`       | Auto-format code after Write/Edit to prevent CI failures              |
| `PermissionRequest` | Route permission prompts to Slack, WhatsApp, or Opus for review       |
| `Stop`              | Run deterministic checks on long tasks, or nudge Claude to keep going |
| `PostCompact`       | Re-inject critical instructions after context compression             |

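Example `PostToolUse` hook for auto-formatting, placed under the `"hooks"` key in `settings.json` (`|| true` keeps a formatter failure from being reported as a hook error):

```
{
  "hooks": {
    "PostToolUse": [
      {
        "matcher": "Write|Edit",
        "hooks": [{ "type": "command", "command": "bun run format || true" }]
      }
    ]
  }
}
```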
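
The `PreToolUse` logging pattern from the table could be sketched as a small script. It assumes the hook receives a JSON payload on stdin and that `CLAUDE_PROJECT_DIR` points at the project root; the script and log file names are hypothetical.

```shell
mkdir -p .claude/hooks
cat > .claude/hooks/log-bash.sh <<'EOF'
#!/bin/sh
# Assumption: stdin carries the hook's JSON payload. The log path is hypothetical.
log="${CLAUDE_PROJECT_DIR:-.}/.claude/bash-log.jsonl"

# Collapse the payload onto one line, then terminate it (JSON Lines format).
tr -d '\n' >> "$log"
echo >> "$log"

# Exit 0 so logging never blocks the tool call.
exit 0
EOF
chmod +x .claude/hooks/log-bash.sh
```

Register it under `PreToolUse` with `"matcher": "Bash"` and the script path as the `"command"`.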

---

## Permissions and safety

### Pre-approve common commands

Run `/permissions` to pre-allow common safe commands and check them into your team’s `.claude/settings.json`. This is the **recommended alternative** to skipping permissions entirely — you get fewer prompts while keeping an auditable allowlist. **Full wildcard syntax is supported**—try `"Bash(bun run *)"` or `"Edit(/docs/**)"`.
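
A minimal sketch of what such an allowlist might look like. The `permissions.allow` and `permissions.deny` layout and the `.env` rule are assumptions to verify against the settings reference, and the scratch file name is hypothetical.

```shell
# Write to a scratch file (hypothetical name) so an existing settings.json is untouched.
# Assumption: rules go in permissions.allow and permissions.deny arrays.
cat > permissions.example.json <<'EOF'
{
  "permissions": {
    "allow": ["Bash(bun run *)", "Edit(/docs/**)"],
    "deny": ["Read(./.env)"]
  }
}
EOF
```

Merge the `permissions` object into `.claude/settings.json` and commit it so changes to the allowlist go through review.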

Claude Code’s permission system layers prompt-injection detection, static analysis, sandboxing, and human oversight. A small set of safe commands is pre-approved out of the box; everything you add via `/permissions` is additive to that baseline.

### Auto mode

Auto mode lets Claude make permission decisions on your behalf. Classifiers evaluate each action before it runs — safe operations get auto-approved, risky ones still get flagged. You can switch permission modes at any time during a session using **Shift+Tab**.

### Sandboxing

Run `/sandbox` to opt into Claude Code’s open-source sandbox runtime. It runs on your machine and supports both **file and network isolation**, improving safety while reducing permission prompts. Three modes are available:

- Sandbox BashTool, with auto-allow

- Sandbox BashTool, with regular permissions

- No sandbox

### Long-running tasks

For very long-running tasks, ensure Claude can work uninterrupted. Recommended approaches:

- Prompt Claude to verify with a background agent when done.

- Use an agent `Stop` hook for deterministic checks (preferred for auditable workflows).

- Use the “ralph-wiggum” community plugin.
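
The `Stop` hook option could be sketched as a command hook that runs your tests. It assumes exit code 2 blocks the stop and sends stderr back to Claude, and that the stdin payload includes `stop_hook_active`; the script name, `CHECK_CMD`, and `bun test` are hypothetical.

```shell
mkdir -p .claude/hooks
cat > .claude/hooks/stop-check.sh <<'EOF'
#!/bin/sh
input=$(cat)

# Assumption: stop_hook_active is true when a Stop hook already forced a retry.
# Allow the stop in that case to avoid looping forever.
case "$input" in
  *'"stop_hook_active":true'* | *'"stop_hook_active": true'*) exit 0 ;;
esac

# CHECK_CMD is a hypothetical override; the default check is illustrative.
if ! output=$(sh -c "${CHECK_CMD:-bun test}" 2>&1); then
  printf 'Checks failed, keep working:\n%s\n' "$output" >&2
  exit 2   # Assumption: 2 blocks the stop and surfaces stderr to Claude.
fi
EOF
chmod +x .claude/hooks/stop-check.sh
```

The guard allows one forced retry per stop, trading persistence for a guaranteed exit.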

For sandboxed environments, use `--permission-mode=dontAsk` or `--dangerously-skip-permissions` to avoid blocks.

---

## Scheduled and recurring tasks

### /loop for local recurring tasks

`/loop` schedules a recurring task locally for up to 3 days at a time. A few examples the Claude Code team runs:

```
/loop 5m /babysit         # auto-address review, rebase, shepherd PRs
/loop 30m /slack-feedback # auto put up PRs for Slack feedback
/loop 1h /pr-pruner       # close out stale PRs
```

### /schedule for cloud jobs

Unlike `/loop`, scheduled jobs run in the **cloud** — they keep working even when your laptop is closed.

```
> /schedule a daily job that looks at all PRs shipped since
  yesterday and updates our docs based on the changes. Use
  the Slack MCP to message #docs-update with the changes
```

**Note:** Experiment with turning your most common workflows into a skill plus a loop: the skill defines the work, and the loop runs it on an interval without you prompting each time.

---

## Mobile and remote control

### Work from your phone

Claude Code has a **mobile app**—download the Claude app for iOS/Android and tap the Code tab. An **iMessage plugin** is also available (`/plugin install imessage@claude-plugins-official`) to send tasks from any Apple device.

### Teleport sessions between devices

Move sessions back and forth between mobile, web, desktop, and terminal:

- `claude --teleport` (or `/teleport` from inside a session) continues a cloud session on your machine.

- `/remote-control` lets you control a local session from your phone or the web.

- `claude remote-control` lets you spawn a new local session from the mobile app. *Availability: Pro, Max, Ultra, Team, and Enterprise plans on CLI v2.1.51+.*

You can also enable **“Enable Remote Control for all sessions”** in `/config`.

---

## Tool integrations (MCP)

Connect Claude to your existing tools so it can search Slack, run BigQuery, grab Sentry logs, and more. Add MCP servers via claude mcp add or the "mcpServers" block in settings.json — see **[code.claude.com/docs/en/mcp](https://code.claude.com/docs/en/mcp)** for configuration.
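
A minimal sketch of an `"mcpServers"` block, assuming a project-scoped `.mcp.json` at the repo root and `${VAR}` expansion from your environment. The server name, script path, and token variable are hypothetical.

```shell
# Assumption: project-scoped servers are read from .mcp.json.
# "internal-logs", its script, and LOGS_API_TOKEN are hypothetical.
if [ -e .mcp.json ]; then
  echo ".mcp.json already exists; merge the entry by hand" >&2
else
  cat > .mcp.json <<'EOF'
{
  "mcpServers": {
    "internal-logs": {
      "command": "node",
      "args": ["./tools/logs-mcp.js"],
      "env": { "LOGS_API_TOKEN": "${LOGS_API_TOKEN}" }
    }
  }
}
EOF
fi
```

Referencing the token by variable name keeps the secret itself out of git.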

### Data and analytics

Ask Claude to use the `bq` CLI to pull and analyze metrics on the fly—keep a BigQuery skill checked into your codebase. The Claude Code team's take: “Personally, I haven’t written a line of SQL in 6+ months.” This works for any database that has a CLI, MCP, or API.
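
This sketch shows the kind of query such a skill might wrap. The `daily_events` helper, the table name, and the `event_ts` column are hypothetical, and it assumes `bq` is installed and authenticated.

```shell
# Hypothetical helper: print event counts per day as CSV (default: last 7 days).
# The table and the event_ts column are placeholders for your own schema.
daily_events() {
  days="${1:-7}"
  # Pass the window as a named parameter instead of splicing it into the SQL.
  bq --format=csv query --use_legacy_sql=false --parameter="days:INT64:${days}" '
    SELECT DATE(event_ts) AS day, COUNT(*) AS events
    FROM `my-project.analytics.events`
    WHERE event_ts >= TIMESTAMP_SUB(CURRENT_TIMESTAMP(), INTERVAL @days DAY)
    GROUP BY day
    ORDER BY day'
}
```

CSV output is compact and easy for Claude to read back and summarize.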

### Bug fixing

Enable the Slack MCP, paste a bug thread into Claude, and just say **“fix”**—zero context switching. Or say **“go fix the failing CI tests”** without micromanaging how. Point Claude at **docker logs** to troubleshoot distributed systems—it’s surprisingly capable at this.

### Plugins

Plugins bundle LSPs (available for every major language), MCPs, skills, agents, and custom hooks. Install from the official Anthropic plugin marketplace, or stand up an internal marketplace for your organization—then check the marketplace reference into `settings.json` so it’s auto-added for every developer. Run `/plugin` to get started.
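
A sketch of what that marketplace reference might look like. The `extraKnownMarketplaces` key and its shape are assumptions to confirm in the settings reference; the marketplace name, repo, and scratch file name are hypothetical.

```shell
# Assumption: extraKnownMarketplaces maps a name to a source.
# "acme-tools" and "acme/claude-plugins" are hypothetical.
cat > marketplace.example.json <<'EOF'
{
  "extraKnownMarketplaces": {
    "acme-tools": {
      "source": { "source": "github", "repo": "acme/claude-plugins" }
    }
  }
}
EOF
```

Merge the object into the shared `.claude/settings.json`.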

---

## Customizing your environment

### Terminal setup

Run `/config` to set light/dark mode and `/terminal-setup` to enable **Shift+Enter** for newlines in IDE terminals, Warp, or Alacritty (Apple Terminal is not supported by `/terminal-setup`). For Vim keybindings, open `/config` → Editor mode. The team recommends **Ghostty** for synchronized rendering and 24-bit color.

### Status line, color, and keybindings

- `/statusline` generates a custom status line based on your `.bashrc`/`.zshrc`—show model, directory, remaining context, cost, or anything else.

- `/color` changes the prompt input color—useful when you have 3–5 sessions open and need to tell them apart at a glance.

- `/keybindings` remaps any key. Settings live-reload and are stored in `~/.claude/keybindings.json`.
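
If you want to hand-edit a status line, this sketch prints the model and directory. It assumes the script receives session JSON on stdin with `display_name` and `current_dir` fields; the script path is hypothetical.

```shell
mkdir -p .claude
cat > .claude/statusline.sh <<'EOF'
#!/bin/sh
# Assumption: stdin is JSON containing display_name and current_dir strings.
input=$(tr -d '\n')

# Naive string-field lookup; it does not handle escaped quotes.
field() {
  printf '%s\n' "$input" | sed -n "s/.*\"$1\" *: *\"\([^\"]*\)\".*/\1/p"
}

model=$(field display_name)
dir=$(field current_dir)

# Show only the last path component of the directory.
printf '[%s] %s\n' "$model" "${dir##*/}"
EOF
chmod +x .claude/statusline.sh
```

The `sed` lookup avoids extra dependencies; `jq` is the sturdier choice if you have it installed.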

### Voice input

You can dictate your prompts instead of typing them. Most of the Claude Code team's coding is done by speaking—you speak roughly 3× faster than you type, and your prompts get more detailed as a result.

- **CLI:** run `/voice` then hold the space bar

- **Desktop:** press the voice button (microphone icon)

- **iOS:** enable dictation in your system settings

- **macOS native:** hit fn×2 for system dictation in any terminal

### Cloud sessions

Beyond the terminal, run additional sessions in the cloud from claude.ai/code. Use the `&` command to send a session to the cloud, or the `--teleport` flag to continue a cloud session on your machine.

### Output styles

Run `/config` and set an output style. **Explanatory** has Claude explain frameworks and patterns as it works (great for new codebases). **Learning** has Claude coach you through changes. You can also create **custom** styles to adjust Claude’s voice.
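
A minimal sketch of a custom style. The `.claude/output-styles/` location and frontmatter fields are assumptions to check against the docs, and the “Terse” style itself is hypothetical.

```shell
# Assumption: project styles are Markdown files in .claude/output-styles/.
mkdir -p .claude/output-styles

# "Terse" is a hypothetical style name.
cat > .claude/output-styles/terse.md <<'EOF'
---
name: Terse
description: Short answers with no preamble
---

Answer in as few words as possible. Lead with the result, then list changed files.
EOF
```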

### Spinner verbs

It’s the little things that make Claude Code feel personal. Ask Claude to customize your spinner verbs, either adding to or replacing the default list. Check `settings.json` into source control to share verbs with your team.

### Customize everything

Claude Code is built to work great out of the box, but when you do customize, **check `settings.json` into git** so your team benefits too. Configuration is supported per-codebase, per-subfolder, per-user, or via enterprise-wide policies.

**By the numbers:** dozens of settings and environment variables—see the **[settings reference](https://code.claude.com/docs/en/settings)**. Use the `"env"` field in `settings.json` to avoid wrapper scripts.
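
A minimal sketch of the `"env"` field replacing a wrapper script. `APP_ENV` and the scratch file name are hypothetical, and `BASH_DEFAULT_TIMEOUT_MS` is an assumption to confirm in the settings reference.

```shell
# Scratch file (hypothetical name); values in "env" are written as strings.
# APP_ENV is a placeholder; BASH_DEFAULT_TIMEOUT_MS is assumed to be supported.
cat > env.example.json <<'EOF'
{
  "env": {
    "APP_ENV": "development",
    "BASH_DEFAULT_TIMEOUT_MS": "300000"
  }
}
EOF
```

Merge the `"env"` object into `settings.json`, and keep secrets out of any copy you commit.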

---

## SDK and multi-repo work

### --bare for faster SDK startup

By default, `claude -p` (and the TypeScript/Python SDKs) searches for local `CLAUDE.md` files, settings, and MCPs. For non-interactive usage, you usually want to specify these explicitly via `--system-prompt`, `--mcp-config`, `--settings`, etc. Add `--bare` for roughly 10× faster startup:

```
claude -p "summarize this codebase" \
    --output-format=stream-json \
    --verbose \
    --bare
```

**Note:** This was a design oversight when the SDK was first built. In a future version, the default will flip to `--bare`. For now, opt in with the flag.
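
Because `--bare` skips discovery, anything the run needs has to be passed in. A sketch of a CI-style call, where the `ci_review` helper, the system prompt, and the `ci/` file paths are hypothetical:

```shell
# Hypothetical helper: run a non-interactive review with explicit configuration.
# ci/settings.json and ci/mcp.json are placeholder paths in your repo.
ci_review() {
  claude -p "$1" \
    --bare \
    --system-prompt "You are a concise code reviewer." \
    --settings ci/settings.json \
    --mcp-config ci/mcp.json \
    --output-format=json
}
```

Calling `ci_review "review the latest commit"` should then depend on the files you named rather than on whatever is configured on the machine.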

### --add-dir for multi-repo work

When working across repositories, use `--add-dir` (or `/add-dir`) to give Claude access and permissions to additional folders. Or add `"additionalDirectories"` to your team’s `settings.json` to always include them.
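
A sketch of the settings form, assuming `"additionalDirectories"` nests under `"permissions"`. The sibling repo paths and scratch file name are hypothetical.

```shell
# Assumption: additionalDirectories lives under permissions.
# ../shared-lib and ../api-schema are placeholder sibling repos.
cat > dirs.example.json <<'EOF'
{
  "permissions": {
    "additionalDirectories": ["../shared-lib", "../api-schema"]
  }
}
EOF
```

For a one-off session, the equivalent would be `claude --add-dir ../shared-lib`.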

### Forking a session

To branch off an existing session, run `/branch` from inside it, or `claude --resume <session-id> --fork-session` from the CLI.

### Setup scripts for cloud environments

In Claude Code cloud sessions and Claude Desktop, add a setup script that runs before each new cloud session—install dependencies, configure settings, set environment variables. The script is skipped on resume.

---

## Appendix: Quick reference

| **Area**         | **Key commands**                                             |
| ---------------- | ------------------------------------------------------------ |
| Parallel work    | `claude --worktree`, `/batch`, `isolation: worktree`         |
| Planning         | Shift+Tab, `/effort max`, `claude --name`                    |
| Memory           | `CLAUDE.md`, `/memory`, `/dream`, `@claude` in PRs           |
| Verification     | Chrome extension, `/simplify`, Desktop app                   |
| Automation       | `.claude/skills/`, `.claude/agents/`, `--agent`              |
| Hooks            | `PostToolUse`, `Stop`, `PostCompact`, `PermissionRequest`    |
| Permissions      | `/permissions`, auto mode, `/sandbox`                        |
| Scheduling       | `/loop`, `/schedule`                                         |
| Remote           | `--teleport`, `/remote-control`, mobile app, iMessage        |
| Customization    | `/statusline`, `/color`, `/voice`, `/keybindings`, `/config` |
| SDK & multi-repo | `--bare`, `--add-dir`, `/branch`                             |

---

## Appendix: Related articles

| **Resource**                | **Link**                                                                                       |
| --------------------------- | ---------------------------------------------------------------------------------------------- |
| Hooks reference             | **[code.claude.com/docs/en/hooks](https://code.claude.com/docs/en/hooks)**                     |
| Subagents and custom agents | **[code.claude.com/docs/en/sub-agents](https://code.claude.com/docs/en/sub-agents)**           |
| Scheduled tasks             | **[code.claude.com/docs/en/scheduled-tasks](https://code.claude.com/docs/en/scheduled-tasks)** |
| Chrome extension            | **[code.claude.com/docs/en/chrome](https://code.claude.com/docs/en/chrome)**                   |

Claude Code ships frequently. Verify version-specific details against **[code.claude.com/docs](https://code.claude.com/docs)** before distributing internally.