Claude Code user FAQ

Short answers to the questions that come up most at office hours, with a link to go deeper. Organized by where you are in your first few weeks.

How to use this guide

Five sections follow the arc of a developer’s first weeks: getting started, day-to-day use, leveling up, common gotchas, and privacy and trust. Skim the section that matches where you are, or search for a specific question.

1. Getting started

1.1 How do I install it?

Easiest: download Claude Desktop, sign in with your plan, and open the “Code” tab. Claude Code is built in, so there’s nothing else to install.

Terminal:

• macOS/Linux: curl -fsSL https://claude.ai/install.sh | bash
• Windows PowerShell: irm https://claude.ai/install.ps1 | iex
• Homebrew: brew install --cask claude-code
• WinGet: winget install Anthropic.ClaudeCode

Then run claude from any repo.


Reference: Quickstart

1.2 Installed, but “claude: command not found”

The native installer puts the binary at ~/.local/bin/claude (Windows: %USERPROFILE%\.local\bin). Add that directory to your PATH, e.g. export PATH="$PATH:$HOME/.local/bin" in ~/.zshrc or ~/.bashrc, then restart your terminal.
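
A minimal sketch of the PATH fix for macOS/Linux that is safe to run more than once. The helper name add_claude_path is hypothetical, not part of Claude Code.

```shell
# add_claude_path is a hypothetical helper name.
# Appends the PATH line to a shell profile unless it is already there.
add_claude_path() {
  rc_file="$1"
  line='export PATH="$PATH:$HOME/.local/bin"'
  touch "$rc_file"
  # -x matches the whole line, -F treats the pattern as a fixed string
  grep -qxF "$line" "$rc_file" || printf '\n%s\n' "$line" >> "$rc_file"
}
```

Example: add_claude_path ~/.zshrc, then open a new terminal and run command -v claude to check that the binary resolves.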

1.3 Login opens a browser on the wrong machine / I’m on SSH

Press c at the login prompt to copy the auth URL. Open it in a local browser, then paste the code back into the terminal.

1.4 Auth errors right after login, but I have access

• 400 “organization disabled”: a stray ANTHROPIC_API_KEY env var is overriding your login. Unset it, remove it from your shell profile, and restart your terminal. Run /status to confirm which auth method is active.
• 403 Forbidden: your admin hasn’t enabled Claude Code for your workspace yet, or a corporate proxy is interfering.
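
For the 400 case, here’s a small sketch that tracks down where the variable comes from without printing the key itself. The helper name find_stray_key is hypothetical, and which profile files to check depends on your shell.

```shell
# find_stray_key is a hypothetical helper; it only reports, it never edits.
find_stray_key() {
  if [ -n "${ANTHROPIC_API_KEY:-}" ]; then
    echo "set in current shell"
  fi
  # Check each profile passed as an argument, skipping missing files
  for rc_file in "$@"; do
    if [ -f "$rc_file" ] && grep -q 'ANTHROPIC_API_KEY' "$rc_file"; then
      echo "mentioned in $rc_file"
    fi
  done
}
```

Example: find_stray_key ~/.zshrc ~/.bashrc ~/.profile, then delete the line it points to and run unset ANTHROPIC_API_KEY.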

1.5 Is Claude Code included in my plan?

Yes. It’s included with paid Claude plans and with Console (API) access. Sign in with your work account; SSO is handled automatically. A 403 after login usually means your admin still needs to enable it for the workspace.


Reference: Authentication

1.6 Claude Code vs. chat in Claude?

Claude Code: a coding agent that reads your repo, edits files, and runs commands. It’s the “Code” tab in Claude Desktop, and it also runs in your terminal or IDE.
Chat in Claude (web, Claude Desktop, or mobile): for conversations and one-off questions.
Same models underneath, different shape of tool.


Reference: Overview

1.7 Does it work in my IDE?

Yes. Extensions are available for VS Code and JetBrains IDEs (IntelliJ, PyCharm, etc.). Same features, embedded in the editor instead of a separate terminal.


Reference: VS Code · JetBrains

1.8 How is this different from Copilot/Cursor autocomplete?

Autocomplete suggests the next few lines. Claude Code is an agent: give it a task (“fix the failing tests”) and it reads files, runs commands, and makes multi-file edits until done. Less “finish my sentence,” more “here’s a problem, go work it.”


Reference: Overview

1.9 What should I try first?

Point it at a tedious-but-not-hard bug you’ve been putting off. Example: “the test in [file] is flaky, figure out why.” Let it read the code instead of you explaining the code.


Reference: Common use cases

1.10 How do I update it?

Native installs auto-update in the background. To force one now, run claude update.
Homebrew/WinGet don’t auto-update: run brew upgrade claude-code or winget upgrade Anthropic.ClaudeCode periodically.


Reference: Setup: updates


2. Day-to-day use

2.1 It keeps asking permission for the same commands

Approvals last for the current session by default. To make them persist:
• Pick “always allow” at the prompt
• Add the pattern to permissions.allow in .claude/settings.json
• Or run /permissions to manage interactively
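
A minimal sketch of the settings-file option. The two commands (npm run lint, git status) are example choices; swap in whatever you keep approving. It writes to a scratch directory so your real settings aren’t overwritten.

```shell
# Work in a scratch directory so no real settings file is replaced
cd "$(mktemp -d)"
mkdir -p .claude
# The two allowed commands are examples (assumptions), written as exact matches
cat > .claude/settings.json <<'EOF'
{
  "permissions": {
    "allow": [
      "Bash(npm run lint)",
      "Bash(git status)"
    ]
  }
}
EOF
```

If your repo already has a .claude/settings.json, merge these entries into its allow list rather than replacing the file.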


Reference: Permissions

2.2 Permission modes and how to switch

Press Shift+Tab to cycle modes:

  • auto · auto-approves with a background safety check. Available on supported models unless your organization has turned it off in managed settings.

  • manual · asks before risky edits or commands

  • acceptEdits · file edits go through; still asks before running commands

  • plan · read-only; proposes a plan and waits for approval


Reference: Permission modes

2.3 What is /init and when do I run it?

Run it once, early, in any repo you’ll work in more than once. It scans the project and writes CLAUDE.md with build commands, architecture, and conventions. Every future session loads it automatically, so Claude starts with context.

2.4 What goes in CLAUDE.md?

Things tooling can’t enforce that a new teammate would get wrong on day one: “deploy from release, not main”, “all IDs are strings”, “never call the DB directly from a route handler.” Keep it under two screens; longer gets skimmed.

2.5 Claude isn’t following my CLAUDE.md

• Too long or too vague: trim to the rules that actually matter
• Buried in prose: put hard rules near the top, use imperative language (“Never X. Always Y.”)
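
As a rough sketch, here are the example rules from 2.4 rewritten as short imperatives at the top of the file. The section names and the npm test command are assumptions; use your project’s own.

```shell
# Scratch directory so an existing CLAUDE.md is not overwritten
cd "$(mktemp -d)"
# Hard rules come first; headings and "npm test" are placeholder assumptions
cat > CLAUDE.md <<'EOF'
# Hard rules
- Always deploy from release. Never deploy from main.
- Always treat IDs as strings.
- Never call the DB directly from a route handler.

# Commands
- Test: npm test
EOF
```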


Reference: Best practices

2.6 Point it at a specific file without pasting it

Type @ followed by the path (Tab completes it). The mentioned file is read before Claude responds.


Reference: Common workflows

2.7 Paste a screenshot into the prompt

Drag the image into the terminal, or press Ctrl+V. On Mac that’s Ctrl, not Cmd (Cmd+V pastes text). Works for error dialogs, UI mockups, whiteboard photos.

2.8 Copy Claude’s response out of the terminal

/copy puts the last response on your clipboard. /export writes the whole conversation to a file.

2.9 Get a previous session back

claude --continue resumes the most recent one. claude --resume opens a list to pick from. Sessions are stored locally per project directory.

2.10 Switch models

/model opens the picker. Set a default in .claude/settings.json if you want the same model every session.
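
A minimal sketch of a default-model setting. The "model" key and the "sonnet" value are assumptions here; check /model for the names available on your plan.

```shell
# Scratch directory so no real settings file is replaced
cd "$(mktemp -d)"
mkdir -p .claude
# Assumption: the key is "model" and "sonnet" is an accepted model name
cat > .claude/settings.json <<'EOF'
{
  "model": "sonnet"
}
EOF
```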

2.11 Extended thinking

On by default. The reasoning itself is hidden in the normal view; press Ctrl+O to switch to the verbose transcript if you want to read it. Use /effort to dial depth up or down. Worth the extra latency for tricky debugging or architecture calls.

2.12 Stop it mid-task

Press Ctrl+C to cancel the current generation, then tell it what to do instead. No need to start the conversation over.


3. Leveling up

3.1 What is MCP?

MCP (Model Context Protocol) connects Claude Code to your external tools: GitHub, Linear, Slack, your database, your observability stack. With one .mcp.json config, Claude can read your issues, query your data, and work in the same tools you do. Common first connector: your issue tracker.


Reference: MCP

3.2 Wire up your first MCP server

• Add a .mcp.json at the project root, or use claude mcp add
• Each entry names a server package plus any env vars (usually an auth token)
• Restart Claude Code and run /mcp to confirm it’s connected
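
The first two steps might look like this sketch. The server name (tracker), the package name (your-tracker-mcp-package), and TRACKER_TOKEN are hypothetical placeholders, and launching through npx assumes the server ships as an npm package. Replace them with values from your server’s own docs before using the file.

```shell
# Scratch directory standing in for the project root
cd "$(mktemp -d)"
# Quoting EOF keeps ${TRACKER_TOKEN} literal, so no secret lands in the file.
# tracker, your-tracker-mcp-package, and TRACKER_TOKEN are hypothetical.
cat > .mcp.json <<'EOF'
{
  "mcpServers": {
    "tracker": {
      "command": "npx",
      "args": ["-y", "your-tracker-mcp-package"],
      "env": { "TRACKER_TOKEN": "${TRACKER_TOKEN}" }
    }
  }
}
EOF
```

Referencing the env var instead of pasting the token keeps the file safe to commit, assuming your version expands ${VAR} in .mcp.json.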


Reference: MCP setup

3.3 What are hooks for?

Hooks are shell scripts that fire on events (before a tool runs, after a file edit, when Claude is waiting on you). Common first hook: a Notification hook that pings your desktop when Claude needs input. The same mechanism can run your linter after every edit, post to Slack, or block edits to protected paths.
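
A minimal sketch of that Notification hook, assuming a Linux desktop with notify-send installed. The nesting of the hooks block is an assumption to check against the hooks guide for your version.

```shell
# Scratch directory so no real settings file is replaced
cd "$(mktemp -d)"
mkdir -p .claude
# Assumptions: Linux with notify-send, and this hooks/matcher layout
cat > .claude/settings.json <<'EOF'
{
  "hooks": {
    "Notification": [
      {
        "matcher": "",
        "hooks": [
          {
            "type": "command",
            "command": "notify-send 'Claude Code' 'Waiting for your input'"
          }
        ]
      }
    ]
  }
}
EOF
```

On macOS or Windows, keep the structure and swap in your platform’s notification command.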


Reference: Hooks guide

3.4 Make a reusable prompt / skill

Create .claude/skills/ship/SKILL.md and the folder name becomes the command: /ship. Plain English, no special syntax. Easiest path: ask Claude to write it for you. (The legacy .claude/commands/ship.md path still works.)
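
A minimal sketch of a /ship skill. The three instructions are invented for illustration; write whatever steps your team follows.

```shell
# Scratch directory standing in for the project root
cd "$(mktemp -d)"
# The folder name (ship) becomes the command name (/ship)
mkdir -p .claude/skills/ship
# Hypothetical instructions, in plain English
cat > .claude/skills/ship/SKILL.md <<'EOF'
Run the test suite and stop if anything fails.
Summarize the uncommitted changes in a few sentences.
Propose a commit message and wait for my approval before committing.
EOF
```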


Reference: Skills

3.5 Skills vs. legacy commands

Same mechanism; commands have been merged into skills. .claude/commands/foo.md and .claude/skills/foo/SKILL.md both create /foo. The skill form is preferred and gives you a folder for supporting files (reference docs, templates, helper scripts).


Reference: Skills

3.6 What are subagents good for?

Parallel work: search different parts of the codebase, review a diff along separate dimensions, or generate competing implementations at the same time. The main session aggregates the results.


Reference: Subagents

3.7 Run non-interactively (CI / scripts)

claude -p "your prompt" runs once and prints the result. Good for CI hooks, pre-commit checks, or piping into other tools. Auth via your logged-in session or ANTHROPIC_API_KEY.
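
A small sketch of the pre-commit case: pipe the staged diff into claude -p. The helper name review_staged and the prompt wording are hypothetical.

```shell
# review_staged is a hypothetical helper for a pre-commit style check.
review_staged() {
  diff_text=$(git diff --cached)
  # Skip the model call when nothing is staged
  if [ -z "$diff_text" ]; then
    echo "nothing staged"
    return 0
  fi
  # The diff arrives on stdin; the prompt says what to do with it
  printf '%s\n' "$diff_text" | claude -p "Review this diff and list likely bugs."
}
```

The result goes to stdout, so review_staged > review.txt saves it for later.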


Reference: Unix-style usage

3.8 Undo what it did

/rewind rolls back to an earlier checkpoint. Checkpoints are taken automatically at every prompt you send. For anything already committed, use a normal git revert.


Reference: Checkpointing

3.9 Share your setup with the team

Check .claude/ into the repo (CLAUDE.md, commands, MCP config). Anyone who clones the repo gets the same setup automatically. Skills can also be packaged as a plugin that teams install via /plugin.
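
A sketch of staging the shared files from the repo root. The helper name share_setup is hypothetical, and it assumes personal overrides live in .claude/settings.local.json and should stay out of git.

```shell
# share_setup is a hypothetical helper; run it from the repo root.
share_setup() {
  # Assumption: settings.local.json holds per-person overrides
  ignore='.claude/settings.local.json'
  touch .gitignore
  grep -qxF "$ignore" .gitignore || printf '\n%s\n' "$ignore" >> .gitignore
  # Stage only the pieces that exist in this repo
  for item in .gitignore .claude CLAUDE.md .mcp.json; do
    if [ -e "$item" ]; then
      git add "$item"
    fi
  done
}
```

Review git diff --cached before committing to make sure no tokens are hard-coded in the config.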


Reference: Plugins


4. Common gotchas

4.1 Can’t find files / search returns nothing

Claude Code ships with a bundled copy of ripgrep, so you do not need to install it. The bundled binary can fail on Alpine/musl systems; in that case install a system copy (apk add ripgrep) and set USE_BUILTIN_RIPGREP=0 so Claude uses it instead.
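
A minimal sketch of the Alpine workaround, assuming you have permission to run apk. The helper name use_system_ripgrep is hypothetical.

```shell
# use_system_ripgrep is a hypothetical helper for Alpine/musl systems.
use_system_ripgrep() {
  # Install ripgrep only if rg is not already available
  command -v rg >/dev/null 2>&1 || apk add ripgrep || return 1
  # Applies to this shell and anything launched from it
  export USE_BUILTIN_RIPGREP=0
}
```

Run it in the same shell you launch claude from, or add the export line to your profile to make it permanent.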

4.2 Copy/paste and scroll broken over SSH or in tmux

The terminal UI captures mouse events. Hold Shift while selecting to bypass it, or configure tmux to pass mouse events through. /copy and /export sidestep the issue entirely.

4.3 Slow on WSL

Reading Windows files through /mnt/c/ carries a known performance penalty. Move the repo into the WSL filesystem (~/ instead of /mnt/c/...). The speed difference is dramatic.
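
A cautious sketch that copies the repo rather than moving it, so the Windows-side original stays put until you’ve checked the copy. The helper name copy_to_wsl_home is hypothetical.

```shell
# copy_to_wsl_home is a hypothetical helper; pass it the repo's current path.
copy_to_wsl_home() {
  src="${1%/}"
  dest="$HOME/$(basename "$src")"
  # Refuse to overwrite an existing directory in the WSL home
  if [ -e "$dest" ]; then
    echo "$dest already exists" >&2
    return 1
  fi
  # -a copies recursively, including dotfiles such as .git
  cp -a "$src" "$dest" && echo "$dest"
}
```

Then cd into the printed path and start claude from there.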

4.4 Image paste isn’t working on Mac

Use Ctrl+V, not Cmd+V. Cmd+V pastes text; Ctrl+V is the image-from-clipboard path.

4.5 Wildcard permission rule doesn’t match

Build rules incrementally: approve commands interactively first, check what got written to settings, then generalize.
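
For the “check what got written” step, here’s a quick sketch that lists the saved Bash rules. The helper name list_bash_rules is hypothetical, and it assumes interactive approvals may land in .claude/settings.local.json as well as .claude/settings.json.

```shell
# list_bash_rules is a hypothetical helper; run it from the repo root.
list_bash_rules() {
  # Assumption: approvals may be saved to either file
  for f in .claude/settings.json .claude/settings.local.json; do
    if [ -f "$f" ]; then
      # Print each quoted Bash(...) rule, prefixed with its source file
      grep -o '"Bash([^"]*)"' "$f" | sed "s|^|$f: |"
    fi
  done
}
```

This is a text match, so it shows allow and deny rules alike. Use the exact strings it prints as the starting point for a wildcard version.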

4.6 Non-interactive -p mode behaves differently

  • MCP servers that need OAuth can’t prompt in non-interactive mode

  • Interactive approvals don’t carry over

For non-interactive/CI runs, prefer API-key auth and MCP servers configured with env-var tokens.
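
A minimal CI sketch that fails fast without an API key and grants tools up front, since nobody is there to approve them. The helper name run_ci_prompt is hypothetical; the --allowedTools flag and the Read,Grep list are assumptions to confirm with claude --help.

```shell
# run_ci_prompt is a hypothetical wrapper for CI jobs.
run_ci_prompt() {
  # Fail early instead of relying on an interactive login
  if [ -z "${ANTHROPIC_API_KEY:-}" ]; then
    echo "ANTHROPIC_API_KEY is not set" >&2
    return 1
  fi
  # Assumption: --allowedTools pre-approves these read-only tools
  claude -p "$1" --allowedTools "Read,Grep"
}
```

Keep the tool list as narrow as the job allows.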

4.7 Ran out of context mid-task

/compact summarizes earlier conversation to free up space. /clear starts fresh while keeping CLAUDE.md and settings loaded. For long tasks, break the work into phases with a /clear between them.


Reference: Managing context


5. Privacy and trust

5.1 Does Anthropic train on my code?

No. Under your organization’s Team/Enterprise terms, your code and conversations are not used to train models, unless your organization has chosen to provide its data for model improvement, such as through the Development Partner Program. If you send feedback with /feedback, we may use it to improve our products and services.


Reference: Data usage

5.2 Where does my code actually go?

Claude Code runs on your machine. Source files are read locally, and only the portions needed for the current task are sent to the API to generate a response. Your repo is never indexed or uploaded as a whole. Your code isn’t used for training unless your organization has chosen to provide its data for model improvement. If you send a report with /feedback, or choose to share your session transcript after a survey, that conversation, including any code in it, is sent to Anthropic.


Reference: Data usage

5.3 Can anyone else see my conversations?

Teammates can’t open your local sessions unless you share them. Local sessions are stored on your machine, per project directory. Use /export if you want to share a conversation. Your company may be able to review your sessions. Cloud sessions set to Team visibility, or started from Slack, can be visible to other members of your organization.

5.4 How do I keep secrets and .env files out of the conversation?

Claude only reads files it needs for the task; it doesn’t scan your whole repo. To hard-block specific files, add a Read deny rule in .claude/settings.json (e.g. "Read(.env*)"). Denied files can’t be read even if you accidentally ask for them.
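
A minimal sketch showing where that rule goes. The permissions.deny list mirrors permissions.allow from 2.1; the secrets/ directory and its pattern are hypothetical additions.

```shell
# Scratch directory so no real settings file is replaced
cd "$(mktemp -d)"
mkdir -p .claude
# Read(.env*) is the rule from the answer; ./secrets/** is a hypothetical extra
cat > .claude/settings.json <<'EOF'
{
  "permissions": {
    "deny": [
      "Read(.env*)",
      "Read(./secrets/**)"
    ]
  }
}
EOF
```

After merging it into your real settings, run /permissions to confirm the rules were picked up.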


Reference: Permissions

5.5 What can “acceptEdits” mode do without asking me?

File edits go through without a prompt. It still asks before running shell commands, making network calls, or touching anything outside your working directory. For tighter control, stay in default mode.


Reference: Permissions


Appendix: Still stuck?

  • /help · built-in command listing what’s available in your session

  • /feedback · file an issue from the terminal (alias for /bug)

  • code.claude.com/docs · everything here, in detail

  • Your team’s #claude-code channel · small wins and weird errors both belong there


Appendix: Resource directory

Claude Code ships frequently. Verify version-specific details against code.claude.com/docs before distributing internally.
