# Claude Code champion kit

Adoption of a new developer tool rarely happens just because of a rollout announcement. It happens because someone on the team begins using the tool well, talks about it openly, and makes it easy for others to follow. This kit is designed to support that effort without turning it into a second job. It gives shape to things you are likely already doing and provides material you can hand directly to colleagues.

The work you do as a champion has a disproportionate effect. Every example you share shortens the learning curve for the engineers who come after you, and every question you answer in public turns one person’s experience into something the whole team can build on. You are acting as a multiplier for your team, not as a help desk, and this guide is structured to keep the role sustainable on those terms.

## How to use this guide

The champion role consists of three behaviors that reinforce one another: sharing what you discover, being the person people ask, and growing the circle of active users. After an overview of the role, the sections below cover each behavior in turn (including a thirty-day playbook), followed by guidance for responding to common concerns, a quick-reference sheet you can hand to anyone, and a resource directory.

Use whatever fits your team and set aside whatever does not. Nothing here is a checklist you are expected to complete; it is a set of patterns that have worked across many engineering organizations.

---

## Phase 1: The champion role

### What a champion does

| **Behavior**             | **What it looks like in practice**                                                                                                                                                       | **Why it matters**                                                                                                                                                                      |
| ------------------------ | ---------------------------------------------------------------------------------------------------------------------------------------------------------------------------------------- | --------------------------------------------------------------------------------------------------------------------------------------------------------------------------------------- |
| Share what you discover  | Post the prompts, screenshots, and small wins from your own work in the places your team already reads, such as an engineering channel, a standup thread, or a pull-request description. | Examples drawn from your own codebase are more persuasive than any external documentation, because colleagues can see exactly how the tool applies to the problems they share with you. |
| Be the person people ask | When a colleague asks how you accomplished something, respond with the actual prompt you used so they can apply it directly to their own task.                                           | A concrete, runnable example removes the gap between curiosity and a first successful use, which is where most adoption efforts stall.                                                  |
| Grow the circle          | Establish a small number of lightweight, recurring habits, such as a dedicated channel or a weekly thread, so that momentum continues even when your attention is elsewhere.             | Adoption that depends on a single person is fragile. Adoption that is carried by shared habits continues to compound on its own.                                                        |

Most of this fits naturally inside the work you are already doing. The difference is being slightly more deliberate about where you post your discoveries and how many people see your answers.

### Why this matters

Tools spread inside an organization when someone trusted demonstrates that they are worth the effort. Documentation can describe what is possible, but what moves people from curiosity to a first attempt is a colleague’s example, drawn from the same codebase, the same workflows, and the same constraints. By making your own experience visible, you remove the most common reason adoption stalls: not knowing where to start.

### What this should cost you

Set expectations early, both with yourself and with your lead. The activities below are intended to fit inside a normal working week, and the role should remain a multiplier on your existing work rather than an additional support responsibility.

| **Activity**                            | **Time per week** | **Guidance**                                                                                                                                                   |
| --------------------------------------- | ----------------- | -------------------------------------------------------------------------------------------------------------------------------------------------------------- |
| Posting wins and prompts                | About 15 minutes  | Capture these in the moment with a screenshot and one or two sentences; avoid turning them into formal write-ups.                                              |
| Answering questions in a shared channel | About 20 minutes  | Answer publicly once, then link back to that answer when the question recurs.                                                                                  |
| Hosting a weekly show-and-tell thread   | About 5 minutes   | You post the opening prompt; the team supplies the content.                                                                                                    |
| Optional pairing or walkthroughs        | 0–30 minutes      | Reserve this for colleagues who are genuinely blocked, and offer the **[Quickstart](https://code.claude.com/docs/en/quickstart)** link before scheduling time. |
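
When you discuss the role with your lead, a single weekly total may be easier to agree on than four separate estimates. A rough sum of the table above, where $t_{\text{pair}}$ is a symbol introduced here for optional pairing time in minutes and the other figures are taken as approximate:

$$
T_{\text{week}} \approx 15 + 20 + 5 + t_{\text{pair}} = 40 + t_{\text{pair}}, \qquad 0 \le t_{\text{pair}} \le 30
$$

That puts a typical week at roughly 40 to 70 minutes. A week with three fifteen-minute pairing sessions ($t_{\text{pair}} = 45$) would come to about 85 minutes, so treat it as an exception rather than the norm.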

---

## Phase 2: Share what you discover

Your own experience is the most persuasive material your colleagues will encounter, because it is specific to the codebase, workflows, and problems you all share. Documentation tells people what is possible; your posts show them what is actually working in your environment.

### What is worth sharing

The most useful posts describe a technique a colleague can reuse tomorrow rather than an outcome that is already complete. Techniques compound as they spread through a team; status updates do not.

| **Worth sharing (a technique others can reuse)**                                                                                                       | **Less useful (a status update)**              |
| ------------------------------------------------------------------------------------------------------------------------------------------------------ | ---------------------------------------------- |
| “I learned that @-mentioning a directory works — pointing it at `@src/components/` and asking which were missing tests surfaced two I had overlooked.” | “I migrated the payments service with Claude.” |
| “Plan mode (Shift+Tab) shows exactly which files will be touched before any edit is made, which is why I am comfortable using it on shared code.”      | “Claude saved me a lot of time this sprint.”   |
| “I configured a Stop hook so I receive a desktop notification when a long task completes; configuration is in the thread.”                             | “I closed eight tickets this week.”            |
| “Running `/init` generates a `CLAUDE.md` from the repository so the assistant stops re-asking about our conventions.”                                  | “Claude is really good; you should try it.”    |

### Where to share it

Post wherever your team already reads. The goal is to place examples in the path of normal work rather than to create a new destination.

| **Location**                                    | **Best suited for**                                                        | **Recommended format**                                                                      |
| ----------------------------------------------- | -------------------------------------------------------------------------- | ------------------------------------------------------------------------------------------- |
| A `#claude-code` or general engineering channel | Discoveries, prompts, and “today I learned” moments                        | A screenshot accompanied by one or two sentences of context                                 |
| Pull-request descriptions                       | Demonstrating the approach on real code that reviewers are already reading | A single line such as “Claude and I did this refactor; happy to walk through the approach.” |
| Standups or weekly written updates              | Normalizing usage with leads and skip-level managers                       | One sentence describing one concrete outcome                                                |
| Team wiki or internal documentation             | Durable patterns, custom skills, and `CLAUDE.md` examples                  | A short page, linked from the channel topic so it remains discoverable                      |

### The format that works

A screenshot accompanied by a single line of context, or a brief before-and-after description, is generally the right level of detail. Keep each post short enough that someone scrolling past still absorbs the point. A long write-up tends to be saved for later and forgotten, whereas a short post with a screenshot tends to be copied and tried.

### Example posts

The following are illustrations of tone and length rather than templates to copy verbatim.

*Learned today that @-mentioning a directory works. I pointed it at `@src/components/` and asked which components were missing tests, and it surfaced two I had forgotten about.*

*I configured a Stop hook so I receive a desktop notification when a long task completes. I started a refactor, stepped away, and was notified when it finished. Configuration is in the thread.*

*Plan mode is the reason I am comfortable using this on code that matters. Press Shift+Tab until you see “plan”; it lays out exactly which files it intends to touch before changing anything.*
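
The Stop hook post above promises a configuration in the thread, so it helps to have one ready. The sketch below prints a JSON fragment you could attach. It assumes hooks live under a `hooks` key in a Claude Code `settings.json` file with the nesting shown; check that shape against the current hooks documentation before sharing. The helper name `with_stop_hook`, the message text, and the choice of `osascript` (macOS) and `notify-send` (Linux) are illustrative assumptions.

```python
import copy
import json
import sys

# Assumption: these OS notifier commands are illustrative choices, not part of Claude Code.
NOTIFY_COMMANDS = {
    "darwin": "osascript -e 'display notification \"Task finished\" with title \"Claude Code\"'",
    "linux": "notify-send 'Claude Code' 'Task finished'",
}


def with_stop_hook(settings: dict, platform: str) -> dict:
    """Hypothetical helper: return a copy of settings with a Stop notification added."""
    # Assumed settings shape: hooks -> Stop -> list of groups, each with its own hooks list.
    group = {"hooks": [{"type": "command", "command": NOTIFY_COMMANDS[platform]}]}
    merged = copy.deepcopy(settings)  # Leave the caller's settings untouched.
    merged.setdefault("hooks", {}).setdefault("Stop", []).append(group)
    return merged


if __name__ == "__main__":
    # Anything that is not macOS falls back to the Linux notifier in this sketch.
    current = "darwin" if sys.platform == "darwin" else "linux"
    print(json.dumps(with_stop_hook({}, current), indent=2))
```

The helper appends to any existing `Stop` entries instead of replacing them, so a colleague who already has hooks configured can merge it without losing their own.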

---

## Phase 3: Be the person people ask

Once you have shared a few examples, questions will follow. This is where the champion role has the greatest leverage, because a good answer to one person frequently unblocks several others who are watching the same channel.

### Answer with a prompt rather than an explanation

When a colleague asks how you accomplished something, the most useful response is the prompt you actually used. They will learn more from running that prompt against their own problem than from any description you could write, and it gives them something they can act on immediately.

**Colleague:** *How did you get it to find that race condition?*

**Champion:** *I asked, “The test in @tests/scheduler.test.ts is flaky — figure out why,” and it traced two unjoined promises in the scheduler. Try the same phrasing on your test.*

### Point at the feature rather than the documentation

A response such as “Try plan mode: press Shift+Tab until you see it” is more useful in the moment than a link to the documentation. If the person needs more depth later, they will find it on their own; right now they need the single thing that unblocks them.

### Questions you are likely to hear

The table below covers the questions champions are asked most frequently, along with a suggested response and the resource to offer when the person is ready for more depth.

| **Question you are likely to hear**                | **Suggested response**                                                                                                                                                                                                       | **Follow-up resource**                                                                                                  |
| -------------------------------------------------- | ---------------------------------------------------------------------------------------------------------------------------------------------------------------------------------------------------------------------------- | ----------------------------------------------------------------------------------------------------------------------- |
| “What should I try it on first?”                   | Recommend a real but contained task, ideally a bug or chore the person has been postponing because it is tedious rather than difficult.                                                                                      | **[Common workflows](https://code.claude.com/docs/en/common-workflows)**                                                |
| “How do I trust it with my code?”                  | Introduce plan mode: pressing Shift+Tab cycles into it, Claude proposes exactly what it intends to change, and nothing is modified until the user approves.                                                                  | **[Permission modes](https://code.claude.com/docs/en/permission-modes)**                                                |
| “Is the setup worth the effort?”                   | If they have Claude Desktop, there is nothing to install: sign in and open the “Code” tab. A terminal install takes roughly two minutes. After that, running `/init` once is enough to begin working.                        | **[Quickstart](https://code.claude.com/docs/en/quickstart)**                                                            |
| “It produced an incorrect result.”                 | Encourage them to give the failure back to Claude. Pasting the error message or failing test is far more effective than rephrasing the original request.                                                                     | **[Common workflows](https://code.claude.com/docs/en/common-workflows)**                                                |
| “It does not understand our codebase conventions.” | Suggest running `/init` to generate a `CLAUDE.md` file, then adding the team’s conventions, test commands, and any directories that should be avoided.                                                                       | **[CLAUDE.md documentation](https://code.claude.com/docs/en/memory)**                                                   |
| “Is this just autocomplete?”                       | Offer a brief demonstration in which Claude explains an unfamiliar file, traces a bug across services, or drafts a migration plan. These tasks require reasoning across the repository rather than completing a single line. | A two-minute live demonstration                                                                                         |
| “What about security and data handling?”           | Refer this question to your administrator. Your organization’s deployment configuration and data-handling policy are already in place, and champions should not improvise this answer.                                       | **[Security](https://code.claude.com/docs/en/security)** · **[Data usage](https://code.claude.com/docs/en/data-usage)** |
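
For the question about codebase conventions, colleagues often want to see what the additions to `CLAUDE.md` look like after running `/init`. The sketch below appends the three kinds of content named in the table (conventions, test commands, and directories to avoid) to existing file text. The helper name, the section headings, and every sample entry are hypothetical; `CLAUDE.md` is free-form Markdown, so any clear layout should serve.

```python
HEADING = "## Team notes"  # Hypothetical heading; also used to detect a previous run.


def add_team_notes(
    claude_md: str,
    conventions: list[str],
    test_commands: list[str],
    avoid_dirs: list[str],
) -> str:
    """Hypothetical helper: return claude_md with a team section appended once."""
    if HEADING in claude_md.splitlines():
        return claude_md  # The section already exists, so change nothing.
    lines = [HEADING, "", "### Conventions"]
    lines += [f"- {item}" for item in conventions]
    lines += ["", "### Test commands"]
    lines += [f"- `{item}`" for item in test_commands]
    lines += ["", "### Do not modify"]
    lines += [f"- `{item}`" for item in avoid_dirs]
    return claude_md.rstrip("\n") + "\n\n" + "\n".join(lines) + "\n"


if __name__ == "__main__":
    # All values below are placeholders; substitute your team's own.
    print(add_team_notes(
        "# Project overview\n",
        conventions=["Place a test file next to each component."],
        test_commands=["npm test"],
        avoid_dirs=["generated/"],
    ))
```

Treat the “do not modify” list as guidance that Claude reads, not as an access control; diff review still applies.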

---

## Phase 4: Grow the circle

The objective is not to build a program or to own a rollout. It is to establish a small number of lightweight habits that allow momentum to continue after you have stopped actively driving it. When questions in the channel are being answered by people other than you, the role has done its job.

### Patterns that tend to work

| **Pattern**                       | **How to run it**                                                                                                                                                                                                                                      | **Effort required**                                |
| --------------------------------- | ------------------------------------------------------------------------------------------------------------------------------------------------------------------------------------------------------------------------------------------------------ | -------------------------------------------------- |
| **A dedicated channel**           | Create a `#claude-code` channel (or a recurring thread in an existing one), pin the **[Quickstart](https://code.claude.com/docs/en/quickstart)** link and one strong example, and answer questions publicly so each answer benefits everyone watching. | Approximately five minutes to set up, then ambient |
| **A weekly show-and-tell thread** | Each Friday, post “What did Claude help you with this week?” No preparation, slides, or meeting are required; screenshots and short descriptions are sufficient.                                                                                       | Approximately two minutes per week                 |
| **Share a custom skill**          | Post your most useful `.claude/skills/<name>/SKILL.md` file — for example a `/ship` skill that runs tests and lint before committing — with a one-line description. Because skills are plain Markdown, colleagues can adopt them immediately.          | Approximately five minutes per skill               |
| **Pair on a first task**          | Offer a single fifteen-minute pairing session to anyone getting started. One successful outcome on their own code is more persuasive than any presentation.                                                                                            | Approximately fifteen minutes per person           |
| **Identify the next champion**    | The colleague who asks you the most questions is usually ready to take on this role. Forward them this kit and divide the channel responsibilities between you.                                                                                        | Negligible                                         |
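
If you do not yet have a skill to share, the `/ship` example from the table is a reasonable first one. The sketch below prints a possible `SKILL.md` for it, assuming the file starts with YAML front matter containing `name` and `description` fields followed by Markdown instructions. The helper name, the description, the steps, and the `npm` commands are hypothetical and should be replaced with your team’s own.

```python
import json


def render_skill(name: str, description: str, steps: list[str]) -> str:
    """Hypothetical helper: build SKILL.md text from front matter plus numbered steps."""
    numbered = "\n".join(f"{i}. {step}" for i, step in enumerate(steps, start=1))
    # json.dumps yields a double-quoted string, which keeps colons safe in YAML.
    return f"---\nname: {name}\ndescription: {json.dumps(description)}\n---\n\n{numbered}\n"


# Assumption: the project exposes these npm scripts; adjust to your own commands.
SHIP_SKILL = render_skill(
    "ship",
    "Run tests and lint, then commit if both pass.",
    [
        "Run `npm test`. If anything fails, stop and report the failure.",
        "Run `npm run lint`. If anything fails, stop and report the failure.",
        "Summarize the staged changes and commit them with a descriptive message.",
    ],
)

if __name__ == "__main__":
    print(SHIP_SKILL, end="")
```

Saved under the hypothetical name `ship_skill.py`, it could be run from the repository root with `mkdir -p .claude/skills/ship && python ship_skill.py > .claude/skills/ship/SKILL.md`. The generated Markdown file, not the script, is what you post in the channel.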

### A thirty-day playbook

If a loose plan is helpful, the sequence below reflects what tends to work across most teams. Adjust freely to fit your context.

| **Week** | **Recommended activity**                                                                                                                                        | **Signal that it is working**                                                              |
| -------- | --------------------------------------------------------------------------------------------------------------------------------------------------------------- | ------------------------------------------------------------------------------------------ |
| Week 1   | Create the channel, pin the **[Quickstart](https://code.claude.com/docs/en/quickstart)**, and post two or three of your own examples with the prompts included. | A few colleagues react or reply, and at least one question is asked in the channel.        |
| Week 2   | Start the weekly show-and-tell thread, answer every question publicly, and share one custom skill or `CLAUDE.md` snippet.                                       | Someone other than you posts an example of their own.                                      |
| Week 3   | Offer two or three short pairing sessions and consolidate the most common questions and answers into a pinned FAQ message.                                      | You see repeat usage: the same colleagues returning rather than trying once and stopping.  |
| Week 4   | Identify a second champion, and send your lead or administrator a brief summary of what is working and what is not.                                             | Questions in the channel are being answered by people other than you.                      |

### When someone wants to go deeper

You are the warm introduction rather than the onboarding program. When a colleague moves from “Should I try this?” to “How do I become effective with it?”, point them to the official **[Quickstart](https://code.claude.com/docs/en/quickstart)** and **[Common workflows](https://code.claude.com/docs/en/common-workflows)** pages. They contain short sections covering features that are useful but hard to discover unaided.

---

## Phase 5: Responding to common concerns

Healthy skepticism is to be expected; engineers should be cautious about new tools. The most effective response is rarely to argue the general case. Instead, acknowledge the concern, offer a brief reframe, and propose one concrete demonstration on the person’s own code. Most concerns are resolved by a single successful experience.

| **Concern**                                   | **Suggested response**                                                                                                                                                                                       | **Evidence to offer**                                                      |
| --------------------------------------------- | ------------------------------------------------------------------------------------------------------------------------------------------------------------------------------------------------------------ | -------------------------------------------------------------------------- |
| “I am faster without it.”                     | That is likely true for code the person writes routinely. Suggest trying it on the work they tend to avoid (legacy files, unfamiliar services, or test scaffolding), where the leverage is highest.          | Time one tedious task both ways and compare.                               |
| “I do not trust AI to touch production code.” | Agree that no change should land unread. Plan mode combined with normal diff review means nothing lands that the engineer has not inspected, which is the same standard as any pull request.                 | Demonstrate plan mode on a real file.                                      |
| “It will make junior engineers weaker.”       | Used well, it is an effective explainer. Encourage junior engineers to ask Claude to explain a file and its call sites before asking it to change anything.                                                  | Run “Explain @file and where it is called from” together.                  |
| “I tried it once and it hallucinated.”        | This is usually a context problem rather than a model problem. @-mentioning the relevant files, running `/init`, and providing the actual error output typically resolves it.                                | Re-run their original prompt with proper @-context.                        |
| “We do not have time to learn another tool.”  | Claude Code is a tab in the Claude app they may already use, or a terminal command, rather than a platform to learn. If it does not return value within the first session, it is reasonable to set it aside. | Open the “Code” tab (or a two-minute terminal install), then one real bug. |

---

## Appendix: Quick-reference sheet

The techniques below are the ones that most reliably move someone from a first trial to daily use. This table is intended to be pinned in a channel or shared on its own.

| **Technique**                    | **How to apply it**                                                                                                                                        |
| -------------------------------- | ---------------------------------------------------------------------------------------------------------------------------------------------------------- |
| Provide the right context        | Use `@file` or `@directory/` references, or paste the error or log output directly. Supplying relevant context is more effective than elaborate prompting. |
| Review the plan before the edit  | Press **Shift+Tab** until plan mode is active. Claude will describe the intended changes for your approval before executing them.                          |
| Teach it your repository         | Run `/init` to generate a `CLAUDE.md` file, then add your conventions, test commands, and any directories that should not be modified.                     |
| Reuse a workflow                 | Save a `SKILL.md` file in `.claude/skills/<name>/` to create a `/name` skill, then commit it so the entire team can use it.                                |
| Stay informed during long tasks  | Configure a Stop hook to send a desktop notification when Claude finishes responding, so you can step away from long-running tasks.                        |
| Recover from an incorrect result | Rather than rephrasing the request, paste the failing test or stack trace back to Claude and ask it to address that specific failure.                      |
| Keep edits surgical              | Ask for a diff, or specify “only change X.” Claude respects scope when scope is stated.                                                                    |
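
Three of these techniques (providing context, passing back the actual failure, and stating scope) combine naturally into one prompt. The sketch below runs a test command and, if it fails, prints a prompt you can paste into Claude Code. The helper name, the prompt wording, and the 40-line output limit are assumptions made for illustration; the script does not call Claude Code itself.

```python
import subprocess
import sys
from typing import Optional


def failure_prompt(file_path: str, command: list[str], tail: int = 40) -> Optional[str]:
    """Hypothetical helper: return a paste-ready prompt if command fails, else None."""
    result = subprocess.run(
        command,
        stdout=subprocess.PIPE,
        stderr=subprocess.STDOUT,  # Merge both streams so the stack trace is captured.
        text=True,
    )
    if result.returncode == 0:
        return None
    # Assumption: the most useful part of test output is near the end.
    output = "\n".join(result.stdout.splitlines()[-tail:])
    return (
        f"The test in @{file_path} fails with the output below. "
        "Address this specific failure and only change what is needed to fix it.\n\n"
        f"{output}"
    )


if __name__ == "__main__" and len(sys.argv) > 2:
    # First argument: the file to @-mention. Remaining arguments: the test command.
    print(failure_prompt(sys.argv[1], sys.argv[2:]) or "Command passed; nothing to send.")
```

Saved under the hypothetical name `failure_prompt.py`, it could be run as `python failure_prompt.py tests/scheduler.test.ts npm test`, assuming `npm test` is your project’s test command.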

---

## Appendix: Resource directory

| **Resource**                   | **Link**                                                                                         |
| ------------------------------ | ------------------------------------------------------------------------------------------------ |
| Quickstart                     | **[code.claude.com/docs/en/quickstart](https://code.claude.com/docs/en/quickstart)**             |
| Common workflows               | **[code.claude.com/docs/en/common-workflows](https://code.claude.com/docs/en/common-workflows)** |
| Skills                         | **[code.claude.com/docs/en/skills](https://code.claude.com/docs/en/skills)**                     |
| Anthropic Academy              | **[anthropic.com/learn](https://www.anthropic.com/learn)**                                       |
| Full Claude Code documentation | **[code.claude.com/docs](https://code.claude.com/docs)**                                         |

Thank you for taking on this role. People adopt new tools because someone they trust showed them it was worth the effort, and that is the contribution you are making. Claude Code is updated frequently; please verify version-specific details against **[code.claude.com/docs](https://code.claude.com/docs)** before distributing this material internally.