# Claude Code communications kit

This kit covers launch communications, a twenty-message “tips and tricks” drip campaign, and a quick-reference FAQ for the questions you’ll get asked most. Each message links to a docs page where developers can go deeper.

## How to use this kit

Three parts, in the order you’ll need them. **Part 1** is your launch announcement: one primary message in email and Slack formats, with swap-in variants for an executive-sponsored send and for pilot groups. **Part 2** provides twenty drip-campaign messages packaged as ready-to-paste Slack/Teams posts. **Part 3** is a quick-reference FAQ and link directory.

**Treat everything in this kit as draft copy, not finished copy.** Rewrite each message in your org’s voice, swap the example tasks for real bugs and modules from your own codebase, and replace the [bracketed placeholders] before sending. The announcements that actually drive adoption are the ones that read like someone at your company wrote them.
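
Leftover placeholders are easy to miss in a long draft. Here’s a minimal sketch of a pre-send check, assuming your draft is saved as a text or markdown file. The `find_placeholders` helper and the sample draft are hypothetical, and the pattern is a heuristic: it flags any bracketed text that isn’t a markdown link.

```shell
# Hypothetical helper: print "line:text" for each line with a [placeholder].
# The trailing ([^(]|$) skips markdown links, where "]" is followed by "(".
find_placeholders() {
  grep -nE '\[[^]]+\]([^(]|$)' "$1"
}

# Hypothetical sample draft, written to a temp file.
draft="$(mktemp)"
cat > "$draft" <<'EOF'
Claude Code is live for Platform Engineering.
Details: [Data Usage](https://code.claude.com/docs/en/data-usage)
Questions go to #claude-code. [Owner name] is watching it this week.
EOF

# grep exits 0 when it finds a match, so a match means "not ready to send".
if find_placeholders "$draft"; then
  echo "Replace the placeholders above before sending."
else
  echo "No placeholders left."
fi
```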

---

## Part 1: Launch communications

One announcement in two formats, two optional variants, and a follow-up DM for recruiting champions. Pick whichever fits your rollout and rewrite it from there.

### 1.1 Before you send

| **Item**                                                                                                                                | **Why it matters**                                                                  |
| --------------------------------------------------------------------------------------------------------------------------------------- | ----------------------------------------------------------------------------------- |
| **`#claude-code` channel created** and linked in the message                                                                            | Gives questions one place to land                                                   |
| **Claude Desktop sign-in tested** on at least one machine in your environment (and the terminal install command, if you’re offering it) | Catches proxy/firewall issues before 200 people hit them                            |
| **Security/data-handling link** ready — [Data Usage](https://code.claude.com/docs/en/data-usage) or your internal equivalent            | “Where does my code go?” will be the first reply                                    |
| **One concrete first task** chosen — a real bug or file in *your* codebase                                                              | Generic examples don’t convert; “fix the flaky test in `auth_test.go`” does         |
| **A named owner** for the channel for the first 48 hours                                                                                | Unanswered launch-day questions kill momentum                                       |
| **A C-suite sponsor** lined up to send (or co-sign) the announcement                                                                    | Exec-sent launches consistently see higher first-week adoption than admin-sent ones |
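
If you’re offering the terminal install, the proxy/firewall item can be spot-checked without installing anything. This is a minimal sketch, assuming `curl` is available; the `check_url` helper and the 10-second timeout are hypothetical choices.

```shell
# Hypothetical helper: fetch a URL, discard the body, and report the result.
# -f fails on HTTP errors (such as a proxy's 403) and -L follows redirects.
# The 10-second timeout is an arbitrary assumption.
check_url() {
  if curl -fsSL -o /dev/null --max-time 10 "$1" 2>/dev/null; then
    echo "OK   $1"
  else
    echo "FAIL $1"
    return 1
  fi
}
```

Run `check_url https://claude.ai/install.sh` from a machine on your corporate network. It only shows that the installer is reachable, so still test sign-in by hand.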

### 1.2 The announcement

Use this as your standard org-wide rollout message. It covers what Claude Code is, gets readers running in two minutes, hands them one concrete task to try, and answers “where does my code go?” before anyone has to ask.

**Email**

- **Subject:** Claude Code is live for [Engineering / your team]Team —As of today you have access to **Claude Code** — an AI coding agent that reads your actual codebase and works through real tasks end-to-end: debugging, refactors, tests, PRs. It’s not autocomplete and it’s not a chat window. It edits files, runs your commands, and asks permission before anything risky.Get running in two minutes: download Claude Desktop, sign in with your company account, and open the Code tab. Claude Code is built in. Prefer the terminal?```
curl -fsSL https://claude.ai/install.sh | bash
cd <your-repo>
claude
```

Then run `/init` once — Claude reads your project and writes a `CLAUDE.md` with your build commands and conventions, so you stop re-explaining the basics.Then try one of these on the repo you’re already in:

- *“The test in [file] is flaky — figure out why and fix it”*

- *“Walk me through how [module] handles [X]”*

- *“Look at my working diff and tell me what’s risky before I push”*

**Where your code goes.** Where your code goes. Claude Code runs on your machine and talks directly to Anthropic’s API — no third-party servers in the loop. It asks before editing files or running commands. Under our Enterprise agreement, Anthropic does not use your code or prompts to train its models. Details: **[Data Usage](https://code.claude.com/docs/en/data-usage)** · **[Security](https://code.claude.com/docs/en/security)****Where to go with questions:** `#claude-code`. [Owner name] is watching it this week.— [Name]**P.S.** Prefer your editor or terminal? There’s a **[VS Code extension](https://code.claude.com/docs/en/vs-code)**, a **[JetBrains plugin](https://code.claude.com/docs/en/jetbrains)**, and a terminal CLI — same agent.

**Slack / Teams**

- 🚀 **Claude Code is live for [team]**AI coding agent, reads your repo, does real work — bugs, refactors, tests, PRs. Asks before it touches anything.Get started: download Claude Desktop, sign in with your [company] account, open the Code tab. Terminal instead?```
curl -fsSL https://claude.ai/install.sh | bash
cd <your-repo>
claude
```

**First thing to try** → run `/init`, then: *“the test in [file] is flaky — figure out why and fix it.”*🔒 Runs in your terminal, talks only to Anthropic’s API. Under our Enterprise plan your code and prompts aren’t used to train models. **[Data usage →](https://code.claude.com/docs/en/data-usage)**📚 **[Quickstart](https://code.claude.com/docs/en/quickstart)** · **[VS Code](https://code.claude.com/docs/en/vs-code)** · **[Free 1-hr course](https://anthropic.skilljar.com/claude-code-in-action)**Questions → this thread. [Owner] is on point.

### 1.3 Variant: Executive sponsor send

**Send this from your sponsoring C-suite executive** (CTO, CIO, or SVP Engineering), under their name and from their account. Launches that go out under an exec’s name consistently see higher open rates and faster first-week activation than the same message from an admin or tooling team. An exec send signals a company priority rather than an optional experiment.

This version is deliberately stripped to **one ask**: install it and run it on one real task. No feature tour, no FAQ. The exec’s job is to make the ask land that day; 1.2 and `#claude-code` handle the how.

**Email**

**Subject:** One thing I’d like every engineer to try this week

Team,

We’ve turned on **Claude Code** for all of engineering. It’s an AI agent that works directly on your actual codebase, and the early results from teams already using it are strong enough that I want everyone on it this week.

I’m asking for ten minutes: download Claude Desktop, sign in with your [company] account, and open the Code tab. Or, if you prefer the terminal:

```
curl -fsSL https://claude.ai/install.sh | bash
cd <your-repo>
claude
```

Then hand it one real task: the bug you’ve been putting off, or *“walk me through how [module] works.”*

That’s the whole ask. [Owner name] and team are in `#claude-code` for anything you hit along the way.

[Exec Name]<br>[Title]

**Slack / Teams**

📣 **From [Exec Name]: one thing to try this week**

We’ve turned on **Claude Code** for all of engineering. Early results are strong enough that I’m asking everyone to give it ten minutes on real work this week.

Download Claude Desktop, sign in with your [company] account, and open the Code tab. Or, if you prefer the terminal:

```
curl -fsSL https://claude.ai/install.sh | bash
cd <your-repo>
claude
```

→ Then hand it one real task.

That’s it. Questions → `#claude-code`.

### 1.4 Variant: Pilot / early-access group

Use for a phased rollout. Send to the pilot cohort only.

| **Subject:** You’re in the Claude Code pilot<br>[Name / team] —<br>You’re in the first wave of Claude Code at [company]. We picked this group because you’ll put it on real problems and tell us the truth about it.<br>**The ask:** use it on at least one real task this week, then drop a note in `#claude-code-pilot` — what worked, what was annoying, what surprised you. That feedback decides how we roll it out to everyone else.<br>*[Continue with “Get running in two minutes” from 1.2]*<br>**One extra thing for pilots:** on your first multi-file change, hit **Shift+Tab** until you see “plan.” Claude will lay out exactly what it intends to do before it touches a file — it’s the fastest way to calibrate how much to trust it.<br> |
| ---------------------------------------------------------------------------------------------------------------------------------------------------------------------------------------------------------------------------------------------------------------------------------------------------------------------------------------------------------------------------------------------------------------------------------------------------------------------------------------------------------------------------------------------------------------------------------------------------------------------------------------------------------------------------------------------------------------------------------------------------------- |

### 1.5 Champion recruitment DM

After launch, DM the two or three people who are most active in `#claude-code`.

| Hey [name] — your `#claude-code` posts are doing more for adoption than my announcement did. A couple of people told me your [thread / screenshot] was why they actually tried it.<br>Want to make that semi-official? Low lift — mostly keep posting what you’re posting, plus first crack at new features and a direct line to the Anthropic team. I can share a short playbook for that if you’re in. |
| -------------------------------------------------------------------------------------------------------------------------------------------------------------------------------------------------------------------------------------------------------------------------------------------------------------------------------------------------------------------------------------------------------- |

---

## Part 2: Tips and tricks campaign

Twenty ready-to-paste Slack/Teams messages designed to drive feature activation after launch. Each follows the same pattern: a hook, the payoff, a **“try it now”** prompt, and a docs link. Post one or two a week in `#claude-code`, or pick the five that match your team’s gaps. Each message stands alone, so there’s no required order.

Copy the message body from each table below directly into Slack or Teams. Replace [bracketed placeholders] before sending.

### 2.1 Getting started

**Message 1 — Choosing the right model**

| 🎯 **Tip: Match the model to the moment**<br>Using Opus to fix a typo? Burning compute. Using Haiku for a 12-file refactor? Asking for a re-do.<br>Claude Code runs on the same models as the Claude app—and you can switch mid-session. **Sonnet** is the workhorse default for everyday feature work, bugs, tests, and reviews. Reach for **Opus** on large refactors, gnarly debugging, or anything high-stakes. Drop to **Haiku** for quick questions, formatting, and mechanical edits where speed wins.<br>**Try it now:** type `/model` in your session and pick Sonnet if you haven’t already—it’s the right default for most tasks.<br>📖 **[Model configuration](https://code.claude.com/docs/en/model-config)**<br> |
| ---------------------------------------------------------------------------------------------------------------------------------------------------------------------------------------------------------------------------------------------------------------------------------------------------------------------------------------------------------------------------------------------------------------------------------------------------------------------------------------------------------------------------------------------------------------------------------------------------------------------------------------------------------------------------------------------------------------------------- |

*Quick reference:*

| **Model**                      | **Best for**                                                                          |
| ------------------------------ | ------------------------------------------------------------------------------------- |
| Opus                           | Large-scale refactors, complex debugging, architecture decisions, high-stakes changes |
| Sonnet *(recommended default)* | Everyday feature work, bug fixes, tests, documentation, code review                   |
| Haiku                          | Quick questions, formatting, mechanical edits, rapid iteration                        |
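
The same table can be written as a lookup for picking a model at launch. This is a minimal sketch: the `model_for` helper and its task labels are hypothetical, and it assumes your CLI version accepts the `opus`, `sonnet`, and `haiku` aliases with `--model`.

```shell
# Hypothetical helper: map a task label (labels are made up) to a model alias.
model_for() {
  case "$1" in
    refactor|debug|architecture) echo opus ;;   # high-stakes work
    question|format|mechanical)  echo haiku ;;  # speed wins
    *)                           echo sonnet ;; # recommended default
  esac
}

# Print the launch command for a few sample tasks instead of running it.
for task in refactor bugfix format; do
  printf 'claude --model %s  # %s\n' "$(model_for "$task")" "$task"
done
```

Anything unlisted falls through to Sonnet, which mirrors the tip’s advice to treat it as the default.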

**Message 2 — Quick wins to try first**

| 🚀 **Tip: Three things to try in your first 10 minutes**<br>Installed Claude Code but not sure what to actually ask it? Start with the stuff that’s been bugging you all week.<br>1. Fix something annoying: *“the test in [file] is flaky, figure out why”*<br>2. Get oriented in code you didn’t write: *“walk me through how [module] works”*<br>3. Sanity-check before you push: *“look at my working diff and tell me what looks risky”*<br>None of these need setup. Just open the Code tab in Claude Desktop and pick your repo, or `cd` into it and run `claude`.<br>**Try it now:** pick the bug you’ve been avoiding and paste the error message in. That’s it.<br>📖 **[Quickstart](https://code.claude.com/docs/en/quickstart)**<br> |
| ---------------------------------------------------------------------------------------------------------------------------------------------------------------------------------------------------------------------------------------------------------------------------------------------------------------------------------------------------------------------------------------------------------------------------------------------------------------------------------------------------------------------------------------------------------------------------------------------------------------------------------------------------------------------------------------------------------------------------------------------- |

### 2.2 Project memory

**Message 3 — /init and CLAUDE.md**

| 📁 **Tip: Stop re-explaining your repo every session**<br>Telling Claude “we use pnpm, not npm” for the fifth time? There’s a one-time fix for that.<br>Run `/init` once per repo. Claude reads your project structure and writes a `CLAUDE.md` file — your build commands, architecture, conventions. Every future session in that repo starts from this file automatically. Keep it under two screens. It’s a cheat sheet, not documentation.<br>**Try it now:** open your main repo, run `claude`, type `/init`. Thirty seconds, pays off every session after.<br>📖 **[CLAUDE.md and project memory](https://code.claude.com/docs/en/memory)**<br> |
| ---------------------------------------------------------------------------------------------------------------------------------------------------------------------------------------------------------------------------------------------------------------------------------------------------------------------------------------------------------------------------------------------------------------------------------------------------------------------------------------------------------------------------------------------------------------------------------------------------------------------------------------------------- |
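
People often ask what “cheat sheet” size looks like. This sketch writes a hypothetical `CLAUDE.md` for a pnpm project; the commands, paths, and conventions are assumptions, and what `/init` generates for your repo will differ. It writes to a scratch directory so it can’t overwrite a real file.

```shell
# Scratch directory standing in for your repo root.
repo="$(mktemp -d)"

# Hypothetical contents: assumes package.json defines build and test scripts.
cat > "$repo/CLAUDE.md" <<'EOF'
# Project notes

## Commands
- Install: `pnpm install` (use pnpm, not npm)
- Build: `pnpm build`
- Test: `pnpm test`

## Architecture
- UI components live in `src/components/`
- Design rules live in `docs/design-system.md`

## Conventions
- Add or update a test with every bug fix
EOF

# Line count as a rough proxy for the "under two screens" guideline.
wc -l < "$repo/CLAUDE.md"
```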

**Message 4 — @-references**

| 📎 **Tip: Stop pasting file contents into the chat**<br>Copying 200 lines of a component into your prompt so Claude can “see” it? You don’t have to.<br>Type `@` then a file path — Claude pulls the file directly into context. Works for whole directories too.<br>*> the styles in @src/components/Button.tsx look off, check against @docs/design-system.md*<br>**Try it now:** type `@` then Tab — autocomplete shows you every file in reach.<br>📖 **[Referencing files](https://code.claude.com/docs/en/common-workflows#reference-files-and-directories)**<br> |
| --------------------------------------------------------------------------------------------------------------------------------------------------------------------------------------------------------------------------------------------------------------------------------------------------------------------------------------------------------------------------------------------------------------------------------------------------------------------------------------------------------------------------------------------------------------------- |

**Message 5 — Memory — “remember that…”**

| 🧠 **Tip: Teach Claude your team’s quirks once**<br>Claude just suggested deploying from `main`, but you deploy from `release`. Don’t correct it again next week.<br>When Claude misses something it should’ve known about your project, just tell it: *“remember that we deploy from the release branch, not main.”* Claude saves the fact to auto memory and starts every future session knowing it.<br>**Try it now:** next time you correct Claude on a project detail, start the correction with *“remember that…”*<br>📖 **[Memory and CLAUDE.md](https://code.claude.com/docs/en/memory)**<br> |
| ---------------------------------------------------------------------------------------------------------------------------------------------------------------------------------------------------------------------------------------------------------------------------------------------------------------------------------------------------------------------------------------------------------------------------------------------------------------------------------------------------------------------------------------------------------------------------------------------------------- |
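
Assuming auto memory stays on each developer’s machine, a rule the whole team should share belongs in a committed `CLAUDE.md`. A minimal sketch of adding one by hand follows; the `add_rule` helper is hypothetical and is not how Claude Code stores auto memory.

```shell
# Hypothetical helper: append "- <rule>" to a file unless that exact line exists.
add_rule() {
  grep -qxF -e "- $2" "$1" 2>/dev/null || printf '%s\n' "- $2" >> "$1"
}

# Scratch path standing in for your repo's CLAUDE.md.
memory_file="$(mktemp -d)/CLAUDE.md"

# The second call is a no-op because the line is already present.
add_rule "$memory_file" "We deploy from the release branch, not main."
add_rule "$memory_file" "We deploy from the release branch, not main."
cat "$memory_file"
```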

### 2.3 Control and safety

**Message 6 — Permission modes**

| 🛡️ **Tip: One keystroke between “look but don’t touch” and “just do it”**<br>Sometimes you want Claude to ask before every edit. Sometimes you just want it to ship. You shouldn’t have to pick one forever.<br>**Shift+Tab** cycles through how much leash Claude gets: **default** (asks before risky edits or commands), **acceptEdits** (file edits and common filesystem commands like `mkdir`, `mv`, and `cp` go through; other shell commands still prompt), and **plan** (proposes, you approve before anything changes). Plan mode is the trust-builder, so start there for anything touching multiple files.<br>**Try it now:** on your next refactor, hit Shift+Tab until you see “plan”, then describe the change. You’ll get a full proposal before a single file moves.<br>📖 **[Permission modes](https://code.claude.com/docs/en/permissions)**<br> |
| -------------------------------------------------------------------------------------------------------------------------------------------------------------------------------------------------------------------------------------------------------------------------------------------------------------------------------------------------------------------------------------------------------------------------------------------------------------------------------------------------------------------------------------------------------------------------------------------------------------------------------------------------------------------------------------------------------------------------------------------------------------------------------------------------------------------------------------------- |

*Quick reference (the three you’ll use most — see **[docs](https://code.claude.com/docs/en/permissions)** for the full list):*

| **plan**                                             | **default**                                | **acceptEdits**                                                                                                    |
| ---------------------------------------------------- | ------------------------------------------ | ------------------------------------------------------------------------------------------------------------------ |
| Claude proposes, you approve before anything changes | Claude asks before risky edits or commands | File edits and common filesystem Bash commands go through without asking; still checks before other shell commands |
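
A team that wants sessions to start in plan mode can set it once instead of pressing Shift+Tab each time. This is a minimal sketch, assuming your version reads `permissions.defaultMode` from a project-level `.claude/settings.json`; confirm the key against the permissions docs, and merge it into any settings file you already have.

```shell
# Scratch directory standing in for your repo root.
repo="$(mktemp -d)"
mkdir -p "$repo/.claude"

# Assumption: permissions.defaultMode sets the mode new sessions start in.
cat > "$repo/.claude/settings.json" <<'EOF'
{
  "permissions": {
    "defaultMode": "plan"
  }
}
EOF

cat "$repo/.claude/settings.json"
```

For a single session, `claude --permission-mode plan` should have the same effect without changing any file.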

**Message 7 — Checkpointing and /rewind**

| ⏪ **Tip: There’s an undo button for the whole conversation**<br>Claude went down the wrong path three turns ago and now you’re untangling spaghetti? You don’t have to fix forward.<br>`/rewind` rolls back to an earlier point in the conversation — including the file changes Claude made along the way. Checkpointing is automatic; you don’t set anything up.<br>**Try it now:** hit **Esc** twice to open the rewind menu, or type `/rewind`. Pick the point before things went sideways.<br>📖 **[Checkpointing](https://code.claude.com/docs/en/checkpointing)**<br> |
| --------------------------------------------------------------------------------------------------------------------------------------------------------------------------------------------------------------------------------------------------------------------------------------------------------------------------------------------------------------------------------------------------------------------------------------------------------------------------------------------------------------------------------------------------------------------------- |

### 2.4 Connect your tools

**Message 8 — MCP connectors**

| 🔌 **Tip: Let Claude read your issue tracker so you don’t have to paste tickets**<br>Copy-pasting Jira tickets into the terminal feels like a step backward. It is.<br>One config file (`.mcp.json` at your project root) wires Claude into GitHub, Jira, Linear, or whatever tracker you use via MCP (Model Context Protocol). Then *“what’s the top-priority issue assigned to me?”* and *“go ahead and fix it”* happen in the same conversation. Wire up your issue tracker first: it’s the highest-leverage connector.<br>**Try it now:** ask Claude *“set up an MCP connector for [GitHub/Jira/Linear] in this repo”* and it’ll write the config for you.<br>📖 **[MCP connectors](https://code.claude.com/docs/en/mcp)**<br> |
| ---------------------------------------------------------------------------------------------------------------------------------------------------------------------------------------------------------------------------------------------------------------------------------------------------------------------------------------------------------------------------------------------------------------------------------------------------------------------------------------------------------------------------------------------------------------------------------------------------------------------------------------------------------------------------------------------- |
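
It helps to know roughly what that config looks like before approving it. This is a minimal sketch, assuming your tracker exposes a remote HTTP MCP server with token auth. The server name `tracker`, the URL, and the `TRACKER_TOKEN` variable are hypothetical; take the real values from your vendor’s docs.

```shell
# Scratch directory standing in for your project root.
repo="$(mktemp -d)"

# Hypothetical name, URL, and variable. The quoted 'EOF' stops the shell from
# expanding ${TRACKER_TOKEN}, so the file holds a reference, not the secret.
cat > "$repo/.mcp.json" <<'EOF'
{
  "mcpServers": {
    "tracker": {
      "type": "http",
      "url": "https://mcp.tracker.example.com/mcp",
      "headers": {
        "Authorization": "Bearer ${TRACKER_TOKEN}"
      }
    }
  }
}
EOF

cat "$repo/.mcp.json"
```

Keeping the token in an environment variable lets you commit the file while each developer supplies their own credential.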

**Message 9 — IDE integrations**

| 💻 **Tip: You don’t have to leave your editor**<br>Prefer your editor? The same agent runs inside VS Code and JetBrains.<br>VS Code extension and JetBrains plugin available now — same model, same features, embedded in your editor. No alt-tabbing to the terminal.<br>**Try it now:** search “Claude Code” in your editor’s extension marketplace and hit install. You’ll be running in under a minute.<br>📖 **[VS Code extension](https://code.claude.com/docs/en/vs-code)**<br> |
| ------------------------------------------------------------------------------------------------------------------------------------------------------------------------------------------------------------------------------------------------------------------------------------------------------------------------------------------------------------------------------------------------------------------------------------------------------------------------------------ |
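
If your team scripts its machine setup, the VS Code install can go there too. This sketch assumes the `code` command is on `PATH` and that the extension ID is `anthropic.claude-code` (verify it on the marketplace listing); the `install_claude_extension` helper is hypothetical.

```shell
# Hypothetical helper: install the extension through the VS Code CLI if present.
install_claude_extension() {
  if command -v code >/dev/null 2>&1; then
    # Assumption: this is the extension's marketplace ID.
    code --install-extension anthropic.claude-code
  else
    echo "VS Code CLI not found; install from the marketplace instead." >&2
    return 1
  fi
}
```

Call `install_claude_extension` from your onboarding script; the non-zero return lets that script decide whether a missing editor is fatal.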

### 2.5 Automate your workflows

**Message 10 — Slash commands and skills**

| ⚡ **Tip: Turn that prompt you keep retyping into a command**<br>Typed “summarize what I worked on today from git log, format it for standup” three times this week? That’s a slash command waiting to happen.<br>A `SKILL.md` file in `.claude/skills/<name>/` becomes a reusable prompt—type /name to run it. The rule of thumb: make one the second time you type a multi-step prompt you’ve typed before. Easiest path? Ask Claude to make it for you.<br>**Try it now:** type *“make me a /standup skill that summarizes what I worked on today from git log”* — then run `/standup` tomorrow morning.<br>📖 **[Skills](https://code.claude.com/docs/en/skills)**<br> |
| ------------------------------------------------------------------------------------------------------------------------------------------------------------------------------------------------------------------------------------------------------------------------------------------------------------------------------------------------------------------------------------------------------------------------------------------------------------------------------------------------------------------------------------------------------------------------------------------------------------------------------------------------------------------------ |
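
A hand-written `/standup` skill might look like the sketch below. It assumes `SKILL.md` takes YAML frontmatter with `name` and `description`; the instructions and the 24-hour window are hypothetical, and what Claude writes for you will differ.

```shell
# Scratch directory standing in for your repo root.
repo="$(mktemp -d)"
skill_dir="$repo/.claude/skills/standup"
mkdir -p "$skill_dir"

# Hypothetical skill body. The quoted 'EOF' keeps the git command as plain text.
cat > "$skill_dir/SKILL.md" <<'EOF'
---
name: standup
description: Summarize my recent commits for standup
---

1. Run `git log --since="24 hours ago" --author="$(git config user.email)" --oneline`.
2. Group the commits by topic.
3. Write one short bullet per topic, ready to paste into standup.
EOF

cat "$skill_dir/SKILL.md"
```

Committing `.claude/skills/` makes the command available to everyone who works in that repo.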

**Message 11 — Hooks**

| 🔔 **Tip: Get pinged when your refactor finishes — go get coffee**<br>Sitting at your desk watching Claude work through a long task? You’ve got better things to do for those eight minutes.<br>Hooks are shell commands that fire on Claude Code events. A `Stop` hook that sends a desktop notification means you can kick off a long refactor, walk away, and get pinged the moment it’s done.<br>**Try it now:** ask Claude *“add a Stop hook that sends a desktop notification when you finish”* — it’ll write the script and wire it up.<br>📖 **[Hooks guide](https://code.claude.com/docs/en/hooks-guide)**<br> |
| --------------------------------------------------------------------------------------------------------------------------------------------------------------------------------------------------------------------------------------------------------------------------------------------------------------------------------------------------------------------------------------------------------------------------------------------------------------------------------------------------------------------------------------------------------------------------------------------------------------------- |
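
A `Stop` notification takes two pieces: a script and a settings entry that points to it. This is a minimal sketch, assuming `osascript` on macOS or `notify-send` on Linux, and assuming the `hooks` layout and `CLAUDE_PROJECT_DIR` variable match your version’s hooks guide. The script name `notify.sh` and the message text are hypothetical.

```shell
# Scratch directory standing in for your repo root.
repo="$(mktemp -d)"
mkdir -p "$repo/.claude/hooks"

# Hypothetical notifier: uses whichever tool exists, otherwise does nothing.
cat > "$repo/.claude/hooks/notify.sh" <<'EOF'
#!/bin/sh
msg="Task finished"
if command -v osascript >/dev/null 2>&1; then
  osascript -e "display notification \"$msg\" with title \"Claude Code\""
elif command -v notify-send >/dev/null 2>&1; then
  notify-send "Claude Code" "$msg"
fi
exit 0
EOF
chmod +x "$repo/.claude/hooks/notify.sh"

# Assumed layout: event name -> list of groups -> list of command hooks.
cat > "$repo/.claude/settings.json" <<'EOF'
{
  "hooks": {
    "Stop": [
      {
        "hooks": [
          {
            "type": "command",
            "command": "\"$CLAUDE_PROJECT_DIR\"/.claude/hooks/notify.sh"
          }
        ]
      }
    ]
  }
}
EOF
```

`Stop` fires each time Claude finishes responding, so expect a ping after short replies as well as long refactors.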

**Message 12 — Subagents**

| 🤖 **Tip: Big tasks get parallelized**<br>Ever notice some tasks finish faster than the math says they should? That’s subagents.<br>For large jobs — multi-file refactors, broad codebase searches — Claude can spin up specialized subagents that work in parallel without cluttering your main conversation. It’ll often do this on its own, and you can also define your own custom subagents for repeat workflows.<br>**Try it now:** on your next big refactor, just describe the whole job at once instead of file-by-file: *“update every API call in src/ to use the new client”*. Watch it parallelize.<br>📖 **[Subagents](https://code.claude.com/docs/en/sub-agents)**<br> |
| ------------------------------------------------------------------------------------------------------------------------------------------------------------------------------------------------------------------------------------------------------------------------------------------------------------------------------------------------------------------------------------------------------------------------------------------------------------------------------------------------------------------------------------------------------------------------------------------------------------------------------------------------------------------------------------ |
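
For the custom case, here’s a minimal sketch of a read-only search subagent. It assumes project subagents are markdown files in `.claude/agents/` with `name`, `description`, and `tools` frontmatter; the name `api-call-finder` and its prompt are hypothetical.

```shell
# Scratch directory standing in for your repo root.
repo="$(mktemp -d)"
mkdir -p "$repo/.claude/agents"

# Hypothetical subagent. Its tool list omits editing and shell tools.
cat > "$repo/.claude/agents/api-call-finder.md" <<'EOF'
---
name: api-call-finder
description: Finds API call sites. Use before migrating to a new client.
tools: Read, Grep, Glob
---

List every API call under src/ with its file path and line number.
Group the results by directory and do not propose edits.
EOF

cat "$repo/.claude/agents/api-call-finder.md"
```

Limiting the tools keeps the search separate from the edits, and only the summary comes back to the main conversation.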

### 2.6 Day-to-day dev

**Message 13 — Effort levels**

| 🧩 **Tip: Give Claude permission to actually think about the hard ones**<br>Got a bug that’s defeated you twice? Don’t ask for a fast answer. Ask for a careful one.<br>`/effort max` pushes reasoning depth to the top of the scale. Claude takes longer, explores more branches, and gives an answer that’s more likely to hold up under scrutiny. Save it for the problems where being wrong costs you an afternoon.<br>**Try it now:** type `/effort max` before describing your hardest open bug. Then go refill your water while it works.<br>📖 **[Effort levels](https://code.claude.com/docs/en/model-config#adjust-effort-level)**<br> |
| --------------------------------------------------------------------------------------------------------------------------------------------------------------------------------------------------------------------------------------------------------------------------------------------------------------------------------------------------------------------------------------------------------------------------------------------------------------------------------------------------------------------------------------------------------------------------------------------------------------------------------------- |

**Message 14 — Screenshots and images**

| 📸 **Tip: Stop describing the error dialog — just show it**<br>Typing out “there’s a red box that says something about a null reference and it’s pointing at line 47-ish”? Screenshot it.<br>Drag a screenshot straight into the terminal and Claude sees it — error dialogs, UI mockups, whiteboard photos, Figma exports. **Ctrl+V** pastes from clipboard (use Ctrl+V on macOS too — not Cmd+V).<br>**Try it now:** next time something visual breaks, screenshot it and paste it right into the prompt. Then just type *“what’s wrong here?”*<br>📖 **[Working with images](https://code.claude.com/docs/en/common-workflows#work-with-images)**<br> |
| ------------------------------------------------------------------------------------------------------------------------------------------------------------------------------------------------------------------------------------------------------------------------------------------------------------------------------------------------------------------------------------------------------------------------------------------------------------------------------------------------------------------------------------------------------------------------------------------------------------------------------------------------------ |

**Message 15 — Git workflows**

| 🌿 **Tip: Hand off the whole git ceremony**<br>The fix took 5 minutes. The commit message, branch, and PR description took 15. That ratio is wrong.<br>Claude handles the full git flow: branches, conventional commit messages, and PRs with proper summaries. One ask: *“fix the off-by-one, commit with a conventional commit message, and open a PR.”* Reviewing someone else’s work? Paste the PR URL and ask Claude to walk you through the diff. On GitHub, the PR steps work best with the `gh` CLI installed and signed in.<br>**Try it now:** after your next fix, instead of switching to your git client, just type *“commit this with a good message and open a PR.”*<br>📖 **[Creating pull requests](https://code.claude.com/docs/en/common-workflows#create-pull-requests)**<br> |
| -------------------------------------------------------------------------------------------------------------------------------------------------------------------------------------------------------------------------------------------------------------------------------------------------------------------------------------------------------------------------------------------------------------------------------------------------------------------------------------------------------------------------------------------------------------------------------------------------------------------------------------------------------------------------------------------------------------------- |
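
If someone in the thread asks what that one prompt replaces, here is a rough sketch of the manual sequence. It assumes GitHub with the `gh` CLI and a remote named `origin`; the `run` and `ship_fix` helpers, branch name, and messages are hypothetical, and the commands Claude actually picks will vary by repo.

```shell
# Hypothetical dry-run helper: prints each command instead of executing it.
run() { printf '+ %s\n' "$*"; }

# Hypothetical helper: branch, commit, push, and open a PR.
# Assumes a remote named "origin" and an authenticated gh CLI.
ship_fix() {
  branch="$1"
  message="$2"
  summary="$3"
  run git switch -c "$branch" || return 1       # create and switch to a new branch
  run git add -u || return 1                    # stage changes to tracked files
  run git commit -m "$message" || return 1      # conventional commit message
  run git push -u origin "$branch" || return 1  # publish the branch
  run gh pr create --title "$message" --body "$summary"
}

# Example values only.
ship_fix "fix/off-by-one" "fix: correct off-by-one in loop bound" "Stops the loop from skipping the last item."
```

Redefining the helper as `run() { "$@"; }` executes the commands for real and stops at the first failure.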

**Message 16 — Background tasks**

| ⏱️ **Tip: Don’t block on the test suite — keep talking**<br>Full test suite takes 4 minutes? That’s 4 minutes you could spend planning the next change.<br>Long-running commands — builds, test suites, dev servers — can run in the background while you keep working with Claude. You just have to ask for it explicitly.<br>**Try it now:** instead of *“run the tests”*, say *“run the tests in the background”*. Then keep going: *“while that runs, walk me through the auth module.”*<br>📖 **[Background commands](https://code.claude.com/docs/en/interactive-mode#background-bash-commands)**<br> |
| ---------------------------------------------------------------------------------------------------------------------------------------------------------------------------------------------------------------------------------------------------------------------------------------------------------------------------------------------------------------------------------------------------------------------------------------------------------------------------------------------------------------------------------------------------------------------------------------------------------- |
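
For anyone who thinks in shell terms, the idea is close to ordinary job control: start the slow command, capture its output, keep working, and collect the result later. This is an analogy rather than how Claude Code implements it, and `slow_tests` is a hypothetical stand-in for your real test suite.

```shell
# Hypothetical stand-in for a long-running test suite.
slow_tests() { sleep 2; echo "tests finished"; }

log=$(mktemp)

# Start the job in the background and send its output to a file.
slow_tests >"$log" 2>&1 &
pid=$!

# The foreground stays free for other work while the job runs.
echo "planning the next change while job $pid runs"

# Collect the exit status and output once they are needed.
wait "$pid"
rc=$?
echo "exit status: $rc"
cat "$log"
```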

### 2.7 Share and scale

**Message 17 — Plugins**

| 📦 **Tip: Someone probably already built that skill**<br>About to spend an hour building a `/deploy` command? Check if it already exists.<br>Skills get bundled and shared as plugins. `/plugin` browses what’s available and installs in one step. Five minutes of browsing can save an hour of building.<br>**Try it now:** type `/plugin` right now and scroll through. You’ll find at least one thing you didn’t know you wanted.<br>📖 **[Plugins](https://code.claude.com/docs/en/plugins)**<br> |
| ---------------------------------------------------------------------------------------------------------------------------------------------------------------------------------------------------------------------------------------------------------------------------------------------------------------------------------------------------------------------------------------------------------------------------------------------------------------------------------------------------- |
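
To make “bundled as a plugin” concrete, here is a minimal sketch of a plugin wrapping one skill. It assumes the manifest lives at `.claude-plugin/plugin.json` and skills live under `skills/<name>/SKILL.md`; check the Plugins page for the current layout. The `team-tools` name and the skill text are hypothetical.

```shell
# Build in a scratch directory so no real project is touched.
# "team-tools" is a hypothetical plugin name.
plugin_dir="$(mktemp -d)/team-tools"
mkdir -p "$plugin_dir/.claude-plugin" "$plugin_dir/skills/deploy"

# Manifest identifying the plugin (assumed location and fields).
cat >"$plugin_dir/.claude-plugin/plugin.json" <<'EOF'
{
  "name": "team-tools",
  "description": "Shared skills for our team",
  "version": "0.1.0"
}
EOF

# One skill: YAML frontmatter followed by instructions (hypothetical content).
cat >"$plugin_dir/skills/deploy/SKILL.md" <<'EOF'
---
name: deploy
description: Run the tests, then walk through a staging deploy
---
Run the test suite. If it passes, list the staging deploy steps and wait for confirmation.
EOF

# Show the resulting files.
find "$plugin_dir" -type f | sort
```

Starting a session with `claude --plugin-dir "$plugin_dir"` should load it for local testing. Plugin skills are namespaced, so expect `/team-tools:deploy` rather than `/deploy`.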

**Message 18 — Keyboard shortcuts**

| ⌨️ **Tip: Five shortcuts that pay rent every day**<br>If you only learn five things, make it these. You’ll reach for each one dozens of times a day.<br>**Shift+Tab** → cycle permission modes · **@** then Tab → autocomplete file paths · **/** then pause → see every command · **Ctrl+C** → stop mid-task · **Esc** twice → open rewind menu<br>**Try it now:** hit `/` and pause. That’s your full command list. Anything you didn’t know about?<br>📖 **[Interactive mode and shortcuts](https://code.claude.com/docs/en/interactive-mode)**<br> |
| -------------------------------------------------------------------------------------------------------------------------------------------------------------------------------------------------------------------------------------------------------------------------------------------------------------------------------------------------------------------------------------------------------------------------------------------------------------------------------------------------------------------------------------------------------------- |

### 2.8 Security and admin

**Message 19 — Security architecture**

| 🔐 **Tip: The answer to “is this safe?” — for the next time you’re asked**<br>Someone on your team is going to ask “wait, where does my code go?” Here’s the short version you can paste.<br>Permission-first by design. Every file edit, shell command, and external call is gated by your approval. Claude Code runs on your machine and talks directly to Anthropic’s API — no third-party servers — with optional OS-level sandboxing for shell commands. Under our Enterprise plan, Anthropic does not use your code or prompts to train its models.<br>**Try it now:** save these two links for the next time the question comes up — they answer most security-review questions.<br>📖 **[Security and permissions](https://code.claude.com/docs/en/security)** · **[Data usage](https://code.claude.com/docs/en/data-usage)**<br> |
| --------------------------------------------------------------------------------------------------------------------------------------------------------------------------------------------------------------------------------------------------------------------------------------------------------------------------------------------------------------------------------------------------------------------------------------------------------------------------------------------------------------------------------------------------------------------------------------------------------------------------------------------------------------------------------------------------------------------------------------------------------------------------------------------------------------------------------------- |
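
Security reviewers often want to see what “permission-first” looks like as configuration. This is a minimal sketch of a project-level `.claude/settings.json`; the individual rules are hypothetical, and the rule syntax and `sandbox` key are assumptions to confirm against the current permissions docs before rollout.

```shell
# Write to a scratch directory so no real settings file is overwritten.
project=$(mktemp -d)
mkdir -p "$project/.claude"

# Hypothetical rules (assumed syntax):
#   allow: run without prompting
#   ask:   always prompt first
#   deny:  block outright
# "sandbox" turns on OS-level sandboxing for shell commands (assumed key).
cat >"$project/.claude/settings.json" <<'EOF'
{
  "permissions": {
    "allow": ["Bash(npm run test *)"],
    "ask": ["Bash(git push *)"],
    "deny": ["Read(./.env)", "Read(./secrets/**)"]
  },
  "sandbox": {
    "enabled": true
  }
}
EOF

cat "$project/.claude/settings.json"
```

Deny rules take precedence over ask and allow rules, so a broad allow entry can’t override a matching deny entry.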

**Message 20 — Best practices**

| ✅ **Tip: The 4 habits that separate “tried it once” from “use it daily”**<br>Most people who bounce off Claude Code skipped one of these. Most people who stick with it did all four in week one.<br>1. Start in plan mode for anything touching multiple files.<br>2. Run `/init` early; the CLAUDE.md it creates gives every later session your project’s context.<br>3. Review diffs before committing; Claude can be confidently wrong.<br>4. Verify changes that touch critical paths; treat it like a sharp junior, not an oracle.<br>**Try it now:** pick one you haven’t done yet and do it on your next task. Post what changed in `#claude-code`.<br>📖 **[Best practices](https://code.claude.com/docs/en/best-practices)**<br> |
| ----------------------------------------------------------------------------------------------------------------------------------------------------------------------------------------------------------------------------------------------------------------------------------------------------------------------------------------------------------------------------------------------------------------------------------------------------------------------------------------------------------------------------------------------------------------------------------------------------------------------------------------------------------------------------------------------------------- |

---

## Part 3: Quick reference

### 3.1 FAQ responses

One-line Slack replies for the questions you’ll get asked most.

| **Question**                             | **Response**                                                                                                                                                                                                                                               |
| ---------------------------------------- | ---------------------------------------------------------------------------------------------------------------------------------------------------------------------------------------------------------------------------------------------------------- |
| “Does it work in VS Code?”               | Yes — VS Code extension and JetBrains plugin. Same features, embedded in your editor. **[Docs →](https://code.claude.com/docs/en/vs-code)**                                                                                                                |
| “Do I have to configure anything first?” | No — sign in to Claude Desktop and open the Code tab, or install the CLI and run `claude` in any repo. Run `/init` once and you’re set. **[Quickstart →](https://code.claude.com/docs/en/quickstart)**                                                     |
| “Where does my code go?”                 | Claude Code runs on your machine and sends context to Anthropic’s API for inference — no third-party servers. Under our Enterprise plan, your code and prompts aren’t used to train models. **[Data Usage →](https://code.claude.com/docs/en/data-usage)** |
| “Can it see my whole repo?”              | It reads what you give it access to. File reads inside your working directory don’t prompt; permission prompts gate edits, shell commands, and anything outside that directory. **[Permissions →](https://code.claude.com/docs/en/permissions)**           |
| “How is this different from Copilot?”    | Copilot autocompletes lines. Claude Code is an agent — reads files, runs commands, makes multi-file edits. **[Overview →](https://code.claude.com/docs/en/overview)**                                                                                      |
| “What should I try first?”               | A bug you’ve been putting off because it’s tedious. *“the test in [file] is flaky — figure out why.”* **[Quickstart →](https://code.claude.com/docs/en/quickstart)**                                                                                       |
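
For the “do I have to configure anything first?” question, a small check can tell CLI users which step they’re on. This is a sketch: the `preflight` helper is hypothetical, and it assumes `/init` leaves a `CLAUDE.md` at the repo root.

```shell
# Hypothetical helper: reports the next setup step for a given repo directory.
preflight() {
  repo="$1"
  # Step 1: is the CLI installed and reachable?
  if ! command -v claude >/dev/null 2>&1; then
    echo "missing: claude is not on PATH"
    return 1
  fi
  # Step 2: assumes /init writes CLAUDE.md at the repo root.
  if [ -f "$repo/CLAUDE.md" ]; then
    echo "ready: CLAUDE.md found"
  else
    echo "next: run claude, then /init"
  fi
}

# Check the current directory.
preflight . || echo "see the Quickstart for install steps"
```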

### 3.2 Prompt templates

| **Task**             | **Prompt**                                                                    |
| -------------------- | ----------------------------------------------------------------------------- |
| Fix a bug            | *“the tests in [file] are failing — figure out why and fix it”*               |
| Understand code      | *“walk me through how [module] works, then tell me where the entry point is”* |
| Safe refactor        | *“refactor [module] to [goal] — use plan mode so I can review first”*         |
| Write tests          | *“write tests for [file] that cover the edge cases around [scenario]”*        |
| Review before commit | *“look at my working diff and tell me what looks risky”*                      |
| Open a PR            | *“fix [issue], write a conventional commit, and open a PR with a summary”*    |
| Make a skill         | *“make me a /ship skill that runs tests and lint before commit”*              |
| Debug a stack trace  | *“here’s the stack trace — find the root cause, don’t just paper over it”*    |
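
The templates can also be filled in and launched from the terminal. A minimal sketch for the “Safe refactor” row, where the `fill` helper, module path, and goal are hypothetical:

```shell
# Hypothetical helper: replace every [name] placeholder in a template.
# Values must not contain "|", "&", or backslashes (sed metacharacters here).
fill() {
  printf '%s\n' "$1" | sed "s|\[$2\]|$3|g"
}

template='refactor [module] to [goal]'

# Example values only; swap in your own module and goal.
prompt=$(fill "$template" module "src/auth")
prompt=$(fill "$prompt" goal "use dependency injection")

# Warn if a bracketed placeholder was left unfilled.
case "$prompt" in
  *\[*\]*) echo "unfilled placeholder in: $prompt" ;;
  *) echo "$prompt" ;;  # prints: refactor src/auth to use dependency injection
esac
```

Running `claude --permission-mode plan "$prompt"` then starts the session in plan mode, so you review the approach before any edits happen.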

---

## Appendix: Verified links reference

| **Resource**                        | **URL**                                                                                                  |
| ----------------------------------- | -------------------------------------------------------------------------------------------------------- |
| Claude Code docs (home)             | **[code.claude.com/docs](https://code.claude.com/docs)**                                                 |
| Quickstart & install                | **[code.claude.com/docs/en/quickstart](https://code.claude.com/docs/en/quickstart)**                     |
| Claude Code in Action (free course) | **[anthropic.skilljar.com/claude-code-in-action](https://anthropic.skilljar.com/claude-code-in-action)** |
| VS Code extension                   | **[code.claude.com/docs/en/vs-code](https://code.claude.com/docs/en/vs-code)**                           |
| JetBrains plugin                    | **[code.claude.com/docs/en/jetbrains](https://code.claude.com/docs/en/jetbrains)**                       |
| CLAUDE.md & memory                  | **[code.claude.com/docs/en/memory](https://code.claude.com/docs/en/memory)**                             |
| Permission modes                    | **[code.claude.com/docs/en/permission-modes](https://code.claude.com/docs/en/permission-modes)**         |
| MCP connectors                      | **[code.claude.com/docs/en/mcp](https://code.claude.com/docs/en/mcp)**                                   |
| Skills                              | **[code.claude.com/docs/en/skills](https://code.claude.com/docs/en/skills)**                             |
| Hooks                               | **[code.claude.com/docs/en/hooks-guide](https://code.claude.com/docs/en/hooks-guide)**                   |
| Subagents                           | **[code.claude.com/docs/en/sub-agents](https://code.claude.com/docs/en/sub-agents)**                     |
| Plugins                             | **[code.claude.com/docs/en/plugins](https://code.claude.com/docs/en/plugins)**                           |
| Checkpointing                       | **[code.claude.com/docs/en/checkpointing](https://code.claude.com/docs/en/checkpointing)**               |
| Model configuration                 | **[code.claude.com/docs/en/model-config](https://code.claude.com/docs/en/model-config)**                 |
| Common workflows                    | **[code.claude.com/docs/en/common-workflows](https://code.claude.com/docs/en/common-workflows)**         |
| Interactive mode & shortcuts        | **[code.claude.com/docs/en/interactive-mode](https://code.claude.com/docs/en/interactive-mode)**         |
| Security                            | **[code.claude.com/docs/en/security](https://code.claude.com/docs/en/security)**                         |
| Data usage                          | **[code.claude.com/docs/en/data-usage](https://code.claude.com/docs/en/data-usage)**                     |
| Best practices                      | **[code.claude.com/docs/en/best-practices](https://code.claude.com/docs/en/best-practices)**             |

Claude Code ships frequently—verify version-specific details against **[code.claude.com/docs](https://code.claude.com/docs)** before distributing internally.
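
One way to spot-check the links before you send is sketched here. It assumes `curl` is installed and your copy of the kit is saved as markdown; the two helper functions and the `kit.md` filename are hypothetical.

```shell
# Hypothetical helper: list each unique https URL used in a markdown link.
extract_urls() {
  grep -oE '\]\(https://[^)]+\)' "$1" | sed -e 's/^](//' -e 's/)$//' | sort -u
}

# Hypothetical helper: read URLs from stdin and print "<status> <url>".
# Follows redirects; curl reports 000 when no response is received.
check_urls() {
  while IFS= read -r url; do
    code=$(curl -sL -o /dev/null --max-time 15 -w '%{http_code}' "$url") || true
    printf '%s %s\n' "$code" "$url"
  done
}

# Usage (kit.md is a hypothetical filename): show only links that did not return 200.
# extract_urls kit.md | check_urls | grep -v '^200 '
```

A 200 status only shows that the page exists. It doesn’t confirm that a `#section` anchor or the behavior described on the page is unchanged, so still skim those pages by hand.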