Set up your design system in Claude Design

A design system captures your colors, typography, components, and layout patterns so Claude can apply them to every new design and deck. Claude extracts these elements from the assets you provide, such as codebases, slide decks, or other design references.

Design systems are available in beta on Pro, Max, Team, and Enterprise plans. They're on by default on Pro, Max, and Team plans. On Enterprise plans, they're off until an owner turns on Design systems in Organization settings > Artifacts. Standalone Claude Design at claude.ai/design has its own separate setting.

This guide is for the designer or brand owner who will set up the design system. On Team and Enterprise plans, you only need to set it up once; after that, it applies to everyone's work.

Before you start

  • On Team and Enterprise plans, the Design systems setting must be on for your organization, and an owner may limit who can publish a design system or set the default.

  • You'll need at least one of the following as source material:

    • A codebase with your design system or component library

    • A slide deck or document that reflects your visual identity

    • Brand guideline assets (logos, color palettes, typography specs)


Create a design system

From a chat

Ask Claude to build a design system from your connected apps, uploaded files, Figma files, decks, logos, and fonts. This works best for brand design systems with fonts, colors, and guidelines.

From Claude Code

If your design system already exists as React components, run /design-sync in Claude Code. The command reads your tokens and components directly and works best for product design systems defined in code.
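
To illustrate what "tokens and components" can look like in code, here is a minimal sketch of a token object and a button style built from it. The token names, the values, and the buttonStyle helper are all hypothetical, and this is not a format that /design-sync is documented to require.

```typescript
// Hypothetical design tokens: every name and value here is an assumption.
const tokens = {
  color: { primary: "#1F4FD8", surface: "#FFFFFF" },
  space: { sm: 8, md: 16 }, // pixels
  radius: { control: 6 }, // pixels
} as const;

type ButtonVariant = "primary" | "secondary";

interface ButtonStyle {
  background: string;
  color: string;
  border: string;
  padding: string;
  borderRadius: number;
}

// Hypothetical helper: derives a button's colors, spacing, and radius from tokens.
function buttonStyle(variant: ButtonVariant): ButtonStyle {
  const filled = variant === "primary";
  return {
    // Primary is filled; secondary swaps the two colors for an outlined look.
    background: filled ? tokens.color.primary : tokens.color.surface,
    color: filled ? tokens.color.surface : tokens.color.primary,
    border: `1px solid ${tokens.color.primary}`,
    padding: `${tokens.space.sm}px ${tokens.space.md}px`,
    borderRadius: tokens.radius.control,
  };
}

console.log(buttonStyle("primary").padding); // prints "8px 16px"
```

A React button could pass this object to its style prop. Keeping values in named tokens, rather than repeating them in each component, gives every color and spacing decision a single definition.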

Bring over a design system from claude.ai/design

  1. Open the "Design" tab at the bottom of the sidebar.

  2. Click "Migrate team design systems" in the banner.

Each design system becomes an artifact Claude can use in any chat, including in Claude Code. Migrated design systems may need some cleanup, so each one shows a banner. Click "Let Claude clean it up" in that banner, and Claude tidies the design system's guide, tokens, and components.

Manage your design systems

Manage your design systems in Settings > Design systems. On Enterprise plans, admins can reserve publishing, setting the organization default, and deleting design systems for specific users. Learn more in the Artifacts admin guide for Team and Enterprise plans.


Use a design system with a keyboard

To get into and out of the artifact panel, see Use artifacts with a keyboard or screen reader. That article also explains what focus means, what to do on a Mac laptop or in Safari, and how shortcuts are written.

A design system opens as a list of sections beside the section you're reading. You can use these shortcuts:

  • Press Return on a section in the list to move into it.

  • Press Cmd+F6 (Ctrl+F6 on Windows) to move between the list and the section.

  • Press Cmd+Z (Ctrl+Z on Windows) to undo a change when you're not in a text box.
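
These shortcuts depend on both your platform and where focus is. The sketch below models those rules as a small lookup function. It is an illustration, not the product's code: the type, action, and function names are hypothetical.

```typescript
// All names below are hypothetical, for illustration only.
type Platform = "mac" | "windows";
type FocusArea = "list" | "section" | "textBox";
type ShortcutAction = "openSection" | "switchPane" | "undo" | "none";

// Mirrors fields of a browser KeyboardEvent, where Return is reported as "Enter".
interface KeyPress {
  key: string;
  metaKey: boolean;
  ctrlKey: boolean;
}

function actionFor(press: KeyPress, platform: Platform, area: FocusArea): ShortcutAction {
  // The modifier is Cmd (metaKey) on a Mac and Ctrl on Windows.
  const modifier = platform === "mac" ? press.metaKey : press.ctrlKey;

  // Return on a section in the list moves into it.
  if (!modifier && press.key === "Enter" && area === "list") return "openSection";

  // Cmd+F6 (Ctrl+F6 on Windows) moves between the list and the section.
  if (modifier && press.key === "F6") return "switchPane";

  // Undo applies outside text boxes.
  const isZ = press.key.toLowerCase() === "z";
  if (modifier && isZ && area !== "textBox") return "undo";

  return "none";
}

const cmdZ: KeyPress = { key: "z", metaKey: true, ctrlKey: false };
console.log(actionFor(cmdZ, "mac", "section")); // prints "undo"
console.log(actionFor(cmdZ, "mac", "textBox")); // prints "none"
```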

Note: Live component previews in a design system can't be reached with Tab, so they can't be operated from the keyboard. Each component's name and notes can be read.


Set up a design system at claude.ai/design

These steps use standalone Claude Design.

Create or switch to your organization

  1. In the lower-left corner of the project picker, click the current organization name.

  2. Select your organization, or create a new one.

  3. Complete the onboarding flow you're redirected to.

Upload your brand and product assets

During onboarding, or afterward from your organization settings, upload the assets that define your brand and product. Claude analyzes them and extracts a reusable design system.

  • Codebases: If your design system lives in code, such as a React component library, link or upload the repository. Claude reads the components and styles.

  • Prototypes: Screenshots, web flows, and existing design files.

  • Slide decks or documents: Even a well-designed PowerPoint or PDF that reflects your brand can work. Claude extracts colors, layout patterns, and typographic choices.

  • Individual assets: Logos, color palette files, and typography specimens.

You only need one source to get started, but more sources give Claude more to work with.

Review the generated design system

After you upload your assets, Claude generates a design system for your organization. It typically includes:

  • Color palette: Primary, secondary, and accent colors extracted from your assets.

  • Typography: Font families, sizes, and weights.

  • Components: Buttons, cards, navigation elements, and other reusable UI patterns.

  • Layout patterns: Spacing, grid systems, and page structures.
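
One way to review these four categories is to note what was extracted for each and look for gaps. The sketch below shows that idea. The DesignSystem shape, the sample values, and the emptyCategories helper are hypothetical and don't reflect how Claude Design stores a design system.

```typescript
// Hypothetical shape for review notes; not Claude Design's storage format.
interface DesignSystem {
  palette: Record<string, string>; // role name to hex color
  typography: { family: string; sizePx: number; weight: number }[];
  components: string[];
  layout: Record<string, number>; // for example, spacing or column counts
}

// Hypothetical helper: lists the categories that have no entries.
function emptyCategories(system: DesignSystem): string[] {
  const categories: (keyof DesignSystem)[] = ["palette", "typography", "components", "layout"];
  // Object.keys counts entries for both arrays and plain objects.
  return categories.filter((category) => Object.keys(system[category]).length === 0);
}

// Made-up sample: colors and type were captured, components and layout were not.
const reviewNotes: DesignSystem = {
  palette: { primary: "#1F4FD8", accent: "#F2A900" },
  typography: [{ family: "Inter", sizePx: 16, weight: 400 }],
  components: [],
  layout: {},
};

console.log(emptyCategories(reviewNotes).join(", ")); // prints "components, layout"
```

An empty category suggests which kind of asset to add next, such as a component library or a finished page.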

To validate the design system, create a test project and check whether the output matches your brand. Try prompts like these:

  • "Create a landing page for [your product]."

  • "Design a dashboard showing [relevant metrics]."

  • "Make a one-pager about [a topic your team commonly presents on]."
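
Most of this check is visual, but color matching can be partly automated. The sketch below takes CSS as text, then lists any hex colors that aren't in your brand palette. The function names, palette, and sample CSS are hypothetical.

```typescript
// Hypothetical helper: lowercases a hex color and expands #abc to #aabbcc.
function normalizeHex(hex: string): string {
  const digits = hex.slice(1).toLowerCase();
  const full = digits.length === 3 ? digits.split("").map((d) => d + d).join("") : digits;
  return `#${full}`;
}

// Hypothetical helper: returns each distinct hex color not found in the palette.
function offPaletteColors(css: string, palette: string[]): string[] {
  const allowed = palette.map(normalizeHex);
  // Matches 6-digit and 3-digit hex colors only.
  const found: string[] = css.match(/#(?:[0-9a-f]{6}|[0-9a-f]{3})\b/gi) ?? [];
  return found
    .map(normalizeHex)
    .filter((color, i, all) => all.indexOf(color) === i && allowed.indexOf(color) === -1);
}

// Made-up palette and CSS.
const brandPalette = ["#1F4FD8", "#FFFFFF"];
const sampleCss = ".hero { background: #1F4FD8; color: #fff; } .cta { color: #E4572E; }";

console.log(offPaletteColors(sampleCss, brandPalette).join(", ")); // prints "#e4572e"
```

Treat the result as a starting point: it skips rgb(), hsl(), named colors, and hex colors with an alpha channel, and it can mistake an ID selector such as #add for a color.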

Make it available to your team

When you're happy with the design system, turn on the "Published" toggle. Once it's published, projects created from the Claude Design home screen in your organization use your design system instead of the default.

Update your design system

When your design system changes, you can update it within Claude Design.

  1. In your Claude Design organization settings, click "Open" next to the design system you want to edit.

  2. Click "Remix" in the upper-right corner to open the chat interface on the left side of the window.

  3. Work with Claude in the chat to change your design system.


Tips for best results

  • Include real examples, not just specs. A finished landing page or marketing site tells Claude more about your brand's feel than a color palette alone.

  • Iterate. If the first extraction doesn't capture your brand well, upload additional or different assets.
