Claude Design admin guide for Team and Enterprise plans

Claude Design lets your team create on-brand designs, prototypes, and interactive microsites through conversation with Claude. Presentations now have their own tool, Claude Slides.

Claude Design is available on Free, Pro, Max, Ultra, Team, and Enterprise plans. It's on by default on Team and Enterprise plans.

Note: Settings for artifacts, templates (including Design), design systems, and sharing now live in one place. Learn more in the Artifacts admin guide for Team and Enterprise plans. This guide covers how to roll out Claude Design with a design system in place.

Claude Design works best when your organization sets up a design system first, so the projects your team creates stay true to your brand, typography, color palette, and component patterns. The sections below walk you through enabling Claude Design, setting up that foundation, and rolling it out to your team.


Turn on Claude Design for your organization

Claude Design in conversations and the Artifacts tab

To turn on the Design template, see the instructions in the Artifacts admin guide for Team and Enterprise plans.

Projects from the standalone version

The standalone version of Claude Design closed on December 14, 2026. Users can move or download any projects that haven't moved yet from the Artifacts page in Claude. For that to work, keep these settings on:

On Enterprise plans with custom roles, each user's role needs these capabilities too.

With the HIPAA-ready configuration, moved projects and design systems aren't covered under your BAA, so keep protected health information (PHI) out of them.

Important: If your organization has a retention period that covers artifacts, that period applies to projects and design systems that move, or have already moved, to Claude. They can be permanently deleted if nobody opens them within that period. Learn more in Move from standalone Claude Design to Claude and Configure custom data retention controls for Enterprise plans.
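To see which moved items might need attention, you can compare each item's last-opened date with your retention period. The sketch below is a rough planning aid, not a description of how Claude calculates deletion. It assumes you keep your own list of last-opened dates and that the period is counted in whole days from the last open. The function names, item names, dates, 90-day period, and 14-day warning window are all hypothetical.

```python
from datetime import date, timedelta


def earliest_deletion(last_opened: date, retention_days: int) -> date:
    # Assumption: the period runs in whole days from the last time someone opened the item.
    return last_opened + timedelta(days=retention_days)


def at_risk(items: dict, retention_days: int, today: date, warn_days: int = 14) -> list:
    """Return names of items whose period ends on or before today + warn_days."""
    cutoff = today + timedelta(days=warn_days)
    return sorted(
        name
        for name, last_opened in items.items()
        if earliest_deletion(last_opened, retention_days) <= cutoff
    )


# Hypothetical, hand-kept list of last-opened dates.
moved_items = {
    "Brand design system": date(2027, 1, 5),
    "Launch microsite": date(2027, 3, 1),
}

print(at_risk(moved_items, retention_days=90, today=date(2027, 3, 25)))
# prints ['Brand design system']
```

Under these assumptions, the design system's period would end on April 5, 2027, inside the warning window, so someone should open it before then.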

Before you turn on broad access, read through the rollout approach below. Without a design system in place, your team gets functional but generic output.


The design system: why it comes first

The most important thing you can do before rolling out Claude Design is have an experienced designer set up your organization’s design system. Once it's in place and set as the default, it's preselected for new designs, so your team's projects reflect your brand from the start.

This means your rollout has a natural sequence: design system setup first, then broader access.

Who should set up the design system

For best results, we recommend involving designers from both brand and product design. Together they can make sure the design system covers brand identity as well as product UI patterns.

What they’ll do

  1. Ask an Owner to turn on Design systems in Organization settings > Artifacts, if it's off.

  2. Gather brand assets, such as codebases, slide decks, or other design references.

  3. Create the design system from a chat or from Claude Code. See Set up your design system in Claude Design.

  4. Validate that Claude generates designs consistent with your brand.

Anyone with access to design systems can create one. Only an Owner or Primary Owner can share a design system with everyone in your organization or set the default.


Recommended rollout phases

On Enterprise plans, you can phase access to Claude Design using custom roles, with the Design capability (under Artifacts).

Phase 1: Design system setup

  • Who: 2–4 trusted designers and design leads across brand and product design.

  • Goal: Create and validate your organization’s design system, including product templates everyone can use as a starting point.

  • Checkpoint: Review generated output for brand consistency before proceeding.

Phase 2: Design team onboarding

  • Who: Full design team.

  • Goal: Build familiarity with Claude Design; stress-test the design system across real projects.

  • Checkpoint: Gather feedback on design quality and refine the design system if needed.

Phase 3: Product and UX onboarding

  • Who: Product managers, UX researchers, and adjacent functions.

  • Goal: Enable faster prototyping and design collaboration beyond the design team.

  • Checkpoint: Observe usage throughout the organization and gather feedback on usability.

Phase 4: Broader organization

  • Who: Entire organization or specific departments.

  • Goal: Make design creation available widely while maintaining brand consistency.

  • Checkpoint: Observe usage throughout the organization and gather feedback on usability.
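The four phases above can be tracked as a simple gate: passing a checkpoint opens the next phase. This is a minimal planning sketch that doesn't call any Claude API; you would still grant the Design capability yourself through custom roles. It assumes access is cumulative and that every checkpoint gates the next phase. The role names and the function name are hypothetical.

```python
# Phase names come from the plan above; role names are hypothetical placeholders.
PHASES = [
    ("Design system setup", {"design-leads"}),
    ("Design team onboarding", {"design-team"}),
    ("Product and UX onboarding", {"product-managers", "ux-researchers"}),
    ("Broader organization", {"all-staff"}),
]


def roles_with_design(checkpoints_passed: int) -> set:
    """Return the custom roles that should have the Design capability."""
    if checkpoints_passed < 0:
        raise ValueError("checkpoints_passed can't be negative")
    # Assumption: each passed checkpoint opens one more phase,
    # and roles from earlier phases keep their access.
    open_phases = PHASES[: checkpoints_passed + 1]
    return set().union(*(roles for _, roles in open_phases))


# After the Phase 1 checkpoint, Phase 2 opens.
print(sorted(roles_with_design(1)))
# prints ['design-leads', 'design-team']
```

Keeping access cumulative means the designers who built the design system can keep refining it as feedback arrives from later phases.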

Rollout tips

  • Announce each phase clearly so people know when their turn is coming.

  • Consider running a short training session or office hours during early phases.

  • Establish a feedback channel for design system improvements.

  • Share strong examples of Claude Design work internally to give teams ideas for their own projects.


What your team can do with Claude Design

Once Claude Design is set up, your team can use it to:

  • Create prototypes and mockups: Describe a UI and get a working interactive prototype.

  • Build presentations with Claude Slides: Make on-brand decks from notes, reports, or an existing conversation, and export them to PowerPoint or PDF. Claude Slides has its own setting in Organization settings > Artifacts.

  • Design microsites and landing pages: Create polished single-page sites.

  • Iterate with inline comments: Annotate designs directly on the canvas and ask Claude to implement changes.

  • Hand off to engineering: Export design intent for use with Claude Code or your existing development workflow.


Frequently asked questions

Do all team members need to upload brand assets?

No. Once an Owner or Primary Owner sets your design system as the default, it's preselected when people start a new design, so team members can start creating right away.

Can we have multiple design systems for different brands or sub-teams?

Yes. Organizations can have multiple design systems.

What happens if someone starts using Claude Design before the design system is set up?

They’ll get functional designs, but the designs won’t reflect your brand. We strongly recommend completing design system setup first for the best team experience.

How many users can we onboard at once?

There are no strict limits, but we recommend the phased approach outlined above so you can check quality and gather feedback before each expansion.

Can we export or archive generated designs?

Claude Design supports exporting to HTML, PDF, PNG, and ZIP; handing off to Claude Code; and sending designs to the partner tools listed in Get started with Claude Design.
