Claude Design admin guide for Team and Enterprise plans

Claude Design lets your team create on-brand designs, prototypes, and interactive microsites through conversation with Claude. Presentations now have their own tool, Claude Slides.

Claude Design is available on Free, Pro, Max, Team, and Enterprise plans. It's on by default on Team plans. On Enterprise plans, it turns on by default on October 15, 2026, and owners can turn it on before then.

Note: Settings for artifacts, templates (including Design), design systems, and sharing live in one place now. Learn more in the Artifacts admin guide for Team and Enterprise plans. This guide covers how to roll out Claude Design with a design system in place, and what to do before standalone Claude Design at claude.ai/design closes.

Claude Design works best when your organization sets up a design system first, so every project your team creates stays true to your brand, typography, color palette, and component patterns. This guide walks you through turning on Claude Design, setting up that foundation, and rolling it out to your team.


Turn on Claude Design for your organization

Your team can use Claude Design in two places, and each has its own setting. Turning one on doesn't turn on the other.

Claude Design in conversations and the Artifacts tab

To turn on the Design template, see the instructions in the Artifacts admin guide for Team and Enterprise plans.

Standalone Claude Design at claude.ai/design

  1. Find the Enable for your organization toggle under Claude Design [standalone] and switch it on.

On Enterprise plans, you can control access to standalone Claude Design with custom roles.

Important: Standalone Claude Design closes on [placeholder: close date for Team and Enterprise plans]. Before then, check that the Artifacts and Design systems settings are on in Organization settings > Artifacts so users can migrate their design systems. On Enterprise plans, the Design systems setting is off by default. Learn more in Migrate from standalone Claude Design to Claude.
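
If you track this check in a script or runbook, here's a minimal sketch of the logic. It assumes you copy each toggle's state by hand from Organization settings. The OrgSettings class, its fields, and migration_blockers are hypothetical names, not a Claude API.

```python
from dataclasses import dataclass


# Hypothetical record of toggles copied by hand from Organization settings.
# This is not a Claude API.
@dataclass
class OrgSettings:
    artifacts: bool
    design_systems: bool
    standalone_design: bool  # Separate setting; not checked for migration


def migration_blockers(settings: OrgSettings) -> list[str]:
    """Return the names of required settings that are still off."""
    required = {
        "Artifacts": settings.artifacts,
        "Design systems": settings.design_systems,
    }
    return [name for name, is_on in required.items() if not is_on]


# Example: standalone Claude Design is on, but Design systems is still off.
org = OrgSettings(artifacts=True, design_systems=False, standalone_design=True)
print(migration_blockers(org))  # ['Design systems']
```

The standalone toggle is left out of the check on purpose: the settings to check are Artifacts and Design systems.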

Before you turn on broad access, read through the rollout approach below. Turning on Claude Design without a design system in place means your team gets functional but generic output.


The design system: why it comes first

The single most important thing you can do before rolling out Claude Design is to have an experienced designer set up your organization’s design system. Once the design system is in place, every project your team creates automatically reflects your brand.

This means your rollout has a natural sequence: design system setup first, then broader access.

Who should set up the design system

For best results, we recommend involving designers from both brand and product design. Together, they can make sure the design system covers brand identity and product UI patterns.

What they’ll do

  1. Create your organization in Claude Design (see Set up your design system in Claude Design).

  2. Complete the onboarding flow.

  3. Upload brand assets (codebases, slide decks, or other design references).

  4. Validate that Claude generates designs consistent with your brand.

Any member with Claude Design access can create and edit design systems. On Enterprise plans, you can restrict who can publish design systems, set the organization default, and delete design systems.


Recommended rollout phases

On Enterprise plans, you can phase access to standalone Claude Design by using custom roles with the Design capability (under Artifacts).

Phase 1: Design system setup

  • Who: 2–4 trusted designers and design leads across brand and product design.

  • Goal: Create and validate your organization’s design system, including product templates everyone can use as a starting point.

  • Checkpoint: Review generated output for brand consistency before proceeding.

Phase 2: Design team onboarding

  • Who: Full design team.

  • Goal: Build familiarity with Claude Design and stress-test the design system on real projects.

  • Checkpoint: Gather feedback on design quality and refine the design system if needed.

Phase 3: Product and UX onboarding

  • Who: Product managers, UX researchers, and adjacent functions.

  • Goal: Enable faster prototyping and design collaboration beyond the design team.

  • Checkpoint: Observe usage throughout the organization and gather feedback on usability.

Phase 4: Broader organization

  • Who: Entire organization or specific departments.

  • Goal: Make design creation widely available while maintaining brand consistency.

  • Checkpoint: Observe usage throughout the organization and gather feedback on usability.
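
The four phases can be sketched as a simple gate for planning who should have access at each stage. This is a minimal sketch, assuming access is cumulative and each phase opens only after you sign off on the previous checkpoint. The group names and groups_with_access are hypothetical, and the code doesn't change any Claude settings.

```python
# Hypothetical group names; replace them with your own groups or custom roles.
PHASES = [
    ("Design system setup", {"design-system-team"}),
    ("Design team onboarding", {"design-team"}),
    ("Product and UX onboarding", {"product-managers", "ux-researchers"}),
    ("Broader organization", {"all-staff"}),
]


def groups_with_access(checkpoints_passed: int) -> set[str]:
    """Return the groups that should have access at this point in the rollout."""
    if checkpoints_passed < 0:
        raise ValueError("checkpoints_passed can't be negative")
    # Assumption: Phase 1 is open from the start, each signed-off checkpoint
    # opens one more phase, and earlier groups keep their access.
    open_phases = PHASES[: checkpoints_passed + 1]
    return set().union(*(groups for _, groups in open_phases))


# After the Phase 1 checkpoint, the full design team joins.
print(sorted(groups_with_access(1)))  # ['design-system-team', 'design-team']
```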

Rollout tips

  • Announce each phase clearly so people know when their turn is coming.

  • Consider running a short training session or office hours during early phases.

  • Establish a feedback channel for design system improvements.

  • Share examples of creative Claude Design projects internally to inspire other teams.


What your team can do with Claude Design

Once setup is complete, your team can use Claude Design to:

  • Create prototypes and mockups: Describe a UI and get a working interactive prototype.

  • Build presentations with Claude Slides: Make on-brand decks from notes, reports, or an existing conversation, and export them to PowerPoint or PDF. Claude Slides has its own setting in Organization settings > Artifacts.

  • Design microsites and landing pages: Create polished single-page sites.

  • Iterate with inline comments: Annotate designs directly on the canvas and ask Claude to implement changes.

  • Hand off to engineering: Export design intent for use with Claude Code or your existing development workflow.


Preview sandbox isolation

Claude Design project previews run inside a sandboxed iframe on a separate content domain that Anthropic operates. The sandbox helps keep each project preview separate from the others. The code in a preview can't reach your Claude account, your login, or the editor.

Access to a preview is controlled by signed tokens: short-lived passes that prove someone is allowed in. Claude re-checks these tokens against your sharing permissions every time someone opens the preview, so when you remove someone's access, they're locked out right away.
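
To make this pattern concrete, here's a minimal sketch of a sandboxed embed paired with a signed, short-lived token that's re-checked on every open. It illustrates the general technique, not Anthropic's implementation. The HMAC-SHA256 signature, token format, five-minute lifetime, sandbox flags, domain, and all function names are assumptions.

```python
import hashlib
import hmac
import html
import time
from urllib.parse import quote, urlencode

# All values below are hypothetical and for illustration only.
SECRET = b"example-signing-key"
CONTENT_ORIGIN = "https://previews.example.com"  # Separate from the app's domain
TTL_SECONDS = 300
shares = {"project-1": {"alice", "bob"}}  # Current sharing permissions


def sign(payload: str) -> str:
    """Return an HMAC-SHA256 signature (assumed scheme) as a hex string."""
    return hmac.new(SECRET, payload.encode(), hashlib.sha256).hexdigest()


def issue_token(user: str, project: str, now: int) -> str:
    """Create a short-lived token. Assumes IDs contain no colons."""
    payload = f"{user}:{project}:{now + TTL_SECONDS}"
    return f"{payload}:{sign(payload)}"


def can_open(token: str, project: str, now: int) -> bool:
    """Check signature, scope, and expiry, then current sharing permissions."""
    payload, _, signature = token.rpartition(":")
    if not hmac.compare_digest(signature.encode(), sign(payload).encode()):
        return False  # Forged or altered token
    user, token_project, expires = payload.split(":")
    if token_project != project or now >= int(expires):
        return False  # Issued for another project, or expired
    # A valid token isn't enough: the user must still be on the share list.
    return user in shares.get(project, set())


def preview_iframe(project: str, token: str) -> str:
    """Build the embed markup for a preview on the content domain."""
    query = urlencode({"token": token})
    url = f"{CONTENT_ORIGIN}/{quote(project)}?{query}"
    # Without allow-same-origin, the browser gives the frame an opaque origin.
    return f'<iframe sandbox="allow-scripts" src="{html.escape(url)}"></iframe>'


now = int(time.time())
token = issue_token("bob", "project-1", now)
before = can_open(token, "project-1", now)
shares["project-1"].discard("bob")  # Remove Bob's access
after = can_open(token, "project-1", now)
print(before, after)  # True False
```

In this sketch, the last line of can_open is what makes removal immediate. Bob's token is still correctly signed and unexpired, but the permission lookup fails as soon as he's off the share list.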


Frequently asked questions

Do all team members need to upload brand assets?

No. Once a designer sets up your organization’s design system, all projects created within that organization automatically use it. Team members can start creating right away.

Can we have multiple design systems for different brands or sub-teams?

Yes. Organizations can have multiple design systems.

What happens if someone starts using Claude Design before the design system is set up?

They’ll get functional designs, but the designs won’t reflect your brand. We strongly recommend completing design system setup first for the best team experience.

How many users can we onboard at once?

There are no strict limits, but we recommend the phased approach outlined above to ensure quality and successful adoption across your organization.

Can we export or archive generated designs?

Claude Design supports exporting to HTML bundles, PPTX, PDF, and Google Slides; handing off to Claude Code; and sending designs to the partner tools listed in Get started with Claude Design.
