Get started with Claude Design

Claude Design lets you create designs, interactive prototypes, one-pagers, and other visual work by chatting with Claude. It's one of the templates you can start an artifact from, so you can use it in any chat, in Claude Code, and from the Artifacts tab, with on-canvas editing and your design system included. This guide walks you through creating your first design, iterating on it, and getting the most out of it. Learn more about what artifacts are and how to use them.

Claude Design is available on Free, Pro, Max, Ultra, Team, and Enterprise plans, and it's on by default. The standalone version of Claude Design closed on December 14, 2026. Learn more in Move from standalone Claude Design to Claude.

This guide assumes your organization’s design system has already been set up, so everything you create will automatically use your brand’s colors, typography, and component patterns. If you’re a design lead who needs to set up or modify the design system itself, see Set up your design system in Claude Design.

Where you can use Claude Design

  • In a conversation: Ask Claude for a design, like "Make a one-pager from this proposal" or "Mock up the onboarding flow we just discussed." Claude builds it beside your conversation, and you refine it there. You can also select Output > Design in the message box.

  • In the Artifacts tab: Go to the Artifacts tab and pick a Design template. If you see your library instead, open it and, if it has tabs, select "Artifacts." If there are no templates on the page, click "New" in the top right.

  • In Claude Code: On desktop or in the terminal, ask Claude to turn your idea into a design, or use the /design command.

  • In the Claude app for iOS and Android: Ask for a design in any conversation and check back later for the result, then view it full screen in the Artifacts tab. You can also edit a design. To change sharing settings, use Claude on web or desktop.


How Claude Design works

Claude Design pairs a conversation with a canvas. You describe what you want, and Claude generates a working design on the canvas beside the conversation. From there, you refine it through chat, inline comments, and direct edits on the canvas until it’s right.

The typical flow is:

  1. Start a design from a conversation or the "Artifacts" tab.

  2. Attach or import the design system you want Claude to build with.

  3. Add any relevant context (screenshots, a codebase).

  4. Describe what you want to build.

  5. Review what Claude generates on the canvas.

  6. Refine through chat, edit directly on the canvas, or leave inline comments.

  7. Export or share when you’re happy with the result.

Move between Claude Design and Claude Code

You can move between Claude Design and Claude Code and keep your work synced. Use /design-sync in Claude Code to pull in your design system, so everything you build in Claude Design starts from your existing components. When a design is ready to become software, you can hand it off to Claude Code, which continues from your existing work instead of starting over from a screenshot.

From Claude Code, use /design to create a new design. To build a design in your codebase, open the menu under the design's name and choose "Hand off to Claude Code."


Create a new project

When you create a project, it automatically inherits your organization’s design system. Your brand colors, fonts, and components are already in place, so you don’t need to upload brand assets or configure anything.

Attach or import your design system

Bring in one or more design systems from a GitHub repo, design files, raw uploads, or your local codebase using the /design-sync command in Claude Code. Claude builds with your real components, checks its output against your design system, and makes corrections before you see the result.

On Team and Enterprise plans, only an Owner or Primary Owner can share a design system with everyone in your organization or set the default. Learn more in the Artifacts admin guide for Team and Enterprise plans.

Move a design system from the standalone version

On paid plans, you can use the Artifacts page in Claude to move design systems you made in the standalone version. Claude can then use them in any chat, including in Claude Code. With the HIPAA-ready configuration, design systems move only when an Owner or Primary Owner uses "Move everything." The Free plan doesn't include design systems in Claude, but you can download the ones you own. Learn more in Move from standalone Claude Design to Claude.

Add context to your project

The more context you give Claude, the better your output will be. You can attach reference material at any point during a project.

  • Screenshots, images, or existing assets: Upload screenshots of existing designs, competitor products, wireframes, or visual inspiration. You can also attach a slide deck or document with a design style you want to replicate. These are useful for “make it look like this” requests.

  • Codebases and existing design files: Link a code repository so Claude understands your existing components, architecture, and styling patterns. This makes prototypes more production-ready from the start. You can also import existing product design work in several ways.

Write effective prompts

You don’t need to be a designer to get great results. Be specific about what you’re building, who it’s for, and what matters most.

A good prompt includes the goal (what you’re building), the layout (how things should be arranged), the content (what information to display), and the audience (who will use it). Claude will also ask clarifying questions if it needs more information.

Here are some examples of prompts that work well:

  • “Create a dashboard showing monthly revenue with filters for region and product line.”

  • “Design a mobile app onboarding flow with 4 screens that walks users through our core features.”

  • “Build a landing page for our new API product with a hero section, code examples, and pricing.”

  • “Create a form for collecting customer feedback with conditional questions based on category.”

  • “Design an internal tool for our ops team to review and approve content submissions.”
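If your team writes similar prompts often, a small template can help make sure each one covers the goal, layout, content, and audience. Here is a minimal sketch; the DesignBrief name, the field labels, and the sample values are hypothetical and aren't part of Claude Design.

```python
from dataclasses import dataclass


@dataclass
class DesignBrief:
    """Hypothetical helper holding the four parts of a good prompt."""

    goal: str      # what you're building
    layout: str    # how things should be arranged
    content: str   # what information to display
    audience: str  # who will use it

    def to_prompt(self) -> str:
        # Refuse to build a prompt that leaves any of the four parts blank.
        missing = [name for name, value in vars(self).items() if not value.strip()]
        if missing:
            raise ValueError("Missing: " + ", ".join(missing))
        # The label wording is an assumption; any clear phrasing works.
        return (
            f"{self.goal}. Layout: {self.layout}. "
            f"Content: {self.content}. Audience: {self.audience}."
        )


brief = DesignBrief(
    goal="Create a revenue dashboard",
    layout="metrics in the top row, chart below",
    content="monthly revenue with filters for region and product line",
    audience="sales managers",
)
print(brief.to_prompt())
```

Paste the printed text into the message box as your prompt.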


Refine your design

The first generation is a starting point. The real value comes from iterating.

Using chat

Chat is best for broad changes that affect the overall design:

  • “Make the color scheme darker and more minimal.”

  • “Rearrange the dashboard so metrics are in the top row and the chart is below.”

  • “Add a settings panel on the right side.”

  • “Show me 2–3 alternative layouts for this page.”

You can also ask Claude to explain its design decisions, suggest improvements, or review the design for accessibility.

Using inline comments

Inline comments let you click directly on a specific part of the canvas and request a targeted change. This is faster than describing the location in chat.

Examples of good inline comments:

  • “Make this button padding larger.”

  • “Change this to a dropdown instead of radio buttons.”

  • “Use the primary brand color here.”

  • “Make this section collapsible.”

Note: If your comments aren’t being picked up, paste the feedback directly into the chat instead. This is a known workaround for an intermittent issue where comments can disappear before Claude reads them.

Edit directly on the canvas

For quick visual changes, use the layout controls to drag, resize, and align elements yourself.

When to use chat, comments, or direct edits

Use comments for targeted, component-level changes (“fix this button,” “adjust this spacing”). Use chat for structural changes, new sections, or anything that requires explanation or context. Edit directly for quick visual and aesthetic changes.


Use Claude Design with a keyboard

To get into and out of the artifact panel, and to comment from the panel's header, see Use artifacts with a keyboard or screen reader. That article also explains what focus means, what to do on a Mac laptop or in Safari, and how the tables show keys.

A design is a canvas of artboards. Each artboard holds layers, such as text, shapes, and images, and a layer can hold other layers inside it.

Move between the editor's areas

Press F6 to move to the next area and Shift+F6 to move to the previous one. Cmd+F6 (Ctrl+F6 on Windows) works in place of F6, with or without Shift. The areas are the top bar, the canvas, and the properties panel. When something is selected and the properties panel is closed, F6 also stops at the toolbar that floats over the selection.

Note: F6 moves you out of a text edit without ending it, so press Escape or Tab to finish editing before you press F6.

Work inside an artboard

Press Tab until you reach an artboard's title. Its name includes its position, such as "artboard 1 of 7." From the title, Space selects the artboard, and Return (Enter on Windows) goes inside it, to its layers. Once inside:

  • Tab and Shift+Tab move between layers. Home and End move to the first and last layer.

  • Return on a layer that holds other layers moves inside it. On a text layer, Return starts editing.

  • Shift+Return goes up one level.

  • Escape leaves the artboard, and the artboard stays selected. Escape again clears the selection.

To finish editing a text layer, press Escape or Tab. As you move, the editor tells screen readers what's selected and its position, such as "1 of 5."
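Because layers can nest, these keys work like walking a tree. The following sketch models that behavior for illustration only. The class names and sample layers are hypothetical, and it leaves out Tab past the first or last layer and Shift+Return at the top level.

```python
from dataclasses import dataclass, field


@dataclass
class Layer:
    name: str
    is_text: bool = False
    children: list = field(default_factory=list)


class ArtboardNavigator:
    """Hypothetical model of keyboard navigation inside an artboard."""

    def __init__(self, layers):
        self.levels = [[layers, 0]]  # one [siblings, index] pair per nesting level
        self.mode = "inside"

    def press(self, key):
        if self.mode == "editing":
            if key in ("Escape", "Tab"):  # either key ends the text edit
                self.mode = "inside"
            return
        if self.mode != "inside":
            if key == "Escape":  # a second Escape clears the selection
                self.mode = "nothing selected"
            return
        level = self.levels[-1]
        siblings, index = level
        if key == "Tab":
            level[1] = index + 1
        elif key == "Shift+Tab":
            level[1] = index - 1
        elif key == "Home":
            level[1] = 0
        elif key == "End":
            level[1] = len(siblings) - 1
        elif key == "Return":
            if siblings[index].children:
                self.levels.append([siblings[index].children, 0])
            elif siblings[index].is_text:
                self.mode = "editing"
        elif key == "Shift+Return":
            self.levels.pop()  # goes up one level
        elif key == "Escape":
            self.mode = "artboard selected"

    def announce(self):
        # What's selected and its position, such as 1 of 5.
        siblings, index = self.levels[-1]
        return f"{siblings[index].name}, {index + 1} of {len(siblings)}"


header = Layer("Header", children=[Layer("Title", is_text=True), Layer("Logo")])
nav = ArtboardNavigator([header, Layer("Chart"), Layer("Footer")])
for key in ("Return", "End", "Shift+Return", "Tab"):
    nav.press(key)
print(nav.announce())  # Chart, 2 of 3
```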

Move, duplicate, and delete

To move an artboard, select it (Space on its title) and press the arrow keys. It moves one pixel at a time, or 10 with Shift.

Inside an artboard, the arrow keys do something else: with or without Shift, they move you to the next or previous layer and never move the layer itself. To move the layer you're on, hold Option (Alt on Windows) and press an arrow key. A freely placed layer moves one pixel, or 10 with Shift. A layer that's part of a row, column, or grid swaps places with its neighbor instead: Up or Left moves it earlier, and Down or Right moves it later. The editor sends a short confirmation of the move to screen readers.
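The two outcomes of Option+arrow (Alt+arrow) can be sketched as follows. The function names are hypothetical, and the sketch leaves out a layer already at the start or end of its row, column, or grid.

```python
# Screen coordinates, where y grows downward.
DIRECTIONS = {"Left": (-1, 0), "Right": (1, 0), "Up": (0, -1), "Down": (0, 1)}


def nudge(x: int, y: int, key: str, shift: bool = False) -> tuple:
    """Freely placed layer: move 1 pixel, or 10 with Shift."""
    dx, dy = DIRECTIONS[key]
    step = 10 if shift else 1
    return x + dx * step, y + dy * step


def reorder(siblings: list, index: int, key: str) -> tuple:
    """Layer in a row, column, or grid: swap with its neighbor.

    Returns the new order and the layer's new index.
    """
    target = index - 1 if key in ("Up", "Left") else index + 1
    result = list(siblings)
    result[index], result[target] = result[target], result[index]
    return result, target


print(nudge(100, 40, "Up", shift=True))     # (100, 30)
print(reorder(["A", "B", "C"], 1, "Left"))  # (['B', 'A', 'C'], 0)
```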

With an artboard or layer selected, press Cmd+D (Ctrl+D on Windows) to duplicate it, and Delete or Backspace to delete it. Press Cmd+Z (Ctrl+Z on Windows) to undo. The editor sends a short confirmation of each of these to screen readers.

Use the toolbar over a selection

The toolbar that floats over a selection appears only while the properties panel is closed, and you can reach it with F6. In it, the arrow keys move between its controls, Home and End move to the first and last control, and Escape goes back to the canvas with your selection kept. You can also reach each control with Tab.

Use the properties panel and the list of layers

Cmd+\ (Ctrl+\ on Windows) opens the properties panel and moves focus into it. Pressing it again closes the panel, and focus returns to the "Properties" button in the top bar. Color, font, and other pop-ups in the panel take focus when they open, and Escape closes them. When you choose a text color, the color picker tells you whether its contrast against the background is good or poor.
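This guide doesn't say how the color picker decides between good and poor contrast. As a rough way to check a color pair yourself, here is a sketch that uses the WCAG 2 contrast ratio and its 4.5:1 AA minimum for normal-size text. The picker's verdict may differ, and the function names are hypothetical.

```python
def relative_luminance(hex_color: str) -> float:
    """WCAG 2 relative luminance of a color written as #RRGGBB."""
    digits = hex_color.lstrip("#")
    channels = []
    for start in (0, 2, 4):
        c = int(digits[start:start + 2], 16) / 255
        # Convert the sRGB channel to linear light.
        channels.append(c / 12.92 if c <= 0.04045 else ((c + 0.055) / 1.055) ** 2.4)
    r, g, b = channels
    return 0.2126 * r + 0.7152 * g + 0.0722 * b


def contrast_ratio(text: str, background: str) -> float:
    """Ratio from 1 (identical) to 21 (black on white)."""
    darker, lighter = sorted((relative_luminance(text), relative_luminance(background)))
    return (lighter + 0.05) / (darker + 0.05)


def rate_contrast(text: str, background: str) -> str:
    # 4.5:1 is the WCAG 2 AA minimum for normal-size text.
    return "pass" if contrast_ratio(text, background) >= 4.5 else "fail"


print(rate_contrast("#767676", "#FFFFFF"))  # pass
print(rate_contrast("#777777", "#FFFFFF"))  # fail
```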

In the properties panel's list of layers:

  • The Up arrow and Down arrow keys move between rows.

  • The Right arrow key expands a row and then moves inside it.

  • The Left arrow key collapses a row and then moves out.

  • Return or Space selects that layer on the canvas, and Return again on a text layer edits it.

Warning: In the list of layers, Delete, Backspace, and Cmd+X (Ctrl+X on Windows) act on whatever is selected on the canvas, which might not be the row you moved to. Press Return on the row first.
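The catch is that the row you're on and the canvas selection are tracked separately. This minimal sketch illustrates the difference with a flat list of rows. The LayerList class and layer names are hypothetical.

```python
class LayerList:
    """Hypothetical model: the focused row and the canvas selection are separate."""

    def __init__(self, rows, selected):
        self.rows = list(rows)
        self.focus = 0            # the row you moved to
        self.selected = selected  # what's selected on the canvas

    def press(self, key):
        if not self.rows:
            return
        if key == "Down":
            self.focus = min(self.focus + 1, len(self.rows) - 1)
        elif key == "Up":
            self.focus = max(self.focus - 1, 0)
        elif key in ("Return", "Space"):
            self.selected = self.rows[self.focus]  # selection now matches the row
        elif key in ("Delete", "Backspace"):
            self.rows.remove(self.selected)  # acts on the selection, not the row
            self.focus = min(self.focus, max(len(self.rows) - 1, 0))


def rows_after(keys):
    panel = LayerList(["Header", "Chart", "Footer"], selected="Header")
    for key in keys:
        panel.press(key)
    return panel.rows


print(rows_after(["Down", "Down", "Delete"]))            # ['Chart', 'Footer']
print(rows_after(["Down", "Down", "Return", "Delete"]))  # ['Header', 'Chart']
```

Without Return, the delete removes Header, which was still selected, even though you had moved to Footer.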

Claude Design keyboard shortcuts

| Action                                                   | Mac                               | Windows                           |
|----------------------------------------------------------|-----------------------------------|-----------------------------------|
| Next area                                                | F6 or Cmd+F6                      | F6 or Ctrl+F6                     |
| Previous area                                            | Shift+F6 or Cmd+Shift+F6          | Shift+F6 or Ctrl+Shift+F6         |
| Move to an artboard's title                              | Tab                               | Tab                               |
| Select the artboard (on its title)                       | Space                             | Space                             |
| Go into the artboard, move inside a layer, or edit text  | Return                            | Enter                             |
| Next layer, previous layer (inside an artboard)          | Tab, Shift+Tab, or the arrow keys | Tab, Shift+Tab, or the arrow keys |
| First layer, last layer                                  | Home, End                         | Home, End                         |
| Up one level (inside an artboard)                        | Shift+Return                      | Shift+Enter                       |
| Leave the artboard                                       | Escape                            | Escape                            |
| Move the selected artboard (on its title)                | Arrow keys (Shift for 10 pixels)  | Arrow keys (Shift for 10 pixels)  |
| Move or reorder the layer you're on (inside an artboard) | Option+arrow keys                 | Alt+arrow keys                    |
| Duplicate                                                | Cmd+D                             | Ctrl+D                            |
| Delete                                                   | Delete or Backspace               | Delete or Backspace               |
| Copy, paste                                              | Cmd+C, Cmd+V                      | Ctrl+C, Ctrl+V                    |
| Cut (a layer)                                            | Cmd+X                             | Ctrl+X                            |
| Group, ungroup (layers)                                  | Cmd+G, Cmd+Shift+G                | Ctrl+G, Ctrl+Shift+G              |
| Flip horizontally, flip vertically                       | Shift+H, Shift+V                  | Shift+H, Shift+V                  |
| Select all                                               | Cmd+A                             | Ctrl+A                            |
| Undo, redo                                               | Cmd+Z, Cmd+Shift+Z                | Ctrl+Z, Ctrl+Shift+Z              |
| Open or close the properties panel                       | Cmd+\                             | Ctrl+\                            |
| Zoom in, zoom out, fit to the window                     | Cmd+Plus, Cmd+Minus, Cmd+0        | Ctrl+Plus, Ctrl+Minus, Ctrl+0     |
| Show or hide layout guides                               | Shift+G                           | Shift+G                           |


Manage versions and revisions

Claude Design doesn't have version history yet. To explore a different direction without losing your current work, tell Claude: “Save what we have and try a completely different approach.” Claude will save your current project and confirm where it’s saved, so you can easily refer back to earlier iterations in the conversation.


Export and share

Once your design is ready, you can share it with colleagues or export it for use elsewhere. The right format depends on whether you’re getting stakeholder feedback, handing off to engineering, or presenting to a group.

When viewing your project, click the “Export” button in the upper right corner and choose one of these options:

  • Download as .zip

  • Export as PDF

  • Export as PPTX

  • Export to Google Slides

  • Export as standalone HTML

  • Send to the tools you already use: Adobe Experience Manager, Adobe for Creativity, Adobe Journey Optimizer, Base44, Canva, Gamma, HubSpot, Hyperframes, Lovable, Miro, Netlify, Replit, v0, Vercel, and Wix

Designs start private to you. To share one, click "Share" and choose who can open it and what they can do. People you share a design with can view, comment on, or edit it. Learn more about sharing artifacts.


Usage and pricing

Claude Design draws from the same usage limits as the rest of your work with Claude, including Claude Code, so there's no separate Claude Design allowance to track. Complex projects with large codebases or many iterations consume more usage.

If you reach your usage limits, Claude Design is unavailable until your limits reset. If you've enabled usage credits, you can keep working after reaching your included limits. Learn more about how usage and length limits work.
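The shared pool can be sketched as a single total checked against a single limit. The function name, the units, and the numbers below are hypothetical and don't reflect how usage is actually measured on any plan.

```python
def design_available(usage: dict, plan_limit: int, credits_enabled: bool) -> bool:
    """Hypothetical model: all activity draws from one shared pool."""
    total = sum(usage.values())  # no separate Claude Design allowance
    # Past the included limit, only usage credits keep you working.
    return total < plan_limit or credits_enabled


# Made-up units, for illustration only.
usage = {"chat": 30, "Claude Code": 55, "Claude Design": 15}
print(design_available(usage, plan_limit=100, credits_enabled=False))  # False
print(design_available(usage, plan_limit=100, credits_enabled=True))   # True
```

In this example, Claude Design is unavailable without credits even though it accounts for the smallest share of the total.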

Note: Claude Design previously had its own weekly allowance, separate from your other usage limits. All Claude Design activity now counts toward your plan's shared limits.


Tips for best results

  • Import a complete design system. Make sure it includes your styles, fonts, and components.

  • Start simple, then layer in complexity. Begin with the core layout and content, then add interactions, edge cases, and polish. Claude responds well to incremental requests.

  • Be specific in your feedback. “This doesn’t look right” is hard to act on. “Tighten the spacing between form fields to 8px” gives Claude exactly what it needs.

  • Reference your design system. If you know a component exists in your brand’s system, mention it by name: “Use the Primary Button component” or “Apply the Card layout pattern.”

  • Think about responsiveness early. Mention whether your design needs to work on mobile, tablet, and desktop, or just one of those.

  • Ask for variations. If you’re unsure about a direction, ask Claude to show you 2–3 options. Comparing alternatives is much faster than guessing.

  • Ask Claude for feedback. Claude can review your design for accessibility, contrast ratios, information hierarchy, and general usability. Treat it as a design collaborator, not just a generator.


Known limitations

A few things to be aware of:

  • Comment persistence: Inline comments occasionally don't appear on the page, but you can still see them by opening the comments view.

  • Large codebases: Consider linking very large repositories from Claude Code to avoid lag or browser issues. To sync a design system, use /design-sync from Claude Code.

  • Mobile: You can't change sharing settings in the Claude app for iOS and Android. Use Claude on web or desktop instead.

  • Multi-person editing: Support for two or more people editing a design project at the same time is still basic and may not work reliably.

  • Design system import: An import is only as good as its source. Problems in a messy codebase or an incomplete file will show up in the output.

  • Version history: Claude Design doesn't have version history yet.

  • Deleting from the list of layers: In the properties panel's list of layers, Delete, Backspace, and cut act on what's selected on the canvas, not the row you moved to. Press Return on the row first.

  • Adding to a design with a keyboard: Placing a new text layer, artboard, shape, or note on the canvas needs a mouse or trackpad. Ask Claude to add it.
