Claim and migrate accounts on your domain

Domain claiming lets Enterprise admins discover, claim, and migrate existing personal Claude accounts (Free, Pro, and Max) on a verified company domain into their Enterprise workspace. This gives your organization a clean path to consolidate accounts on day one of an Enterprise deployment, and allows people using Claude on personal accounts to keep their work. Domain claiming is available for Enterprise plans, whether purchased directly through Anthropic or through the AWS Marketplace, and works the same in both cases.

Domain claiming is supported on Claude Enterprise plans only.

On Team plans, admins can verify a domain and block new personal accounts from being created, but they can't claim or migrate existing accounts. People on a Team plan can still migrate their own personal accounts voluntarily. See Move your personal Claude account to a Team or Enterprise organization.


Prerequisites

Before you can enable domain claiming, your organization must have all of the following in place:

  1. Restrict organization creation on your verified domain.

  2. Complete domain verification (DNS).

  3. Enforce SSO (configuring it isn't enough; SSO must be actively enforced). See Set up single sign-on (SSO).

  4. Enable JIT provisioning or SCIM. See Set up JIT or SCIM provisioning.

These prerequisites exist to prevent people from being locked out of Claude during the migration process. If SSO is enforced and provisioning is active, everyone on your domain will have a path to sign in after their accounts are migrated.
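
If you track rollout readiness in a script, the four prerequisites can be written as a simple checklist. This is a minimal sketch: OrgReadiness, its fields, and missing_prerequisites are hypothetical names, and the values are ones you would fill in by hand, not data returned by a Claude API.

```python
from dataclasses import dataclass


@dataclass(frozen=True)
class OrgReadiness:
    """Hypothetical record filled in by hand; not a Claude API object."""
    org_creation_restricted: bool
    domain_verified: bool
    sso_enforced: bool  # True only if SSO is enforced, not merely configured
    jit_enabled: bool
    scim_enabled: bool


def missing_prerequisites(org: OrgReadiness) -> list[str]:
    """Return the prerequisites that are not yet met, in checklist order."""
    checks = [
        (org.org_creation_restricted, "Restrict organization creation"),
        (org.domain_verified, "Complete domain verification (DNS)"),
        (org.sso_enforced, "Enforce SSO"),
        # Either provisioning method satisfies the fourth prerequisite.
        (org.jit_enabled or org.scim_enabled, "Enable JIT provisioning or SCIM"),
    ]
    return [label for met, label in checks if not met]


# Made-up example: everything is ready except SSO enforcement.
org = OrgReadiness(True, True, False, False, True)
print(missing_prerequisites(org))  # ['Enforce SSO']
```

An empty list means all four prerequisites are in place.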


How domain claiming works

Review accounts on your domain

After verifying your domain, you can view all existing personal accounts (Free, Pro, and Max) on that domain that aren’t already in your organization. For each account, you’ll see the email address, plan type, account creation date, and last active date. You can also export this list as a CSV.

Use this view to understand the scope of the migration before initiating a claim. Check which accounts are in your identity provider (IdP) and which aren’t. People who aren’t in the IdP won’t be able to sign in after migration unless you add them.
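
One way to run this check offline is to compare the exported account list against a user export from your IdP. The sketch below reads both files as CSVs, takes the name of each file's email column as an argument, and lowercases addresses before comparing them. The function names and sample rows are hypothetical, so pass the column names from your real exports.

```python
import csv
import io
from typing import TextIO


def read_emails(csv_file: TextIO, column: str) -> set[str]:
    """Collect lowercased, non-empty addresses from one CSV column."""
    emails = set()
    for row in csv.DictReader(csv_file):
        # A column name that isn't in the file raises KeyError
        # instead of silently reporting that nobody is missing.
        value = (row[column] or "").strip().lower()
        if value:
            emails.add(value)
    return emails


def missing_from_idp(accounts_csv: TextIO, accounts_column: str,
                     idp_csv: TextIO, idp_column: str) -> list[str]:
    """Return addresses in the account export that the IdP export lacks."""
    return sorted(
        read_emails(accounts_csv, accounts_column) - read_emails(idp_csv, idp_column)
    )


# Made-up sample data standing in for the two exported files.
accounts = io.StringIO(
    "email,plan\nana@example.com,Pro\nBo@example.com,Free\ncy@example.com,Max\n"
)
idp = io.StringIO("email\nana@example.com\nbo@example.com\n")

to_add = missing_from_idp(accounts, "email", idp, "email")
print(to_add)  # ['cy@example.com']
```

Each address in the result belongs to someone you would need to add to the IdP if they should keep access.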

Enable domain capture

To enable domain capture, navigate to Organization settings > Organization and access, scroll down to Security, and turn on the Migrate accounts using your domain toggle. This organization-level setting enforces a policy: no non-Enterprise accounts can exist on your verified domain.

Warning: Domain capture is a one-way door. Once enabled, it can’t be reversed. The admin UI will display a prominent confirmation before you proceed. Make sure your prerequisites are fully in place and you’ve reviewed the affected accounts before enabling.

Initiate the claim

When you enable domain capture, you’ll walk through a flow that shows you the migration impact:

  • A preview of all accounts that will be affected (with CSV export)

  • Which accounts are in your IdP and which aren’t

  • Warnings about any potential issues

Once you confirm, all affected accounts are notified immediately, both by email and through an in-product banner. The migration window is 30 days from the date you initiate the claim.

The 30-day migration window

The migration deadline is a single date for the claim, not a rolling per-user timer. Every account covered by the claim shares that deadline. If you claim an additional domain later, that claim gets its own 30-day window (see Add a domain after you've started a claim below).
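
For planning internal reminders, the shared deadline can be estimated from the claim date alone. This sketch assumes plain calendar-day counting and ignores time zones and cutoff times, which this article doesn't specify. The function names and dates are hypothetical.

```python
from datetime import date, timedelta

WINDOW = timedelta(days=30)  # fixed window; custom deadlines aren't supported


def claim_deadline(initiated_on: date) -> date:
    """One deadline per claim; no per-user date is involved."""
    # Assumption: simple calendar-day addition, no time zone handling.
    return initiated_on + WINDOW


def days_left(initiated_on: date, today: date) -> int:
    """Whole days until the deadline, never below zero."""
    return max(0, (claim_deadline(initiated_on) - today).days)


start = date(2025, 3, 3)  # made-up claim date
print(claim_deadline(start))                # 2025-04-02
print(days_left(start, date(2025, 3, 20)))  # 13
```

Someone who first signs in on day 17 of the window has 13 days left, not a fresh 30.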

During this window, each person on the domain can sign in and choose how to migrate:

  • Merge and join: Bring existing chats, projects, files, and memory into a new account within your Enterprise workspace. See the full list: What moves when you migrate.

  • Join fresh: Start with a clean Enterprise account.

What happens at the deadline

  • Any remaining personal accounts that haven’t been migrated are deactivated.

  • Paid subscriptions (Pro and Max) are automatically canceled with a prorated refund. Any usage credits remaining on the account are also refunded.

  • Once all accounts are migrated or deactivated, no personal accounts exist on your domain.

  • People who don’t choose before the deadline get a fresh Enterprise account by default. Their data is emailed to them, but they can no longer access their personal account.

After domain capture is enabled, new accounts on the domain go directly through SSO and your Enterprise workspace. No personal account is created.
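
The deadline rules for someone who never made a choice can be summarized as a small function, which may help when drafting internal notices. This is an illustrative model of the rules in this article (including the App Store exception under What’s not supported), not Anthropic's implementation. The function name, parameters, and action strings are hypothetical.

```python
PAID_PLANS = {"Pro", "Max"}


def deadline_actions(plan: str, has_usage_credits: bool,
                     bought_via_app_store: bool = False) -> list[str]:
    """Hypothetical model: what happens to an account that made no choice."""
    actions = [
        "personal account deactivated",
        "fresh Enterprise account created",
        "data emailed to the person",
    ]
    if plan in PAID_PLANS:
        if bought_via_app_store:
            # App Store subscriptions aren't canceled automatically.
            actions.append("person must cancel in Apple ID settings")
        else:
            actions.append("subscription canceled with prorated refund")
    if has_usage_credits:
        actions.append("remaining usage credits refunded")
    return actions


# Made-up example: a Pro account with leftover usage credits.
for action in deadline_actions("Pro", has_usage_credits=True):
    print("-", action)
```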

Add a domain after you've started a claim

Each claim covers the domains that were verified on your organization at the moment you initiated it. A domain you verify after starting a claim won't be added to the claim in progress, and accounts associated with that domain aren't notified or migrated as part of it.

To migrate accounts on a domain you verified later:

  1. Wait for the current claim's 30-day window to end. Only one claim can be in progress at a time.

  2. Verify the new domain if you haven't already. See Set up single sign-on (SSO).

  3. Review the accounts on the new domain, then initiate a new claim. This claim has its own 30-day window, and the accounts on the new domain receive the same email and in-product notifications.

Note: If you're onboarding several domains in phases, verify all of them before you initiate a claim when possible. That way, one claim and one deadline cover every account. Otherwise, each phase needs its own claim, and each claim has to finish its 30-day window before the next one can start.
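
To see how phasing affects the overall timeline, the sketch below schedules claims back to back using the two rules in this section: a claim covers only domains already verified when it starts, and only one claim runs at a time. It assumes the next claim can start on the day the previous window ends. The function name, domains, and dates are hypothetical.

```python
from datetime import date, timedelta

WINDOW = timedelta(days=30)


def plan_claims(verified_on: dict[str, date],
                first_start: date) -> list[tuple[date, date, list[str]]]:
    """Return (start, deadline, domains) for each claim needed."""
    pending = dict(verified_on)
    start = first_start
    claims = []
    while pending:
        # Don't start before at least one pending domain is verified.
        start = max(start, min(pending.values()))
        # A claim covers only domains verified by its start date.
        covered = sorted(d for d, day in pending.items() if day <= start)
        deadline = start + WINDOW
        claims.append((start, deadline, covered))
        for domain in covered:
            del pending[domain]
        # Assumption: the next claim may begin the day this one ends.
        start = deadline
    return claims


# Made-up domains and verification dates.
domains = {"a.example": date(2025, 3, 1), "b.example": date(2025, 3, 10)}

early = plan_claims(domains, date(2025, 3, 3))   # starts before b is verified
later = plan_claims(domains, date(2025, 3, 10))  # waits for both domains
print(len(early), early[-1][1])  # 2 2025-05-02
print(len(later), later[-1][1])  # 1 2025-04-09
```

In this example, waiting a week to verify both domains finishes the migration more than three weeks sooner.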

What’s not supported

  • Migrating data into organizations with HIPAA readiness or customer-managed encryption keys (CMEK) turned on. You can still claim your domain, and people on it are notified as usual, but they can only join fresh. Nothing from their personal accounts moves over. Learn more about HIPAA-ready Enterprise plans and customer-managed encryption keys.

  • Claiming Team plan accounts. Only individual accounts (Free, Pro, Max) can be claimed.

  • Setting a custom migration deadline. The window is always 30 days.

  • Canceling App Store subscriptions. People who purchased Pro or Max through the Apple App Store need to cancel their subscription themselves through their Apple ID settings. For details, see Respond to an Enterprise domain claim on your Claude account.
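
The first two limits determine which migration options a given person sees. A minimal sketch of that decision, with a hypothetical function name and parameters chosen for illustration:

```python
CLAIMABLE_PLANS = {"Free", "Pro", "Max"}  # Team accounts can't be claimed


def migration_options(plan: str, hipaa_ready: bool, cmek_on: bool) -> list[str]:
    """Hypothetical model of the options offered during a claim."""
    if plan not in CLAIMABLE_PLANS:
        return []  # the account isn't part of the claim
    if hipaa_ready or cmek_on:
        return ["Join fresh"]  # no personal data moves over
    return ["Merge and join", "Join fresh"]


print(migration_options("Pro", hipaa_ready=False, cmek_on=True))  # ['Join fresh']
```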

SSO and provisioning sequencing

Domain claiming integrates with your existing SSO and provisioning setup:

  • If SSO is already enforced: After an organization admin initiates a claim for all personal Claude accounts on the verified domain, users receive an email telling them to migrate and see a banner when they log in to their personal accounts. Users who aren’t in your organization’s IdP will be locked out, so add everyone who needs access before initiating a claim.

  • SCIM and JIT: If SCIM is enabled, provisioned accounts are linked to migrated accounts by matching email address. Don’t enable SCIM and JIT provisioning at the same time. If both are active, SCIM takes precedence.

Important: To prevent lockouts, make sure all affected users are in your IdP before the migration deadline. Anyone not in the IdP won’t be able to sign in to the Enterprise workspace, and their personal account will be deactivated at the 30-day deadline. Your IT team will need to add them to the IdP.
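
Because SCIM links accounts by email, it can be worth previewing the matches to catch addresses that differ between your IdP and people's personal accounts. The sketch below models the SCIM precedence rule and the email match. The function names, IDs, and addresses are hypothetical.

```python
from typing import Optional


def active_provisioning(scim_on: bool, jit_on: bool) -> Optional[str]:
    """SCIM takes precedence if both methods are active."""
    if scim_on:
        return "SCIM"
    return "JIT" if jit_on else None


def preview_links(provisioned: dict[str, str],
                  migrating: list[str]) -> tuple[dict[str, str], list[str]]:
    """Match migrating emails to provisioned IDs; also return non-matches."""
    id_by_email = {email: uid for uid, email in provisioned.items()}
    links, unmatched = {}, []
    for email in migrating:
        uid = id_by_email.get(email)
        if uid is None:
            unmatched.append(email)
        else:
            links[email] = uid
    return links, unmatched


# Made-up data: Bo's IdP address differs from the personal account address.
provisioned = {"user-1": "ana@example.com", "user-2": "bo.lee@example.com"}
links, unmatched = preview_links(provisioned, ["ana@example.com", "bo@example.com"])
print(links)      # {'ana@example.com': 'user-1'}
print(unmatched)  # ['bo@example.com']
```

Review any unmatched addresses with your IT team before the deadline.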


Frequently asked questions

What happens if my organization doesn’t have enough seats available for migrated users?

If you purchased your Enterprise plan directly through Anthropic, you'll see an error message in organization settings prompting you to buy more seats.

If you purchased your Enterprise plan through the AWS Marketplace, migrated users will see a message asking them to contact their admin when they try to log in after the migration.
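
A rough estimate before you initiate a claim can help avoid both situations. This sketch assumes each migrating account needs one seat, which you should confirm for your plan. The function name and numbers are hypothetical.

```python
def seat_shortfall(seats_purchased: int, seats_in_use: int,
                   accounts_to_migrate: int) -> int:
    """Extra seats needed, assuming one seat per migrated account."""
    available = seats_purchased - seats_in_use
    return max(0, accounts_to_migrate - available)


# Made-up numbers: 20 seats are free and 35 accounts are migrating.
print(seat_shortfall(200, 180, 35))  # 15
```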
