Respond to an Enterprise domain claim on your Claude account

If your organization has set up Claude Enterprise, it may claim your existing personal Claude account (Free, Pro, Max, or Ultra). This article explains what to expect and what your options are.

Note: If your admin hasn't claimed your domain yet and you're exploring your options, see Move your personal Claude account to a Team or Enterprise organization.

What it means when your domain is claimed

Your organization’s admin has started a process called domain claiming. This means all personal Claude accounts tied to your company’s email domain (for example, @yourcompany.com) will close. You have until a set deadline to choose whether to bring what you can into your organization’s Enterprise workspace.

You’ll receive an email and an in-product notification letting you know that your account has been claimed, along with a deadline to choose what happens to your data. This deadline is at least 30 days from the date your admin initiates the claim.

The notification is a banner at the top of Claude, on the web and in Claude Desktop, titled "Choose what happens to your personal data." Click "See options" to make a choice. The banner appears in your personal account, and in your organization if you’ve already joined.

Your two options

Note: If your organization has turned on HIPAA readiness or customer-managed encryption keys (CMEK), the "Bring what you can" option isn't available, so your only option is "Start fresh." Export your data before the deadline if you want a copy. The export doesn’t include copies of your artifacts or the original files you uploaded. Your subscription is still handled as described below. Learn more about HIPAA-ready Enterprise plans and customer-managed encryption keys.

Bring what you can

Bring your existing data into your organization's Enterprise workspace. To do this, you need a seat in your organization, so ask your admin for one.

Some things don't move. Most importantly, custom skills, Claude Docs, Cowork tasks in the cloud, and your connected apps are left in your personal account. Before you confirm, you’ll see a list of what will and won’t move from your account. Save anything that won’t move first (see Before you migrate). For the full list of what does and doesn’t move, see What moves when you migrate.
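
The conditions for this option can be sketched as a simple check. This is a minimal illustration of the rules in this article, not Claude's actual logic. The function and parameter names are hypothetical.

```python
# Hypothetical sketch: all names are placeholders, not a Claude API.
def usable_options(
    hipaa_ready: bool, cmek_enabled: bool, has_seat: bool
) -> list[str]:
    """Return the choices you can complete right now."""
    options = []
    # HIPAA readiness or CMEK rules out bringing data, and a seat is required.
    if not (hipaa_ready or cmek_enabled) and has_seat:
        options.append("Bring what you can")
    options.append("Start fresh")
    return options


print(usable_options(hipaa_ready=False, cmek_enabled=False, has_seat=True))
# ['Bring what you can', 'Start fresh']
print(usable_options(hipaa_ready=False, cmek_enabled=True, has_seat=True))
# ['Start fresh']
```

A missing seat is something your admin can fix before the deadline, while HIPAA readiness and CMEK are organization-level settings.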

After the move, your personal account closes and will be deleted, along with anything that didn’t move, per our data retention practices. This can’t be undone. If you subscribed through the Apple App Store, your personal account closes a few weeks after you move and is then deleted under the same practices. What moved stays in your organization’s workspace. Learn more about how long Anthropic stores your data.

Start fresh

Your existing data won’t move to your organization’s Enterprise workspace. Your personal account closes, and its data will be deleted, per our data retention practices.

If you want a copy, you can get one in two ways:

  • Before you choose "Start fresh," sign in to your personal account, go to Settings > Privacy, export your data, and download the file.

  • After you choose "Start fresh," pick "Download your data." We’ll email you a link after your personal account closes. The link expires after 24 hours and may work only once, so download the file right away.

Claude for Teachers and FERPA-covered accounts don’t get a download link. Export and download your data before you choose "Start fresh." For Claude for Teachers, go to Organization settings > Data and privacy. For FERPA-covered accounts, go to Settings > Privacy. If you can’t export, contact Support before you choose "Start fresh."

Exported data is for your personal records only and can’t be imported into your organization’s workspace. Neither copy includes the files in your artifacts or the original files you uploaded.

What happens if you don’t choose

If you don’t make a choice before the deadline, your personal account closes and will be deleted, along with its data, per our data retention practices. You’ll get an email with a link to download your data. The download doesn’t include your artifacts or the original files you uploaded.

Download the file right away: the link expires after 24 hours and may work only once. It opens only when you’re signed in to Claude with the same email address. If it has expired or won’t open, contact Support (an Owner of your organization may need to reach out for you).

Claude for Teachers and FERPA-covered accounts don’t get a download link. Export and download your data before the deadline. For Claude for Teachers, go to Organization settings > Data and privacy. For FERPA-covered accounts, go to Settings > Privacy. If you can’t export, contact Support before the deadline.

To use Claude in your organization, sign in with single sign-on (SSO). If you can't sign in or don’t see your organization after you sign in, ask your admin to add you. The download link won’t open until you can sign in.

Sign in before the deadline to make your choice.

What happens to your paid subscription

If you bought a Pro, Max, or Ultra subscription directly from us, it will be automatically canceled when you choose an option or when the deadline passes. You’ll receive a prorated refund for any unused time. If you subscribed through Google Play, we ask Google Play to cancel your subscription and refund your unused time. Check Google Play, and cancel there if your plan is still active. See How do refunds work for migrated accounts?

Apple App Store subscriptions: If you purchased your Pro, Max, or Ultra plan through the Apple App Store, we can’t cancel or refund it directly. You’ll need to cancel it yourself through your Apple ID settings:

  1. Open the Settings app on your iPhone or iPad.

  2. Tap your name at the top, then tap "Subscriptions."

  3. Find your Claude subscription and tap "Cancel Subscription."

If you don’t cancel your App Store subscription, Apple will continue to charge you even though your personal account has been closed.

How to sign in after migration

After migration, you’ll sign in to Claude using your organization’s single sign-on (SSO) provider. Go to claude.ai and sign in with your work email, and you’ll be redirected to your company’s login page. When a move finishes or your personal account closes, you’re signed out on all your devices, so you’ll need to sign in again.

Can’t sign in? You may not be set up in your company’s identity provider yet. Contact your IT admin for help.

If you chose "Bring what you can," what moved will be waiting in your organization’s workspace.


Frequently asked questions

Can I undo a move?

No. Moving is permanent. Once your personal account data is transferred to your organization’s workspace, it can’t be moved back to a personal account. Choosing "Start fresh" can’t be undone either.

Can I keep my personal account and also join the Enterprise workspace?

No. Once your domain is claimed, personal accounts on that domain can’t coexist with the Enterprise workspace. You’ll need to choose "Bring what you can" or "Start fresh."

What if I use my personal email, not my work email?

Domain claiming only affects accounts tied to your organization’s verified domain (your work email). If you have a separate Claude account on a personal email address (like Gmail or Yahoo), that account isn’t affected.
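
The rule comes down to comparing the part of your email after the @ with the verified domain. Here is a minimal sketch. The function name and addresses are hypothetical.

```python
# Hypothetical sketch: the name is a placeholder.
def is_affected(email: str, verified_domain: str) -> bool:
    """Return True if the account's email is on the verified domain."""
    # Take the text after the last "@".
    domain = email.rpartition("@")[2]
    return domain.lower() == verified_domain.lower()


print(is_affected("sam@yourcompany.com", "yourcompany.com"))  # True
print(is_affected("sam@gmail.com", "yourcompany.com"))        # False
```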

Will my organization be able to see my old conversations?

Yes. Your organization can access what moves, the same way it can access the rest of its data. For example, its Primary Owner can export it. Your organization’s data retention policies apply to it too. For more information, see Who owns and manages the data of my team?

What if I’m not in my company’s identity provider?

If you’re not in your organization’s identity provider (IdP), you won’t be able to sign in to the Enterprise workspace after migration. Contact your IT admin to make sure you’re added before the deadline. Your admin must add you and give you a seat before you can bring your data.

I have both a personal account and an existing Enterprise account. What happens?

You can choose "Bring what you can." What can move is added to your organization’s workspace. If your personal and organization settings conflict, your organization’s settings apply.
