# Use Claude Security

## Overview

**[Claude Security](https://claude.com/product/claude-security)** is a capability built into Claude that continuously watches your codebases for security vulnerabilities, tracks each finding until it is fixed, and suggests targeted patches for human review. It helps teams find and fix issues that traditional methods often miss.

Claude Security is available in beta for users on Enterprise plans.

Learn how to get started and how leading enterprises use the tool here: **[Getting started with Claude Security](https://academy.claude.com/tutorials/getting-started-with-claude-security)**.

Claude Security allows you to:

1. **Scan your codebase holistically**: Claude Security understands how your code fits together, traces data flows across files and across the repositories in a project, and identifies complex, multi-component vulnerabilities and bugs that traditional rules-based scanners cannot detect.

2. **Run a deep scan**: Create a project and connect up to eight repositories from GitHub or other Git providers. Claude reads the code, writes a threat model, and runs a deep baseline scan.

3. **Scan continuously**: Claude Security runs an efficient scan when new commits land and surfaces any new findings for quick remediation.

4. **Add what the code can’t show**: Tell Claude how your code is deployed, who can reach it, and which risks you’ve accepted. Each project keeps this in a threat model, and Claude uses it to decide what to flag and how to rate it.

5. **Validate findings**: Every finding goes through multi-stage verification, in which Claude critically reviews its own findings before surfacing them. The result is fewer false positives and less noise.

6. **Review and patch**: Move directly from a finding into a Claude Code session to generate a targeted fix, so you resolve vulnerabilities quickly instead of growing a backlog.

7. **Track fixes**: Claude checks open findings against the code that changed and marks them fixed when the fix lands.

8. **Integrate into your workflow**: Read and resolve findings through the Claude Security API or the Claude Security connector (MCP) in Claude and Claude Code, and get a webhook when a new finding is added.

9. **Control access**: Share each project with a Full, Triage, or View role. With role-based access control (RBAC), admins can decide who can create projects and who can view, triage, or manage all projects.

## Severities

Severity is assigned per finding, based on how exploitable the issue is in your codebase rather than on its category. The same category can therefore land at different severities in different repositories. Claude uses the project’s threat model to assess severity.

| **Severity** | **Criteria**                                                                                                                                                      | **Typical example**                                                        |
| ------------ | ----------------------------------------------------------------------------------------------------------------------------------------------------------------- | -------------------------------------------------------------------------- |
| Critical     | Exploitable over the network by anyone, with no login, no action by a victim, and no special conditions. It lets the attacker both read and change data.          | Unauthenticated remote code execution in an internet-facing service.       |
| High         | Serious impact, but short of Critical: the attacker needs a login or a victim's action, or the damage is partial (for example, data can be read but not changed). | SQL injection behind a login that lets an attacker read and change data.   |
| Medium       | Limited impact (for example, a small amount of non-sensitive data), with one realistic precondition such as a login.                                              | SQL injection behind a login that exposes only a few non-sensitive fields. |
| Low          | Limited impact, and needs a login or network proximity plus special conditions outside the attacker’s control.                                                    | Timing side-channel requiring network proximity and thousands of requests. |
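
The table's criteria can be read as a rough decision rule. The sketch below is only one reading of the table, not how Claude rates findings (Claude reasons from the threat model). The `Exploit` type, its fields, and `rough_severity` are hypothetical, and combinations the table doesn't list return `None`.

```python
from dataclasses import dataclass
from typing import Optional


@dataclass(frozen=True)
class Exploit:
    """Hypothetical summary of one finding; not a Claude Security type."""
    impact: str  # "full" (read and change), "partial" (serious, e.g. read only), or "limited"
    needs_login: bool = False
    needs_victim_action: bool = False
    needs_proximity: bool = False
    special_conditions: bool = False  # conditions outside the attacker's control


def rough_severity(e: Exploit) -> Optional[str]:
    """Hypothetical helper that mirrors the wording of the severity table."""
    if e.impact == "limited":
        # Low: login or proximity, plus special conditions.
        gated = e.needs_login or e.needs_proximity
        if gated and e.special_conditions:
            return "Low"
        # Medium: one realistic precondition, such as a login.
        preconditions = sum([e.needs_login, e.needs_victim_action, e.needs_proximity])
        if preconditions == 1 and not e.special_conditions:
            return "Medium"
        return None  # not listed in the table

    has_precondition = (
        e.needs_login or e.needs_victim_action
        or e.needs_proximity or e.special_conditions
    )
    # Critical: full impact, reachable by anyone with no preconditions.
    if e.impact == "full" and not has_precondition:
        return "Critical"
    # High: needs a login or a victim's action, or the damage is partial.
    if e.needs_login or e.needs_victim_action or e.impact == "partial":
        return "High"
    return None  # not listed in the table


# The same category (SQL injection behind a login) at two severities.
print(rough_severity(Exploit("full", needs_login=True)))     # High
print(rough_severity(Exploit("limited", needs_login=True)))  # Medium
```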

---

## Finding structure

Each finding contains the following fields:

- Title: a short, descriptive name for the finding.

- Severity: Critical, High, Medium, or Low.

- Category: the finding type, with its CWE ID when one applies.

- Location: the file path and line range, linked to the source. A finding can cite several files and repositories.

- Status: Open or Resolved, with the date the finding was found.

- Assignee: the person the finding is assigned to, if any.

- What Claude found: a description of the finding and why it matters. It can include a diagram of the attack path.

- How to fix: guidance on how to resolve it.

- Evidence: the files and line ranges Claude cites, grouped by repository, with the branch and commit that were scanned.

- How the attack works: how an attacker would reach and exploit the issue.

- Why Claude believes it: Claude’s assessment, covering the exploit scenario, its preconditions, and the impact.

- History: every change to the finding, newest first.

- Shown only if the finding was resolved:

  - Resolution: Marked fixed, Fixed by a merged pull request, or Dismissed (as a false positive, an accepted risk, a duplicate, or for another reason).

  - Triage note: optional.
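
If you track findings in your own tooling, the structured fields above could be modeled roughly as follows. This is a minimal sketch: the class and attribute names are hypothetical and are not the Claude Security API schema, and the free-text fields are left out.

```python
from dataclasses import dataclass
from datetime import date
from typing import List, Optional


@dataclass
class Location:
    """Hypothetical type: one cited file and line range."""
    repository: str
    path: str
    start_line: int
    end_line: int


@dataclass
class Finding:
    """Hypothetical type; field names are not the API schema."""
    title: str
    severity: str                      # Critical, High, Medium, or Low
    category: str
    locations: List[Location]          # may span several files and repositories
    found_on: date
    cwe_id: Optional[str] = None       # only when a CWE ID applies
    status: str = "Open"               # Open or Resolved
    assignee: Optional[str] = None
    resolution: Optional[str] = None   # resolved findings only
    triage_note: Optional[str] = None  # resolved findings only, optional

    def __post_init__(self) -> None:
        # Resolution details appear only on resolved findings.
        if self.status == "Open" and (self.resolution or self.triage_note):
            raise ValueError("open findings carry no resolution details")


# Made-up example values.
example = Finding(
    title="SQL injection in search handler",
    severity="High",
    category="SQL injection",
    cwe_id="CWE-89",
    locations=[Location("group/project", "app/search.py", 10, 24)],
    found_on=date(2026, 11, 2),
)
```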

---

## Frequently asked questions

### Getting started

**What do I need before I can use Claude Security?**

An active Claude Enterprise plan and **[a seat that includes Claude Code](https://support.claude.com/en/articles/11845131-use-claude-code-with-your-team-or-enterprise-plan)** for each Claude Security user. On seat-based Enterprise plans, usage credits must also be turned on. An owner whose seat includes Claude Code enables Claude Security in **[Organization settings > Claude Security](https://claude.ai/admin-settings/claude-security)**. See the **[getting started guide](https://academy.claude.com/tutorials/getting-started-with-claude-security)** for setup steps.

**How do I give Claude Security access to my repositories?**

For GitHub.com and GitHub Enterprise Server, an owner installs the **[Claude GitHub App](https://github.com/apps/claude)** and grants it access to the repositories you want to scan. For other Git providers, such as GitLab, Azure DevOps, and Bitbucket, enter the repository's HTTPS address and an auth token that can read the repository. Write the address in lowercase, with no username, password, query, or port, for example: `https://gitlab.com/group/project`.
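
If you are preparing many addresses, a quick pre-check of these format rules might look like the sketch below. The `check_repo_address` helper is hypothetical, covers only the rules listed here, and assumes the host is a name rather than an IPv6 literal; Claude Security may apply further checks of its own.

```python
from typing import List
from urllib.parse import urlsplit


def check_repo_address(address: str) -> List[str]:
    """Hypothetical helper: return the format rules the address breaks."""
    parts = urlsplit(address)
    problems = []
    if parts.scheme != "https":
        problems.append("must use https")
    if address != address.lower():
        problems.append("must be lowercase")
    if "@" in parts.netloc:
        problems.append("must not include a username or password")
    if "?" in address:
        problems.append("must not include a query")
    # Drop any credentials, then look for ":port" (assumes no IPv6 literal host).
    host_and_port = parts.netloc.rpartition("@")[2]
    if ":" in host_and_port:
        problems.append("must not include a port")
    return problems


print(check_repo_address("https://gitlab.com/group/project"))       # []
print(check_repo_address("https://gitlab.com:8443/group/project"))  # ['must not include a port']
```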

**Can I scan repositories that aren’t on GitHub?**

Yes. Besides GitHub.com and GitHub Enterprise Server, a project can include repositories hosted on other Git servers, including publicly accessible self-hosted ones, connected with an auth token.

**Which IP addresses do I need to allow?**

Allow the addresses in the **[Outbound IP addresses](https://platform.claude.com/docs/en/api/ip-addresses#outbound-ip-addresses)** list. If you use GitHub Enterprise Server or another Git provider, your instance must allow inbound traffic from these IP addresses so Claude Security can reach your repositories.
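
To confirm that your existing rules cover the published list, you could compare the two sets of ranges. This is a small sketch that assumes both are available as CIDR strings. The `uncovered_ranges` helper is hypothetical, and the ranges shown are reserved documentation addresses standing in for the real ones.

```python
from ipaddress import collapse_addresses, ip_network
from typing import List


def uncovered_ranges(published: List[str], allow_rules: List[str]) -> List[str]:
    """Hypothetical helper: list published ranges your rules don't fully allow."""
    rules = [ip_network(rule) for rule in allow_rules]
    missing = []
    for cidr in published:
        net = ip_network(cidr)
        # Merge adjacent rules of the same IP version, so two /25s count as one /24.
        merged = collapse_addresses(r for r in rules if r.version == net.version)
        if not any(net.subnet_of(rule) for rule in merged):
            missing.append(cidr)
    return missing


# Placeholder values: replace with the published list and your own rules.
published = ["192.0.2.0/24", "198.51.100.0/24"]
allow_rules = ["192.0.2.0/25", "192.0.2.128/25"]
print(uncovered_ranges(published, allow_rules))  # ['198.51.100.0/24']
```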

**Does Claude Security support Zero Data Retention (ZDR)?**

No. Anthropic may retain data where required by law or to address Usage Policy violations.

**Does Claude Security work with customer-managed encryption keys (CMEK)?**

No. Turning on **[customer-managed encryption keys](https://platform.claude.com/docs/en/manage-claude/cmek-coverage-claude-enterprise)** turns off Claude Security for your organization.

**What happens to my existing projects with the latest update?**

The earlier version was retired on November 23, 2026. It no longer runs scans, and you can't open it or export findings from it. Projects were moved to the new experience: their findings were copied to a new project, and the original was archived. Some projects weren't moved, including projects you had archived.

If we moved a project that had no active scan schedule, it arrived paused. Its owner, or anyone with the Full role on it, can click "Resume scans" if they have access to the repository. Resuming turns on continuous monitoring: Claude reviews all the code in the project and keeps reviewing it, charged at token cost.

A project with an active scan schedule normally started continuous monitoring by itself within a day or two of the move, and is charged the same way. To stop it, the owner or anyone with the Full role can click "Pause scans" in the project's menu. Some of these projects arrived paused instead, for example when another project already covers the same code, so check yours.

Starting January 21, 2027, we'll delete the projects, findings, and scan history stored in the earlier version. Backups and scan session records may be kept longer. Projects already in the new experience aren't affected.

If one of your projects wasn't moved and you still need its findings, contact your account team or Support by January 12, 2027.

**Can I migrate my existing projects?**

The move to the new experience has ended. Most projects were moved automatically before the earlier version was retired. If one of your projects wasn't moved and you still need its findings, contact your account team or Support by January 12, 2027. You can also create a new project for its repositories. A new project doesn't include findings from the earlier version. Setup and scans in a new project are charged at token cost.

**What comes with a project when it moves?**

Findings come with their status, and dismissed or fixed findings keep their note. The owner, members, and sharing come too where possible. Scan history, the scan schedule, links to fix pull requests, the date a finding was first found, and who dismissed it aren't copied. In the API, moved projects and findings have new IDs and are dated at the move, so a tool that imports findings may see them as new. A paused project has the status `paused`.
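
One way to avoid importing moved findings twice is to match on their content instead of their ID. The sketch below assumes your importer holds findings as dictionaries; the keys, the sample values, and both helpers are hypothetical, and this kind of matching is a heuristic that can miss or merge findings.

```python
from typing import Dict, List, Tuple


def fingerprint(finding: Dict[str, str]) -> Tuple[str, str, str, str]:
    """Hypothetical key that ignores the ID and date, which change at the move."""
    return (
        finding["repository"],
        finding["path"],
        finding["category"],
        finding["title"].strip().lower(),
    )


def unseen(incoming: List[Dict[str, str]],
           imported: List[Dict[str, str]]) -> List[Dict[str, str]]:
    """Keep only incoming findings whose fingerprint wasn't imported before."""
    known = {fingerprint(f) for f in imported}
    return [f for f in incoming if fingerprint(f) not in known]


# Made-up data: the moved finding has a new ID but the same content.
old = {"id": "1", "repository": "group/project", "path": "app/db.py",
       "category": "SQL injection", "title": "Unsafe query"}
moved = {**old, "id": "new-a"}
fresh = {**old, "id": "new-b", "path": "app/search.py"}
print([f["id"] for f in unseen([moved, fresh], [old])])  # ['new-b']
```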

**Why does a moved project have an owner or sharing I didn't expect?**

A move normally keeps both the owner and the sharing settings. If the owner had already left your organization, the project went to someone it was shared with, or to an organization owner. To change the owner, the current owner or someone with the "Manage all projects" permission clicks "Share," opens the role menu next to the new owner's name, and clicks "Transfer ownership." Members with "View all projects" can see moved projects that were private before, and their findings, even for repositories they can't access on GitHub.

**What changes for my webhooks?**

A project's webhooks are copied where possible. Slack webhooks need no change. Other webhooks get a new signing secret and Standard Webhooks signatures. A receiver that checks signatures rejects messages until you update it, and rejected messages are dropped after a few retries.

To update a receiver:

1. Open Webhooks and click "Rotate signing secret."

2. Copy the secret, which is shown once.

3. Add it to your receiver with a Standard Webhooks check.

4. Turn the webhook on if it's off, then click "Send test event."

Scan completed events are no longer sent, and finding IDs are now strings.

Organization-wide webhooks aren't copied. An organization owner can create them again on the Webhooks page by choosing "All shared projects."
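
The Standard Webhooks check in step 3 could look like the sketch below. It assumes the symmetric (`v1`, HMAC-SHA256) scheme from the Standard Webhooks specification, a base64 secret with an optional `whsec_` prefix, lowercase header keys, and a five-minute timestamp tolerance. The function names are hypothetical.

```python
import base64
import hashlib
import hmac
import time
from typing import Mapping, Optional


def sign(secret: str, msg_id: str, timestamp: str, body: bytes) -> str:
    """Hypothetical helper: base64 HMAC-SHA256 of "id.timestamp.body"."""
    # Assumption: the secret is base64, optionally prefixed with "whsec_".
    encoded = secret[len("whsec_"):] if secret.startswith("whsec_") else secret
    key = base64.b64decode(encoded)
    signed_content = f"{msg_id}.{timestamp}.".encode() + body
    digest = hmac.new(key, signed_content, hashlib.sha256).digest()
    return base64.b64encode(digest).decode()


def verify(secret: str, headers: Mapping[str, str], body: bytes,
           now: Optional[float] = None, tolerance: int = 300) -> bool:
    """Hypothetical helper: True if the message is recent and correctly signed."""
    try:
        msg_id = headers["webhook-id"]
        timestamp = headers["webhook-timestamp"]
        signatures = headers["webhook-signature"]
        sent_at = int(timestamp)
    except (KeyError, ValueError):
        return False  # missing header or non-numeric timestamp

    # Reject timestamps far from the current time to limit replays (assumed 300 s).
    now = time.time() if now is None else now
    if abs(now - sent_at) > tolerance:
        return False

    expected = sign(secret, msg_id, timestamp, body).encode()
    # The header holds one or more space-separated "version,signature" entries.
    for entry in signatures.split():
        version, _, candidate = entry.partition(",")
        if version == "v1" and hmac.compare_digest(candidate.encode(), expected):
            return True
    return False
```

Pass the raw request body to `verify`: parsing and re-serializing the JSON first can change the bytes and break the signature. In production, a maintained Standard Webhooks library is likely a safer choice than hand-written code.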

### Continuous monitoring

**How long does the first scan take?**

Depending on the size of the repositories, the baseline scan can take anywhere from minutes to hours. You can leave the page while it runs. If you have enabled email notifications for Claude Security, you will receive an email when your project’s scan completes with new findings.

**How often does Claude scan after the first scan?**

Claude checks for new commits and scans changes regularly, based on their risk and complexity. There is no fixed schedule.

**How long does a follow-up scan take?**

Scan time varies based on the repository and the agent’s actions.

**What does a follow-up scan read?**

Claude checks for changes, reviews them, and sets the scan scope based on risk, complexity, and your scan effort. Depending on your settings, the scope, and how long it has been since the last scan, Claude may choose a full or an incremental scan. The Activity tab shows which type of scan ran and which changes were in scope.

**Why can two scans of the same code return different results?**

Scans are stochastic by design. Unlike traditional static analyzers, Claude Security uses an agent that adapts its analysis to each run, reasoning over code context rather than applying fixed pattern matches. This enables the depth of analysis needed to catch logic-level vulnerabilities.

**How should I set up a large repository or monorepo?**

Set a folder scope on the repository rather than scanning the full repository, and exclude folders you don’t need covered. Claude can still pull context from the rest of the codebase as needed.

**Is there a limit on repository size?**

Yes. Claude Security doesn't support repositories over 50 GB.

**How many repositories can a project have?**

Up to eight. A repository can be in scope, so Claude scans it and reports findings, or used for context only, so Claude reads it during scans but reports no findings in it. Both count toward the limit. Manage a project's repositories on its Resources tab.
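
When planning a project, the repository count and size limits can be checked together. This is a minimal sketch; `Repo`, `check_project`, and the sample names are hypothetical, and applying the 50 GB limit to context-only repositories as well is an assumption.

```python
from dataclasses import dataclass
from typing import List

MAX_REPOS = 8      # per project
MAX_SIZE_GB = 50   # per repository


@dataclass
class Repo:
    """Hypothetical planning record."""
    name: str
    size_gb: float
    in_scope: bool = True  # False means context only


def check_project(repos: List[Repo]) -> List[str]:
    """Hypothetical helper: list the limits a planned project exceeds."""
    problems = []
    # In-scope and context-only repositories both count toward the limit.
    if len(repos) > MAX_REPOS:
        problems.append(f"{len(repos)} repositories (limit {MAX_REPOS})")
    # Assumption: the size limit applies to every repository, in scope or not.
    problems += [f"{r.name} is over {MAX_SIZE_GB} GB"
                 for r in repos if r.size_gb > MAX_SIZE_GB]
    return problems


# Seven scanned services plus two context-only libraries is one too many.
plan = [Repo(f"service-{i}", 2) for i in range(7)]
plan += [Repo("lib-a", 1, in_scope=False), Repo("lib-b", 1, in_scope=False)]
print(check_project(plan))  # ['9 repositories (limit 8)']
```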

**How do I tell Claude about my environment?**

Open the project’s Resources tab to edit the threat model and add documents such as architecture docs. Claude uses them to decide what to flag and how to rate it.

**Which models does Claude Security use?**

Claude Security scans are powered by a Claude Mythos model. Users receive findings without direct model access. Each project’s chat with Claude uses a model your team picks from the ones your organization allows. Certain subcomponents of Claude Security may use other models when Mythos-class reasoning is not required, for example to enumerate a project directory.

### Findings and fixes

**How is severity assigned, and can I change it?**

Claude rates each finding against the project’s threat model. Your team can edit and correct the threat model, which changes the context Claude uses to rate findings.

**What if a finding describes an attack that isn’t possible in my environment?**

Claude writes the threat model from your code, so it can miss deployment context and the patterns your company has accepted. In the project’s chat, tell Claude why the finding is wrong and ask it to update the threat model. Claude uses the threat model to decide what to flag and how to rate it.

**How do I fix a finding?**

Click “Fix” on a finding to open Claude Code and fix that specific vulnerability. If you don't have **[Claude Code in the cloud](https://code.claude.com/docs/en/claude-code-on-the-web)**, you copy a prompt into your own Claude Code instead. When the code a finding points to changes, Claude re-checks the finding and marks it fixed once that check confirms the fix. You can also mark a finding as fixed manually in the UI at any time.

**How does fix tracking work?**

Claude re-checks findings when the code in the repository changes. If a fixed issue comes back and a later scan finds it, it normally shows up as a new open finding. The earlier finding stays fixed unless it’s reopened manually or from the project’s chat.

**What happens when I dismiss a finding?**

You can dismiss a finding as a false positive, an accepted risk, a duplicate, or for another reason, and add a triage note. A dismissed finding stays closed. When a later scan reports the same issue, Claude matches it to the dismissed finding and keeps it closed. You can reopen a dismissed finding yourself at any time.
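
Fixed and dismissed findings behave differently when the same issue is reported again, which the sketch below illustrates. It models the typical outcome described here, not Claude's matching logic: the state names and `states_after_rescan` are hypothetical.

```python
from typing import List


def states_after_rescan(state: str) -> List[str]:
    """Hypothetical model: given the state of an earlier fixed or dismissed finding,
    return the states after a later scan reports that issue again."""
    if state == "dismissed":
        return [state]            # matched to the dismissal and kept closed
    # Fixed: a new open finding is normally added
    # and the earlier fixed finding stays fixed.
    return [state, "open"]


print(states_after_rescan("fixed"))      # ['fixed', 'open']
print(states_after_rescan("dismissed"))  # ['dismissed']
```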

### Integrations and notifications

**How do I export findings to my own tools?**

To export findings into your own tracking and notification systems, use the Claude Security API, the Claude Security connector, or webhooks.

**How do I use the Claude Security API?**

Create a personal access token under Claude Security settings. A token acts as you: it can see and change only what you can. With the API, you can list and read projects and findings, resolve and reopen findings, and create and manage projects and their repositories.

**What can the Claude Security connector (MCP) do?**

With the Claude Security connector, Claude and Claude Code can list and read your projects and findings, and can resolve or reopen a finding when you ask.

**How do I get notified when there is a new finding?**

Create a webhook under Claude Security settings to push new-finding events into your own systems, such as Slack or Jira.

### Access and sharing

**How do admins control who can use Claude Security?**

A member on a custom role needs both the **Claude Security** and the **Claude Code** capabilities. While Claude Security is in beta, the "All generally available" capability setting doesn't include it. Admins can decide which RBAC roles can create projects and which can view, triage, or manage all projects by configuring the capabilities in **[custom roles](https://support.claude.com/en/articles/13930452-manage-custom-roles-on-enterprise-plans)**.

**How do I share a project, and what can each role do?**

In a project, click “Share” to give members a role: Full (manage findings, settings, and who has access), Triage (view findings, update their status, and start fixes), or View. You can also share a project with your whole organization.

**What happens to a project when its owner leaves?**

If a project's owner is removed from your organization, the project goes to someone with the Full role on it. If nobody has that role, it goes to your organization's Primary Owner or an Owner, even if the project was private. The new owner can see the project's findings, even for repositories they can't access on GitHub. A paused project keeps its old owner until scanning resumes or someone with the "Manage all projects" permission transfers it.
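
The order of these rules can be sketched as a short fallback chain. The function and parameter names are hypothetical, and the sketch returns everyone the project can go to, since the rule for choosing among several candidates isn't specified.

```python
from typing import List


def owner_candidates_after_removal(old_owner: str, paused: bool,
                                   full_members: List[str], org_owners: List[str]) -> List[str]:
    """Hypothetical model of who can own a project once its owner is removed.

    org_owners holds the Primary Owner and Owners.
    """
    if paused:
        return [old_owner]  # unchanged until scanning resumes or it is transferred
    candidates = [m for m in full_members if m != old_owner]
    if candidates:
        return candidates   # someone with the Full role
    return org_owners       # applies even if the project was private


print(owner_candidates_after_removal("ana", False, ["ben"], ["cai"]))  # ['ben']
print(owner_candidates_after_removal("ana", False, [], ["cai"]))       # ['cai']
print(owner_candidates_after_removal("ana", True, ["ben"], ["cai"]))   # ['ana']
```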

### Pricing

**How much does Claude Security cost?**

Claude Security is charged at direct token cost only. There is no additional platform fee. Usage covers scans and other work Claude Security does in a project: writing a threat model, the project chat, and checking fixes.

**How do I control and track what Claude Security costs?**

You can set a separate spend limit for Claude Security. Open Usage in a project’s settings to see its cost for the month to date and per day.

**Is there a launch offer for the updated Claude Security?**

Yes. Eligible Claude Enterprise organizations receive up to $25,000 a month in free usage credits for two months, through December 31, 2026. For organizations that already had Claude Enterprise on October 21, 2026, the first month ends on November 21 at 00:00 UTC and the second on December 21 at 00:00 UTC. The offer appears as a credit in **Organization settings > Usage**. See the full **[launch offer terms](#h_07eed9f41c)** below.
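
To estimate your own credit months from the dates in the offer terms, a sketch like this may help. The helper names are hypothetical. It works in whole dates, and it raises an error for an October 31 start, because November has no matching date and the terms don't cover that case.

```python
from datetime import date
from typing import List, Tuple

LAUNCH = date(2026, 10, 21)
OFFER_END = date(2027, 1, 1)  # exclusive: the end of December 31, 2026 (UTC)


def add_months(day: date, months: int) -> date:
    """Same date N months later; raises ValueError if that month has no such date."""
    year, month_index = divmod(day.year * 12 + day.month - 1 + months, 12)
    month = month_index + 1
    return date(year, month, day.day)


def credit_months(signed_up: date) -> List[Tuple[date, date]]:
    """Hypothetical helper: (start, exclusive end) of each credit month."""
    start = max(signed_up, LAUNCH)  # existing organizations start at launch
    windows = []
    for i in range(2):
        begin = add_months(start, i)
        if begin >= OFFER_END:
            break
        end = min(add_months(start, i + 1), OFFER_END)  # cut off at the offer end
        windows.append((begin, end))
    return windows


# Signing up on November 15 shortens the second month.
for begin, end in credit_months(date(2026, 11, 15)):
    print(begin, end)
# 2026-11-15 2026-12-15
# 2026-12-15 2027-01-01
```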

**Does the launch offer also apply to the old experience?**

No. The launch offer applies to usage in the new experience, including projects that were moved to it. Scans that ran in the earlier version were charged as usual.

### Claude Security plugin for Claude Code

**What is the Claude Security plugin for Claude Code?**

The Claude Security plugin for Claude Code is a separate feature, based on the same technology as Claude Security. It is available for users who want to integrate the scanner directly into their workflows without relying on Anthropic’s hosted agent infrastructure, who have Zero Data Retention (ZDR) requirements, or who need model access through a third-party provider. Learn more here: **[Scan your codebase for vulnerabilities](https://code.claude.com/docs/en/claude-security)**.

**Does the Claude Security plugin for Claude Code use the same model?**

Not necessarily. The plugin uses whichever models are available in your Claude Code account.

**Scope of use:** You will only use Claude Security to scan code that you or your company owns and to which you or your company holds all necessary rights to scan. You will not use Claude Security to scan code owned by or licensed from third parties, including but not limited to open source projects or repositories other than those included in your company's codebase(s).

## Claude Security launch offer terms

**Who is eligible:** Claude Enterprise organizations, including Claude Enterprise purchased through AWS Marketplace.

**What you get:** Up to $25,000 in promotional credits for Claude Security usage in each of two consecutive months. Each month runs from your organization's start date to the same date the following month. Unused credits from a month don't carry over.

**How to get it:** No sign-up is needed. Credits apply automatically to usage in the new Claude Security. Usage in the earlier version wasn't covered. Projects that were moved to the new experience are covered.

**When it starts:** Organizations that already have Claude Enterprise start on October 21, 2026. Organizations that sign up for Claude Enterprise after that date start on the day they sign up. The two months run whether or not your organization uses Claude Security.

**When it ends:** The offer ends at the end of the day on December 31, 2026 (UTC), even if your two months haven't finished. Organizations that sign up after November 1, 2026 won't get two full months.

**How credits apply:** Credits are used before your organization's committed spend or usage credits, and are separate from any prepaid usage credits. After the credits are used or the offer ends, Claude Security usage is charged at direct token cost.
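
As an illustration only, the split between credited and charged usage might be estimated as below. The `split_usage` helper and the usage amounts are hypothetical, and the sketch assumes whole-dollar usage grouped by your organization's credit months, with both months falling before the offer ends.

```python
from typing import List, Tuple

MONTHLY_CREDIT = 25_000  # dollars, in each of two consecutive months
CREDIT_MONTHS = 2        # assumption: both months fall within the offer period


def split_usage(usage_by_month: List[int]) -> List[Tuple[int, int]]:
    """Hypothetical helper: (covered by credits, charged) for each month."""
    result = []
    for month, usage in enumerate(usage_by_month):
        # The allowance resets each month, so unused credits don't carry over.
        allowance = MONTHLY_CREDIT if month < CREDIT_MONTHS else 0
        covered = min(usage, allowance)  # credits are used first
        result.append((covered, usage - covered))
    return result


# The $15,000 left in month one does not offset the overage in month two.
print(split_usage([10_000, 30_000, 5_000]))  # [(10000, 0), (25000, 5000), (0, 5000)]
```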

**Where to see it:** Organization admins can see the promotional balance in **[Organization settings > Usage](https://claude.ai/admin-settings/usage)**, under **Services**, or in **Organization settings > Claude Security**, under **Spend limit**.

The **[Claude Promotional Credit Offer Terms](https://www.anthropic.com/legal/promotion-credit-terms)** also apply, including when credits can be forfeited and when the offer can change. If they differ from this article on this offer, this article controls.