# Use live artifacts in Claude Cowork

Live artifacts are artifacts made in Claude Cowork before August 19, 2026. They stay in your **Artifacts** view and keep working, and you can still open and share them, but you can't edit them in place. This article explains what you can do with a live artifact and how to republish one so you can keep editing it.

Artifacts made in Cowork on or after August 19, 2026 work like any other artifact. Learn more about **[creating and working with artifacts](https://support.claude.com/en/articles/9487310)** and **[sharing artifacts](https://support.claude.com/en/articles/9547008)**.

If your organization uses customer-managed encryption keys (CMEK), zero data retention (ZDR), or a HIPAA-ready configuration, you'll keep using live artifacts.

The new Claude experience, which combines chat and Cowork, is rolling out to Pro, Max, and Ultra plans. On Team and Enterprise plans, it's available where **Chat and Cowork unified** is turned on. If your message box no longer shows "Chat" and "Cowork" options, you have the new experience, and some steps in this article may look different. Learn more in **[Claude Cowork and chat are one Claude](https://support.claude.com/en/articles/16761823)**.

---

## Find your live artifacts

Select "Artifacts" from the sidebar. Live artifacts are marked with a "Cowork" label. Use the "Filter by" dropdown at the top right to narrow the view.

## Update a live artifact

To make changes, republish the live artifact as a new artifact:

1. Open the live artifact and click "Share."

2. Choose to republish it as a new artifact.

3. If you already shared the live artifact, the dialog shows its existing link. People with that link see the new version.

People who have the link see the new version without needing a new link. From there, you can edit it like any other artifact.

## Share a live artifact

The rules for sharing a live artifact haven't changed:

- **Sharing stays within your organization.** There are no external or public links and no per-person recipient selection. Anyone in your organization who has the link can open the artifact.

- **Shared artifacts use the viewer's access, not yours.** When someone opens your artifact, it uses their connectors and data sources. If they don't have access to an underlying data source, that part of the artifact shows an error instead of your data.

**Important:** Only open shared artifacts from people you trust. Treat someone else's artifact the way you'd treat a file from an unknown sender.