# Open Claude Desktop with a link

Claude for macOS, Windows, and Linux responds to the `claude://` URL scheme, much as a browser responds to the `https://` scheme. You can use these links from a website, a script, or another app to open Claude Desktop and jump straight to a chat, a Cowork session, or a Code session.

This article lists the link formats Claude Desktop supports and the parameters each one accepts.

## How deep links work

When your operating system opens a `claude://` URL, it hands the URL to Claude, launching the app first if it isn't already running. Claude then reads the path and query parameters and opens the matching chat, project, or session.

All parameter values must be URL-encoded: for example, a space becomes `%20` and a slash becomes `%2F`. Prompt text passed in `q` is truncated to roughly 14,000 characters.
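
Here is a minimal Python sketch of both rules. The helper names `encode_value` and `may_be_truncated` are hypothetical. It treats 14,000 as approximate.

```python
from urllib.parse import quote

# Prompt text in q is truncated to roughly 14,000 characters.
APPROX_MAX_PROMPT_CHARS = 14_000


def encode_value(value: str) -> str:
    """Hypothetical helper: percent-encode one parameter value."""
    # safe="" also encodes "/", which quote() leaves alone by default.
    return quote(value, safe="")


def may_be_truncated(prompt: str) -> bool:
    """Hypothetical helper: flag prompts longer than the approximate limit."""
    return len(prompt) > APPROX_MAX_PROMPT_CHARS


print(encode_value("/Users/me/repo"))     # %2FUsers%2Fme%2Frepo
print(encode_value("this week's notes"))  # this%20week%27s%20notes
```

Encode each value separately rather than the whole link, so the `?`, `&`, and `=` separators stay intact.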

---

## Start a new chat

```
claude://claude.ai/new
claude://claude.ai/new?q=Summarize%20this%20week%27s%20release%20notes
```

Opens a new chat in Claude Desktop. If you include `q`, the prompt field is prefilled with that text so you can review and send it.

| **Parameter** | **Required** | **Description**                      |
| ------------- | ------------ | ------------------------------------ |
| `q`           | No           | Text to prefill in the prompt field. |
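
If you generate web pages, you might build the link and wrap it in an HTML anchor. This is a sketch: `new_chat_link`, `html_anchor`, and the "Ask Claude" label are hypothetical names chosen for illustration.

```python
from html import escape
from typing import Optional
from urllib.parse import quote, urlencode


def new_chat_link(prompt: Optional[str] = None) -> str:
    """Hypothetical helper: link to a new chat, optionally prefilled."""
    base = "claude://claude.ai/new"
    if not prompt:
        return base  # q is optional
    # quote_via=quote encodes spaces as %20 instead of urlencode's default "+".
    query = urlencode({"q": prompt}, quote_via=quote)
    return f"{base}?{query}"


def html_anchor(url: str, label: str) -> str:
    """Hypothetical helper: HTML-escape the URL and label for an <a> tag."""
    return f'<a href="{escape(url)}">{escape(label)}</a>'


link = new_chat_link("Summarize this week's release notes")
print(html_anchor(link, "Ask Claude"))  # hypothetical label
```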

---

## Open an existing chat or project

```
claude://claude.ai/chat/{conversation-id}
claude://claude.ai/project/{project-id}
```

Opens a specific chat or project by its ID. The ID is the UUID at the end of the chat or project URL in Claude. If the ID is missing or invalid, Claude opens your recent chats (for a chat link) or your projects list (for a project link) instead.
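
One way to get a deep link is to convert a URL you copied from Claude. The sketch below assumes that URL's path looks like `/chat/{id}` or `/project/{id}`. The `to_deep_link` helper and the sample UUID are hypothetical.

```python
from urllib.parse import urlsplit
from uuid import UUID


def to_deep_link(web_url: str) -> str:
    """Hypothetical helper: turn a chat or project URL into a deep link."""
    # Assumption: the path is exactly /chat/{id} or /project/{id}.
    parts = urlsplit(web_url).path.strip("/").split("/")
    if len(parts) != 2 or parts[0] not in ("chat", "project"):
        raise ValueError(f"Not a chat or project URL: {web_url}")
    kind, raw_id = parts
    # UUID() raises ValueError if the ID is malformed.
    return f"claude://claude.ai/{kind}/{UUID(raw_id)}"


# Hypothetical ID, for illustration only.
sample = "https://claude.ai/chat/123e4567-e89b-12d3-a456-426614174000"
print(to_deep_link(sample))
```

Checking the UUID up front lets your tool report a bad ID instead of sending the user to a list view.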

---

## Start a Claude Code session

```
claude://code/new
claude://code/new?q=Fix%20the%20failing%20test&folder=%2FUsers%2Fme%2Frepo
```

Opens Claude Code in Claude Desktop. If you include `q`, the composer is prefilled with that text. Use this for "Open in Claude Code" buttons in your own tools.

| **Parameter** | **Required** | **Description**                                                                                                                                              |
| ------------- | ------------ | ------------------------------------------------------------------------------------------------------------------------------------------------------------ |
| `q`           | No           | Text to prefill in the composer. `prompt` is accepted as an alias.                                                                                           |
| `folder`      | No           | Absolute path to use as the working directory. Claude Desktop asks you to confirm the folder before it's used. Only the first `folder` value applies today.  |
| `file`        | No           | Absolute path to a file to attach. The parameter is accepted, but attaching a file isn't currently supported.                                                |

**Note:** Any folder supplied through a link is treated as untrusted. Claude Desktop always shows a confirmation dialog before adopting it as the working directory, even if you've trusted that folder before.
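
A minimal sketch of building the link behind an "Open in Claude Code" button might look like this. The `code_session_link` helper is hypothetical, and rejecting relative paths early is this example's own choice. It takes a single folder because only the first one is applied.

```python
from pathlib import PurePosixPath, PureWindowsPath
from typing import Optional
from urllib.parse import quote, urlencode


def code_session_link(prompt: Optional[str] = None,
                      folder: Optional[str] = None) -> str:
    """Hypothetical helper: link to a new Claude Code session."""
    params = {}
    if prompt:
        params["q"] = prompt
    if folder:
        # Accept POSIX or Windows absolute paths, whichever OS builds the link.
        if not (PurePosixPath(folder).is_absolute()
                or PureWindowsPath(folder).is_absolute()):
            raise ValueError(f"folder must be an absolute path: {folder}")
        params["folder"] = folder
    base = "claude://code/new"
    if not params:
        return base
    return f"{base}?{urlencode(params, quote_via=quote)}"


print(code_session_link("Fix the failing test", "/Users/me/repo"))
# claude://code/new?q=Fix%20the%20failing%20test&folder=%2FUsers%2Fme%2Frepo
```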

---

## Start a Claude Cowork session

```
claude://cowork/new
claude://cowork/new?q=Draft%20the%20Q2%20update&folder=%2FUsers%2Fme%2Fdocs&file=%2FUsers%2Fme%2Fdocs%2Fnotes.md
```

Opens a new Cowork session. If you include `q`, the composer is prefilled with that text. Use this for "Open in Claude Cowork" buttons in your own tools.

| **Parameter** | **Required** | **Description**                                                                                                                                     |
| ------------- | ------------ | --------------------------------------------------------------------------------------------------------------------------------------------------- |
| `q`           | No           | Text to prefill in the composer.                                                                                                                    |
| `folder`      | No           | Absolute path to a folder to attach. Repeat the parameter to attach more than one. Claude Desktop asks you to confirm each folder before it's used. |
| `file`        | No           | Absolute path to a file to attach. Repeat the parameter to attach more than one.                                                                    |

**Note:** Any folder supplied through a link is treated as untrusted. Claude Desktop always shows a confirmation dialog before adopting it as the working directory, even if you've trusted that folder before.
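
Because `folder` and `file` can repeat, it helps to build the query from a list of pairs rather than a dictionary, which holds only one value per key. This sketch uses a hypothetical `cowork_link` helper, and the `/Users/me/data` path is made up for illustration.

```python
from typing import Iterable, Optional
from urllib.parse import quote, urlencode


def cowork_link(prompt: Optional[str] = None,
                folders: Iterable[str] = (),
                files: Iterable[str] = ()) -> str:
    """Hypothetical helper: link to a new Cowork session."""
    pairs = []
    if prompt:
        pairs.append(("q", prompt))
    # One key=value pair per item produces the repeated parameters.
    pairs.extend(("folder", path) for path in folders)
    pairs.extend(("file", path) for path in files)
    base = "claude://cowork/new"
    if not pairs:
        return base
    return f"{base}?{urlencode(pairs, quote_via=quote)}"


# /Users/me/data is a hypothetical second folder.
print(cowork_link(folders=["/Users/me/docs", "/Users/me/data"]))
# claude://cowork/new?folder=%2FUsers%2Fme%2Fdocs&folder=%2FUsers%2Fme%2Fdata
```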

---

## Test a deep link

### On macOS

Open Terminal and run:

```
open "claude://claude.ai/new?q=Hello"
```

### On Windows

Open Command Prompt and run:

```
start "" "claude://claude.ai/new?q=Hello"
```

### On Linux

Open a terminal and run:

```
xdg-open "claude://claude.ai/new?q=Hello"
```
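
To open links from a script on any of the three platforms, you could combine these steps as sketched below. The `launcher_command` and `open_link` helpers are hypothetical. On Windows, the sketch swaps `start` for Python's `os.startfile`, and it assumes `xdg-open` is installed on Linux.

```python
import os
import subprocess
import sys
from typing import List, Optional


def launcher_command(platform: str, url: str) -> Optional[List[str]]:
    """Hypothetical helper: return the command to run, or None on Windows."""
    if platform == "win32":
        return None
    if platform == "darwin":
        return ["open", url]
    # Assumption: any other platform is Linux with xdg-open available.
    return ["xdg-open", url]


def open_link(url: str) -> None:
    """Hypothetical helper: hand the URL to the operating system."""
    command = launcher_command(sys.platform, url)
    if command is None:
        os.startfile(url)  # Windows only; used here instead of "start"
    else:
        # A list of arguments avoids shell handling of "&" and "?".
        subprocess.run(command, check=True)
```

Calling `open_link("claude://claude.ai/new?q=Hello")` should then behave like the command for your platform.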