Use analytics chat to ask Claude about usage

Analytics chat lets you ask Claude questions about your organization’s usage in plain language. Instead of clicking through dashboard tabs or exporting data, type a question. Claude runs the right query against your organization’s data and responds with a chart and a short summary of what it found.

Analytics chat is available on the Enterprise plan. Access requires the same permissions as the rest of the analytics dashboard.

Access analytics chat

If you can already see the “All activity” view under Analytics, you have access to analytics chat.

  1. Sign in to your Claude account.

  2. Click your name in the lower-left corner and select “Analytics.”

  3. Click the “Analytics Chat” tab.


How it works

Type a question, or select one of the suggested prompts below the input box. Claude matches your question to the closest supported query, runs it against your organization’s pre-aggregated usage data, and returns:

  • A chart, table, or stat card rendered directly in the conversation, which you can expand, drill into, and export.

  • A brief written summary calling out the key trend or numbers.

You can follow up in the same conversation. Claude keeps context, so you can refine a result ("what about just last week?"), drill in ("break that down by product"), or pivot to a related metric without starting over.


What you can ask

Analytics chat answers questions in the following areas.

Active users and adoption

  • "Show me daily, weekly, and monthly active users"

  • "How did our key metrics change week over week?"

  • "Is our stickiness going up or down?"

Spend

  • "Show me daily spend for the last 30 days"

  • "Break down spend by model"

  • "Compare spend on Claude vs Claude Code"

  • "What's our cost per active user?"

  • "What will we spend this month at the current rate?"

Seats and users

  • "What's our seat utilization rate?"

  • "Which seats haven't been used in 30 days?"

  • "Who are our top spenders?"

  • "Who are our least active users?"

  • "How many pending invites do we have?"

Groups and teams

  • "Which teams doubled their Claude usage this month?"

  • "Where are we getting the most value per seat?"

  • "Show me spend by group"

Claude Code and Claude Cowork

  • "Show me Claude Code adoption"

  • "What percentage of our users are using Claude Code?"

  • "Show me Cowork adoption"

  • "Which connectors are Cowork users using?"

Connectors and skills

  • "Which connectors are being used?"

  • "Which skills are being used most?"

By default, results cover the last 30 days, but you can specify a different range in your question. For example: "show me daily spend since January 1."


Review the results

The chart is the answer

The chart renders inline, and Claude’s summary below it calls out the direction and magnitude of change (for example, "spend dropped roughly 40% starting March 12"). Claude won’t judge whether a number is good or bad for your organization, but you can ask it to compare against a prior period.
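
As a rough guide to reading a figure like that, assume it is an ordinary percentage change from a prior value to a current value. The symbols and the daily spend amounts (500 before, 300 after) are hypothetical:

```latex
% Assumption: ordinary percentage change; 500 and 300 are made-up values.
\text{change} = \frac{x_{\text{current}} - x_{\text{prior}}}{x_{\text{prior}}} \times 100\%
              = \frac{300 - 500}{500} \times 100\% = -40\%
```

The sign gives the direction and the size gives the magnitude.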

Data is refreshed daily

Analytics chat reads from tables that are typically updated within one to two days, so results aren’t real-time. The date shown on each result reflects the most recent data available.

User-level results are capped

Queries that list individual users (top spenders, inactive seats, least active users) return up to 20 users at a time.
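
The cap matters if you add up a user list yourself. This minimal sketch, with a hypothetical helper and made-up spend values, shows how a top-spenders list limited to 20 users can sum to less than the organization’s total.

```python
import heapq

USER_CAP = 20  # maximum users returned at a time


def top_spenders(spend_by_user, cap=USER_CAP):
    """Hypothetical helper: up to `cap` (user, spend) pairs, highest first."""
    return heapq.nlargest(cap, spend_by_user.items(), key=lambda item: item[1])


# Made-up data: 25 users spending 10, 20, ..., 250.
spend_by_user = {f"user-{i}": i * 10 for i in range(1, 26)}
listed = top_spenders(spend_by_user)

listed_total = sum(spend for _, spend in listed)
org_total = sum(spend_by_user.values())
print(len(listed), listed_total, org_total)  # 20 3100 3250
```

For an organization-wide figure, ask for total spend directly rather than summing a capped list.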


Export and share results

When Claude returns a chart, hover over it and click to download it. You can share the exported file with stakeholders who don't have access to the analytics dashboard.


Limitations

  • Analytics questions only. Analytics chat is scoped to your organization’s usage data. If you ask an unrelated question, Claude will suggest starting a regular conversation instead. Web search, file uploads, and connectors aren't available here.

  • Your organization only. Results are always scoped to the organization you’re signed in to. Cross-organization comparisons aren’t available.


Tips

  • Start with a suggested prompt. The chips below the input show common starting points. Selecting one is the fastest way to see what's available, and you can refine from there.

  • Ask follow-ups instead of starting over. After any chart, a prompt such as "now compare that to last month" or "show me just Claude Code" refines the result in place.

  • Be specific about dates. "Last 30 days" is the default; say "for March" or "year to date" to change the window.


Troubleshooting

A query times out or shows raw data instead of a chart

Queries can take up to two minutes for large organizations. If a query repeatedly fails, try a shorter date range, or contact Support and include a screenshot of the result.

Data looks out of date

Check the date shown on the result. The underlying data typically lags by one to two days. If it’s more than two days behind, contact Support.
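
That check can be sketched as a simple date comparison, assuming the lag is counted in whole calendar days. The function name and dates are hypothetical.

```python
from datetime import date

EXPECTED_LAG_DAYS = 2  # upper end of the typical one-to-two-day lag


def should_contact_support(result_date, today):
    """Assumption: lag is measured in whole calendar days."""
    return (today - result_date).days > EXPECTED_LAG_DAYS


today = date(2025, 3, 14)  # made-up date
print(should_contact_support(date(2025, 3, 12), today))  # False (2 days behind)
print(should_contact_support(date(2025, 3, 11), today))  # True (3 days behind)
```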

The Analytics Chat tab is missing

Confirm your organization is on the Enterprise plan and that your account has access to the analytics dashboard. If you’re an admin and still don’t see it, contact your Anthropic account team.
