How Claude suggests connected apps

When you connect an app like Spotify or Instacart to Claude, you don’t have to ask for it by name every time. Claude can bring up a connected app on its own when it fits what you’re doing. This article covers when that happens, how Claude picks between apps, and how you stay in control.

Connected apps are available on Claude, Claude Desktop, and Claude for iOS/Android. Installing an app on mobile is currently in beta.


When Claude suggests an app

Claude pays attention to what you’re asking about in the conversation. When a connected app fits that request, Claude suggests it in the thread, even if you haven’t named it.

For example, if you’ve connected AllTrails and ask about a weekend hike, Claude can pull up trails nearby. If you’ve connected Instacart and ask for help putting together a dinner, Claude can start building a cart.

Through memory, Claude also uses context you’ve shared in earlier conversations to make its suggestions more relevant. If you’ve told Claude you have a dog, a trail search can filter for dog-friendly options by default.

Stay in control

Before Claude books, buys, or reserves something on your behalf, it checks with you first. For connected apps with a booking or purchase flow, you confirm the details before anything is finalized. Claude doesn’t transact on its own.
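If it helps to see that rule as logic, here is a minimal sketch of a confirmation step. It illustrates the behavior described here and is not how Claude is actually built; PendingAction, finalize, confirm, and submit are all hypothetical names.

```python
from dataclasses import dataclass
from typing import Callable, List


# All names here are hypothetical; this models the rule, not Claude's internals.
@dataclass(frozen=True)
class PendingAction:
    app: str      # the connected app that would handle the transaction
    details: str  # what you review before confirming


def finalize(
    action: PendingAction,
    confirm: Callable[[PendingAction], bool],
    submit: Callable[[PendingAction], None],
) -> bool:
    """Submit the action only if the user confirms it; return whether it went through."""
    if not confirm(action):
        return False  # declined: nothing is sent to the app
    submit(action)
    return True


submitted: List[PendingAction] = []
cart = PendingAction("Instacart", "dinner ingredients")

declined = finalize(cart, confirm=lambda a: False, submit=submitted.append)
print(declined, len(submitted))  # False 0

approved = finalize(cart, confirm=lambda a: True, submit=submitted.append)
print(approved, len(submitted))  # True 1
```

In this sketch, the only path to submit runs through your confirmation, so declining leaves nothing booked or bought.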

Connecting an app lets Claude access that app on your behalf. Your data from the app isn’t used to train Claude’s models, and the app can’t see your other conversations. You can disconnect it at any time.

When more than one app could help

Sometimes more than one of your connected apps can handle what you’re asking for. If you have both Booking.com and TripAdvisor connected and ask for help planning a trip, Claude shows both and lets you pick. Claude doesn’t silently default to one over the other; you choose which app to use, and Claude proceeds from there.
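The choice can be sketched as a small decision rule. This is a simplified illustration, assuming each app is tagged with topic keywords; the tags, pick_app, and ask_user are hypothetical, and keyword matching only stands in for however Claude actually judges relevance.

```python
from typing import Callable, Dict, List, Optional, Set


# Hypothetical model: topic tags stand in for Claude's real relevance judgment.
def pick_app(
    topic: str,
    connected: Dict[str, Set[str]],
    ask_user: Callable[[List[str]], str],
) -> Optional[str]:
    """Return the app to suggest, asking the user when several apps match."""
    matches = [name for name, topics in connected.items() if topic in topics]
    if not matches:
        return None            # no connected app fits the request
    if len(matches) == 1:
        return matches[0]      # a single match can be suggested directly
    return ask_user(matches)   # several matches: the user decides


# Assumed tags, for illustration only.
apps = {
    "AllTrails": {"hiking"},
    "Booking.com": {"travel"},
    "TripAdvisor": {"travel"},
}

# The lambda simulates a user who picks the last option shown.
print(pick_app("hiking", apps, ask_user=lambda opts: opts[-1]))  # AllTrails
print(pick_app("travel", apps, ask_user=lambda opts: opts[-1]))  # TripAdvisor
```

The branch that matters is the last one: when several apps match, the sketch hands the full list to you instead of picking one itself.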

No paid placements

Claude doesn’t take payment to recommend any connected app. There are no sponsored rankings, no paid placements, and no advertising. When Claude brings up an app, it’s because the app matches what you’re asking for.

When more than one app could help, the order you see them in reflects what’s likely useful to you, not partnership arrangements.


Turn off suggestions or disconnect an app

You control which of your connected apps Claude can bring into a conversation.

Disable an app for one conversation: Click the “+” in the lower left of the chat, hover over Connectors, and toggle the app off. Claude won’t use it for that conversation.

Disconnect an app entirely: Go to Customize > Connectors, find the app, and disconnect it. Claude stops accessing it immediately.
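The two options differ in scope. The sketch below models that difference, assuming one account-wide set of connected apps and a separate set of disabled apps per conversation. ConnectorSettings, its methods, and the conversation names are hypothetical and are not a Claude API.

```python
from collections import defaultdict
from typing import DefaultDict, Iterable, Set


# Hypothetical model of the two controls; not a real Claude API.
class ConnectorSettings:
    def __init__(self, connected: Iterable[str]) -> None:
        self.connected: Set[str] = set(connected)
        # conversation name -> apps toggled off in that conversation
        self.disabled: DefaultDict[str, Set[str]] = defaultdict(set)

    def disable_for(self, conversation: str, app: str) -> None:
        """Turn an app off for one conversation only."""
        self.disabled[conversation].add(app)

    def disconnect(self, app: str) -> None:
        """Remove an app everywhere."""
        self.connected.discard(app)

    def usable(self, conversation: str) -> Set[str]:
        """Apps that are connected and not toggled off in this conversation."""
        return self.connected - self.disabled.get(conversation, set())


settings = ConnectorSettings(["Spotify", "Instacart"])

settings.disable_for("chat-a", "Spotify")
print(sorted(settings.usable("chat-a")))  # ['Instacart']
print(sorted(settings.usable("chat-b")))  # ['Instacart', 'Spotify']

settings.disconnect("Spotify")
print(sorted(settings.usable("chat-b")))  # ['Instacart']
```

Toggling an app off affects only the conversation you’re in, while disconnecting it removes it from every conversation.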

For more on managing connected apps, see Use connectors to extend Claude’s capabilities.
