Claude Enterprise consumption guide

Claude Enterprise gives your organization access to powerful AI across chat, Claude Code, Claude Cowork, Claude Design, and Claude in the tools your teams already use, including Microsoft 365, Chrome, and Slack. With that access comes the responsibility of managing consumption effectively—ensuring your team gets maximum value while keeping usage predictable and within budget.

This guide walks Enterprise admins through the key levers available to control and optimize token consumption: setting spend caps, configuring role-based access controls, educating users, choosing the right model and effort level for the right task, and measuring what your spend produces.


Why consumption management matters

Claude Enterprise is priced on a per-seat, usage-based model. Your org's consumption pool is shared across all users, and some surfaces—particularly Claude Code and Cowork—consume tokens at a significantly higher rate than standard chat.

Admins who proactively configure spend limits and educate users can reduce waste and ensure that high-value use cases get the capacity they need.


Understanding token intensity across surfaces

| Surface | Token intensity and what drives it |
| --- | --- |
| Core Chat | Lower intensity. Standard back-and-forth conversation, summarization, drafting, and Q&A. Token usage scales with message length and conversation history. |
| Claude Code | Higher intensity. Each coding session includes system prompts, file context, tool calls, and multi-turn reasoning, so it uses more tokens per session than chat. |
| Claude Cowork | Higher intensity. Agentic workflows, multi-step task execution, and Skills generate significant intermediate token usage that may not be visible to end users. |

Other surfaces also draw on your organization's usage and appear as separate products in Analytics, the spend export, and the Analytics API:

  • Claude for M365 (Excel, PowerPoint, Word, Outlook add-ins) is subject to the same org, group, and per-user spend limits and model restrictions.

  • Claude Design (beta) bills from your organization's consumption at standard API rates, and org, group, and per-user limits apply.

  • Claude in Chrome runs its side panel as a Claude Cowork session, so multi-step browsing tasks consume like other Cowork agentic work (manage under Organization settings > Cowork).

  • Claude Tag (Claude in Slack, beta) bills channel work to the organization's usage balance rather than to individual seats, so per-user and group limits don't cap it. Set the Claude Tag spend limit (and optional per-channel limits) at claude.ai/admin-settings/usage/claude-tag. DMs with Claude Tag bill to the sender's own seat.

Admin tip: Set expectations with your team

Users running Claude Code or Cowork workflows may not realize how token-intensive their sessions are. A single Cowork task or Claude Code debug session can consume many more tokens than chat. Include this context in any user onboarding you send.
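To give users a feel for why multi-step sessions cost more, here is a minimal sketch, assuming every step re-reads the full context accumulated so far. It ignores output tokens, caching, and context compaction. The function name and all token counts are hypothetical placeholders, not measured figures.

```python
def session_input_tokens(base_context: int, added_per_step: int, steps: int) -> int:
    """Total input tokens, assuming each step re-reads the whole context so far."""
    context = base_context
    total = 0
    for _ in range(steps):
        context += added_per_step  # new message, file, or tool result
        total += context           # assumption: the full context is processed again
    return total


# Hypothetical numbers for illustration only.
chat = session_input_tokens(base_context=500, added_per_step=400, steps=5)
agentic = session_input_tokens(base_context=5_000, added_per_step=1_000, steps=20)
print(chat)     # 8500
print(agentic)  # 310000
```

Under this assumption, total input grows roughly with the square of the number of steps, which is why one long debug session can outweigh many short chats.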


Role-based access controls

Role-based access controls (RBAC) let you group users and manage their access to Claude surfaces and consumption budgets as a unit rather than one user at a time. This is the most scalable way to govern usage in larger organizations.

How to structure groups

Think about groups in terms of job function and use case, not organizational hierarchy. A few principles:

  • Create groups that map to distinct usage patterns, not org chart boxes. "Engineering" and "Sales" are more useful than "North America" and "EMEA" for consumption management. Functional groups also make smart reports more useful, since reports scoped to a team produce findings specific enough to act on.

  • Limit group proliferation. More than 8–10 groups becomes hard to manage. Start with 4–6 and split only if usage patterns clearly diverge.

  • Use groups to gate access to high-intensity surfaces. For example: only members of the "Engineering" group can access Claude Code; other users see Chat and Cowork only. Access is granted by the custom roles you assign to each group, and it only takes effect for members whose organization role is set to Custom. Members left on the built-in User role keep everything enabled org-wide. Groups can be created manually or synced from your identity provider. See Set up role-based permissions on Enterprise plans.

  • Assign group-level spend caps as a starting point, then override at the user level for outliers (e.g., a non-technical PM who needs Claude Code for a specific project).
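The surface-gating rule in this list can be sketched as a small lookup. It shows why a member left on the built-in User role bypasses your group restrictions. The surface names, the grant table, and the function are hypothetical, and combining grants from several groups additively is an assumption. Only the User and Custom roles are modeled.

```python
# Hypothetical surface names and group grants, for illustration only.
ORG_ENABLED = {"chat", "cowork", "claude_code"}
GROUP_GRANTS = {
    "Engineering": {"chat", "cowork", "claude_code"},
    "Sales": {"chat", "cowork"},
}


def surfaces_for(org_role: str, groups: list[str]) -> set[str]:
    """Surfaces a member can use, modeling only the User and Custom roles."""
    if org_role != "Custom":
        # Built-in User role: keeps everything enabled org-wide.
        return set(ORG_ENABLED)
    granted: set[str] = set()
    for group in groups:
        granted |= GROUP_GRANTS.get(group, set())  # assumption: grants add up
    return granted & ORG_ENABLED


print(sorted(surfaces_for("Custom", ["Sales"])))  # ['chat', 'cowork']
print(sorted(surfaces_for("User", ["Sales"])))    # ['chat', 'claude_code', 'cowork']
```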

Group spend management

Once groups are configured:

  • Review group consumption weekly during initial rollout, monthly thereafter.

  • When a group consistently approaches its limit (see Time at limit on the Usage page), investigate before automatically raising it. A smart report scoped to that group shows what the spend is producing, or you can send that group a short survey to ask directly. The right response might be a lower effort cap or clearer model guidance. If the report shows high-value work, raise the limit, because members at their limit are often your top adopters.

  • Consider assigning a "group owner" in each department who is responsible for reviewing usage and fielding questions from their team. This distributes the admin burden and puts someone with business context in the loop. You don't need to make these people Owners or Admins: create a custom role that grants the Analytics (Can view) admin permission, optionally add Billing (Can view) so they can see the Usage page, and assign the role to a small "usage reviewers" group. Admin permissions only apply to members whose role is set to Custom, and Analytics view access is organization-wide rather than limited to their group.

  • To give a group owner a view of just their team, you can let them run smart reports scoped to their groups. See Let team members run smart reports for specific groups.

Governance tip: Surface access as a first gate

Before worrying about token-level limits, make sure the right people have access to the right surfaces. Giving everyone Claude Code and Cowork access on day one is the fastest way to generate unexpected consumption. Roll out higher-intensity surfaces in waves, starting with the teams most likely to use them productively.


Set spend limits

Spend limits are your primary tool for controlling consumption. Claude Enterprise lets admins set limits at three levels: the organization level, the group level (with RBAC), and the individual user level. You can also add optional pooled budgets that give a group one shared monthly amount. We recommend starting with RBAC group-level limits and per-user limits, which give you precise, targeted control without the risk of cutting off your entire org if a limit is hit.

Org-level spend limits

The org-level limit is available as a hard ceiling across all users and surfaces, but use it carefully: hitting it affects everyone simultaneously, which can be disruptive. Most admins find that managing consumption at the group and user level gives them better outcomes with less operational risk.

Group spend limits

Group spend limits let you assign a per-user monthly spend limit to an entire group, so every member of that group inherits the same limit without setting it individually. This is the most scalable way to manage consumption in mid-to-large orgs, and it's where admins should start.

Note the following precedence rules:

  • Individual limits always override group limits, regardless of which is higher.

  • If a user belongs to multiple groups with different limits, the Multi-group spend limit setting under Spending defaults controls whether the higher or lower limit applies. The seat-type default limit is included in this comparison.

  • Org-wide limits remain the hard ceiling.

  • No limit anywhere = no limit. If a member has no individual limit and none of their groups have a limit, their spend isn't capped.
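These precedence rules can be sketched in a few lines, which may help you predict a member's limit before you change a setting. The function names and dollar amounts are hypothetical. The seat-type default joins the comparison when a member belongs to multiple groups with different limits.

```python
import math
from typing import Optional

UNLIMITED = math.inf  # stands in for the "Unlimited" option


def effective_member_limit(
    individual: Optional[float],
    group_limits: list[float],
    seat_default: Optional[float],
    multi_group: str,  # Multi-group spend limit setting: "higher" or "lower"
) -> float:
    if individual is not None:
        return individual  # always wins, even when it is lower than a group limit
    if not group_limits:
        return UNLIMITED  # no individual or group limit means no limit
    if len(set(group_limits)) == 1:
        return group_limits[0]  # members inherit their group's limit
    candidates = list(group_limits)
    if seat_default is not None:
        candidates.append(seat_default)  # included in the multi-group comparison
    return max(candidates) if multi_group == "higher" else min(candidates)


def can_spend(member_spent: float, member_limit: float,
              org_spent: float, org_limit: float = UNLIMITED) -> bool:
    # The org limit is a shared ceiling, so it is checked against total org spend.
    return member_spent < member_limit and org_spent < org_limit


# Hypothetical dollar amounts.
print(effective_member_limit(50, [200, 500], 100, "higher"))   # 50
print(effective_member_limit(None, [200, 500], 100, "lower"))  # 100
print(effective_member_limit(None, [], None, "higher"))        # inf
```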

How to configure: Organization settings > Usage > Spend limits > By group/tier. Set each limit to either a specific dollar amount or "Unlimited."

Pooled group budgets

A group spend cap gives each member the same individual limit. A pooled budget gives the whole group one shared monthly amount that every member draws from. Use it when a team has a fixed budget but uneven usage across members.

Every request counts against both the member's own monthly limit and the group's pool. The member stops when their own limit runs out, or when every pooled budget they can use is used up. Usage can go slightly over a limit before it pauses. Set the per-member limit as a guardrail, not an equal share of the pool. When the pool runs out, usage pauses for group members with no other pooled budget left until an admin raises the pool or it resets the next month. Billing admins get email alerts at 50%, 75%, 95%, and 100% of the pool.

If a member belongs to more than one pooled group, the largest pool is used first. You can set a custom order under Pooled budget priority.
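A minimal sketch of how a request might draw on a member limit and on pools, based on the behavior described here. The classes, pool names, and amounts are hypothetical. It covers a member who belongs to at least one pooled group, and it takes the pool order as input.

```python
from dataclasses import dataclass, field
from typing import Optional


@dataclass
class Pool:
    name: str
    amount: float  # monthly pooled budget
    spent: float = 0.0


@dataclass
class Member:
    limit: Optional[float]  # the member monthly limit is optional
    pools: list[Pool] = field(default_factory=list)
    spent: float = 0.0


def charge(member: Member, cost: float,
           priority: list[str]) -> Optional[str]:
    """Return the name of the pool charged, or None if the member is paused."""
    if member.limit is not None and member.spent >= member.limit:
        return None
    # Largest pool first, or a custom order as under Pooled budget priority
    order = sorted(member.pools, key=lambda p: priority.index(p.name))
    pool = next((p for p in order if p.spent < p.amount), None)
    if pool is None:
        return None  # every usable pool is used up
    # Every request counts against both the member's own limit and the pool.
    member.spent += cost
    pool.spent += cost
    return pool.name


# Hypothetical pools and request costs.
member = Member(limit=200, pools=[Pool("lab", 50), Pool("eng", 100)])
results = [charge(member, 50, ["eng", "lab"]) for _ in range(4)]
print(results)  # ['eng', 'eng', 'lab', None]
```

The fourth request is blocked even though the member has spent only 150 of their 200 limit, because both pools are used up.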

How to configure: Organization settings > Usage > Spend limits > By group/tier. Open the group's menu, select "Edit limit," and set a Monthly pooled budget. A Member monthly limit is optional. If the group doesn't have a spend limit yet, click the add button on the same tab and set the pooled budget when you add the group. Owners, Primary Owners, the Billing role, and custom roles with Billing (Can manage) can set pools. The Billing permission applies to the whole org, so anyone who can edit one group's pool can edit every group's pool. Pools aren't available through the Admin API yet. See Manage pooled group budgets on Enterprise plans.

User-level spend caps

User-level caps let you set consumption limits for individual accounts. These are essential for organizations where usage varies significantly across roles—a developer using Claude Code daily has very different needs than a marketer using chat for copywriting.

Best practices for user-level caps:

  • Define consumption tiers based on role type before rollout. A tiered structure—e.g., light, standard, power—makes it easier to assign and adjust caps consistently.

  • Start conservatively. It's easier to raise a cap when a user asks than to address an overage after the fact.

  • Give power users (engineers, data scientists, researchers) higher or uncapped individual limits, but offset this by ensuring they use the right Claude model for the right task.

  • Check Time at limit on the Usage page monthly to see how often members are reaching their limits. Also watch for users consuming very little, who may not be activated yet.


Model selection guidance

One of the most impactful things an admin can do is set clear guidance for users on which model to use for which tasks. Model choice has a direct and significant impact on spend.

Effort level is a second consumption lever. Users can choose how much thinking Claude applies to each response, and higher effort levels consume more tokens than lower ones. Encourage users to reserve Max effort for only the most demanding tasks and to use lower effort for routine tasks.

The right model for the right task

| Model | Best for | Token intensity | Recommended use |
| --- | --- | --- | --- |
| Claude Fable | The hardest, open-ended work: deep research, complex analysis, and long-running agentic work | Very High | Our most advanced generally available model, for your hardest and highest-value work. |
| Claude Opus | Complex reasoning, research, writing, analysis, coding, and multi-step tasks | High | A strong default for most roles, and for complex, multi-step work. |
| Claude Sonnet | Everyday tasks, writing, analysis, Q&A | Moderate | A fast option for lighter everyday tasks, or a default for groups doing high-volume, simpler work. |
| Claude Haiku | Simple lookups, summaries, fast responses | Low | High-volume, lightweight automation tasks. |

Set your organization's default model

Beyond guiding users toward the right model, you can set the model that new conversations start with for everyone in your org. This is one of the most direct consumption levers available—the default shapes what the majority of users run day to day.

You have two options:

  • Anthropic recommended — automatically updates as new models ship, so your org always starts on our current recommended model for each product with no manual upkeep. Today, that's Sonnet in chat and the unified Claude experience, and Opus in Claude Code and Claude Cowork.

  • Choose your own — sets a specific model as the org default and holds it there until you change it. Use this when you want to standardize on a known model for consumption predictability (for example, defaulting to Opus and giving Fable to the roles that do the hardest work).

This setting applies to new conversations in chat, Claude Cowork, the unified Claude experience, Claude Code (CLI 2.1.199 or later), and Claude for Microsoft 365. If the selected model isn't available in a product, Anthropic's recommended default is used. If you also pin a model for Claude Code through managed settings, that setting takes precedence for the CLI and IDE. See Set a default model for your organization.

Sticky defaults: always start with the default model and effort level. By default, the model picker is sticky: new conversations start on whatever model a member last used. To change that, turn on "Always start with the default model and effort level" in Organization settings > Models. Every new conversation then starts on the org's default model and default effort level. Members can still change both within a conversation.

Sticky defaults upgrade automatically. When a launch changes the default model, the sticky model moves to the new default, so no one is left on an older model. Roles that set their own default model have the same switch in the role editor. It works in chat, Claude Cowork, Claude Code, Claude for Microsoft 365, Claude Design, and Claude Science. See Set a default model for your organization.

You can also set defaults by role through Custom Roles. For example, you might make Claude Opus the org default and Claude Fable the default for your research and analysis roles. This builds on the RBAC groups you've already set up (see Role-based access controls above).

How to configure: Organization settings > Models for the org default. For role defaults, go to Organization settings > Roles > select a role > Models tab.
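Several settings in this section influence which model a new conversation opens on. The sketch below is one reading of how they combine, leaving out a Claude Code model pinned through managed settings. The product keys, parameter names, and function are hypothetical.

```python
from typing import Optional

# Anthropic-recommended defaults as described in this guide (hypothetical keys).
RECOMMENDED = {"chat": "Sonnet", "claude_code": "Opus", "cowork": "Opus"}


def starting_model(
    product: str,
    org_default: str,
    available: set[str],
    role_default: Optional[str] = None,
    last_used: Optional[str] = None,
    always_start_default: bool = False,
) -> str:
    if last_used in available and not always_start_default:
        return last_used  # sticky picker
    chosen = role_default or org_default  # a role can set its own default
    # Fall back when the product doesn't offer the selected model.
    return chosen if chosen in available else RECOMMENDED[product]


models = {"Sonnet", "Opus", "Fable"}
print(starting_model("chat", "Opus", models, last_used="Fable"))  # Fable
print(starting_model("chat", "Opus", models, last_used="Fable",
                     always_start_default=True))                  # Opus
```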

Manage model access for your organization

Beyond setting a default, you can restrict which models are available at all—a firmer lever than guidance alone. This works at two levels:

  • Organization level: each model is enabled or disabled for everyone, including Owners and Admins. Disabling a model here removes it from every picker org-wide.

  • Custom role level: for members on Custom roles, each role grants access to a subset of what's enabled at the org level. A role can't grant a model the org has disabled — the org setting is always the ceiling.

If a member belongs to multiple groups with different custom roles, access is additive — they get every model any of their roles grants (as long as it's enabled org-wide).
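In set terms, a member on Custom roles gets the union of their role grants, intersected with what the org has enabled, plus Haiku models, which are always available and can't be disabled. A minimal sketch, where the function name and role grants are hypothetical:

```python
def models_for_member(org_enabled: set[str], role_grants: list[set[str]]) -> set[str]:
    granted = set().union(*role_grants)         # additive across roles
    return (granted & org_enabled) | {"Haiku"}  # the org setting is the ceiling; Haiku is always available


# Hypothetical setup: Fable is disabled org-wide.
org_enabled = {"Opus", "Sonnet", "Haiku"}
research_role = {"Fable", "Opus"}
support_role = {"Sonnet"}
print(sorted(models_for_member(org_enabled, [research_role, support_role])))
# ['Haiku', 'Opus', 'Sonnet']
```

Because access is additive, adding a member to a more restrictive role never removes a model another role already grants.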

Capping effort level by role

Beyond restricting which models a role can use, you can cap the maximum effort level members on that role can select per model. This enforces, model by model, the effort guidance covered above. You can also set an effort cap for the whole organization, which is the highest level any role can allow. If a member has multiple roles, the highest effort cap across those roles wins.

You can also set a default effort level for a role's default model, so new conversations start at the level you choose, either Anthropic's recommended default or a specific level. The default can't be higher than the effort cap for that model. See Set a default model for your organization to learn more.
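The effort rules for a single model can be sketched as taking the highest cap across a member's roles and bounding it by the org cap. The effort levels are low, medium, high, xhigh, and max; the function names are hypothetical. A role with no cap is passed in as "max".

```python
# Ordered lowest to highest.
EFFORT = ["low", "medium", "high", "xhigh", "max"]


def effective_cap(role_caps: list[str], org_cap: str = "max") -> str:
    """Highest effort a member can select for one model."""
    best_role_cap = max(role_caps, key=EFFORT.index, default=org_cap)
    return min(best_role_cap, org_cap, key=EFFORT.index)  # org cap is the ceiling


def is_valid_default(default_effort: str, cap: str) -> bool:
    # A default effort level can't be higher than the cap for that model.
    return EFFORT.index(default_effort) <= EFFORT.index(cap)


print(effective_cap(["low", "high"]))                  # high
print(effective_cap(["low", "max"], org_cap="medium")) # medium
print(is_valid_default("high", "medium"))              # False
```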

Where this applies

Model access and effort restrictions are enforced across most Claude products, including chat (web, desktop, mobile), Claude Cowork, and Claude Code (CLI 2.1.199 or later—earlier versions still show restricted options but requests using them are rejected). Claude in Chrome and Claude Security don't support this yet. For the current list of supported products, see Manage model access for your organization.

How to configure: Organization settings > Roles > select a role > Models tab. Set model access, an optional effort cap per model, an optional role-level default model, default effort level, and the Always start with the default model and effort level switch. To manage configuration across the org, go to Organization settings > Models. More details in Manage model access for your organization.

Admin configuration recommendations

  • If you have high-volume, low-complexity workflows (e.g., summarizing support tickets, generating first-draft emails), evaluate whether Haiku is a better fit—it can significantly reduce consumption for these use cases.

  • Periodically audit which models your users are actually selecting. If usage is far from your defaults, check whether your model guidance is landing.

What to tell your users about model choice

Sonnet is for everyday work. It's fast, highly capable, and designed for well-scoped tasks such as writing, analysis, and Q&A.

Opus is for harder, more complex work, including coding and agentic tasks. Use it when you're working on a genuinely complex multi-step problem, or when quality matters more than speed.

When in doubt, start with your organization's default. The Anthropic recommended default is Sonnet in chat and the unified Claude experience, and Opus in Claude Code and Claude Cowork. You can always switch models mid-conversation if you need more depth.


Using organization instructions to shape user behavior

Organization instructions let admins inject standing guidance into every Claude conversation across your organization—effectively giving Claude a system prompt that reflects your team's norms, best practices, and guardrails. This is a high-leverage tool for shifting user behavior without adding friction, because the guidance shows up in-product at the moment of use rather than in documentation users have to go find.

A few ways you can use organization instructions to manage consumption and usage patterns:

  • Nudge against token-intensive output formats. If you've noticed a particular artifact type proliferating (e.g., HTML dashboards being shared in cross-functional threads where a simpler format would do), you can instruct Claude to confirm with the user before generating one. This adds a lightweight check without removing the capability entirely.

  • Point users to internal resources. Reference your team's wiki, best-practices docs, or usage guidelines directly in the instructions. Claude will surface them when relevant, steering users toward the right internal context instead of rebuilding it each time.

  • Reinforce model selection norms. Remind Claude (and by extension, users) which model is your default and which workflows need a different one. This complements user education without requiring everyone to internalize it up front.


Track usage and spend

Analytics page

The Analytics page in the user menu (claude.ai/analytics) is the fastest way to get a read on your org. It shows weekly active users, seat utilization, top connectors, total spend (MTD/QTD/YTD), spend by model, and a top-10 users-by-spend leaderboard. Product-specific views for chat, Claude Code, Cowork, and Claude Design break down activity for each surface.

Skills analytics and per-skill ROI

Each skill represents a repeatable workflow—prepping a sales call, reviewing a contract—so its cost can be weighed directly against what that workflow is worth. The Skills view in Analytics shows users, cost per use, and total uses for every skill in your org, filterable by group ("what skills is my legal team using?") or product surface.

To run an ROI analysis:

  1. Export the skills table to CSV from the Skills view.

  2. Assign a value per run to each skill—a rough estimate of what the completed task is worth, such as the employee time it replaces (e.g., "prepping a sales call is worth ~$20 to us").

  3. In your spreadsheet, compute (value per run − cost per use) × total uses to get the net value each skill has generated.

The calculation currently happens outside the product, but the CSV export makes it a quick spreadsheet exercise. Even rough estimates tell a compelling story: a call-prep skill costing $0.90 per run against $20 of value returns 20x on every use.
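If you'd rather script it than use a spreadsheet, here is a minimal sketch of the same calculation. The CSV column names, the skill name, and the 100 uses are hypothetical, so match them to your actual export. The $0.90 cost and $20 value come from the call-prep example.

```python
import csv
import io
from decimal import Decimal

# Hypothetical export layout; check the real column headers in your CSV.
SKILLS_CSV = """skill,cost_per_use,total_uses
call-prep,0.90,100
"""
VALUE_PER_RUN = {"call-prep": Decimal("20")}  # your own estimates


def skill_roi(csv_text: str, values: dict[str, Decimal]) -> dict[str, Decimal]:
    """Net value per skill: (value per run - cost per use) * total uses."""
    net = {}
    for row in csv.DictReader(io.StringIO(csv_text)):
        if row["skill"] in values:  # skip skills you haven't valued yet
            margin = values[row["skill"]] - Decimal(row["cost_per_use"])
            net[row["skill"]] = margin * int(row["total_uses"])
    return net


for skill, net_value in skill_roi(SKILLS_CSV, VALUE_PER_RUN).items():
    print(skill, net_value)  # call-prep 1910.00
```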

Spend report CSV export

If you need a one-off detailed breakdown, you can export a per-user, per-model spend report as a CSV from the Analytics page: in the spend section ("How much is Claude costing?") on the Overview tab, click "Export spend report" and choose MTD, last month, last 90 days, or a custom range up to 90 days back.
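Because the export is broken down per user and per model, you can roll it up along either dimension. A minimal sketch, where the column names, the function, and the sample rows are all hypothetical:

```python
import csv
import io
from collections import defaultdict
from decimal import Decimal

# Hypothetical columns and values; adjust to the headers in your export.
SPEND_CSV = """user,model,spend_usd
a@example.com,Opus,120.50
a@example.com,Sonnet,10.00
b@example.com,Sonnet,45.25
"""


def totals_by(csv_text: str, column: str) -> dict[str, Decimal]:
    """Sum spend by the given column, highest first."""
    totals: defaultdict[str, Decimal] = defaultdict(Decimal)
    for row in csv.DictReader(io.StringIO(csv_text)):
        totals[row[column]] += Decimal(row["spend_usd"])
    return dict(sorted(totals.items(), key=lambda kv: kv[1], reverse=True))


for model, spend in totals_by(SPEND_CSV, "model").items():
    print(model, spend)
# Opus 120.50
# Sonnet 55.25
```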

Spend by project (beta)

Eligible organizations can add project tags, such as a WBS code or client-matter number, to see spend by tag in Organization settings > Usage > Spend by project. Project tags only work inside projects, and not every Claude product is covered. Tag names and values are visible to all users in your organization, and amounts may not match your invoice. Learn more about tracking spend by cost code with project tags.

Analytics chat

Analytics chat lets you ask questions about your org's usage in plain language. Type a question—"show me daily spend for the last 30 days," "who are our top spenders," "what's our seat utilization rate"—and Claude returns a chart and a short written summary of what it found. You can follow up to refine, drill in, or pivot without starting over.

Use this when you have a specific question and don't want to navigate the dashboard, or when you're exploring trends and want fast back-and-forth. Results cover the last 30 days by default; specify a different range in your question if you need it. Data refreshes daily.

Analytics API

For programmatic access, use the Claude Enterprise Analytics API. Pull a ranked list of users by tokens used or dollars spent, or look at usage and cost trends over time broken down by product, model, RBAC group, context window, region, or service tier (standard vs. fast). Grouping the cost report by RBAC group gives per-department spend for chargeback without exporting per-user rows. Each request can span at most 31 days, and its start date must fall within the last 365 days and no earlier than January 1, 2026.

Your Primary Owner can create a key with the read:analytics scope under Organization settings > API. Cost and usage data typically lands within about four hours (occasionally up to 24) and can be revised until seven days after the end of the month it belongs to. For final totals, wait until that window closes before you query a month. Engagement endpoints such as users, skills, plugins, and connectors update daily with roughly a one-day lag. Learn more and review the API reference guide.
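A longer report has to be split across several requests, and a month's totals are only final once the revision window closes. The sketch below handles those date rules without calling the API. The function names are hypothetical, and each window is given as its first and last calendar day.

```python
from calendar import monthrange
from datetime import date, timedelta
from typing import Iterator

EARLIEST = date(2026, 1, 1)
MAX_DAYS = 31


def request_windows(start: date, end: date, today: date) -> Iterator[tuple[date, date]]:
    """Split a range into windows of at most 31 days, as (first day, last day)."""
    # Clamp the start to the last 365 days and to January 1, 2026.
    cursor = max(start, today - timedelta(days=365), EARLIEST)
    while cursor <= end:
        stop = min(cursor + timedelta(days=MAX_DAYS - 1), end)
        yield cursor, stop
        cursor = stop + timedelta(days=1)


def month_is_final(year: int, month: int, today: date) -> bool:
    """True once more than seven days have passed since the month ended."""
    last_day = date(year, month, monthrange(year, month)[1])
    return today > last_day + timedelta(days=7)


windows = list(request_windows(date(2026, 1, 1), date(2026, 3, 31), date(2026, 4, 15)))
for first, last in windows:
    print(first, last)
# 2026-01-01 2026-01-31
# 2026-02-01 2026-03-03
# 2026-03-04 2026-03-31
```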

Per-user skills, plugin, and connector usage

The Analytics API also breaks skill, plugin, and connector usage down per user. The skills, plugins, and connectors endpoints each support a group_by[]=user_id parameter, turning the org-wide totals you see in the dashboard into one row per user per skill (or plugin, or connector)—so you can see exactly who is running a given skill, how often, and which team members have actually invoked a plugin you rolled out. You can also group by RBAC group or product surface, or filter down to a single skill, plugin, or connector by name.

This is useful for the same per-skill ROI questions covered above, broken down by individual user instead of exported to a spreadsheet. For example, you can confirm that a plugin rollout actually landed with the team it was distributed to, rather than only checking that it was installed. Learn more in the API reference: skills, plugins, connectors.

Admin API

For organizations managing limits across many groups, the Admin API moves cost-control workflows into scripts: automating increase-request reviews, flagging members near their limits, and surfacing rapidly changing usage at scale. The API reads every member's effective limit and month-to-date spend, and it sets or clears per-user overrides. Group, seat-type, and org-level limits, along with pooled group budgets, are still configured in Organization settings. The Admin API's user-management endpoints (currently in beta for Enterprise organizations) also let you create groups, add or remove members, and read your custom roles programmatically. See User management.
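Flagging members near their limits only needs those two values per member. A minimal sketch of the filtering step, assuming you have already fetched the effective spend limit records; the 90% threshold and the sample data are hypothetical, and the sample records show only the fields used here.

```python
def near_limit(members: list[dict], threshold: float = 0.9) -> list[str]:
    """Members at or above the threshold share of their limit, closest first."""
    flagged = []
    for m in members:
        limit = m["amount"]  # a string; None means uncapped
        if limit is None or float(limit) == 0:
            continue  # skip uncapped (or zero) limits to avoid dividing by them
        share = float(m["period_to_date_spend"]) / float(limit)
        if share >= threshold:
            flagged.append((share, m["actor"]["email_address"]))
    return [user for _, user in sorted(flagged, reverse=True)]


# Hypothetical records.
members = [
    {"actor": {"email_address": "a@example.com"}, "amount": "200", "period_to_date_spend": "190"},
    {"actor": {"email_address": "b@example.com"}, "amount": "200", "period_to_date_spend": "40"},
    {"actor": {"email_address": "c@example.com"}, "amount": None, "period_to_date_spend": "900"},
]
print(near_limit(members))  # ['a@example.com']
```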

The Admin API can also list project tags (beta), add values to a tag's list, and set a project's tags. Learn more about tracking spend by cost code with project tags.

Spend-threshold alerts

Spend-threshold alerts notify admins at 75% and 90% of an org-level spend limit, giving you time to raise the cap before anyone is blocked mid-task. Pooled group budgets send their own alerts to billing admins at 50%, 75%, 95%, and 100% of the pool.
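To see which alerts a jump in spend would trigger, compare spend before and after against each threshold. The percentages come from this section; the function and dollar amounts are hypothetical, and it is an assumption that an alert fires when spend reaches the threshold exactly.

```python
ORG_ALERTS = (75, 90)            # percent of the org-level limit
POOL_ALERTS = (50, 75, 95, 100)  # percent of a pooled budget


def crossed(before: float, after: float, limit: float,
            thresholds: tuple[int, ...]) -> list[int]:
    # Assumption: reaching a threshold exactly counts as crossing it.
    return [t for t in thresholds if before * 100 < limit * t <= after * 100]


# Hypothetical dollar amounts.
print(crossed(7_000, 9_200, 10_000, ORG_ALERTS))  # [75, 90]
print(crossed(400, 600, 1_000, POOL_ALERTS))      # [50]
```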

In-product surveys

The analytics above tell you how much your team uses Claude; surveys tell you what they're doing with it and what's getting in their way. From Analytics > Surveys, admins can send users a short survey that appears in Cowork or chat at a natural break in their work. Pick the audience by group, set a window, and review aggregated results in the console, including response rate, a breakdown by surface and group, and a feed of written answers, with a CSV export per survey. Learn more about creating surveys for your organization.

Time at limit (Usage page)

The Usage page (Organization settings > Usage) opens with a view of how often members are reaching their spend limits. It shows time at limit per active seat this month, for all members and for your power users (the top 10% by spend), plotted against prior months with a forecast. It also calls out which group or limit type accounts for the most time at limit, so you know where to look first.

Use this view as your check on whether limits fit how people work. Rising time at limit means members are getting blocked mid-task. You can adjust limits from the same page: raise a default, or increase the limits of the members who reached them.
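The power-user split matters because an org-wide average can hide a few heavily blocked members. A rough sketch of that effect, using time at limit per active seat; all names and numbers are hypothetical.

```python
import math
from dataclasses import dataclass


@dataclass
class Seat:
    user: str
    spend: float
    time_at_limit: float


def avg_time_at_limit(seats: list[Seat]) -> float:
    return sum(s.time_at_limit for s in seats) / len(seats)


def power_users(seats: list[Seat]) -> list[Seat]:
    """Top 10% by spend."""
    count = max(1, math.ceil(len(seats) / 10))
    return sorted(seats, key=lambda s: s.spend, reverse=True)[:count]


# Hypothetical active seats.
seats = [Seat("a", 900, 6), Seat("b", 300, 2)]
seats += [Seat(f"u{i}", 50, 0) for i in range(8)]
print(avg_time_at_limit(seats))               # 0.8
print(avg_time_at_limit(power_users(seats)))  # 6.0
```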

Smart reports

Analytics shows how much each team spends. Smart reports show what that spend is producing. Scope a report to a team, a date range, and the products you want to include. Claude reviews a sample of transcripts and breaks down spend, at list price, by workstream and output type.

For consumption management, focus on these sections:

  • Cost per session by type of output. See which kinds of work are expensive to produce, and whether that cost matches their value.

  • Most common frictions and Inefficiencies. Rework loops and sessions with no usable output are spend with no return. Repeated friction often points to a connector or setting you can turn on in minutes.

  • Recommendations. See the recurring workflows you can turn into skills. Packaging repeated work as a shared skill gets the whole team a consistent result faster. Once it's rolled out, track its cost and ROI in the Skills view.

  • Most expensive sessions. See where spend concentrates.

Smart reports are designed to help you understand adoption and plan investment, not to evaluate individual performance. For availability, setup, and how to create and share reports, see Get started with smart reports.

Surveys

You can run a short survey inside Claude to learn what people use Claude for, what it's worth to them, and where they're stuck. Then compare their answers with your spend data.

Surveys show up as a card between tasks in Claude Cowork, or after a reply in chat, and never interrupt a running task. You can send one to all members or to specific groups, pick Cowork, chat or both, and set start and end dates. Each user sees a survey only once. Results update while the survey is live: response rate, bar charts for multiple-choice questions, and a feed of written answers you can filter by group. You can also export them to CSV.

For consumption management, surveys are useful for:

  • Checking value behind high spend. When a group is often at its limit, ask what it's using Claude for before you raise or lower the cap.

  • Filling in your ROI numbers. Ask how much time Claude saves on key workflows, and use the answers as your value-per-run estimates in the Skills ROI analysis.

  • Finding friction. Ask where Claude isn't helping. Answers often point to a connector, skill, or model setting to change.

How to configure: Analytics > Surveys > New survey. Primary Owners, Owners, Admins, and custom roles with Analytics view access can create surveys and see results. Responses go to your org's admins, and Anthropic accesses them only as needed to run the service. Don't put regulated data such as PHI in responses. Responses aren't anonymous: the export includes each respondent's email. Surveys aren't available yet for organizations using customer-managed encryption keys (CMEK). See Create surveys for your organization.


End user education

Technology controls will get you most of the way, but user behavior drives the rest. A team that understands how consumption works will make better choices independently—and surface fewer edge cases for you to troubleshoot.

What to communicate to end users

When you onboard users, share the following:

How Claude is billed

  • Usage is measured in tokens. Long prompts and long conversations consume more tokens.

  • Claude Code and Cowork sessions are significantly more token-intensive than chat. A single long coding session can use many more tokens than a typical chat session.

  • Check your usage by going to Settings > Usage.

How to choose a model

  • Sonnet handles most everyday tasks well. Use Opus for complex, multi-step work, such as coding.

  • Your org has a default model set for new conversations; you can still pick a different model. Choose it at the start of a task.

  • The model selector is visible in the interface. Check it, especially when you're running complex tasks.

  • Unless your admin has turned on "Always start with the default model and effort level," the model selector remembers your last choice, so check it before you start a task.

  • The effort level appears next to the model name. Higher effort means more thorough responses but higher token consumption, so match it to the task.

What happens when they hit a cap

  • Users are notified in-product as they approach their spend limit and, once they hit it, can click "Request more usage" to send an increase request to admins without leaving Claude. Tell users who their approver is and your expected turnaround.

  • Nothing they've already produced is lost. The request that's already in flight completes, but further requests are blocked, so a multi-step Claude Code or Claude Cowork task may pause before it finishes. They can pick the work back up as soon as an admin raises the limit, or when limits reset at 00:00 UTC on the 1st of the month.

  • If their group uses a pooled budget, usage can pause when the shared pool runs out, even if they haven't reached their own limit.
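Because limits reset at 00:00 UTC on the 1st, the reset can fall on the last day of the month in local time. If you want to tell users when their limit resets, here is a minimal sketch; the function name, the example timestamps, and the UTC-7 offset are hypothetical.

```python
from datetime import datetime, timedelta, timezone


def next_reset(now: datetime) -> datetime:
    """Next 00:00 UTC on the 1st of a month; `now` must be timezone-aware."""
    utc_now = now.astimezone(timezone.utc)
    if utc_now.month == 12:
        year, month = utc_now.year + 1, 1
    else:
        year, month = utc_now.year, utc_now.month + 1
    return datetime(year, month, 1, tzinfo=timezone.utc)


local = timezone(timedelta(hours=-7))  # hypothetical user offset
reset = next_reset(datetime(2026, 3, 20, 9, 0, tzinfo=local))
print(reset.isoformat())                    # 2026-04-01T00:00:00+00:00
print(reset.astimezone(local).isoformat())  # 2026-03-31T17:00:00-07:00
```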

Resources to share with users
