Find and join a Console organization

Organization discovery lets you find and join your company’s existing Console organization when you start the sign-up flow with a business email address. Instead of creating a personal account, you can ask to join the organization. Depending on its configuration, you’re either added automatically or added once an Admin approves your request.

Note: Organization discovery applies only to organization accounts on the Console, not individual accounts, and an Admin must enable it before it can be used. It’s unavailable for organizations that have single sign-on (SSO) enabled. If your organization uses SSO, your existing provisioning settings remain in effect.

Admin setup

Enable discoverability

Admins can manage organization discovery from the Security page.

To enable discoverability:

  1. Log in as an Admin.

  2. Go to the Security page.

  3. Locate your organization’s domains, which are listed at the top of the page.

  4. Find the domain you want to make discoverable and turn on its toggle under Discoverable.

  5. Find New member approval under User provisioning and choose either “Approve automatically” or “Require admin approval.”

Configure allowed domains

Admins control which email domains can discover and join the organization from the Domains list on the Security page. The organization owner’s domain appears on this list automatically. To allow another domain, click “Add domain” under Domains, verify the domain, and toggle Discoverable on. Personal email domains (like Gmail) and .edu domains can’t be added to the list.
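
As an illustration, these domain rules can be modeled in a few lines of Python. This is a minimal sketch, not a Console API: the names Domain, can_add_domain, and allows_discovery are hypothetical, and the personal-domain list is an assumption that contains only gmail.com.

```python
from dataclasses import dataclass

# Assumption: illustrative list only; the full set of blocked personal
# domains isn't specified here.
PERSONAL_DOMAINS = {"gmail.com"}


@dataclass
class Domain:
    """Hypothetical entry on the Domains list."""
    name: str
    verified: bool = False
    discoverable: bool = False


def can_add_domain(name: str) -> bool:
    """Return False for personal email domains and .edu domains."""
    normalized = name.strip().lower()
    return normalized not in PERSONAL_DOMAINS and not normalized.endswith(".edu")


def allows_discovery(domain: Domain) -> bool:
    """An added domain must be eligible, verified, and toggled Discoverable."""
    return can_add_domain(domain.name) and domain.verified and domain.discoverable
```

In this sketch, adding a domain isn’t enough on its own: it must also be verified and have Discoverable turned on.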

Choose an approval mode

Admins select how join requests are handled:

  • Approve automatically: People are added to the organization automatically when they ask to join. They can immediately access the workspaces and resources their role permits.

  • Require admin approval: An Admin reviews each join request individually. People aren’t added to the organization until an Admin approves their request.
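
The difference between the two modes can be sketched as follows. This is a rough model rather than the Console’s implementation; ApprovalMode, Organization, request_to_join, review, and the returned status strings are all hypothetical names.

```python
from dataclasses import dataclass, field
from enum import Enum


class ApprovalMode(Enum):
    """Hypothetical enum mirroring the two New member approval options."""
    AUTOMATIC = "Approve automatically"
    ADMIN = "Require admin approval"


@dataclass
class Organization:
    """Hypothetical in-memory organization; not a Console API object."""
    mode: ApprovalMode
    members: set[str] = field(default_factory=set)
    pending: set[str] = field(default_factory=set)

    def request_to_join(self, email: str) -> str:
        if self.mode is ApprovalMode.AUTOMATIC:
            # Added right away, with no review step.
            self.members.add(email)
            return "joined"
        # Held until an Admin reviews the request.
        self.pending.add(email)
        return "pending"

    def review(self, email: str, approve: bool) -> None:
        # Raises KeyError if there is no pending request for this email.
        self.pending.remove(email)
        if approve:
            self.members.add(email)
```

With “Require admin approval,” the only path from a join request to membership in this sketch is an approving review.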


How to find and join an organization

When someone signs up for the Console with a business email address whose domain matches a discoverable organization, they see the option to join during the sign-up flow. They can join the organization or continue with a personal account.

  • If the organization uses “Approve automatically” to handle join requests, they’re added to the Console organization immediately.

  • If the organization uses “Require admin approval” for join requests, the request is sent to an Admin for review. The requester can continue with a personal account until the request is approved or denied.

If multiple organizations share the same email domain and are all discoverable, the requester sees all of them and can choose which one to join.
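
The matching step can be pictured as a lookup on the email domain. The following is a minimal sketch; Org, discoverable_domains, and find_organizations are hypothetical names, and the organization names are made up.

```python
from dataclasses import dataclass


@dataclass(frozen=True)
class Org:
    """Hypothetical organization record; not a Console API object."""
    name: str
    discoverable_domains: frozenset[str]


def find_organizations(email: str, orgs: list[Org]) -> list[str]:
    """Return the name of every organization discoverable from this email."""
    domain = email.rsplit("@", 1)[-1]
    return [org.name for org in orgs if domain in org.discoverable_domains]


# Hypothetical data: two organizations share the same discoverable domain.
orgs = [
    Org("Example Research", frozenset({"example.com"})),
    Org("Example Platform", frozenset({"example.com"})),
    Org("Other Co", frozenset({"example.org"})),
]
print(find_organizations("sam@example.com", orgs))
# -> ['Example Research', 'Example Platform']
```

The function returns a list rather than a single result because several organizations can share a domain, and the requester picks one.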


Other ways to join an organization

In addition to organization discovery, there are a few other ways to join a Console organization:

  • Email invitation: An Admin or existing member of the organization can send you an email invitation to join.

  • Admin invitation: An Admin can add you directly from the Members page (platform.claude.com/settings/members).


SSO and organization discovery

Organization discovery isn’t available for Console organizations with single sign-on enabled. If your organization uses SSO, your existing provisioning settings (including any just-in-time provisioning) remain unchanged. To enable organization discovery, you must first turn off SSO.
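
The relationship between SSO and discovery can be summarized with a small model. This is only a sketch: OrgSettings, its fields, and enable_discovery are hypothetical.

```python
from dataclasses import dataclass, replace


@dataclass(frozen=True)
class OrgSettings:
    """Hypothetical settings record; not a Console API object."""
    sso_enabled: bool
    jit_provisioning: bool = False
    discovery_enabled: bool = False


def enable_discovery(settings: OrgSettings) -> OrgSettings:
    """Turn discovery on if SSO is off, leaving other fields untouched."""
    if settings.sso_enabled:
        # SSO must be turned off first; existing settings remain unchanged.
        return settings
    return replace(settings, discovery_enabled=True)


def discovery_available(settings: OrgSettings) -> bool:
    """Discovery requires an Admin to enable it and SSO to be off."""
    return settings.discovery_enabled and not settings.sso_enabled
```

When SSO is on, the function leaves the existing provisioning settings exactly as they were.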
