Open the Claude mobile app with a link

The Claude mobile apps for iOS and Android respond to the claude:// URL scheme. Third-party apps, shortcuts, and web pages can use these links to open the Code tab, jump to an existing session, or prefill the new-session composer. All parameter values must be URL-encoded.

These links work only if your account has access to Claude Code.
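
The URL-encoding requirement can be met with a standard library call. This is a minimal sketch in Python; encode_value is a hypothetical helper name, not part of any Claude SDK. It assumes spaces should be sent as %20 and slashes as %2F, which matches the sample link in this article.

```python
from urllib.parse import quote


def encode_value(value: str) -> str:
    """Hypothetical helper: percent-encode one parameter value."""
    # safe="" makes quote() encode "/" too; by default it leaves "/" as-is.
    return quote(value, safe="")


print(encode_value("Fix the failing test"))    # Fix%20the%20failing%20test
print(encode_value("anthropics/claude-code"))  # anthropics%2Fclaude-code
```

Encode each value separately rather than the whole link, so the ?, &, and = separators stay intact.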

Open the Code tab

claude://code

Opens the Code tab on the session list.

Open an existing Code session

claude://code/{session-id}

Opens an existing Claude Code session by ID. If the ID isn't recognized, you'll land on the session list.
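
One way to cover both the session list and a specific session is sketched here. The code_link helper and the ID "example-session-id" are hypothetical, and percent-encoding the ID as a path segment is an assumption made for safety, since the ID format isn't specified.

```python
from typing import Optional
from urllib.parse import quote


def code_link(session_id: Optional[str] = None) -> str:
    """Hypothetical helper: link to the Code tab or to one session."""
    if not session_id:
        # No ID given: link to the session list.
        return "claude://code"
    if session_id == "new":
        # "new" is the new-session route, so reject it as a session ID.
        raise ValueError("'new' is not a session ID")
    # Assumption: the ID is one path segment, so percent-encode it.
    return "claude://code/" + quote(session_id, safe="")


print(code_link())                      # claude://code
print(code_link("example-session-id"))  # claude://code/example-session-id
```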

Open a new Code session

claude://code/new

With optional parameters: claude://code/new?q=Fix%20the%20failing%20test&repo=anthropics%2Fclaude-code&branch=main

Opens the new-session composer, prefilled with any parameters you pass. All parameters are optional.

| Parameter | Required | Description |
| --- | --- | --- |
| q | No | Text to prefill in the composer. prompt is accepted as an alias. |
| mode | No | Pre-selects the session mode. Accepts plan or code. Ignored if the mode isn't available on your plan. |
| repo | No | Pre-selects a GitHub repository in owner/name format (case-insensitive). Ignored if the repo isn't in your connected GitHub account. |
| branch | No | Pre-selects a branch. Requires repo. |

The desktop-only folder and file parameters are ignored on mobile.
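
The parameter rules can be sketched as a small link builder. The new_session_link name is hypothetical, and raising an error on invalid input is this sketch's own choice, not a description of how the app handles such links.

```python
from typing import Optional
from urllib.parse import quote, urlencode


def new_session_link(
    q: Optional[str] = None,
    mode: Optional[str] = None,
    repo: Optional[str] = None,
    branch: Optional[str] = None,
) -> str:
    """Hypothetical helper: build a claude://code/new link."""
    # Assumption: failing early is preferable to emitting a malformed link.
    if mode is not None and mode not in ("plan", "code"):
        raise ValueError("mode must be 'plan' or 'code'")
    if repo is not None and repo.count("/") != 1:
        raise ValueError("repo must be in owner/name format")
    if branch is not None and repo is None:
        raise ValueError("branch requires repo")

    # Keep only the parameters that were supplied.
    pairs = [("q", q), ("mode", mode), ("repo", repo), ("branch", branch)]
    params = {key: value for key, value in pairs if value is not None}

    # quote_via=quote encodes spaces as %20 instead of "+".
    query = urlencode(params, quote_via=quote)
    return "claude://code/new" + ("?" + query if query else "")


link = new_session_link(
    q="Fix the failing test", repo="anthropics/claude-code", branch="main"
)
print(link)
# claude://code/new?q=Fix%20the%20failing%20test&repo=anthropics%2Fclaude-code&branch=main
```

The builder checks only the format of each value. Whether a mode or repository is actually applied still depends on the plan and connected GitHub account of the person opening the link.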

Universal links

The same Code routes are also reachable via https://claude.ai/code/... universal links. If the app is installed, the operating system opens the link in the app; otherwise, the link opens in the browser.

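| Equivalent claude:// route | Opens |
| --- | --- |
| claude://code/new | New-session composer |
| claude://code/{session-id} | Existing session |
| claude://code/new?q=Fix%20the%20failing%20test&repo=anthropics%2Fclaude-code&branch=main | New-session composer, prefilled with the GitHub repository, branch, and "Fix the failing test." |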
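
If you already have a claude:// link, converting it might look like this minimal sketch. It assumes the path and query string carry over unchanged when claude://code is swapped for https://claude.ai/code; to_universal_link is a hypothetical helper name.

```python
SCHEME_PREFIX = "claude://code"
WEB_PREFIX = "https://claude.ai/code"


def to_universal_link(link: str) -> str:
    """Hypothetical helper: convert a claude://code link to its https form."""
    rest = link[len(SCHEME_PREFIX):]
    # Accept the bare prefix, or the prefix followed by a path or query.
    if not link.startswith(SCHEME_PREFIX) or rest[:1] not in ("", "/", "?"):
        raise ValueError("not a claude://code link")
    # Assumption: the path and query are identical in both forms.
    return WEB_PREFIX + rest


print(to_universal_link("claude://code/new?mode=plan"))
# https://claude.ai/code/new?mode=plan
```

The https form is likely the better fit for web pages and shared messages, because it falls back to the browser when the app isn't installed.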