Use the Claude Agent SDK with your Claude plan

Eligible Claude subscription plans can now receive a monthly Agent SDK credit. The credit covers Claude Agent SDK usage, the claude -p command, and third-party apps built on the Agent SDK. This article explains what the credit covers, how it works, and how to claim it.

The credit is available on Pro, Max, Team, and Enterprise plans starting June 15, 2026. Claude Platform accounts that use an API key don’t receive a credit; for those accounts, pay-as-you-go billing continues as before.

What’s changing

Starting June 15, 2026, Claude Agent SDK and claude -p usage no longer counts toward your Claude plan’s usage limits. Those limits stay the same size and are reserved for interactive use of Claude Code, Claude Cowork, and Claude.

To support Agent SDK use, eligible Pro, Max, Team, and Enterprise plan users can claim a separate monthly credit. The credit applies only to Agent SDK usage and refreshes with your billing cycle.

Monthly credit by plan

Plan                                     Monthly credit
Pro                                      $20
Max 5x                                   $100
Max 20x                                  $200
Team (Standard seats)                    $20
Team (Premium seats)                     $100
Enterprise (usage-based)                 $20
Enterprise (seat-based Premium seats*)   $200

*Members of seat-based Enterprise plans on Standard seats aren’t eligible to claim the Agent SDK monthly credit.
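
If you track Agent SDK budgets in your own scripts, the amounts above can be written as a small lookup. This is a minimal sketch: the dollar amounts come from this article, but the plan keys and the monthly_credit_usd function are hypothetical names, not part of any Claude API.

```python
from typing import Optional

# Amounts in US dollars, taken from this article.
# The keys are hypothetical labels, not official plan identifiers.
MONTHLY_CREDIT_USD = {
    "pro": 20,
    "max_5x": 100,
    "max_20x": 200,
    "team_standard": 20,
    "team_premium": 100,
    "enterprise_usage_based": 20,
    "enterprise_seat_premium": 200,
    # Standard seats on seat-based Enterprise plans can't claim the credit.
    "enterprise_seat_standard": None,
}


def monthly_credit_usd(plan: str) -> Optional[int]:
    """Return the monthly credit for a plan, or None if it isn't eligible."""
    if plan not in MONTHLY_CREDIT_USD:
        raise ValueError(f"unknown plan: {plan}")
    return MONTHLY_CREDIT_USD[plan]
```

Using None rather than 0 keeps an ineligible seat distinct from an eligible account that has spent its credit.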


What the credit covers

The Agent SDK monthly credit applies to:

  • Claude Agent SDK usage in your own projects (Python or TypeScript)

  • The claude -p command in Claude Code (non-interactive mode)

  • The Claude Code GitHub Actions integration

  • Third-party apps that authenticate with your Claude subscription through the Agent SDK

The credit doesn’t apply to:

  • Interactive Claude Code in the terminal or IDE

  • Claude conversations on the web, desktop, or mobile apps

  • Claude Cowork

  • Other features that draw from usage credits
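
As an example of usage the credit covers, here is a minimal sketch that calls claude -p from a Python script. It assumes the claude command is installed, on your PATH, and signed in with your Claude subscription rather than an API key. The helper names build_command and run_non_interactive are hypothetical.

```python
import subprocess


def build_command(prompt: str) -> list[str]:
    """Build the argument list for a non-interactive claude -p call."""
    if not prompt.strip():
        raise ValueError("prompt must not be empty")
    # Passing a list avoids shell quoting problems in the prompt text.
    return ["claude", "-p", prompt]


def run_non_interactive(prompt: str) -> str:
    """Run claude -p and return what it writes to standard output."""
    # Assumption: claude is on PATH and signed in with a subscription.
    result = subprocess.run(
        build_command(prompt),
        capture_output=True,
        text=True,
        check=True,  # raises CalledProcessError on a nonzero exit code
    )
    return result.stdout
```

A call such as run_non_interactive("Summarize this repository") would draw from the monthly credit, while an interactive Claude Code session in the same terminal would not.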


How the credit works

Per-user, not pooled. Credits belong to individual accounts. They can’t be shared or pooled across teammates.

Refreshes monthly. Your credit resets at the start of each billing cycle. Any unused credit doesn’t roll over to the next cycle.

One-time opt-in. You claim your credit through your Claude account once. After that, it refreshes automatically each cycle.

Used first. Agent SDK usage draws from your monthly credit before any other source.

Past the credit, usage moves to usage credits. When your monthly credit runs out, additional Agent SDK usage is charged to usage credits at standard API rates, but only if you’ve enabled them. If usage credits aren’t enabled, Agent SDK requests stop until your monthly credit refreshes.
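
These rules can be sketched as a small model of one person’s claimed credit. The class and method names are hypothetical and don’t describe how Claude’s billing is implemented.

```python
from dataclasses import dataclass


class CreditExhausted(Exception):
    """Raised when the credit has run out (hypothetical name)."""


@dataclass
class AgentSdkCredit:
    monthly_cents: int           # amounts in cents to avoid float rounding
    usage_credits_enabled: bool
    remaining_cents: int = 0

    def start_billing_cycle(self) -> None:
        # Reset rather than add, so unused credit doesn't roll over.
        self.remaining_cents = self.monthly_cents

    def charge(self, cost_cents: int) -> tuple[int, int]:
        """Return (cents from monthly credit, cents from usage credits)."""
        from_credit = min(cost_cents, self.remaining_cents)  # credit goes first
        overflow = cost_cents - from_credit
        self.remaining_cents -= from_credit
        if overflow > 0 and not self.usage_credits_enabled:
            raise CreditExhausted("requests stop until the credit refreshes")
        return from_credit, overflow


pro = AgentSdkCredit(monthly_cents=2000, usage_credits_enabled=True)
pro.start_billing_cycle()
first = pro.charge(1500)   # (1500, 0)
second = pro.charge(800)   # (500, 300)
```

In this model, a Pro user who spends $15 and then $8 uses the full $20 credit and pays the last $3 from usage credits.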


What stays the same

This change doesn’t affect:

  • Subscription usage limits. Your plan’s usage limits are the same as before this update.

  • Interactive Claude Code. Using Claude Code in the terminal or your IDE continues to use your subscription usage limits exactly as before.

  • Claude conversations. Web, desktop, and mobile chat continue to use subscription usage limits.

  • API key users. If you use the Agent SDK with an API key from the Claude Platform, nothing changes. Pay-as-you-go billing continues, and you don’t receive an Agent SDK monthly credit.
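
Put together, where usage is billed depends on how you authenticate and what you’re running. The sketch below captures that mapping, assuming an eligible subscription user who has already claimed the credit. All labels and the first_billing_source function are hypothetical, and it covers only the combinations this article describes.

```python
# (how you authenticate, what you run) -> where usage is billed first.
# All labels are hypothetical. Assumption: the credit has been claimed.
BILLING_SOURCE = {
    ("subscription", "interactive_claude_code"): "subscription_limits",
    ("subscription", "claude_chat"): "subscription_limits",
    ("subscription", "agent_sdk"): "agent_sdk_credit",
    ("subscription", "claude_p"): "agent_sdk_credit",
    ("api_key", "agent_sdk"): "pay_as_you_go",
}


def first_billing_source(auth: str, usage: str) -> str:
    """Return the first source charged for a given kind of usage."""
    try:
        return BILLING_SOURCE[(auth, usage)]
    except KeyError:
        # Fail loudly instead of guessing at cases the article doesn't cover.
        raise ValueError(f"not described here: {auth}, {usage}") from None
```

The same Agent SDK code can therefore land on different bills: the monthly credit under a subscription, or pay-as-you-go under an API key.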


For Team and Enterprise admins

If you administer a Team or Enterprise account, here’s what to know:

Credits are per-user. Each eligible user on your team claims their own credit. Credits can’t be pooled, transferred, or shared across the organization.

Production automation at scale. The Agent SDK monthly credit is sized for individual experimentation and automation. Teams running shared production automation should use the Claude Platform with an API key for predictable pay-as-you-go billing.

What you need to do. Nothing right now. Eligible users on your team will receive an email with details and instructions to claim their credit before June 15, 2026.
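
To see why per-user credits matter for planning, here is a minimal sketch comparing them with a pooled budget. It uses the $20 Team Standard seat credit from this article; the member names, usage figures, and function names are hypothetical.

```python
CREDIT_PER_SEAT_USD = 20  # Team (Standard seats), from this article

# Hypothetical Agent SDK usage for one billing cycle, in US dollars.
usage_usd = {"member_a": 35, "member_b": 5, "member_c": 0}


def overflow_per_user(usage: dict[str, int], credit: int) -> int:
    """Usage beyond the credit when each person has a separate credit."""
    return sum(max(0, spent - credit) for spent in usage.values())


def overflow_if_pooled(usage: dict[str, int], credit: int) -> int:
    """For comparison only: pooling isn't how the credit works."""
    return max(0, sum(usage.values()) - credit * len(usage))


separate = overflow_per_user(usage_usd, CREDIT_PER_SEAT_USD)  # 15
pooled = overflow_if_pooled(usage_usd, CREDIT_PER_SEAT_USD)   # 0
```

The team’s $40 of usage is under the combined $60, yet member_a still goes $15 past their own credit. A shared job running under one person’s account hits that limit regardless of what teammates leave unused.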
