Get started with Claude Compliance API integrations

Security and compliance platforms have built integrations on top of the Claude Compliance API, so your team can monitor Claude activity within the tools you already use. Integrations span the categories enterprises rely on: DLP, SASE, data security, SIEM and security operations, identity, eDiscovery, AI security posture management, and AI observability and telemetry infrastructure.

This article lists the available Compliance API integrations, with links to their setup documentation. If you represent a security, compliance, or IT platform that has built a Compliance API integration, apply here to join the program.

The Claude Compliance API is available on Claude Enterprise plans and to Claude Platform customers.

What data you can access

The Compliance API provides access to different data depending on the product:

  • Claude Enterprise:

    • Conversation content, including chats, uploaded files, and projects

    • Session content from Cowork (via Claude, Claude Desktop, and Claude Mobile) and Claude Code (via CLI and Claude Desktop). Includes prompts and responses, tool call content, and skill and artifact content captured as transcript text.

    • Session content from the Claude for Microsoft 365 add-ins (Excel, Word, PowerPoint, and Outlook) and Claude Science, in beta. Includes prompts and responses, plus drafted emails, formulas, and document text from the Microsoft 365 add-ins.

    • Activity feed events covering user logins, admin actions, and configuration changes

  • Claude Platform:

    • Activity feed events, including admin and system events (such as member and workspace changes, API key creation, and account settings) and resource events (such as file creation, downloads, and skill changes)

    • Note: Conversation content (prompts and model responses) is not available through the Compliance API for the Claude Platform.
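
Because the available data differs by product, it can help to check what an integration needs before choosing one. The following minimal sketch encodes the list above as a lookup table. The product keys, category labels, and the missing_data function are hypothetical names for illustration, not Compliance API identifiers.

```python
# Data categories per product, transcribed from this article.
# Assumption: all keys and labels are hypothetical, not API identifiers.
AVAILABLE_DATA = {
    "enterprise": {
        "conversations",              # chats, uploaded files, projects
        "cowork_and_code_sessions",   # Cowork and Claude Code transcripts
        "m365_and_science_sessions",  # in beta
        "activity_feed",              # logins, admin actions, config changes
    },
    "platform": {
        "activity_feed",              # admin, system, and resource events
    },
}


def missing_data(product: str, required: set[str]) -> set[str]:
    """Return the required categories that the product does not expose."""
    return required - AVAILABLE_DATA[product]


# A DLP-style use case needs conversation content as well as audit events.
needs = {"conversations", "activity_feed"}
print(sorted(missing_data("enterprise", needs)))  # []
print(sorted(missing_data("platform", needs)))    # ['conversations']
```

In this sketch, a use case that inspects prompts or responses is covered on Claude Enterprise but not on Claude Platform, while an audit-only use case is covered on both.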

How to set up an integration

For Claude Enterprise customers, using an integration is straightforward:

  1. Ask your organization's Primary Owner to enable the Compliance API (only the Primary Owner can do this), then create an access key. Owners can create keys limited to their own organization. Learn how to access the Compliance API.

  2. Connect your instance to a supported security platform. Setup guides are available in the Available integrations section.

Claude activity will flow into the same dashboards and workflows your team uses for every other application.

Important: For Claude Enterprise organizations, the Compliance API is enabled from Organization settings > API, and keys are created on the same page by clicking "+Create key" under Keys. What you can do on that page depends on your role:

  • Primary Owner: The only role that can turn the Compliance API on or off. Can create a key covering every linked organization.

  • Owners: See the page but not the Compliance API toggle. Can create keys limited to their own organization.

  • Admins: Don't see the page at all.

If your organization is linked to a parent organization, the parent organization's Primary Owner enables the API and the setting applies to every linked organization.
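
These role rules can be sketched as a small permission model, which may help when deciding whom to ask for access. The Role enum, function names, and scope strings are hypothetical and are not part of the Compliance API. For an organization linked to a parent, the parent's Primary Owner enables the API.

```python
from enum import Enum
from typing import Optional


class Role(Enum):
    """Hypothetical labels for the roles named in this article."""
    PRIMARY_OWNER = "primary_owner"
    OWNER = "owner"
    ADMIN = "admin"


def can_see_api_page(role: Role) -> bool:
    """Admins don't see Organization settings > API; the other two roles do."""
    return role is not Role.ADMIN


def can_toggle_api(role: Role) -> bool:
    """Only a Primary Owner can turn the API on or off."""
    # In an organization linked to a parent, the parent
    # organization's Primary Owner enables the API.
    return role is Role.PRIMARY_OWNER


def broadest_key_scope(role: Role) -> Optional[str]:
    """Return the widest key scope the role can create, or None if no key."""
    # Hypothetical scope strings; roles not listed here get None.
    scopes = {
        Role.PRIMARY_OWNER: "all_linked_organizations",
        Role.OWNER: "own_organization",
    }
    return scopes.get(role)


# An Owner can create a scoped key but cannot enable the API.
print(can_toggle_api(Role.OWNER))      # False
print(broadest_key_scope(Role.OWNER))  # own_organization
```

Enabling the API and creating keys are modeled as separate checks because an Owner has the second permission without the first.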

For Claude Platform, contact your Anthropic sales team and review the Compliance API documentation on Claude API Docs.

Available integrations

  • Above Security: Above Security brings enterprise Claude activity (claude.ai chats and Claude Code, Cowork, and remote Cowork sessions) into its AI-powered insider risk platform via the Claude Compliance API. Read-only and privacy-preserving, it gives security teams evidence-grounded, automated investigations of how people use Claude across the organization. To set up this integration, see the Above Security setup guide.

  • Air: Air uses the Claude Compliance API as a core part of its agentic security platform, giving security teams unified posture management, real-time runtime protection, and supply-chain governance across all their endpoint, cloud, and SaaS agents from a single control plane. To set up this integration, see the Air setup guide.

  • Airia: Airia's integration with the Compliance API gives security and risk teams policy enforcement, automated compliance reporting, and continuous audit trails across Claude usage, so enterprises can detect risky behavior, enforce governance policies, and demonstrate regulatory compliance with confidence. To set up this integration, see the Airia setup guide.

  • aizome: aizome discovers and inventories how Claude is used across your organization (users, agents, projects, skills, MCP servers, and connectors). It surfaces governance risks, produces audit reports, and decides which agents to onboard into an identity-aware control plane with scoped permissions, just-in-time access, and full auditability. Learn more about aizome's integration with the Claude Compliance API.

  • Akeyless Security: Akeyless gives Claude agents secretless, just-in-time access to the systems they act on—databases, cloud services, and SaaS APIs—removing standing credentials and ensuring each agent performs only its permitted task, with a full audit trail of every action. To set up this integration, see the Akeyless Security setup guide.

  • Akto: Akto's Claude Compliance API integration gives security teams visibility into Claude Enterprise chats, files, connectors, and projects across AI agents, MCP servers, and human users—detecting prompt injection, sensitive-data exposure, and policy violations. To set up this integration, see the Akto setup guide.

  • Alignmt AI: Alignmt AI transforms Compliance API activity into a risk-scored inventory of every AI resource, surfacing autonomous automations, write-capable connectors, and sensitive-data exposure, with provenance on every fact and human attestation for what evidence can't resolve. Learn more about Alignmt AI's integration with the Claude Compliance API.

  • Apiiro: Apiiro uses the Compliance API activity feed to give security teams visibility into the AI coding agents, MCP servers, skills, and plugins active across their organization, correlating that activity with Apiiro's software supply chain risk model to surface unsafe or unauthorized components. Learn more about Apiiro’s integration with the Claude Compliance API.

  • Artemis Security: Artemis ingests Claude Compliance API data to detect and investigate malicious behavior, correlating Claude activity with the rest of the environment for machine-speed detection and response. To set up this integration, see the Artemis setup guide.

  • Axonius: Axonius brings Claude Enterprise into the Axonius Asset Cloud, reconciling directory and access artifacts against every other asset and exposure in your stack. Decision-grade asset intelligence surfaces coverage gaps, drift, and identity risk across the environment, mapped to the assets and owners behind them. To set up this integration, see the Axonius setup guide.

  • Bay: Bay secures AI agents in the enterprise—providing real-time visibility and enforcement for Claude across all endpoints, containers, and browsers. To set up this integration, see the Bay setup guide.

  • Beacon Security: Beacon is the platform for AI-native SecOps, serving as the data and context layer for security teams. Its Claude connector ingests Claude Enterprise activity and compliance data, normalizes and enriches it, and makes it available to security agents, SIEMs, data lakes, and compliance archives. Learn more about Beacon's integration with the Claude Compliance API.

  • BigID: BigID secures Claude usage by giving security teams visibility into every file shared with Claude, pinpointing exactly which sensitive attributes are present the moment a risky file is uploaded. Learn more about BigID's integration with the Claude Compliance API.

  • Bloom Security: Bloom is the endpoint security platform for the AI-native era, giving security teams visibility and governance over every AI tool, plugin, and MCP server across their organization. The Claude Compliance API integration deepens that coverage—into every session, file, and configuration change across every user—so security teams can enable Claude at scale without losing control. To set up this integration, see the Bloom Security setup guide.

  • Bluebear Security: Bluebear uses the Compliance API to continuously check a Claude Enterprise organization's security settings—including SSO enforcement, trusted devices, permission bypass, network egress, data retention, and connector auto-approval—against a secure baseline, opening an incident with remediation steps when a control drifts and tying Claude activity to what AI coding agents executed on developer machines. To set up this integration, see the Bluebear Security setup guide.

  • Bold Security: Bold Security provides real-time protection directly on the endpoint to prevent users or AI agents from misusing sensitive data. To set up this integration, see the Bold Security setup guide.

  • Brava Security: Brava ingests the Claude activity feed via the Compliance API and turns it into security telemetry that is routed into your existing SIEM, data lake, and archive and is searchable for investigation, so one feed powers monitoring, insider risk, retention, and governance with no custom collectors. To set up this integration, see the Brava Security setup guide.

  • C1.ai: C1.ai integrates with the Claude Compliance API to bring usage-informed access reviews, dormant-account detection, and automated lifecycle workflows to Claude Enterprise and Claude Platform—extending the same identity governance customers already run across the rest of their stack. To set up this integration, see the C1.ai setup guide.

  • Capsule Security: Capsule connects to the Claude Compliance API to turn your organization's members, conversations, and activity into an auditable AI inventory, giving security and compliance teams continuous visibility, data-leakage detection, rogue-agent detection, and audit-ready governance over Claude usage. To set up this integration, see the Capsule Security setup guide.

  • Cato Networks: Cato AI Security integrates with the Compliance API to secure, govern, and audit all Claude interactions, enforcing real-time policies, preventing data leakage, and maintaining comprehensive compliance visibility. To set up this integration, see the Cato Networks setup guide.

  • Check Point: Check Point's Workforce AI Security integration with the Claude Compliance API gives enterprises audit-grade visibility into Claude usage across surfaces and organization-level MCP servers. It provides per-user and per-surface usage analytics plus content-level exposure analysis across chats and uploaded files, flagging PII, credentials, and regulated data for existing security workflows. To set up this integration, see the Check Point setup guide.

  • CloudEagle.ai: CloudEagle.ai integrates with the Compliance API to give IT and security teams first-party visibility into who uses Claude and whether their access is current, pairing activity data with usage and spend analytics and automated provisioning and deprovisioning—so Claude is governed alongside every other SaaS and AI tool. To set up this integration, see the CloudEagle.ai setup guide.

  • Cloudflare: Cloudflare’s CASB integration provides security teams agentless visibility into posture, data, and compliance risks across their organization’s use of Claude. To set up this integration, see the Cloudflare setup guide.

  • Clover Security: Clover uses the Compliance API to give security teams organization-wide visibility into Claude Code usage—who's building with Claude Code, how much is already protected by Clover, and where the gaps are—then extends Clover's security controls to every developer. Learn more about Clover Security's integration with the Claude Compliance API.

  • Concentric AI: Concentric AI Semantic DLP gives organizations visibility into the AI tools employees use, including shadow AI. Through its integration with the Compliance API, it captures every prompt, response, and attachment—including historical activity across Claude's browser and desktop apps—to strengthen governance, accelerate investigations, and demonstrate compliance. Learn more about Concentric AI's integration with the Claude Compliance API.

  • Cribl: The Claude Compliance API lets you ingest audit activity from Claude Enterprise and Claude Platform into Cribl Stream over HTTPS as a first-class telemetry stream. The integration pulls user activities, including authentication, chat interactions, file uploads, and administrative actions, so you can normalize, enrich, mask, and route that data alongside the rest of your observability and security pipelines. To set up this integration, see the Cribl setup guide.

  • CrowdStrike: CrowdStrike built an integration with the Claude Compliance API that brings Claude activity into the Falcon platform, delivering real-time visibility, detection, and automated response through Falcon Next-Gen SIEM and CrowdStrike’s Agentic SOAR. It will further extend protection with Falcon AIDR and Falcon Shield to continuously detect, govern, and secure AI usage at scale. To set up this integration, see the CrowdStrike setup guide.

  • Cyberhaven: Cyberhaven integrates with the Compliance API to give enterprise security teams visibility into the data their employees share with Claude, applying Cyberhaven's data classification engine to chats, files, and projects so customers can adopt Claude confidently while meeting their security and compliance requirements. To set up this integration, see the Cyberhaven setup guide.

  • Cyera: Cyera integrates with Claude Enterprise through the Claude Compliance API, giving security teams comprehensive visibility into conversations, files, and user activity across the platform. Every interaction is analyzed through OmniDLP and enriched with Cyera’s 95%-precision data classification and risk scoring, helping teams identify sensitive data exposure, detect risky or unsanctioned behavior, and maintain audit-ready oversight from day one. Deployment takes just minutes. Learn more about the integration and contact your Cyera Sales Rep to get started.

  • Dash Security: Dash Security provides real-time, intent-aware monitoring and policy enforcement over Claude Enterprise conversations, detecting sensitive-data exposure, prompt injection, and risky behavior. By extracting conversational intent, Dash understands what users are actually doing with AI and distinguishes real threats from false positives and benign activity. To set up this integration, see the Dash Security setup guide.

  • Datadog: Datadog’s Claude Compliance integration ingests audit logs from the Claude Platform into Datadog, giving security teams visibility into admin activity, API key lifecycle events, and authentication events across their Claude organization for SIEM and compliance use cases. To set up this integration, see the Datadog setup guide.

  • Daylight Security: Daylight Security monitors Claude usage in an organization for security investigations and compliance purposes. To set up this integration, see the Daylight Security setup guide.

  • Elastic: Elastic collects Claude audit and usage activity to detect security risks, support compliance requirements, and investigate AI-related incidents. To set up this integration, see the Elastic setup guide.

  • Endor Labs: Endor Labs AI Governance uses the Compliance API to pull Claude Enterprise users, roles, and groups, attributing Claude Code activity to real developer identities so security teams can apply role- and group-aware guardrails across their AI coding agents. To set up this integration, see the Endor Labs setup guide.

  • Eon: Eon provides AI governance for Claude through automated data classification and natural-language security queries, helping enterprises maintain visibility and control over sensitive data shared with AI tools. Learn more about Eon's integration with the Claude Compliance API.

  • eSentire: eSentire Atlas integrates with the Compliance API to deliver 24/7 managed detection and response for Claude usage. eSentire ingests activity events and conversation content, correlates them with endpoint, identity, and cloud telemetry, and investigates and responds to threats and policy violations on customers' behalf. Learn more about eSentire's integration with the Claude Compliance API.

  • Evoke Security: Evoke Security provides runtime threat detection and response for AI agents, covering Claude Code and Cowork. Its Compliance API integration extends that coverage to the Claude Enterprise conversation layer, joining chats, files, projects, and activity events with endpoint telemetry in Evoke's detection and response platform. To set up this integration, see the Evoke Security setup guide.

  • Exaforce: Exaforce ingests Claude Compliance API activity, chat, and file data into the Exaforce Agentic SOC Platform, giving security teams a governed, SOC-ready view of Claude usage to monitor, detect, and investigate risky activity alongside their broader security signals. To set up this integration, see the Exaforce setup guide.

  • ForceAI Security: ForceAI PineSMITH integrates with the Claude Compliance API to provide enterprise visibility into Claude activity, users, chats, files, projects, governance events, and audit-ready compliance data. To set up this integration, see the ForceAI Security setup guide.

  • Forcepoint: Forcepoint's solution for securely enabling AI now extends to Claude Enterprise via the Claude Compliance API, ingesting all conversations, file uploads, generated content, and user activity into a unified AI governance dashboard. Security teams can apply existing DLP and DSPM policies across all Claude interactions to detect sensitive data exposure, enforce compliance, and maintain a complete audit trail. Historical activity is backfilled the moment the connector is deployed. To set up this integration, see the Forcepoint setup guide.

  • Forever: Forever uses the Compliance API to bring Claude Enterprise conversations and activity logs into its record of agent activity, giving security teams visibility into what Claude agents and chats are doing so they can apply their security standards and investigate risky actions. Learn more about Forever's integration with the Claude Compliance API.

  • Fortinet: The Fortinet data security posture management integration with the Claude Compliance API enables organizations to monitor and analyze user interactions within Claude Enterprise, including prompts and uploaded files, to detect potential exposure of sensitive data such as PII, PHI, CHD, and authentication data. The integration provides visibility, alerting, and auditability for AI usage, helping security teams strengthen governance, compliance, and data protection across enterprise AI workflows. To set up this integration, see the Fortinet setup guide.

  • Geordie AI: Geordie, the agentic security and governance platform, uses the Claude Compliance API to extend its existing coverage of the Claude suite, including Claude Code and Claude Cowork, across the full Claude Enterprise deployment surface. This gives security and compliance teams a single, coherent view of every Claude use case and activity across the enterprise, with the visibility and controls to govern them. To set up this integration, see the Geordie AI setup guide.

  • Global Relay: Global Relay uses the Compliance API to capture Claude Enterprise conversations, files, artifacts, and projects in a compliant archive, supporting eDiscovery, supervision, and retention requirements under regulations such as SEC Rule 17a-4 and FINRA rules. To set up this integration, see the Global Relay setup guide.

  • Glow: Glow ingests the Compliance API activity feed to complete its picture of AI adoption and security posture across an organization's Claude workspace, enabling consistent governance and security controls across every form of Claude adoption, from individual users to managed deployments and agentic integrations. To set up this integration, see the Glow setup guide.

  • Grip Security: Grip integrates with the Claude Compliance API to deliver SSPM checks, remediation, and AI agent visibility for Claude. To set up this integration, see the Grip Security setup guide.

  • Hadrius: Hadrius is the agentic compliance infrastructure for SEC- and FINRA-regulated firms. Its Claude integration captures conversations and activity into a compliant books-and-records archive with automated surveillance, so advisers and broker-dealers can adopt Claude while meeting their recordkeeping and supervision obligations. To set up this integration, see the Hadrius setup guide.

  • Harmonic Security: Harmonic Security uses the Claude Compliance API to govern Claude use across every surface (Desktop, Web, Mobile, Claude Code, Cowork). It classifies every interaction with proprietary detection models to surface sensitive-data exposure and prompt injection, along with AI usage and adoption insights broken down by team, department, and location. To set up this integration, see the Harmonic Security setup guide.

  • IBM Guardium: IBM Guardium helps organizations monitor data access and usage by agentic AI systems and ensure that autonomous activities remain within approved security boundaries. With ready-to-use templates, customizable policies, continuous audit workflows, and compliance reporting aligned to frameworks such as the EU AI Act, AIDA, PCI, SOX, HIPAA, GDPR, and CPRA, Guardium helps security and compliance teams confidently demonstrate oversight of AI-driven activity. Learn more about IBM Guardium.

  • Island: Island's Claude Compliance API integration gives security and compliance teams visibility into every Claude session—user-driven or autonomous—covering conversation topics, tool/model/skill usage, and continuously enriched detection of sensitive-data exposure and policy violations for posture assessment and anomaly detection. Learn more about Island's integration with the Claude Compliance API.

  • Kapalins: Kapalins uses the Compliance API to bring Claude Enterprise activity into one timeline with every other AI tool an organization uses, attributing each event to a user and evaluating it with the same policy engine and detection rules to raise incidents backed by an evidence chain. To set up this integration, see the Kapalins setup guide.

  • KnowBe4: KnowBe4 Agent Risk Manager uses the Compliance API to inventory AI agents and Claude usage, map activity back to its human, system, or agent source, and detect risks such as prompt injection, sensitive information disclosure, excessive agency, and unbounded consumption, with no on-device software to deploy. To set up this integration, see the KnowBe4 setup guide.

    • Note on availability: General availability is planned for November 2026.

  • Lasso Security: Lasso integrates with the Compliance API to give security teams centralized visibility into Claude activity—who is using Claude, what they are doing, and which MCP servers and skills they invoke—classifying each interaction against customer-defined policies with a full audit trail for compliance. To set up this integration, see the Lasso Security setup guide.

  • Linx Security: Linx integrates with the Claude Compliance API to govern access across human, non-human, and agent identities in Claude—delivering visibility, risk detection, access reviews, and least-privilege enforcement. To set up this integration, see the Linx Security setup guide.

  • Lumia Security: Lumia Security uses the Compliance API to analyze Claude Enterprise conversations, files, and session transcripts against organization-specific policies written in natural language, detecting sensitive-data exposure, risky behavior, and policy violations to support security investigations and compliance oversight. Learn more about Lumia Security's integration with the Claude Compliance API.

    • Note on availability: This integration is available in beta, with general availability planned for December 2026.

  • Microsoft Purview: Purview's integration with the Claude Compliance API extends its enterprise security and compliance coverage by surfacing insights from the Claude activity feed and chat conversations, enabling scenarios within Purview Data Security Posture Management and Audit. It provides centralized visibility into activities across Claude Enterprise and Claude Platform, allowing organizations to understand how data is accessed and used across their Claude systems. Surfacing this signal within Purview helps close a critical governance gap as enterprises rapidly adopt AI across multiple platforms. The same comprehensive visibility Purview provides for Copilot and the broader Microsoft AI ecosystem is now available for Claude Enterprise users. To set up this integration, see the Microsoft Purview setup guide.

  • Mimecast: Mimecast's Governance, Compliance & Insights (GCI) platform now integrates with the Claude Compliance API to bring Claude Enterprise conversations into the same unified governance and compliance experience organizations already use for email and collaboration data, with no new interfaces or workflows required. To set up this integration, see the Mimecast setup guide.

  • Mind Security Inc: MIND integrates with the Compliance API to discover Claude usage across the organization, correlate it with user identities, and classify the data shared in chats and files, so security teams can detect data risk in Claude alongside SaaS, endpoint, and GenAI activity. Learn more about Mind Security Inc's integration with the Claude Compliance API.

  • Mint Security: Mint provides contextual runtime security for AI agents, using the Claude Compliance API to apply organization-specific visibility, context, and policy controls to how teams use Claude. To set up this integration, see the Mint Security setup guide.

  • Neo Security: Neo uses the Compliance API to bring Claude Enterprise conversation content and audit log events into its console, giving security teams a user-attributed view of how Claude, Claude Code, and Cowork are used alongside Neo's endpoint view of AI agents, MCP servers, and extensions. To set up this integration, see the Neo Security setup guide.

  • Netskope: Netskope's integration with the Claude Compliance API lets organizations connect Claude Enterprise directly into the enhanced AI security features of the Netskope One platform, delivering full asset, identity, and activity visibility, robust policy enforcement, advanced data security, and comprehensive security posture management, all within the workflows security and compliance teams already rely on. To set up this integration, see the Netskope setup guide.

    • Note on availability: Available in private preview.

  • Nightfall AI: Nightfall integrates with the Claude Compliance API to detect sensitive data (PII, PHI, PCI, secrets, source code) in Claude Enterprise chats and file uploads. The integration is monitor-only, with admin alerts, end-user notifications, and an audit trail in the same workflow as other SaaS connectors. To set up this integration, see the Nightfall AI setup guide.

  • Noma Security: Noma's AI Detection and Response (AI-DR) integration with the Compliance API gives security teams continuous visibility into Claude Enterprise usage, detecting sensitive-data exposure, risky prompts, and policy violations with full behavioral context—so teams can say yes to Claude with governance in place. Learn more about Noma Security's integration with the Claude Compliance API.

  • Obsidian Security: Obsidian extracts posture and activity data from the Compliance API and 200+ other applications. That data is normalized, and enterprise customers use it for continuous governance, drift detection, and the identification and investigation of potential threats. Learn more about Obsidian Security's integration with the Claude Compliance API.

  • Okta: Okta's integration with the Claude Compliance API brings Claude usage into Okta Identity Security Posture Management. Security and compliance teams can contextualize Claude user activity with signals from other identity platforms, SaaS tools, and cloud providers, and surface identity blind spots from one unified view. This enables organizations to continuously assess identity risk posture, detect misconfigurations and risks (such as overprivileged users, dormant accounts, and unused admin keys), remediate issues by severity, and securely deploy AI at scale. Learn more about Okta's integration with the Claude Compliance API.

    • Note on availability: This offering will soon be available in beta to select customers using Okta Identity Security Posture Management alongside either Anthropic’s Claude Enterprise or Claude Platform.

  • Onyx Security: Onyx is the secure AI control plane that gives enterprises observability, security, and governance over AI agents across SaaS, cloud, endpoint, and code. This integration extends Onyx's guardrails and audit trail to Claude deployments—letting security teams monitor usage, enforce policies, prevent data exfiltration, and meet compliance requirements without slowing Claude adoption. To set up this integration, see the Onyx Security setup guide.

  • Opal Security: Opal uses the Compliance API to show security and IAM teams how their organization uses Claude—including MCP server connections and API keys—and to tighten what Claude agents can reach by adjusting entitlements in connected systems, before over-broad access becomes an incident. To set up this integration, see the Opal Security setup guide.

  • Opsin: Opsin provides AI risk and agent governance for Claude Enterprise. Its Compliance API integration surfaces data oversharing, risky user behavior, and agent sprawl within 24 hours, using a context graph that connects identity, data, and model for root-cause remediation. To set up this integration, see the Opsin setup guide.

  • Orca Security: Orca Security extends its unified platform to Claude Enterprise, giving security teams complete visibility into Claude identities, access, AI workspaces, and the sensitive data within them—to surface risk, enforce least privilege, and track compliance. To set up this integration, see the Orca Security setup guide.

  • Origin: Origin is endpoint observability for agentic AI: every AI agent on your fleet, what it did, and where your AI spend goes. The Compliance API adds Claude Enterprise usage from claude.ai and Claude Desktop, attributed to each user and folded into the same record as the agents Origin observes. To set up this integration, see the Origin setup guide.

  • Palo Alto Networks: The Claude Compliance API integration enables organizations to understand what data is being shared with Claude, detect sensitive content and policy violations, identify threats and anomalous behavior, and guide users toward safer AI usage. To set up this integration, see the Palo Alto Networks setup guide.

  • Pi Security: Pi Security uses the Compliance API to understand how engineering teams build with Claude (the tasks they delegate, the workflows they follow, and where security-relevant decisions happen), so its agentic application security guidance reflects real development practice and catches risk earlier in the SDLC. Learn more about Pi Security’s integration with the Claude Compliance API.

  • Pluto Security: Pluto provides real-time visibility and enforcement across the Anthropic ecosystem—Claude Code, Cowork, and Office Agents. It monitors agent activity, detects risks like prompt injection and sensitive-data exposure, identifies malicious ecosystem components, and enforces policies on agent actions, MCPs, connectors, and tool usage. Learn more about Pluto Security's integration with the Claude Compliance API.

  • Proofpoint: Proofpoint’s integration with the Claude Compliance API brings security and governance together across AI interactions. Sensitive data in prompts, responses, and files is protected with DLP, AI-aware classifiers, and Insider Threat signals, while activity is captured and retained for eDiscovery, supervision, and compliance purposes. The result is comprehensive visibility, control, and retention for organizations using Claude, consistent with the controls protecting the rest of their tech stack. To set up this integration, see the Proofpoint setup guide.

  • Radware: Radware Agentic AI Protection integrates with the Compliance API to inspect Claude Enterprise chat interactions for sensitive-data exposure, OWASP LLM and agentic AI violations, and other agentic security threats, helping security teams evaluate posture across agents and tools and prioritize risk. Learn more about Radware's integration with the Claude Compliance API.

  • Rapid7: Rapid7 Surface Command uses the Compliance API to bring Claude Enterprise organizations, users, roles, groups, and settings into its unified asset and identity inventory, correlating each Claude account with identity provider, endpoint, and cloud data so security teams can see who has access to Claude and where privileged access creates risk. To set up this integration, see the Rapid7 setup guide.

  • Reco: Reco monitors Claude Enterprise for AI security threats, posture risks, and identity anomalies. Using the Compliance API, it ingests activity logs and conversation data to detect MCP server abuse, permission escalations, and unauthorized access, surfacing violations mapped to MITRE ATT&CK, OWASP LLM Top 10, and more. Learn more about Reco's integration with the Claude Compliance API.

  • RelativityOne: RelativityOne enables legal, compliance, and security teams to collect Claude Enterprise data directly from the source via the Claude Compliance API. This includes conversation prompt and response data such as chats, uploaded files, and projects. Collected data is automatically mapped, preserved, and processed into a reviewable format, including normalization into Relativity Short Message Format (RSMF). Teams can then quickly analyze conversational evidence with full context while maintaining the metadata and transparency required for defensibility. To set up this integration, see the RelativityOne setup guide.

  • ReliaQuest: The ReliaQuest GreyMatter platform integrates with the Claude Compliance API to bring Claude Enterprise activity data into GreyMatter, giving security and IT teams visibility into activity logs so they can detect threats or unwanted behavior. To set up this integration, see the ReliaQuest setup guide.

  • Reva.ai: Reva brings runtime authorization to Claude Code and Claude Enterprise agents, evaluating policy at the moment of action through pre-tool hooks and Inference Hooks, and checking each request against the agent's purpose and normal patterns to catch drift and misuse that permission checks alone miss. Learn more about Reva.ai's integration with the Claude Compliance API.

  • Rubrik: Rubrik Agent Cloud integrates with the Claude Compliance API to help organizations control how Claude is used at work. Teams can see who is using Claude, review activity when needed, flag risky behavior, and use Rubrik SAGE to create natural-language policies that route alerts to their security tools. To set up this integration, see the Rubrik setup guide.

  • Safeguard: Safeguard integrates with the Claude Compliance API to monitor Claude usage as part of AI-native software supply chain security, surfacing vulnerabilities and risks with AI-driven remediation across the lifecycle. To set up this integration, see the Safeguard setup guide.

  • SailPoint: The SailPoint Claude Compliance API integration streamlines identity and access management by aggregating organizational users, groups, and roles. To set up this integration, see the SailPoint setup guide.

  • Salt Security: Salt Security's Claude Compliance API integration gives security teams a continuous, authoritative inventory of every MCP server connected to Claude Enterprise. It tracks added, removed, and active servers through a single read-only scope that never touches prompts or conversation content. To set up this integration, see the Salt Security setup guide.

  • Saviynt: The Saviynt Claude Compliance API integration streamlines identity governance for Claude Enterprise by aggregating users, groups, and roles to enable centralized visibility, automated access certifications, and seamless lifecycle management. To set up this integration, see the Saviynt setup guide.

  • SentinelOne: SentinelOne's Compliance API integration gives security teams the visibility and control to adopt Claude across the enterprise. Prompt Security scans every prompt and response against your policies, flagging violations in real time. Singularity AI SIEM correlates Claude activity across your security telemetry to accelerate investigation, detection, and response. Learn more about SentinelOne's integration with the Claude Compliance API.

  • Sentra: Sentra's integration lets you discover sensitive data across projects, chats, prompts, and files; identify data exposure risks; and extend data security and compliance controls to your AI environments. To set up this integration, see the Sentra setup guide.

  • Shield: Shield uses the Compliance API to capture Claude Enterprise chats, files, projects, and artifacts into compliant long-term storage, where they are surveilled with behavioral analytics and NLP-based risk detection. This gives regulated financial institutions an examination-ready recordkeeping and eDiscovery layer for their Claude usage. To set up this integration, see the Shield setup guide.

  • Silverfort: Silverfort uses the Compliance API to map Claude identities and activity into its unified identity graph, helping security teams investigate access and surface risks such as dormant privileged users, incomplete offboarding, SSO bypass, public artifacts, exposed tunnel secrets, and ungoverned MCP servers. Learn more about Silverfort's integration with the Claude Compliance API.

  • Smarsh: Smarsh Capture helps organizations monitor and retain Claude Enterprise interactions, so you can adopt and govern AI with confidence and support compliance workflows. It connects directly to the Claude Compliance API to give you structured access to Claude conversations; consistent, complete records; and support for audit and regulatory response. This helps you adopt and govern Claude Enterprise company-wide while staying ahead of evolving regulations. To set up this integration, see the Smarsh setup guide.

  • Snyk: This integration gives security and compliance teams a complete inventory of their Claude Enterprise environment, including models, approved MCP servers, and tool-level permissions, in the platform they already use to govern the rest of the stack. To set up this integration, see the Snyk setup guide.

  • Sola Security: Sola connects to the Compliance API to bring Claude Enterprise activity, user access, and conversation data into Sola's AI-powered security platform, where security teams can query their Claude environment in plain language, correlate it with identity tools, and surface governance risks like overprivileged users and orphaned accounts. To set up this integration, see the Sola Security setup guide.

  • Splunk, a Cisco Company: Splunk ingests Claude Enterprise audit, usage, cost, and spend-limit data through the Compliance API and related Claude APIs, with CIM-normalized events, ready-made detections, and dashboards for security auditing, governance, and usage and spend analytics. To set up this integration, see the Splunk setup guide.

  • Strac: Strac helps enterprises safely adopt Claude by using the Compliance API to detect sensitive-data exposure, monitor usage, and generate audit-ready security insights. To set up this integration, see the Strac setup guide.

  • Straiker: Straiker provides real-time security for Claude Enterprise, detecting prompt injection, data exfiltration, and agentic misuse across Claude chat and Claude Code. Security teams get unified visibility, enforcement, and forensic investigation across all Claude surfaces in a single platform. Learn more about Straiker's integration with the Claude Compliance API.

  • Sumo Logic: Sumo Logic’s integration with the Claude Compliance API brings Claude Enterprise and Claude Platform activity logs into the Sumo Logic Intelligence Operations Platform. Teams can make AI governance a transparent, enterprise-ready operation and reduce risk through real-time monitoring and automated detection, investigation, and response within Sumo Logic. To set up this integration, see the Sumo Logic setup guide.

  • Sun Security: Sun Security uses the Compliance API to discover and inventory the agents, MCP servers, skills, and plugins in use across Claude, Claude Code, and Cowork, enriching that activity with endpoint, SaaS, cloud, and identity context to surface sensitive-data exposure and risky agent behavior. To set up this integration, see the Sun Security setup guide.

  • Surf AI: Surf reads Claude usage from the Compliance API to detect unsanctioned MCP connections, tie each to an accountable owner, and drive remediation. Learn more about Surf AI's integration with the Claude Compliance API.

  • Sysdig: Sysdig detects suspicious Claude credential activity and correlates it with runtime and security events on the same machine, turning isolated API alerts into clear evidence of misuse and allowing security teams to respond to real threats with full context. To set up this integration, see the Sysdig setup guide.

  • Teleskope: Teleskope uses the Compliance API to scan Claude Enterprise conversations and files for sensitive data already present, helping security teams find and investigate exposure and enforce their data security policies. To set up this integration, see the Teleskope setup guide.

  • Tenable: Tenable's integration with the Claude Compliance API will use visibility into user interactions to detect malicious and suspicious activity. This lets organizations safely adopt Claude Enterprise company-wide without losing sight of how users engage with it. To set up this integration, see the Tenable setup guide.

  • Theta Lake: As enterprises deploy Claude across their workforce to unlock productivity and ROI at scale, interactions among humans, AI, and AI agents are producing entirely new user behaviors and a new class of communications. Security, compliance, and legal teams need complete visibility into how Claude is being used. This integration lets organizations use Theta Lake’s Investigation, Analytics, and Regulatory Compliance capabilities, each of which received the top scores in the Gartner® Critical Capabilities. To set up this integration, see the Theta Lake setup guide.

  • Token Security: Token Security integrates with Anthropic's Compliance API to discover, govern, and secure the non-human identities (NHIs) powering Claude usage, surfacing stale keys, ownership gaps, and agent activity within a unified NHI security platform. Learn more about Token Security's integration with the Claude Compliance API.

  • Torch Security: Torch brings Claude Enterprise under identity governance: it reads the Claude org directory and activity feed via the Compliance API, correlates every account to a real identity, and runs access reviews that flag out-of-band (non-SCIM) group grants, orphaned accounts, and dormant access. The integration is read-only and never touches conversation content. To set up this integration, see the Torch Security setup guide.

  • Trellix: The Trellix Claude Compliance API integration uses the Trellix Data Security Engine to check all chat content, artifacts, and responses against customer-defined privacy policies, and it creates detection and audit events in Trellix Helix. Customer-specific patterns and policies already defined for endpoint, server, and collaboration software are applied to Claude as well. To set up this integration, see the Trellix setup guide.

  • TrendAI: TrendAI's integration with the Claude Compliance API automatically collects and monitors Claude chat activity across your organization, scans for prompt injection, harmful content, and sensitive-data leakage, and correlates findings with your broader security signals through SIEM and XDR for investigation and audit-ready compliance and governance. To set up this integration, see the TrendAI setup guide.

  • Twine Security: Twine's AI digital employee, Alex, uses the Compliance API to bring identity governance to Claude Enterprise. It maps who has access and which roles, groups, and connectors they hold, and it flags risks such as accounts provisioned outside the identity provider, with remediation routed for human approval. To set up this integration, see the Twine Security setup guide.

  • Valence Security: Valence integrates with the Compliance API to give security teams visibility into how Claude Enterprise and Claude Platform are used, including users, agents, MCP servers, connectors, and tools. Valence correlates this activity with identities and configurations across the rest of the environment, helping teams detect risky behavior and remediate exposure. To set up this integration, see the Valence Security setup guide.

  • Vanta: Vanta uses the Compliance API to build an AI inventory from Claude Enterprise chats and Claude Code and Cowork sessions in its AI Governance product, so compliance teams can monitor Claude usage and produce audit-ready reports against their policies and controls. Note on availability: This integration is available in beta to select Vanta AI Governance customers using Claude Enterprise, with general availability planned for January 2027. To set up this integration, see the Vanta setup guide.

  • Varonis: The Compliance API integration deepens Varonis' support for Claude, enabling security and governance teams to monitor usage, investigate misuse across full sessions, and assess AI-related risk with data context. To set up this integration, see the Varonis setup guide.

  • Vega: Vega ingests your organization's Compliance API activity feed, normalizes it to a common security schema, and lets your team search, run detections on, alert on, and investigate Claude audit events alongside the rest of your security telemetry. Learn more about Vega's integration with the Claude Compliance API.

  • Venice: Venice uses the Compliance API to discover Claude Enterprise users and correlate AI agents with their owners' identities, scoring each one's blast radius and flagging standing privilege so security teams can move it to just-in-time access. Learn more about Venice's integration with the Claude Compliance API.

  • Vero Security: Vero Security integrates with the Compliance API to provide security insights for enterprises, enabling full context for governance and policy enforcement so teams can monitor, manage, and safely scale Claude adoption across the organization. Learn more about Vero Security's integration with the Claude Compliance API.

  • Willow: Willow gives every AI agent an identity and permissioned access to the right tools and skills, with a full audit trail. Through its integration with the Compliance API, Willow extends that governance to Claude usage so security teams can see and control agent activity across the organization. To set up this integration, see the Willow setup guide.

  • WithWings: WithWings uses the Compliance API to discover the AI agents and sessions across a Claude Enterprise environment, map their identities, permissions, and integrations, and assess whether each agent's actions stay aligned with its original purpose, detecting drift between intent and behavior. To set up this integration, see the WithWings setup guide.

  • Wiz: The Wiz connector for the Claude Compliance API allows organizations to discover AI projects, models, and users while identifying security risks like elevated roles or sensitive data within knowledge bases. It also maps identity relationships and tracks model usage across the enterprise. Learn more about Wiz's integration with the Claude Compliance API.

  • Zenity: Zenity automatically discovers and inventories all Claude agents, MCP servers, connected resources, and non-human identities, mapping their relationships and security posture from the moment a session starts. To set up this integration, see the Zenity setup guide.

  • Zscaler: By integrating with the Claude Compliance API, Zscaler provides deep visibility into and granular control over every Claude prompt created by an enterprise user. Zscaler Data Security and DLP workflows help administrators strengthen their data protection programs through detailed analysis of organizational data and activity logs extracted from Claude. This enables faster enforcement actions to prevent data loss across multiple exfiltration channels. To set up this integration, see the Zscaler setup guide.
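
Several of the identity integrations above (such as Torch Security, Sola Security, and Silverfort) correlate Claude accounts with an identity provider to flag risks like orphaned accounts, dormant access, or out-of-band group grants. Here is a minimal sketch of that kind of access review, assuming the account data has already been exported. The `Account` fields, the `review_access` function, the finding labels, and the 90-day dormancy threshold are all hypothetical. They aren't the Compliance API schema or any vendor's implementation.

```python
from dataclasses import dataclass
from datetime import date, timedelta
from typing import Dict, Iterable, List, Optional, Tuple


# Hypothetical record shape; not the Compliance API schema.
@dataclass(frozen=True)
class Account:
    email: str
    last_active: Optional[date]            # None means no recorded activity
    non_scim_groups: Tuple[str, ...] = ()  # groups granted outside SCIM


def review_access(
    accounts: Iterable[Account],
    idp_emails: Iterable[str],
    today: date,
    dormant_days: int = 90,  # assumed threshold; set it to match your policy
) -> Dict[str, List[str]]:
    """Return {email: [findings]} for accounts with at least one finding."""
    known = {email.lower() for email in idp_emails}
    cutoff = today - timedelta(days=dormant_days)
    report: Dict[str, List[str]] = {}
    for account in accounts:
        findings = []
        # Orphaned: no matching identity in the identity provider.
        if account.email.lower() not in known:
            findings.append("orphaned")
        # Dormant: never active, or last active before the cutoff date.
        if account.last_active is None or account.last_active < cutoff:
            findings.append("dormant")
        # Out-of-band: holds a group that SCIM did not provision.
        if account.non_scim_groups:
            findings.append("out-of-band grant")
        if findings:
            report[account.email] = findings
    return report
```

A review like this only needs directory and activity metadata, which is why it can run without reading conversation content.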
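
Many of the data security integrations above (such as Teleskope, Strac, and Trellix) check Claude Enterprise content for sensitive data. Here is a minimal sketch of one simple approach, pattern matching, assuming the messages have already been retrieved as text. The message fields (`id`, `text`), the function names, the finding labels, and the two patterns are hypothetical examples. They aren't the Compliance API schema or any vendor's detection logic, which may rely on very different techniques.

```python
import re
from typing import Dict, Iterable, List, Tuple

# Hypothetical example patterns; a real policy would cover many more types.
SSN_LIKE = re.compile(r"\b\d{3}-\d{2}-\d{4}\b")
CARD_LIKE = re.compile(r"\b\d(?:[ -]?\d){12,18}\b")  # 13 to 19 digits


def luhn_ok(digits: str) -> bool:
    """Luhn checksum, used to discard digit runs that can't be card numbers."""
    total = 0
    for position, char in enumerate(reversed(digits)):
        value = int(char)
        if position % 2 == 1:  # double every second digit from the right
            value *= 2
            if value > 9:
                value -= 9
        total += value
    return total % 10 == 0


def scan_messages(messages: Iterable[Dict[str, str]]) -> List[Tuple[str, str]]:
    """Return (message id, label) pairs. The id/text keys are assumed."""
    findings = []
    for message in messages:
        text = message["text"]
        if SSN_LIKE.search(text):
            findings.append((message["id"], "ssn"))
        # Strip separators from each candidate before running the checksum.
        candidates = (re.sub(r"\D", "", m.group()) for m in CARD_LIKE.finditer(text))
        if any(luhn_ok(candidate) for candidate in candidates):
            findings.append((message["id"], "card"))
    return findings
```

The findings hold only the message ID and a label, so the sensitive value isn't copied into downstream alerts. This kind of scan applies to Claude Enterprise only, because conversation content isn't available through the Compliance API for the Claude Platform.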
