Connect to Microsoft 365

Connecting Microsoft 365 lets Claude search, analyze, and act on your Outlook email and calendar and your OneDrive files. A work or school account also adds SharePoint and Teams. Ask Claude for what you need, and it pulls the right information or takes the action.

The Microsoft 365 connector is available on all Claude plans: Free, Pro, Max, Ultra, Team, and Enterprise. You can connect a personal Microsoft account on Free, Pro, Max, and Ultra plans.

You can connect one Microsoft account at a time. Go to the section for your account:

  • Work or school account

  • Personal account

The sections after those two apply to both account types.

Work or school account

Your company or school gives you this account, which is tied to a Microsoft Entra tenant. It connects SharePoint, OneDrive, Outlook, and Teams. If your admin has enabled write tools, Claude can also draft and send emails, manage calendar events, create and update files, and send Teams messages. If you're not sure whether your account qualifies, check with your IT administrator.

Before you connect

Before anyone in your organization can connect, an admin needs to set up Microsoft 365. On Team and Enterprise plans, your Claude organization Owner or Primary Owner enables Microsoft 365 for the organization. In every tenant, a Microsoft Entra Global Administrator also needs to grant a one-time consent. For details on the admin side, see Set up the Microsoft 365 connector.

Connect your account

Once your admin has finished setup:

  1. Find Microsoft 365 in the list and click “Add.”

  2. Choose “Work or school account,” if you're asked.

  3. Sign in with that account when prompted.

Note: Once you've connected Microsoft 365 to your Claude account, you can also use it on Claude for iOS and Claude for Android.

What Claude can do

SharePoint and OneDrive

  • Search documents across SharePoint sites and libraries to locate project specifications, strategic plans, and other business documents.

  • Access and analyze files stored in your OneDrive, so you don't have to upload them manually.

  • Consolidate information from distributed file locations and analyze trends across multiple documents.

Outlook email

  • Search email threads and conversations to track project status, client feedback, and team alignment.

  • Access message content and metadata, filtering by date, sender, subject, and other criteria.

  • Find specific information from past correspondence.

Outlook Calendar

  • Review meeting summaries, attendee information, and content to prepare for upcoming meetings or catch up on ones you missed.

  • Analyze scheduling patterns and track project decisions.

Teams

  • Access Teams chat messages and channel discussions where you're a participant.

  • Review team collaboration patterns and find decisions made across conversations.

Write tools

If your admin has enabled write tools for your organization, Claude can also:

  • Draft, send, and organize email, including managing categories, inbox rules, and automatic replies.

  • Create, update, and delete calendar events, and send invitations to attendees.

  • Create and update files in OneDrive and SharePoint.

  • Send a Teams chat message, post or reply in a channel, or start a new chat.

When Claude sends an email, it includes a message header identifying it as agent-initiated. Teams messages, file writes, and calendar writes aren't currently tagged. Write tools are subject to per-user limits.
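
If you want to look for that header in a message you saved as an .eml file, one approach is to list the headers that aren't part of an everyday email. This is a minimal sketch using Python's standard email package. This article doesn't name the header, so the sketch doesn't search for a specific one. The function name, the list of common headers, and the X-Example-Agent-Initiated header in the sample message are all hypothetical.

```python
from email import message_from_bytes, policy

# Assumption: an illustrative, incomplete list of headers to hide.
COMMON_HEADERS = {
    "from", "to", "cc", "subject", "date", "message-id",
    "mime-version", "content-type", "content-transfer-encoding",
}


def uncommon_headers(raw_message: bytes) -> dict:
    """Hypothetical helper: return headers outside COMMON_HEADERS as name -> value."""
    message = message_from_bytes(raw_message, policy=policy.default)
    return {
        name: str(value)
        for name, value in message.items()
        if name.lower() not in COMMON_HEADERS
    }


# Hypothetical sample: the X-Example-* header is a placeholder, not the real name.
SAMPLE = (
    b"From: sender@example.com\r\n"
    b"To: recipient@example.com\r\n"
    b"Subject: Status update\r\n"
    b"X-Example-Agent-Initiated: true\r\n"
    b"\r\n"
    b"Hello\r\n"
)

if __name__ == "__main__":
    print(uncommon_headers(SAMPLE))
```

A real message usually carries many transport headers as well, so expect to read through the output by hand.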

Note: Attachments aren't currently supported in write tools. Claude can't send, forward, or draft emails with attachments.

Note: On Team and Enterprise plans, your admin can set each Teams write tool separately. If your organization added the Microsoft 365 connector before the Teams write tools launched in September 2026, these tools may be blocked by default until your admin turns them on.

On Team and Enterprise plans, in chat and Cowork, Claude asks you to confirm each time before it sends a chat message or posts or replies in a channel. There are two exceptions:

  • Your admin set the Teams tool for that action to Always allow on or after November 9, 2026.

  • Your organization added the Microsoft 365 connector for the first time after November 9, 2026.

In those cases, Claude still asks by default, but you can choose Always allow for the tool if your admin allows it. If you chose Always allow for the tool in the past, that earlier choice can take effect right away, so Claude can stop asking you.

On or after December 9, 2026, you can choose Always allow for any of these tools your admin sets to Always allow.

These exceptions don't apply in organizations that have enabled HIPAA.

On Free, Pro, Max, and Ultra plans, outside “Automatically approve” mode, Claude asks by default, and you can choose Always allow for these tools, as for any other tool.

“Automatically approve” mode and scheduled tasks are different: if your admin sets one of these tools to Always allow, Claude may use it without asking anyone first. This applies in “Automatically approve” mode and in some scheduled tasks, such as a cloud scheduled task set to “Automatically approve” or a Claude Code routine.
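
The plan, date, and HIPAA conditions overlap, so it can help to read them as a single decision. This sketch is one reading of when you can choose Always allow for a Teams write tool in chat or Cowork, outside “Automatically approve” mode. It isn't how Claude implements the check, and the function and parameter names are hypothetical. Organizations that have enabled HIPAA aren't part of the December 9 change either.

```python
from datetime import date
from typing import Optional

INDIVIDUAL_PLANS = {"Free", "Pro", "Max", "Ultra"}
EXCEPTION_DATE = date(2026, 11, 9)


def can_choose_always_allow(
    plan: str,
    limit_removed: bool = False,
    hipaa: bool = False,
    admin_allows: bool = False,
    admin_set_on: Optional[date] = None,
    connector_added_on: Optional[date] = None,
) -> bool:
    """Hypothetical model of whether a user can pick Always allow."""
    if plan in INDIVIDUAL_PLANS:
        return True
    # HIPAA rules out every exception, including the December 9 change.
    # admin_allows stands for "if your admin allows it".
    if hipaa or not admin_allows:
        return False
    # The limit is removed on or after December 9, 2026.
    # admin_set_on is when the admin set the tool to Always allow, if they did.
    if limit_removed and admin_set_on is not None:
        return True
    # The admin setting counts "on or after" November 9.
    if admin_set_on is not None and admin_set_on >= EXCEPTION_DATE:
        return True
    # The first-time connector setup counts only "after" November 9.
    return connector_added_on is not None and connector_added_on > EXCEPTION_DATE
```

Under this reading, a Team plan user whose admin set the tool to Always allow in October 2026 keeps confirming each message until the limit is removed on or after December 9, 2026.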

Claude can always search and analyze your data. Your admin decides whether Claude can also take actions like sending email, updating your calendar, creating files, or sending Teams messages. Claude can't change Teams settings or permissions.

For the full list of permissions the integration requests, see Set up the Microsoft 365 connector or the Microsoft 365 connector security guide.

Disconnect your account

Disconnecting removes Claude's access to your Microsoft 365 data. Reconnecting later doesn't require admin reapproval as long as your admin's consent is still active.

  1. Find Microsoft 365 in your connected services.

  2. Click “Disconnect.”

Fix authentication issues

  • Confirm you chose “Work or school account,” or sign in with a work or school account if you weren't asked which account to connect. A work or school account can't sign in through “Personal account.”

  • Confirm your Microsoft 365 license is active.

  • If you're not a Microsoft Entra Global Administrator, check with your admin that tenant-wide consent has been granted for Microsoft 365. Without this, you'll see an error during authentication.

  • Your IT team may need to approve third-party app access. If your organization restricts unapproved apps, ask your admin to check organizational policies.

  • If Microsoft keeps asking you to verify or sends you back to sign in, a Conditional Access policy may be blocking the connection. Ask your Microsoft Entra admin to review “Conditional Access is blocking the connection.”

  • Try a different browser, or disable ad blockers and privacy extensions that might block authentication popups.

  • Clear cookies and cache and try again.

Frequently asked questions

Can Claude modify my Microsoft 365 data?

Only if your admin has enabled write tools. When they're enabled, Claude can draft and send emails, manage calendar events, create and update files, and send Teams messages (a chat message, a post or reply in a channel, or a new chat), always within your existing Microsoft 365 permissions. When they're not enabled, the integration is read-only. Either way, Claude can't change Teams settings or permissions. Attachments also aren't supported in write tools, so Claude can't send, forward, or draft emails with attachments.

Does Claude search shared drives and team sites?

Yes. Claude can search any SharePoint sites and shared drives you have permission to access, including team sites, communication sites, document libraries, and shared OneDrive folders.

Can I point my project at a specific SharePoint site?

No. The Sites.Selected permission isn't supported, so you can't scope the Microsoft 365 connector to an allowlist of specific SharePoint sites. The connector searches across all SharePoint content you already have permission to access.

Can Claude search shared mailboxes?

Yes. Claude can search shared mailboxes you have delegate access to in Microsoft 365. This includes full access shared mailboxes and folder-level delegation, such as when you can see only the inbox of another mailbox. Search access follows your existing Microsoft 365 permissions: if you can open a shared mailbox in Outlook, Claude can search it.

Why don't I see write tools?

Write tools require extra setup on the admin side: a Microsoft Entra administrator needs to consent to updated permissions, and your organization needs to enable write tools for your account. If you connected before write tools (or the Teams write tools) launched, ask your admin to complete both steps. On or after December 9, 2026, write tools that are still blocked by default will be turned on and set to Needs approval, unless your admin has set those tools, or the whole connector, to Blocked. For details, see Set up the Microsoft 365 connector.
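
The December 9 change depends on the difference between a tool that is blocked by default and one your admin blocked on purpose. This minimal sketch models that difference. The function, its parameters, and the “Blocked by default” label are hypothetical. The change takes effect on or after December 9, 2026, and organizations that have enabled HIPAA aren't part of it.

```python
def write_tool_setting(
    change_applied: bool,
    current: str,
    admin_blocked_tool: bool = False,
    admin_blocked_connector: bool = False,
) -> str:
    """Hypothetical model of a write tool's setting before or after the change."""
    # An explicit admin block on the tool or the connector always wins.
    if admin_blocked_tool or admin_blocked_connector:
        return "Blocked"
    # "Blocked by default" is an illustrative label for an untouched default.
    if current == "Blocked by default" and change_applied:
        return "Needs approval"
    return current
```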

Why does Claude ask me to confirm before it sends or changes something?

By default, in chat and Cowork outside “Automatically approve” mode, Claude asks you to confirm each time it sends or forwards an email; sends a Teams message; creates, changes, deletes, or responds to a calendar event; or sets an automatic reply. In “Automatically approve” mode, these actions can run without asking you, unless an automated check flags them as risky or your organization requires approval. The check can miss risky actions. To approve them yourself, use Manual mode or set the tool's permission to “Always ask” if that option is available. On Free, Pro, Max, and Ultra plans, you can choose Always allow for any of these tools, and Claude then uses that tool without asking you each time.

On Team and Enterprise plans, Claude asks each time for these tools, unless your admin has set that tool to Always allow on or after November 9, 2026, or your organization added the Microsoft 365 connector for the first time after November 9, 2026. In those cases, you can choose Always allow for the tool if your admin allows it. If you chose Always allow for the tool in the past, that earlier choice can take effect right away, so Claude can stop asking you. These exceptions don't apply in organizations that have enabled HIPAA.

"Automatically approve" mode and scheduled tasks are different: if your admin sets one of these tools to Always allow, Claude may use it without asking anyone first. This applies in "Automatically approve" mode and in some scheduled tasks, such as a cloud scheduled task set to "Automatically approve" or a Claude Code routine.

Can Claude access private Teams channels?

Only ones you're a member of. Claude mirrors your Microsoft 365 permissions, so if you can see a private channel, Claude can search it; if you're not a member, it can't.

Why can't Claude open a file or email I can open?

Your organization may block some Microsoft Purview sensitivity labels in Claude (Enterprise plans). The connector then refuses a file or email with a blocked label, or one whose label can't be determined, even when you can open it in Microsoft 365. Mail folder lists leave these emails out. Learn more in Block files and email from Claude by sensitivity label.
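
The rule is stricter than a plain blocklist, because an item whose label can't be determined is refused too. This sketch shows that behavior as described here, not the connector's own code. The function, the UNDETERMINED marker, and the label names are hypothetical, and it covers only the label rule in an organization that blocks at least one label.

```python
# Hypothetical marker for "the label couldn't be determined".
UNDETERMINED = object()


def connector_refuses(label, blocked_labels: set) -> bool:
    """Hypothetical model of label blocking."""
    # Fail closed: an unknown label is treated like a blocked one.
    if label is UNDETERMINED:
        return True
    return label in blocked_labels


# Hypothetical label name, for illustration only.
BLOCKED = {"Highly Confidential"}
```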

What if I try to connect before my admin has set things up?

You'll see an error saying that an administrator must grant app permissions before you can connect. Ask your organization's Microsoft Entra Global Administrator to complete consent. If you're on a Team or Enterprise plan, your Claude organization Owner or Primary Owner also needs to enable Microsoft 365 in organization settings.


Personal account

On Free, Pro, Max, and Ultra plans, you can connect a personal Microsoft account, such as an Outlook.com, Hotmail, Live, or MSN account. It connects Outlook and OneDrive, and Claude can also draft and send emails, manage calendar events, and create and update files. You don't need an admin to set it up. This option isn't shown on Team and Enterprise plans.

Connect your account

  1. Find Microsoft 365 in the list and click “Connect.”

  2. Choose “Personal account.”

  3. Sign in with that account when prompted.

Note: Use Claude on the web to choose a personal account. Once you've connected Microsoft 365 to your Claude account, you can also use it on Claude for iOS and Claude for Android.

What Claude can do

OneDrive

  • Access and analyze files stored in your OneDrive, so you don't have to upload them manually.

  • Consolidate information from distributed file locations and analyze trends across multiple documents.

Outlook email

  • Search email threads and conversations to track project status, client feedback, and team alignment.

  • Access message content and metadata, filtering by date, sender, subject, and other criteria.

  • Find specific information from past correspondence.

Outlook Calendar

  • Review attendee information and content to prepare for upcoming meetings or catch up on ones you missed.

  • Analyze scheduling patterns and track project decisions.

Write tools

Write tools are included. Claude can always search and analyze your data, and when you ask, it can also:

  • Draft, send, and organize email, including managing categories and moving messages to Deleted Items.

  • Create, update, and delete calendar events, and send invitations to attendees.

  • Create, update, rename, move, and delete files in OneDrive (deleted files go to the recycle bin).

In chat, outside “Automatically approve” and “Skip all approvals” modes, Claude asks before it sends, creates, changes, moves, or deletes anything. In “Automatically approve” mode, these actions can run without asking you, unless an automated check flags them as risky or your organization requires approval. The check can miss risky actions. To approve them yourself, use Manual mode or set the tool's permission to “Always ask” if that option is available. Searching and reading run without asking. You can change each tool's permission under Tool permissions.
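
The default behavior across modes can be sketched as a short decision. This is a simplified reading of the rules, not Claude's implementation, and the function, parameter, and action names are hypothetical. It leaves out “Skip all approvals” mode and covers the case where you haven't changed the tool's permission, other than setting it to “Always ask” if that option is available.

```python
READ_ACTIONS = {"search", "read"}


def asks_first(
    action: str,
    mode: str,
    flagged_risky: bool = False,
    org_requires_approval: bool = False,
    always_ask: bool = False,
) -> bool:
    """Hypothetical model of whether Claude prompts before an action in chat."""
    # Searching and reading run without asking.
    if action in READ_ACTIONS:
        return False
    if mode == "Automatically approve":
        # flagged_risky comes from an automated check that can miss risky actions.
        # Setting the tool to "Always ask" lets you approve actions yourself.
        return flagged_risky or org_requires_approval or always_ask
    # Outside "Automatically approve" and "Skip all approvals", Claude asks before a write.
    return True
```

The case to notice is a risky write in “Automatically approve” mode that the check doesn't flag: with no other condition set, it runs without a prompt.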

Emails Claude sends, forwards, or drafts include a header identifying the emails as agent-initiated. Drafts Claude didn’t create and calendar invitations aren’t tagged. Write tools are subject to per-user limits.

Note: Attachments aren't currently supported in write tools, so Claude can't send, forward, or draft emails with attachments.

A personal account doesn't include SharePoint, Teams, meeting summaries, inbox rules, automatic replies, shared mailboxes or calendars, or finding times when other people are free. Claude searches your own OneDrive, including shared items you've added to it.

For the full list of permissions a personal account requests, see Personal Microsoft accounts in the security guide.

Disconnect your account

  1. Find Microsoft 365 in your connected services.

  2. Click “Disconnect.”

Disconnecting removes Claude's access, and Claude no longer reads or changes anything in that Microsoft account. The permission you gave Claude stays active in your Microsoft account until you remove it there. Learn more about managing apps that have permissions for your Microsoft account (Microsoft sign-in required).

Fix authentication issues

  • Confirm you chose “Personal account.” A personal account can't sign in through “Work or school account.” If you weren't asked which account to connect, Microsoft 365 may already be connected. To switch accounts, disconnect and connect again.

  • Try a different browser, or disable ad blockers and privacy extensions that might block authentication popups.

  • Clear cookies and cache and try again.

Frequently asked questions

Can Claude modify my Microsoft 365 data?

Only through write tools, which are on unless you turn them off under Tool permissions. Attachments aren't supported in write tools, so Claude can't send, forward, or draft emails with attachments.

Does Claude search shared drives and team sites?

No. Claude searches your own OneDrive, including shared items you've added to it.

Why don't I see write tools?

Check that the tools are on under Tool permissions.


Use Microsoft 365 with Claude

Ask Claude a question that needs information from your Microsoft 365 data. Claude detects which tools it needs and retrieves the relevant content.

Example queries:

  • "Find the Q4 strategic planning document in SharePoint."

  • "Summarize email conversations about the product launch."

  • "What discussions happened in the Teams channel about the marketing campaign?"

  • "Review meeting notes from last week's leadership sync."

  • "Draft a reply to the latest email from the vendor, but don't send it."

  • "Schedule a 30-minute sync with the design team next Tuesday."

  • "Post a summary of this thread in the #project-updates channel in Teams."

Examples that name SharePoint or Teams need a work or school account.


Supported file types

When reading files from SharePoint and OneDrive, Claude can open these formats:

  • Word, Excel, and PowerPoint, including older .doc, .xls, and .ppt files

  • PDF

  • Plain-text files: .txt, .md, .csv, .tsv, .json, .xml, .html, .htm, and .log

Files in any other format can't be read. They still appear in search results because they're ordinary files in your libraries, but when Claude tries to open one, you'll see a "mime type '...' is not allowed" error.

Note: OneNote isn't supported. With a work or school account, notebooks show up in search results, but read attempts return a "mime type 'application/msonenote' is not allowed" error. To bring OneNote content into Claude, export pages or sections to Word or PDF in the same library.
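
If you have a list of file names and want to spot the ones to convert first, a rough check by extension may be enough. This is a minimal sketch with a hypothetical function name and sample file names. It assumes .docx, .xlsx, and .pptx are the current Word, Excel, and PowerPoint formats meant here. The error messages refer to MIME types, so an extension is only an approximation of what the connector accepts.

```python
from pathlib import PurePath

READABLE_EXTENSIONS = {
    # Assumption: .docx, .xlsx, and .pptx cover the current Office formats.
    ".docx", ".xlsx", ".pptx",
    ".doc", ".xls", ".ppt",
    ".pdf",
    ".txt", ".md", ".csv", ".tsv", ".json", ".xml", ".html", ".htm", ".log",
}


def likely_unreadable(file_names: list) -> list:
    """Hypothetical helper: return names whose extension isn't in the supported set."""
    return [
        name
        for name in file_names
        # Compare in lowercase so "Report.PDF" matches ".pdf".
        if PurePath(name).suffix.lower() not in READABLE_EXTENSIONS
    ]


if __name__ == "__main__":
    # Hypothetical file names, for illustration only.
    print(likely_unreadable(["Report.PDF", "budget.xls", "Notes.one", "diagram.png"]))
```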


Manage your connection

Turn individual tools on or off

You can selectively turn off specific tools within Microsoft 365. For example, you might keep document search on but turn off email access. To do this:

  1. Click “Microsoft 365.”

  2. Toggle the tool on or off under Tool permissions.

Turn the connector on or off per chat

You can also enable or disable Microsoft 365 in a specific conversation.

  1. Click the “+” button in the lower-left corner of the chat window.

  2. Hover over “Connectors.”

  3. Find Microsoft 365 in the list and toggle it on or off.

Switch accounts

On Free, Pro, Max, and Ultra plans, to switch between a work or school account and a personal account, disconnect and connect again.


What Claude can access

Microsoft 365 stays under your control once connected. A few things to keep in mind:

  • Your permissions apply. Claude can only access data you can already see in Microsoft 365. If you don't have access to a SharePoint site or aren't a member of a private Teams channel, Claude can't reach that content either.

  • On your request. Claude accesses Microsoft 365 when you ask, or when a scheduled task you set up needs it.

  • You can disconnect at any time. Use the steps for your account to remove Claude's access.


Troubleshooting

Claude says it can't find a document I know exists

  1. Verify you can access the document directly in Microsoft 365.

  2. Make sure the document is in SharePoint or OneDrive, not stored locally on your machine.

  3. If the file was uploaded recently, try again later. New files may take time to become searchable.

  4. With a work or school account:

    1. Your organization may block the document's sensitivity label (Enterprise plans), which can leave it out of search results. See “Why can't Claude open a file or email I can open?” in Frequently asked questions.

    2. Try specifying the SharePoint site or library name in your prompt.

  5. Search by exact file name or unique keywords from the document.

  6. If SharePoint's own search finds a file but Claude doesn't, ask your Microsoft 365 admin to review “Claude doesn't find files that SharePoint search finds.”

Search results are incomplete or irrelevant

  • Be specific about what you're looking for.

  • Specify locations, such as site names, date ranges, or document types.

  • Use exact phrases for better matching.

  • Break complex questions into simpler, more focused ones.

  • Double-check spelling of names, projects, or technical terms.


Frequently asked questions

How do I tell Claude to search a specific place?

Be specific in your prompts:

  • "Search the Engineering team site in SharePoint for architecture documents."

  • "Find emails from the last week about the Q4 budget."

  • "Show me Teams discussions with Sarah about the product roadmap."

  • "Find PowerPoint presentations in SharePoint about sales strategy."

Prompts that name SharePoint or Teams need a work or school account.

Why can't Claude read OneNote notebooks?

OneNote isn't currently a supported file type. With a work or school account, notebooks show up in SharePoint search results because they're ordinary files in your libraries, but Claude can't open them, so read attempts return a "mime type 'application/msonenote' is not allowed" error. To work with OneNote content in Claude, export pages or sections to Word or PDF. For the full list of formats Claude can read, see Supported file types above.

Can Claude search archived emails?

Yes, but only if they're in your primary mailbox. Claude can search every folder in your primary Outlook mailbox, including its Archive folder. Claude doesn't search the separate Online Archive mailbox (also called the In-Place Archive), so messages that a retention policy has moved there won't appear in results. To work with one of those messages, move it back into a folder in your primary mailbox, or open it in Outlook and paste the content into your chat.

Can Claude summarize long email threads?

Yes. Try a prompt like "Summarize the email thread about the vendor selection process." Claude will read the thread and provide a summary with key points and decisions.
