Designate support contacts for human support

Designate support contacts to choose which members of your organization can open tickets with Anthropic's human support team. Users who aren't designated as support contacts get help from AI support, which can answer many common questions instantly.

This feature is available on the Enterprise plan and can be configured by Primary Owners and Owners.

The Support contacts setting controls who can reach Anthropic's human support team. To tell members which person inside your organization to contact for help with Claude, use the internal help contact setting instead (see Set an internal help contact for your organization).

How support routing works

When support contacts are turned on, members of designated groups can reach human support. Everyone else in your organization gets AI support, which handles most questions instantly.

When support contacts are turned off, everyone in your organization gets AI support and no one is routed to a human.

You can also extend human support to all Admins and Owners by checking "Always include Admins and Owners" when you configure support contacts.
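
The routing rules above can be read as a short decision function. The sketch below is only a way to reason about the outcome for a given user, not Anthropic's implementation or an API you can call. The names SupportSettings and support_channel, the role strings, and the group names are hypothetical.

```python
from dataclasses import dataclass

ADMIN_ROLES = frozenset({"Admin", "Owner"})


@dataclass(frozen=True)
class SupportSettings:
    """Hypothetical model of the Support contacts setting."""

    enabled: bool
    always_include_admins_and_owners: bool
    designated_groups: frozenset


def support_channel(settings, role, groups):
    """Hypothetical helper: return "human" or "ai" for one user."""
    # Feature turned off: no one is routed to a human.
    if not settings.enabled:
        return "ai"
    # The checkbox covers Admins and Owners regardless of their groups.
    if settings.always_include_admins_and_owners and role in ADMIN_ROLES:
        return "human"
    # Membership in any designated group grants human support.
    if not settings.designated_groups.isdisjoint(groups):
        return "human"
    return "ai"


# "central-it" and "sales" are hypothetical group names.
settings = SupportSettings(True, True, frozenset({"central-it"}))
print(support_channel(settings, "User", {"central-it"}))  # human
print(support_channel(settings, "User", {"sales"}))  # ai
print(support_channel(settings, "Admin", set()))  # human
```

The toggle is checked first because turning the feature off sends everyone to AI support, including Admins and Owners.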

Default settings at launch

When the Support contacts setting becomes available, the feature is turned on and "Always include Admins and Owners" is checked by default. This preserves existing behavior: your Admins and Owners keep human support access without any configuration, and other users get AI support unless you add them to a designated group.

To grant human support access to additional users (such as a central IT team), add them to a group and designate that group in organization settings. To remove human support access for Admins and Owners, uncheck "Always include Admins and Owners".
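
To see how these two changes shift access away from the defaults, here is a minimal sketch that lists who keeps human support while the feature is turned on. The roster, the group names, and the human_support_users function are hypothetical. It also assumes that an Admin who belongs to a designated group keeps access through that group after the checkbox is cleared.

```python
# Hypothetical roster: user name -> (role, group memberships).
ROSTER = {
    "ana": ("Owner", set()),
    "ben": ("Admin", {"central-it"}),
    "cam": ("User", {"central-it"}),
    "dee": ("User", {"sales"}),
}


def human_support_users(roster, designated=frozenset(), include_admins=True):
    """Hypothetical helper: sorted names of users who can reach human support.

    The default arguments mirror the launch defaults: no designated groups
    and the Admins and Owners checkbox checked.
    """
    return sorted(
        name
        for name, (role, groups) in roster.items()
        # Assumption: the checkbox and group membership grant access independently.
        if (include_admins and role in {"Admin", "Owner"})
        or not groups.isdisjoint(designated)
    )


# Launch defaults: only Admins and Owners.
print(human_support_users(ROSTER))  # ['ana', 'ben']
# Designate the IT group: its members are added.
print(human_support_users(ROSTER, {"central-it"}))  # ['ana', 'ben', 'cam']
# Uncheck the box as well: only members of the IT group remain.
print(human_support_users(ROSTER, {"central-it"}, False))  # ['ben', 'cam']
```

Under these assumptions, unchecking the box with no group designated leaves no one with human support, so designate a group first.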

Configure support contacts

Before configuring support contacts, make sure the groups you want to designate already exist in organization settings. Groups can be synced from your identity provider through SCIM or created manually. For more information, see Manage groups and group spend limits on Enterprise plans.

To configure support contacts:

  1. In organization settings, find the Support contacts section and toggle the feature on.

  2. Select the groups whose members should receive human support.

  3. Check or uncheck "Always include Admins and Owners" to control whether your organization's Admins and Owners can reach human support.

  4. Save your changes.

To stop routing anyone to human support, turn the Support contacts toggle off. All users in your organization, including Admins and Owners, will then receive AI support only.

When changes take effect

The Support contacts setting will be available in organization settings starting June 1, 2026. Changes you make between June 1 and June 8 don't affect support routing during that window, and organization settings will show a notice that changes are pending until the feature takes effect.

On June 8, 2026, the setting will take effect for all Enterprise plan organizations. Once it takes effect, users who aren't designated as support contacts can access only AI support.
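
The two dates split the rollout into three phases, which can be sketched as a date comparison. The rollout_phase function and the phase labels are hypothetical. The sketch treats June 8 as active because the setting takes effect on that date, and it ignores time of day and time zone because neither is specified here.

```python
from datetime import date

SETTING_AVAILABLE = date(2026, 6, 1)
SETTING_EFFECTIVE = date(2026, 6, 8)


def rollout_phase(today):
    """Hypothetical helper: describe the setting's state on a given date."""
    if today < SETTING_AVAILABLE:
        return "unavailable"  # the setting isn't in organization settings yet
    if today < SETTING_EFFECTIVE:
        return "pending"  # configurable, but routing is unaffected
    # The setting takes effect on June 8.
    return "active"


print(rollout_phase(date(2026, 5, 31)))  # unavailable
print(rollout_phase(date(2026, 6, 4)))  # pending
print(rollout_phase(date(2026, 6, 8)))  # active
```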
