Set a default model for your organization

This guide explains how to choose the Claude model that new conversations start on across your organization. You can set one default for your whole organization, or set different defaults for specific custom roles. You can also make every new conversation start on your default model and effort level, even after users pick a different model.

Default model settings are available for Enterprise plan organizations. Primary Owners, Owners, and members whose custom role grants the Identity & Access permission can manage them in Organization settings > Models.

You can also set the default effort level that new conversations start on, or leave it on Anthropic's recommended default effort. To control which models members can use and cap the effort level they can select, see Manage model access for your organization.


How default models work

When you set or change a default model, it replaces the model currently selected in each member’s model picker. New conversations in chat, Cowork, Claude Code, Claude for Office, Claude Design, and Claude Science then start on the model you’ve chosen.

Note: Not all models are available in every product. If the default model you selected isn't available in a product, that product uses Anthropic’s recommended default instead.

Users can still select a different model for any conversation. By default, Claude remembers each user's last selection, so their next conversation starts on whichever model they last used. When you update the default again, the new default replaces their selection. To have every new conversation start on the default instead, see Always start new chats on the default model below.

For example, you set the organization default to Claude Sonnet 4.6, and every member’s new conversations start on Sonnet 4.6. A member switches a conversation to Claude Opus 4.7, so their next conversations start on Opus 4.7. When you later change the organization default, the new default replaces their selection again. If you instead keep Sonnet 4.6 as the default and turn on Always start with the default model and effort level, their next chat starts on Sonnet 4.6 no matter which model they used last.
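The short Python sketch below walks through this behavior for one organization. It is an illustration only: the Organization class, its fields and methods, and the member name are hypothetical and aren't part of any Claude API.

```python
from dataclasses import dataclass, field


@dataclass
class Organization:
    """Hypothetical model of the default and each member's last selection."""

    default_model: str
    always_start_on_default: bool = False
    last_used: dict = field(default_factory=dict)  # member -> model

    def set_default(self, model: str) -> None:
        # Updating the default replaces every member's remembered selection.
        self.default_model = model
        self.last_used.clear()

    def switch_model(self, member: str, model: str) -> None:
        # A member picks a different model; Claude remembers the choice.
        self.last_used[member] = model

    def starting_model(self, member: str) -> str:
        if self.always_start_on_default:
            return self.default_model
        return self.last_used.get(member, self.default_model)


org = Organization("Claude Sonnet 4.6")
org.switch_model("member-a", "Claude Opus 4.7")  # hypothetical member
print(org.starting_model("member-a"))  # Claude Opus 4.7

org.always_start_on_default = True
print(org.starting_model("member-a"))  # Claude Sonnet 4.6
```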

You can set a default at two levels:

  • Organization default: applies to every member of your organization.

  • Custom role default: applies to members assigned to that role and takes precedence over the organization default.

If you turn on the model router (beta), Auto becomes the default in the unified Claude experience for members who have it, in place of the organization or custom role default. Your default model still applies in other products, such as Claude Code.
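One way to read the order of precedence is sketched below: Auto first (where it applies), then the custom role default, then the organization default, with Anthropic's recommendation as the fallback when a product doesn't offer the chosen model. The function, its parameters, and the model names are hypothetical placeholders.

```python
from typing import Optional


def resolve_default(
    org_default: str,
    role_default: Optional[str],  # None when the role sets no default
    has_auto: bool,               # member has Auto via the model router (beta)
    in_unified_experience: bool,
    product_models: set,          # models the current product offers
    recommended: str,             # Anthropic's recommended default
) -> str:
    """Hypothetical helper: return the default model a member sees."""
    if has_auto and in_unified_experience:
        return "Auto"
    # A custom role default takes precedence over the organization default.
    chosen = role_default or org_default
    # Fall back to the recommendation if the product lacks the chosen model.
    return chosen if chosen in product_models else recommended


models = {"model-a", "model-b"}  # placeholder names
print(resolve_default("model-a", "model-b", True, True, models, "model-a"))   # Auto
print(resolve_default("model-a", "model-b", True, False, models, "model-a"))  # model-b
```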

Alongside the default model, you can set a default effort level. New conversations on the default model start at that effort level. Members can still change the effort level for any conversation, within the organization's effort cap for that model and any cap set by their custom role. If the default effort is higher than a cap that applies to a member, their conversations start at the highest level they're allowed.
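In effect, a conversation starts at the lowest of the default effort and any caps that apply. A minimal sketch, using the five ordered levels low, medium, high, xhigh, and max (the available levels differ by model) and a hypothetical starting_effort helper:

```python
from typing import Optional

# Level names, ordered from lowest to highest.
EFFORT_LEVELS = ["low", "medium", "high", "xhigh", "max"]


def starting_effort(
    default: str,
    org_cap: Optional[str] = None,
    role_cap: Optional[str] = None,
) -> str:
    """Hypothetical helper: clamp the default effort to the caps that apply."""
    limits = [default] + [cap for cap in (org_cap, role_cap) if cap is not None]
    # The lowest level among the default and the caps wins.
    return min(limits, key=EFFORT_LEVELS.index)


print(starting_effort("high", org_cap="high", role_cap="medium"))  # medium
```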

Note: Members on Claude Code CLI versions earlier than 2.1.199 won't pick up the organization default. Versions 2.1.196 through 2.1.198 also had a bug where setting a specific organization default caused other enabled models to disappear from the model picker in the CLI and VS Code extension; updating to 2.1.199 or later resolves both.
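If you collect CLI version numbers from members, a check like the following could flag who needs to update. It's a sketch that assumes plain major.minor.patch version strings; the helper names are hypothetical.

```python
def parse_version(version: str) -> tuple:
    # Assumes a plain "major.minor.patch" string with no suffix.
    return tuple(int(part) for part in version.split("."))


def cli_status(version: str) -> dict:
    """Hypothetical helper: apply the version ranges from the note above."""
    v = parse_version(version)
    return {
        "picks_up_org_default": v >= (2, 1, 199),
        "has_picker_bug": (2, 1, 196) <= v <= (2, 1, 198),
    }


print(cli_status("2.1.197"))
# {'picks_up_org_default': False, 'has_picker_bug': True}
```

The versions are compared as tuples of integers because a plain string comparison would rank "2.1.99" above "2.1.199".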

For member-facing CLI instructions, see Claude Code model configuration.

For member-facing instructions on switching models, see Change the model, effort, and thinking settings.


Set the organization default model

The organization default applies to every member. To set it in Organization settings > Models:

  1. Under Default model, select an option from the model dropdown list:

    1. "Use Anthropic’s recommended default": Anthropic’s recommended model, which updates automatically when new models are released.

    2. "Choose a specific model": a model you pick yourself. When a newer version of that model is released, the default may move to it. The Models page shows the date ahead of time, and your organization can opt out of that update.

  2. If you select "Choose a specific model," choose a model from the list. Only models enabled under Model access on the same page can be selected.

  3. Click "Save changes."


Set the default effort level

The default effort level applies to new conversations on the organization default model. To set it in Organization settings > Models:

  1. Under Default model, select an option from the effort level dropdown list:

    1. "Use Anthropic's recommended default effort": Anthropic's recommended effort level for the default model, which updates automatically when recommendations change.

    2. A specific level from the list: available effort levels differ depending on the model, and some models don't support effort level settings at all.

  2. Click "Save changes."

The default effort level can't be higher than the organization's effort cap for the default model. If you lower that cap below the current default effort, the default effort is lowered to match.
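The relationship between the default effort and the cap can be sketched as follows. The EffortSettings class is hypothetical, and raising an error stands in for the settings page not allowing the choice.

```python
from dataclasses import dataclass

# Level names, ordered from lowest to highest.
LEVELS = ["low", "medium", "high", "xhigh", "max"]


@dataclass
class EffortSettings:
    """Hypothetical effort settings for the default model."""

    cap: str
    default: str

    def set_default(self, level: str) -> None:
        # The default effort can't be higher than the organization's cap.
        if LEVELS.index(level) > LEVELS.index(self.cap):
            raise ValueError(f"{level} is above the cap ({self.cap})")
        self.default = level

    def set_cap(self, level: str) -> None:
        self.cap = level
        # A cap below the current default lowers the default to match.
        self.default = min(self.default, level, key=LEVELS.index)


settings = EffortSettings(cap="high", default="high")
settings.set_cap("medium")
print(settings.default)  # medium
```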


Always start new chats on the default model

By default, each user's next conversation starts on the model they last used. To have every new conversation start on your organization's default model and default effort level instead, turn on this setting in Organization settings > Models:

  1. Under Default model, select "Choose a specific model," then choose a model. This setting isn't available with Anthropic's recommended default.

  2. Turn on Always start with the default model and effort level.

  3. Click "Save."

With this setting on:

  • Every new conversation starts on the default model at the default effort level. The exception is members who have Auto through the model router (beta): on web and desktop, their new chats in the unified Claude experience start on Auto, even if they switched models in their last chat.

  • Users can still change the model and effort level within a conversation. Their next conversation starts on the default again.

  • When the default model changes, new conversations move to the new default. For example, if your default moves to a newer version of the model you chose, every user's next conversation starts on the newer version.

This setting applies in chat, Cowork, Claude Code, Claude for Office, Claude Design, and Claude Science.
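With the setting on, outside existing chat projects, the starting point depends on the current default and the Auto exception, not on what the member used last. The sketch below shows that rule; the function, platform labels, and model and effort names are hypothetical, and it leaves the effort level under Auto unspecified.

```python
def new_chat_start(
    default_model: str,
    default_effort: str,
    has_auto: bool,
    platform: str,  # assumed labels, such as "web", "desktop", or "cli"
    in_unified_experience: bool,
) -> tuple:
    """Hypothetical helper: (model, effort) with the always-start setting on."""
    if has_auto and in_unified_experience and platform in {"web", "desktop"}:
        # Effort under Auto isn't covered here, so None is a placeholder.
        return "Auto", None
    # The member's last-used model is deliberately not an input.
    return default_model, default_effort


print(new_chat_start("model-a", "medium", True, "web", True))   # ('Auto', None)
print(new_chat_start("model-a", "medium", True, "cli", False))  # ('model-a', 'medium')
```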

In projects

Projects keep their own model selection. Claude remembers the model each user last picked in each project, and this setting doesn’t override that choice in existing chat projects. With Always start with the default model and effort level turned on:

  • New projects start on the default model.

  • Existing chat projects start on the model the user last selected in that project.

  • New Cowork tasks in a project start on the default model.
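The three project cases above can be sketched as a single lookup. The helper and its parameters are hypothetical.

```python
def project_start_model(
    default_model: str,
    is_new_project: bool,
    is_cowork_task: bool,
    last_pick_in_project: str,  # this user's last pick
) -> str:
    """Hypothetical helper, with the always-start setting turned on."""
    if is_new_project or is_cowork_task:
        return default_model
    # Existing chat project: keep the user's own pick for that project.
    return last_pick_in_project


print(project_start_model("model-a", False, False, "model-b"))  # model-b
print(project_start_model("model-a", False, True, "model-b"))   # model-a
```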

For a custom role

Custom roles that set their own default model have the same switch in the role editor.

  1. Click the role you want to edit.

  2. Select the Models tab and choose a default model for the role.

  3. Turn on Always start with the default model and effort level.

  4. Click "Save role."


Set a default model for a custom role

Custom role defaults let you set different starting models for different teams. For example, you can keep most of your organization on the recommended default while a specific group starts on a different model.

  1. Click the role you want to edit, or create a new role.

  2. Select the Models tab, then under Default model, select a model. Roles are set to "Organization default" unless you choose a specific model. Only models the role has access to can be selected.

  3. Click "Save role" to save your changes.

A role’s default model takes precedence over the organization default for members assigned to that role.

If a member belongs to multiple groups whose custom roles set different default models, the most capable model is the default. Capability is determined first by model family (Haiku, Sonnet, Opus, from least to most capable), then by release date. A more capable family takes precedence, and within the same family the newer model takes precedence.

The role's effort cap for the default model, if any, still applies. A role can't set an effort cap higher than the organization's cap for that model. For details, see Limit the maximum effort level for a custom role.

Note: Custom roles only affect members whose role is set to "Custom." Members with the User, Admin, or Owner roles get the default model from the organization setting, not from custom roles.
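The role rules in this section amount to a check on the member's role followed by a two-part sort key of family and release date. A minimal sketch, where the Model type, the member_default helper, and the model names and dates are all made-up placeholders:

```python
from dataclasses import dataclass
from datetime import date

# Families ranked from least to most capable.
FAMILY_RANK = {"Haiku": 0, "Sonnet": 1, "Opus": 2}


@dataclass(frozen=True)
class Model:
    name: str
    family: str
    released: date


def member_default(role: str, org_default: Model, role_defaults: list) -> Model:
    """Hypothetical helper: pick a member's default model."""
    # Custom role defaults only affect members whose role is "Custom".
    if role != "Custom" or not role_defaults:
        return org_default
    # Compare by family first, then by release date within a family.
    return max(role_defaults, key=lambda m: (FAMILY_RANK[m.family], m.released))


# Placeholder names and dates, not real releases.
haiku = Model("haiku-x", "Haiku", date(2000, 1, 1))
new_sonnet = Model("sonnet-y", "Sonnet", date(2000, 6, 1))
old_opus = Model("opus-x", "Opus", date(2000, 2, 1))

print(member_default("Custom", haiku, [new_sonnet, old_opus]).name)  # opus-x
print(member_default("Admin", haiku, [new_sonnet, old_opus]).name)   # haiku-x
```

Because family is compared first, an older Opus model outranks a newer Sonnet model.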

For details on creating roles and assigning them to groups, see Manage custom roles on Enterprise plans.


Set the default effort level for a custom role

The default effort level applies to new conversations on the role's default model. To set it:

  1. Click the role you want to edit, or create a new role.

  2. Select the Models tab, then under Default model, select a model. Roles are set to "Organization default" unless you choose a specific model. Only models the role has access to can be selected.

  3. Under Default model, select an option from the effort level dropdown list:

    1. "Use Anthropic's recommended default effort": Anthropic's recommended effort level for the default model, which updates automatically when recommendations change.

    2. A specific level from the list: available effort levels differ depending on the model, and some models don't support effort level settings at all.

  4. Click "Save changes."

The default effort level can't be higher than the organization's effort cap for the default model. If you lower that cap below the current default effort, the default effort is lowered to match.


Default model and Claude Code managed settings

If your organization also configures Claude Code through managed-settings.json, the model setting there takes precedence. When model is set in managed settings, Claude Code CLI and IDE start on that model and ignore the default you set in Organization settings > Models.

If managed-settings.json specifies an availableModels list that doesn't contain the default model, the Claude Code CLI bypasses availableModels and starts on the selected default model unless enforceAvailableModels is set.
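The sketch below shows how these three keys might interact when the CLI picks a starting model. The key names come from this section; the value types, the model names, and the cli_start_model helper are assumptions. It returns None for the enforced case because this article doesn't say which allowed model is used then.

```python
import json
from typing import Optional


def cli_start_model(managed_json: str, org_default: str) -> Optional[str]:
    """Hypothetical helper: starting model given managed-settings.json text."""
    managed = json.loads(managed_json)
    # A managed model setting overrides the organization default.
    if managed.get("model"):
        return managed["model"]
    available = managed.get("availableModels")  # assumed to be a list
    excluded = available is not None and org_default not in available
    if excluded and managed.get("enforceAvailableModels"):  # assumed boolean
        return None  # the default isn't used; the replacement is unspecified
    # Without enforcement, the default is used even if the list excludes it.
    return org_default


print(cli_start_model('{"model": "model-b"}', "model-a"))              # model-b
print(cli_start_model('{"availableModels": ["model-b"]}', "model-a"))  # model-a
```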

A managed-settings.json file applies only to sessions that run on the device that has the file, including local Cowork tasks. An availableModels list that you set in Organization settings > Claude Code > Managed settings also applies to Claude Code cloud sessions, but not to Cowork or the unified Claude experience. To control which models are available there, use Organization settings > Models. For details on each surface, see Surface coverage in the Claude Code docs. For consistent behavior across all Claude Code surfaces, we recommend setting the default only in Organization settings > Models. For more on managed settings, see Claude Code settings.
