Claude Enterprise Admin API reference guide

This guide covers spend limits and spend limit increase requests for your Claude Enterprise organization using the Claude Enterprise Admin API. Spend limits let you cap each member's usage credit spending over a recurring period, see where each member's limit is inherited from, and review or act on members' requests for a higher limit.

For per-user and time-bucketed usage and cost reporting, see the Analytics API reference guide. To set project tags (beta) with the Admin API, see Track spend by cost code with project tags.

The Claude Enterprise Admin API is currently in public beta and is available to organizations on Enterprise plans with usage credits enabled.

Overview

There are eight endpoints across two resources:

| Resource | Endpoints | Use for |
| --- | --- | --- |
| Spend limits | GET /v1/organizations/spend_limits/effective | Read each member's effective limit and period-to-date spend; set or clear a per-user override. |
| | GET /v1/organizations/spend_limits/{spend_limit_id} | |
| | POST /v1/organizations/spend_limits | |
| | DELETE /v1/organizations/spend_limits/{spend_limit_id} | |
| Spend limit increase requests | GET /v1/organizations/spend_limit_increase_requests | List members' requests for a higher limit, with the context needed to decide; approve or deny each request. |
| | GET /v1/organizations/spend_limit_increase_requests/{id} | |
| | POST /v1/organizations/spend_limit_increase_requests/{id}/approve | |
| | POST /v1/organizations/spend_limit_increase_requests/{id}/deny | |

Use the spend limits endpoints to answer "What limit applies to each member, where does it come from, and how close are they to it?" and to set a per-user override. Use the spend limit increase requests endpoints to work through the queue of member-submitted requests.

Prerequisites and authentication

  • Your organization must be on a Claude Enterprise plan.

  • Usage credits must be enabled for your organization. Your Primary Owner can enable this under Billing settings in Claude.

  • The Primary Owner needs to mint an Admin API key with one or both of the following scopes:

    • read:spend_limits (required for all GET endpoints)

    • write:spend_limits (required for POST and DELETE endpoints)

Pass the key in the x-api-key header on every request.

Important: Don't share API keys publicly or check them into source control.

Create an Admin API key for your Claude Enterprise organization

  1. Sign in as the Primary Owner: Only the Primary Owner of your Claude Enterprise parent organization can create these keys.

  2. Open API settings: Go to Organization settings > API and find the Keys section.

  3. Create the key: Name the key and select the scopes you need. You can combine scopes from different APIs (for example, read:analytics and read:spend_limits) on a single key.

  4. Copy and store the secret: Copy the displayed secret (starting with sk-ant-api01-) and store it in your secrets manager. The full secret is shown only once.

Base URL

https://api.anthropic.com
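
As a minimal sketch of how the base URL and the x-api-key header fit together, the helper below builds an authenticated request with the Python standard library. The name build_request and its parameters are hypothetical, and it assumes the key is stored in the ANTHROPIC_ADMIN_KEY environment variable, as in this guide's curl examples.

```python
import json
import os
import urllib.request

BASE_URL = "https://api.anthropic.com"


def build_request(method, path, body=None, api_key=None):
    """Hypothetical helper: build (but don't send) an authenticated request."""
    # Assumption: the key is read from ANTHROPIC_ADMIN_KEY unless passed in.
    headers = {"x-api-key": api_key or os.environ["ANTHROPIC_ADMIN_KEY"]}
    data = None
    if body is not None:
        # Requests with a body send it as JSON.
        data = json.dumps(body).encode("utf-8")
        headers["content-type"] = "application/json"
    return urllib.request.Request(
        BASE_URL + path, data=data, headers=headers, method=method
    )
```

Pass the result to urllib.request.urlopen to send it. Reading the key from the environment keeps it out of source control.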

Rate limiting

All eight endpoints share a single per-organization limit of 60 requests per minute. Requests over the limit return 429 Too Many Requests.
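
One way to handle a 429 is to retry with exponential backoff. This is a sketch, not a prescribed policy: call_with_retry, the send callable, the attempt count, and the delays are all assumptions to tune for your workload.

```python
import time


def call_with_retry(send, max_attempts=5, base_delay=1.0, sleep=time.sleep):
    """Hypothetical helper: retry a request while it returns 429.

    Assumption: send() performs one request and returns (status, body).
    """
    for attempt in range(max_attempts):
        status, body = send()
        # Return on any non-429 status, or once the attempts are used up.
        if status != 429 or attempt == max_attempts - 1:
            return status, body
        # Double the wait after each 429: base_delay, 2x, 4x, and so on.
        sleep(base_delay * 2 ** attempt)
```

Because the limit is shared across the organization, a script can receive a 429 even when its own request rate is low.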

Pagination

GET /v1/organizations/spend_limits/effective and GET /v1/organizations/spend_limit_increase_requests are paginated with an opaque cursor. The first request returns up to limit rows plus a next_page cursor. Pass that cursor unchanged as the page parameter on the next request, and repeat until next_page is null.

Important: Don't change query parameters mid-sequence. Cursors are bound to the filters that issued them. If you change user_ids[], status[], or actor_ids[] and pass an old cursor, you'll get a 400 whose message includes "cursor does not match current query parameters". Start a new sequence from the first page instead.

Treat the cursor string as opaque: don't parse, modify, or construct it yourself.
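
These rules can be sketched as a generator that keeps the filters fixed and changes only page between requests. The names iter_all and fetch_page are hypothetical; fetch_page is assumed to send one GET request and return the parsed JSON body.

```python
def iter_all(fetch_page, path, params):
    """Hypothetical helper: yield every row from a paginated endpoint.

    Assumption: fetch_page(path, query) returns the parsed JSON response,
    where query is a list of (name, value) pairs.
    """
    fixed = list(params)  # Snapshot the filters so they can't change mid-sequence.
    cursor = None
    while True:
        # The first request has no page parameter; later ones pass the cursor unchanged.
        query = fixed + ([("page", cursor)] if cursor is not None else [])
        response = fetch_page(path, query)
        yield from response["data"]
        cursor = response["next_page"]
        if cursor is None:
            return
```

To change a filter, call iter_all again with the new parameters, which starts a fresh sequence from the first page.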

Serializing list parameters

List parameters use bracket notation: repeat the parameter name with [] for each value.

user_ids[]=user_01AbCdEfGh&user_ids[]=user_01JkLmNoPq
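
A small sketch of producing that query string in Python; encode_query is a hypothetical helper name. It keeps the brackets literal so the output matches the form shown here.

```python
from urllib.parse import urlencode


def encode_query(params):
    """Hypothetical helper: serialize lists with repeated bracket notation."""
    pairs = []
    for name, value in params.items():
        if isinstance(value, (list, tuple)):
            # One name[]=value pair per list entry.
            pairs.extend((f"{name}[]", item) for item in value)
        else:
            pairs.append((name, value))
    # safe="[]" stops urlencode from percent-encoding the brackets.
    return urlencode(pairs, safe="[]")


print(encode_query({"user_ids": ["user_01AbCdEfGh", "user_01JkLmNoPq"]}))
# user_ids[]=user_01AbCdEfGh&user_ids[]=user_01JkLmNoPq
```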

Error responses

| Status | Meaning |
| --- | --- |
| 400 | Invalid input, unsupported parameter value, page cursor does not match current parameters, or a precondition is not met (see per-endpoint Validations). |
| 401 | Missing x-api-key header. |
| 403 | API key is missing the required scope (read:spend_limits or write:spend_limits). |
| 404 | Resource not found, or API key is unknown, expired, or revoked. |
| 429 | Rate limit exceeded. |
| 500 | Internal error. |

Error bodies have the shape:

{"type": "error", "error": {"type": "<error_type>", "message": "..."}, "request_id": "req_..."}

error.type is a status-dependent discriminator: invalid_request_error (400), authentication_error (401), permission_error (403), not_found_error (404), rate_limit_error (429), api_error (500). request_id is always present and is the value to quote when contacting support. The Validations table under each endpoint lists the specific messages.
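
A minimal sketch of turning an error body into an exception that keeps request_id available for support tickets. AdminAPIError and parse_error are hypothetical names, and the sketch assumes the body is JSON in the documented shape.

```python
import json


class AdminAPIError(Exception):
    """Hypothetical exception type carrying the documented error fields."""

    def __init__(self, status, error_type, message, request_id):
        super().__init__(f"{status} {error_type}: {message} (request_id={request_id})")
        self.status = status
        self.error_type = error_type
        self.message = message
        self.request_id = request_id


def parse_error(status, raw_body):
    """Build an AdminAPIError from a response status and its raw JSON body."""
    body = json.loads(raw_body)  # Assumption: the body is valid JSON.
    error = body["error"]
    return AdminAPIError(status, error["type"], error["message"], body["request_id"])
```

A not_found_error can also mean the key is unknown, expired, or revoked, so check the key before concluding that the resource is missing.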


Concepts

The spend limit hierarchy

Each member's usage credit spending is capped by an effective spend limit, resolved from a hierarchy of scope levels. When a member has no per-user override, they inherit the limit configured for their seat tier, their group (if your organization uses group-based limits), or the organization-wide default.

Reading GET /v1/organizations/spend_limits/effective returns every current member with their resolved effective limit, where that limit was resolved from (source), and their period-to-date spend. Setting a per-user override via POST /v1/organizations/spend_limits pins a member to a specific limit regardless of what they would otherwise inherit. Deleting the override returns them to the inherited limit.

Scope

A scope identifies the level a spend limit is written or resolved at:

| Type | Fields | Meaning |
| --- | --- | --- |
| user | user_id | A specific member. user_id matches the IDs returned by the Admin API users endpoints. |
| seat_tier | seat_tier | A seat tier default. seat_tier values are fully qualified identifiers such as enterprise_standard or enterprise_tier_1; additional values may be added. |
| rbac_group | rbac_group_id | A group default, when your organization manages limits by group. |
| organization | (none) | The organization-wide default. |

scope.type is an open string. Clients should treat unknown values as opaque and fall through rather than fail. Additional scope types may be added in the future.
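
For example, a client might label scopes as in the sketch below, with a final branch for types it doesn't recognize. The function name describe_scope and the label wording are illustrative assumptions.

```python
def describe_scope(scope):
    """Hypothetical helper: return a display label for a Scope object."""
    kind = scope["type"]
    if kind == "user":
        return f"member {scope['user_id']}"
    if kind == "seat_tier":
        return f"seat tier {scope['seat_tier']}"
    if kind == "rbac_group":
        return f"group {scope['rbac_group_id']}"
    if kind == "organization":
        return "organization default"
    # Unknown type: show the raw value instead of raising an error.
    return f"other ({kind})"
```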

Period

period is the recurring window over which the limit is enforced and spend resets. The only value today is "monthly".

period is an open string. Clients should treat unknown values as opaque and fall through rather than fail. Additional period values may be added in the future.

Amounts and currency

All monetary values are strings in minor units of the organization's billing currency (cents, for USD). For example, "50000" represents 500.00 USD. Parse the string as a decimal and, for USD, divide by 100 to display dollars. Avoid binary floating-point for large values.

amount is nullable: null means unlimited (no limit). "0" means usage credits are disabled for that member.

period_to_date_spend is the usage credit spend the member has accrued since the start of the current period, in the same minor-unit format. It may include a fractional part (for example, "41280.125").
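
These conventions can be sketched with Python's decimal module. The helpers format_usd and describe_limit are hypothetical; the sketch assumes USD billing, and rounding half up to whole cents for display is an illustrative choice.

```python
from decimal import Decimal, ROUND_HALF_UP


def format_usd(minor_units):
    """Hypothetical helper: render a minor-unit string as dollars (assumes USD)."""
    dollars = Decimal(minor_units) / 100
    # Assumption: round half up to whole cents, for display only.
    return f"{dollars.quantize(Decimal('0.01'), rounding=ROUND_HALF_UP)} USD"


def describe_limit(amount):
    """Handle the two special amount values before formatting."""
    if amount is None:
        return "unlimited"
    if Decimal(amount) == 0:
        return "usage credits disabled"
    return format_usd(amount)


print(describe_limit("50000"))  # 500.00 USD
print(format_usd("41280.125"))  # 412.80 USD
```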

Increase request lifecycle

A spend limit increase request is created when a member clicks "request more usage" in claude.ai. Requests are not created via this API.

| Status | Meaning |
| --- | --- |
| pending | Awaiting admin action. The request normally carries a live spend_summary so you can see the member's current effective limit and period-to-date spend while deciding. spend_summary may be null if it couldn't be computed, so handle that case. |
| approved | The request was resolved with approval: either an admin approved it explicitly (writing a per-user spend limit at the admin-supplied amount), another admin action made usage credits available to the member (for example, raising a seat-tier limit or enabling usage credit billing for the organization), or Anthropic support raised a limit on the organization's behalf. spend_summary is null. |
| denied | An admin declined. spend_summary is null. Claude.ai hides that member's request button for 30 days from resolved_at; an admin can still raise the member's limit directly at any time. |

Both approved and denied are terminal. A member has at most one pending request at a time.

Approving via POST …/approve writes the same per-user spend limit row that POST /v1/organizations/spend_limits writes. However, setting a spend limit directly with POST /v1/organizations/spend_limits does not transition a pending request. Use the approve endpoint to resolve a request.

By default, Anthropic emails the member when their request is approved or denied. Pass suppress_notification: true on approve or deny to suppress that email (for example, when your own system notifies the member).


The SpendLimit object

A configured limit at one scope level.

{
  "type": "spend_limit",
  "id": "spl_01AbCdEfGhIjKlMnOpQrSt",
  "created_at": "2026-05-01T12:00:00Z",
  "updated_at": "2026-05-03T09:14:11Z",
  "scope": { "type": "user", "user_id": "user_01AbCdEfGh" },
  "amount": "50000",
  "currency": "USD",
  "period": "monthly"
}

| Field | Type | Description |
| --- | --- | --- |
| type | string | Always "spend_limit". |
| id | string | Prefixed spl_. |
| created_at | string (RFC 3339) | When this limit was first set. |
| updated_at | string (RFC 3339) | When this limit was last changed. |
| scope | Scope | The level this limit is written at. See the "Scope" section. |
| amount | string or null | Limit for the period, in minor units. null means unlimited. |
| currency | string | ISO 4217. The organization's billing currency. |
| period | string | The recurring window over which amount is enforced. See the "Period" section. |

The SpendSummary object

A computed per-member report row: the member's effective limit, where it came from, and their period-to-date spend. Not an addressable resource (no id).

{
  "scope": { "type": "user", "user_id": "user_01AbCdEfGh" },
  "amount": "50000",
  "currency": "USD",
  "period": "monthly",
  "source": { "type": "seat_tier", "seat_tier": "enterprise_standard" },
  "spend_limit_id": "spl_01XyZaBcDeFgHiJkLmNoPq",
  "period_to_date_spend": "31402.5"
}

| Field | Type | Description |
| --- | --- | --- |
| scope | Scope (type: "user") | The member this row is for. |
| amount | string or null | The effective limit for the period, in minor units. null means unlimited; "0" means usage credits are disabled. |
| currency | string | ISO 4217. |
| period | string | The period of the spend limit that source resolved to. See the "Period" section. |
| source | Scope | Where amount was resolved from in the hierarchy. Equals scope when the member has a per-user override. |
| spend_limit_id | string | ID of the SpendLimit that source resolved to. Fetch it with GET /v1/organizations/spend_limits/{spend_limit_id}. |
| period_to_date_spend | string | The usage credit spend the member has accrued since the start of the current period, in minor units. |
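
A single SpendSummary row is enough to tell whether a member has an override and how close they are to their limit. The sketch below shows one way to derive both; has_override and fraction_used are hypothetical helper names.

```python
from decimal import Decimal


def has_override(row):
    """Hypothetical helper: source equals scope when a per-user override applies."""
    return row["source"] == row["scope"]


def fraction_used(row):
    """Hypothetical helper: spend divided by limit, or None if that is undefined."""
    if row["amount"] is None:
        return None  # Unlimited: there is nothing to divide by.
    limit = Decimal(row["amount"])
    if limit == 0:
        return None  # Usage credits are disabled for this member.
    return Decimal(row["period_to_date_spend"]) / limit
```

For the sample row in this section, the limit is inherited from the seat tier and 31402.5 / 50000 = 0.62805, or about 63% of the limit.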

The SpendLimitIncreaseRequest object

{
  "type": "spend_limit_increase_request",
  "id": "slir_01AbCdEfGhIjKlMnOpQrSt",
  "created_at": "2026-05-04T16:22:09Z",
  "status": "pending",
  "resolved_at": null,
  "resolved_by": null,
  "actor": {
    "type": "user_actor",
    "user_id": "user_01AbCdEfGh",
    "name": "Jane Smith",
    "email_address": "[email protected]"
  },
  "spend_summary": {
    "scope": { "type": "user", "user_id": "user_01AbCdEfGh" },
    "amount": "50000",
    "currency": "USD",
    "period": "monthly",
    "source": { "type": "seat_tier", "seat_tier": "enterprise_standard" },
    "spend_limit_id": "spl_01XyZaBcDeFgHiJkLmNoPq",
    "period_to_date_spend": "48900"
  }
}

| Field | Type | Description |
| --- | --- | --- |
| type | string | Always "spend_limit_increase_request". |
| id | string | Prefixed slir_. |
| created_at | string (RFC 3339) | When the member submitted the request. |
| status | string | pending, approved, or denied. |
| resolved_at | string (RFC 3339) or null | When the request was approved or denied. null while pending. |
| resolved_by | Actor or null | Who approved or denied the request: either a user_actor (an admin acted in claude.ai) or a scoped_api_key_actor (resolved via this API). When a request is auto-resolved by an admin action in claude.ai (for example, raising a seat-tier limit, enabling usage credit billing for the organization, or raising the member's limit), resolved_by is the acting admin's user_actor. null while pending, when the resolving admin's account has since been deleted, or when the request was resolved by Anthropic support. A scoped_api_key_actor may reference a key that has since been deleted or revoked. Treat scoped_api_key_id as a historical reference and tolerate lookup failures. |
| actor | Actor (user_actor) | The member who submitted the request. |
| spend_summary | SpendSummary or null | Live decision context for the requester: their effective limit and period-to-date spend. Present while status is pending (may be null if the summary couldn't be computed); always null once resolved. |

Actor

| Field | Type | Description |
| --- | --- | --- |
| type | string | user_actor or scoped_api_key_actor. |
| user_id | string | Present on user_actor. The user's ID; same value accepted by actor_ids[]. |
| name | string or null | Present on user_actor. The user's name; null if the account has been deleted or the user has not set a name. |
| email_address | string or null | Present on user_actor. The user's email; null if the account has been deleted. |
| scoped_api_key_id | string | Present on scoped_api_key_actor. Prefixed apikey_. |
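
resolved_by has several null cases, and name and email_address can each be null on a user_actor. A sketch that covers these cases for display purposes follows; describe_resolver and its label wording are assumptions.

```python
def describe_resolver(request):
    """Hypothetical helper: label whoever resolved an increase request."""
    actor = request["resolved_by"]
    if actor is None:
        if request["status"] == "pending":
            return "not yet resolved"
        # Resolved with no actor: deleted admin account or Anthropic support.
        return "deleted admin or Anthropic support"
    if actor["type"] == "user_actor":
        # name and email_address are nullable, so fall back to user_id.
        return actor["name"] or actor["email_address"] or actor["user_id"]
    if actor["type"] == "scoped_api_key_actor":
        # Show the ID as-is; the key itself may have been deleted or revoked.
        return f"API key {actor['scoped_api_key_id']}"
    return actor["type"]  # Defensive fallback for an unrecognized actor type.
```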


Spend limits

1. List effective spend limits

GET /v1/organizations/spend_limits/effective

Returns every current member of the organization with their resolved effective limit and period-to-date spend. Members without a per-user override appear with a source.type of seat_tier, rbac_group, or organization. Former members aren't listed.

Requires scope: read:spend_limits.

Query parameters

| Field | Type | Required | Default | Description |
| --- | --- | --- | --- | --- |
| user_ids[] | string, max 100 entries | No | all members | Narrow to specific members. Accepts user_... IDs. An entry that isn't a current member is silently omitted from data. |
| limit | integer 1–1000 | No | 20 | Rows per page. |
| page | opaque cursor string | No | (none) | The next_page value from a previous response. |

Response fields

| Field | Type | Description |
| --- | --- | --- |
| data | array of SpendSummary | One entry per member, ordered by when the member joined the organization (newest first). |
| next_page | string or null | Opaque cursor for the next page; null when no more pages. |

Example request

curl "https://api.anthropic.com/v1/organizations/spend_limits/effective?limit=20" \
  -H "x-api-key: $ANTHROPIC_ADMIN_KEY"

Example response

{
  "data": [
    {
      "scope": { "type": "user", "user_id": "user_01AbCdEfGh" },
      "amount": "50000",
      "currency": "USD",
      "period": "monthly",
      "source": { "type": "seat_tier", "seat_tier": "enterprise_standard" },
      "spend_limit_id": "spl_01XyZaBcDeFgHiJkLmNoPq",
      "period_to_date_spend": "31402.5"
    }
  ],
  "next_page": "page_..."
}

Validations

| Condition | Status | Message |
| --- | --- | --- |
| user_ids[] entry malformed | 400 | user_ids[]: entry is not a valid user ID |
| user_ids[] has more than 100 entries | 400 | |
| limit outside 1–1000 | 400 | |
| page cursor invalid | 400 | page: invalid cursor |
| page cursor does not match current user_ids[] | 400 | page: cursor does not match current query parameters |
| page cursor from a different API version | 400 | page: cursor was issued by a different API version |
| Organization is not on an Enterprise plan | 400 | this endpoint is not supported for this organization type |
| Usage credit billing not enabled | 400 | overage billing is not enabled for this organization |
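
Because user_ids[] accepts at most 100 entries and silently omits IDs that aren't current members, a longer lookup has to be batched and checked for gaps. A minimal sketch, where fetch_effective and fetch_all are hypothetical and fetch_all is assumed to call this endpoint, follow next_page, and return every row:

```python
MAX_USER_IDS = 100  # Documented cap on user_ids[] entries per request.


def fetch_effective(user_ids, fetch_all):
    """Hypothetical helper: look up many members in batches of 100.

    Assumption: fetch_all(params) returns all SpendSummary rows for params.
    """
    rows = {}
    for start in range(0, len(user_ids), MAX_USER_IDS):
        batch = user_ids[start:start + MAX_USER_IDS]
        params = [("user_ids[]", user_id) for user_id in batch]
        # Raise limit from the default of 20 so a full batch fits on one page.
        params.append(("limit", str(MAX_USER_IDS)))
        for row in fetch_all(params):
            rows[row["scope"]["user_id"]] = row
    # IDs with no row were omitted because they aren't current members.
    missing = [user_id for user_id in user_ids if user_id not in rows]
    return rows, missing
```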


2. Get a spend limit

GET /v1/organizations/spend_limits/{spend_limit_id}

Returns a single spend limit by ID. Use this to inspect the row that a SpendSummary.spend_limit_id or a POST response referenced.

Requires scope: read:spend_limits.

Path parameters

| Field | Type | Description |
| --- | --- | --- |
| spend_limit_id | string | Prefixed spl_. |

Response

A SpendLimit object.

Example request

curl "https://api.anthropic.com/v1/organizations/spend_limits/spl_01AbCdEfGhIjKlMnOpQrSt" \
  -H "x-api-key: $ANTHROPIC_ADMIN_KEY"

Validations

| Condition | Status | Message |
| --- | --- | --- |
| spend_limit_id not found in this organization | 404 | |
| Organization is not on an Enterprise plan | 400 | this endpoint is not supported for this organization type |
| Usage credit billing not enabled | 400 | overage billing is not enabled for this organization |


3. Set a spend limit

POST /v1/organizations/spend_limits

Sets a per-user spend limit override. Upsert: setting a limit for a user who already has one overwrites it in place.

Only scope.type: "user" is accepted. Seat-tier, group, and organization-level defaults are configured in claude.ai settings.

Setting a spend limit directly does not transition a member's pending increase request. Use the approve endpoint to resolve a request.

Requires scope: write:spend_limits.

Request body

| Field | Type | Required | Description |
| --- | --- | --- | --- |
| scope | object | Yes | { "type": "user", "user_id": "user_..." }. |
| amount | string or null | Yes | New limit for the period, in minor units, as a non-negative integer decimal string. "0" disables usage credits for the member. null removes the limit (unlimited). |
| period | string | No | Default "monthly". See the "Period" section. |

Response

A SpendLimit object reflecting the written override.

Example request

curl -X POST "https://api.anthropic.com/v1/organizations/spend_limits" \
  -H "x-api-key: $ANTHROPIC_ADMIN_KEY" \
  -H "content-type: application/json" \
  -d '{"scope": {"type": "user", "user_id": "user_01AbCdEfGh"}, "amount": "75000"}'

Example response

{
  "type": "spend_limit",
  "id": "spl_01RsTuVwXyZaBcDeFgHiJk",
  "created_at": "2026-05-11T10:02:44Z",
  "updated_at": "2026-05-11T10:02:44Z",
  "scope": { "type": "user", "user_id": "user_01AbCdEfGh" },
  "amount": "75000",
  "currency": "USD",
  "period": "monthly"
}

Validations

| Condition | Status | Message |
| --- | --- | --- |
| scope.type is not "user" | 400 | scope.type: not yet supported |
| scope.user_id malformed | 400 | scope.user_id: malformed |
| scope.user_id not a member of this organization | 400 | scope.user_id: not a member of this organization |
| amount negative, fractional, or not a valid decimal string | 400 | |
| period is not "monthly" | 400 | period: not yet supported |
| Organization is not on an Enterprise plan | 400 | this endpoint is not supported for this organization type |
| Usage credit billing not enabled | 400 | overage billing is not enabled for this organization |
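
To avoid the amount validation error, a client can convert and check the value before sending it. A minimal sketch, assuming USD billing and a hypothetical helper named set_limit_body:

```python
from decimal import Decimal


def set_limit_body(user_id, dollars):
    """Hypothetical helper: build the request body from a dollar string.

    Assumption: USD billing, so one dollar is 100 minor units.
    Pass dollars=None for an unlimited override.
    """
    if dollars is None:
        amount = None
    else:
        cents = Decimal(dollars) * 100
        # The API rejects negative and fractional minor-unit amounts.
        if cents < 0 or cents != cents.to_integral_value():
            raise ValueError(f"not a non-negative whole number of cents: {dollars}")
        amount = str(int(cents))
    return {"scope": {"type": "user", "user_id": user_id}, "amount": amount}
```

For example, set_limit_body("user_01AbCdEfGh", "750") produces the same body as the example request, with amount set to "75000".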


4. Remove a spend limit

DELETE /v1/organizations/spend_limits/{spend_limit_id}

Removes a per-user override so the member falls back to the inherited limit (seat tier, group, or organization default). Seat-tier, group, and organization-level rows can’t be deleted via this endpoint.

Requires scope: write:spend_limits.

Path parameters

| Field | Type | Description |
| --- | --- | --- |
| spend_limit_id | string | Prefixed spl_. Must be the ID of a per-user override. |

Response

{ "type": "spend_limit_deleted", "id": "spl_01RsTuVwXyZaBcDeFgHiJk" }

Example request

curl -X DELETE "https://api.anthropic.com/v1/organizations/spend_limits/spl_01RsTuVwXyZaBcDeFgHiJk" \
  -H "x-api-key: $ANTHROPIC_ADMIN_KEY"

Validations

| Condition | Status | Message |
| --- | --- | --- |
| spend_limit_id not found in this organization | 404 | |
| spend_limit_id is a seat-tier, group, or organization row | 400 | Only per-user spend limits can be deleted via this endpoint. |
| Organization is not on an Enterprise plan | 400 | this endpoint is not supported for this organization type |
| Usage credit billing not enabled | 400 | overage billing is not enabled for this organization |
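
A SpendSummary's spend_limit_id points to whichever row source resolved to, so it is only deletable when that row is a per-user override. One way to guard for this, with override_delete_path as a hypothetical helper name:

```python
def override_delete_path(row):
    """Hypothetical helper: DELETE path for a member's override, or None.

    row is a SpendSummary from GET /v1/organizations/spend_limits/effective.
    """
    if row["source"]["type"] != "user":
        # Inherited limit: the ID is not a per-user row, so DELETE would be rejected.
        return None
    return f"/v1/organizations/spend_limits/{row['spend_limit_id']}"
```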


Spend limit increase requests

5. List increase requests

GET /v1/organizations/spend_limit_increase_requests

Lists increase requests, most recent first. Requests whose requester is no longer a member of the organization are excluded.

Requires scope: read:spend_limits.

Query parameters

| Field | Type | Required | Default | Description |
| --- | --- | --- | --- | --- |
| status[] | one or more of pending, approved, denied | No | all | Filter by status. Repeat the parameter for multiple values. |
| actor_ids[] | string | No | all | Filter by requester. Accepts user_... IDs. |
| limit | integer 1–1000 | No | 20 | Rows per page. |
| page | opaque cursor string | No | (none) | The next_page value from a previous response. |

Response fields

| Field | Type | Description |
| --- | --- | --- |
| data | array of SpendLimitIncreaseRequest | Ordered by created_at descending. |
| next_page | string or null | Opaque cursor for the next page; null when no more pages. |

Example request

curl --globoff "https://api.anthropic.com/v1/organizations/spend_limit_increase_requests?status[]=pending&limit=50" \
  -H "x-api-key: $ANTHROPIC_ADMIN_KEY"

Example response

{
  "data": [
    {
      "type": "spend_limit_increase_request",
      "id": "slir_01AbCdEfGhIjKlMnOpQrSt",
      "created_at": "2026-05-04T16:22:09Z",
      "status": "pending",
      "resolved_at": null,
      "resolved_by": null,
      "actor": {
        "type": "user_actor",
        "user_id": "user_01AbCdEfGh",
        "name": "Jane Smith",
        "email_address": "[email protected]"
      },
      "spend_summary": {
        "scope": { "type": "user", "user_id": "user_01AbCdEfGh" },
        "amount": "50000",
        "currency": "USD",
        "period": "monthly",
        "source": { "type": "seat_tier", "seat_tier": "enterprise_standard" },
        "spend_limit_id": "spl_01XyZaBcDeFgHiJkLmNoPq",
        "period_to_date_spend": "48900"
      }
    }
  ],
  "next_page": null
}

Validations

| Condition | Status | Message |
| --- | --- | --- |
| actor_ids[] entry malformed | 400 | actor_ids[]: invalid tagged user ID |
| limit outside 1–1000 | 400 | |
| page cursor malformed | 400 | "invalid page cursor format" or "invalid page cursor" |
| page cursor does not match current status[] or actor_ids[] | 400 | page cursor does not match current query parameters |
| page cursor from a different API version | 400 | page cursor was issued by a different API version; restart pagination |
| Organization is not on an Enterprise plan | 400 | this endpoint is not supported for this organization type |
| Usage credit billing not enabled | 400 | overage billing is not enabled for this organization |
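
The list is ordered by recency, but you may prefer to review the members closest to their limit first. The sketch below re-sorts pending requests by remaining headroom; remaining, triage, and the ordering itself are illustrative assumptions rather than API behavior.

```python
from decimal import Decimal


def remaining(request):
    """Hypothetical helper: minor units left under the limit, or None if unknown."""
    summary = request["spend_summary"]
    # spend_summary may be null, and a null amount means there is no limit.
    if summary is None or summary["amount"] is None:
        return None
    return Decimal(summary["amount"]) - Decimal(summary["period_to_date_spend"])


def triage(requests):
    """Split pending requests into (ranked by headroom, needs manual review)."""
    pending = [r for r in requests if r["status"] == "pending"]
    ranked = sorted((r for r in pending if remaining(r) is not None), key=remaining)
    manual = [r for r in pending if remaining(r) is None]
    return ranked, manual
```

In the example response, the member has 50000 - 48900 = 1100 minor units (11.00 USD) left.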


6. Get an increase request

GET /v1/organizations/spend_limit_increase_requests/{spend_limit_increase_request_id}

Returns a single increase request.

Requires scope: read:spend_limits.

Path parameters

| Field | Type | Description |
| --- | --- | --- |
| spend_limit_increase_request_id | string | Prefixed slir_. |

Response

A SpendLimitIncreaseRequest object.

Example request

curl "https://api.anthropic.com/v1/organizations/spend_limit_increase_requests/slir_01AbCdEfGhIjKlMnOpQrSt" \
  -H "x-api-key: $ANTHROPIC_ADMIN_KEY"

Validations

| Condition | Status | Message |
| --- | --- | --- |
| Request not found in this organization | 404 | |
| Requester is no longer a member of this organization | 404 | |
| Organization is not on an Enterprise plan | 400 | this endpoint is not supported for this organization type |
| Usage credit billing not enabled | 400 | overage billing is not enabled for this organization |


7. Approve an increase request

POST /v1/organizations/spend_limit_increase_requests/{spend_limit_increase_request_id}/approve

Approves a pending request. Writes a per-user spend limit at amount for the requester and transitions the request to approved. The request doesn't carry a requested amount; the admin supplies the new limit on approval.

Requires scope: write:spend_limits.

Path parameters

| Field | Type | Description |
| --- | --- | --- |
| spend_limit_increase_request_id | string | Prefixed slir_. |

Request body

| Field | Type | Required | Default | Description |
| --- | --- | --- | --- | --- |
| amount | string | Yes | (none) | New per-user limit for the period, in minor units, as a non-negative integer decimal string. |
| period | string | No | "monthly" | See the "Period" section. |
| suppress_notification | boolean | No | false | If true, Anthropic doesn't email the member that their request was approved. |

Response

The SpendLimitIncreaseRequest in status approved, with an additional spend_limit field containing the SpendLimit that was written.

Example request

curl -X POST "https://api.anthropic.com/v1/organizations/spend_limit_increase_requests/slir_01AbCdEfGhIjKlMnOpQrSt/approve" \
  -H "x-api-key: $ANTHROPIC_ADMIN_KEY" \
  -H "content-type: application/json" \
  -d '{"amount": "75000", "suppress_notification": true}'

Example response

{
  "type": "spend_limit_increase_request",
  "id": "slir_01AbCdEfGhIjKlMnOpQrSt",
  "created_at": "2026-05-04T16:22:09Z",
  "status": "approved",
  "resolved_at": "2026-05-11T10:05:02Z",
  "resolved_by": {
    "type": "scoped_api_key_actor",
    "scoped_api_key_id": "apikey_01ZyXwVuTsRqPoNmLkJiHg"
  },
  "actor": {
    "type": "user_actor",
    "user_id": "user_01AbCdEfGh",
    "name": "Jane Smith",
    "email_address": "[email protected]"
  },
  "spend_summary": null,
  "spend_limit": {
    "type": "spend_limit",
    "id": "spl_01RsTuVwXyZaBcDeFgHiJk",
    "created_at": "2026-05-11T10:05:02Z",
    "updated_at": "2026-05-11T10:05:02Z",
    "scope": { "type": "user", "user_id": "user_01AbCdEfGh" },
    "amount": "75000",
    "currency": "USD",
    "period": "monthly"
  }
}

Validations

| Condition | Status | Message |
| --- | --- | --- |
| Request not found in this organization | 404 | |
| Requester is no longer a member of this organization | 404 | |
| Request already approved or denied | 400 | spend limit increase request is already resolved |
| amount negative, fractional, or not a valid decimal string | 400 | |
| period is not "monthly" | 400 | period: not yet supported |
| Organization is not on an Enterprise plan | 400 | this endpoint is not supported for this organization type |
| Usage credit billing not enabled | 400 | overage billing is not enabled for this organization |
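
Since the request carries no amount, automation has to choose one. As an illustration only, the sketch below derives it from spend_summary using a percentage raise; approval_call, raise_percent, and the 50% policy are all hypothetical.

```python
from decimal import Decimal, ROUND_CEILING


def approval_call(request, raise_percent=50, suppress_notification=False):
    """Hypothetical helper: return (path, body) for an approval, or None to skip."""
    summary = request["spend_summary"]
    if request["status"] != "pending" or summary is None or summary["amount"] is None:
        return None  # Already resolved, no context, or no finite limit to raise.
    current = Decimal(summary["amount"])
    if current == 0:
        return None  # A percentage raise on a limit of zero is still zero.
    # Assumed policy: raise the current limit, rounding up to a whole minor unit.
    raised = current * (100 + raise_percent) / 100
    amount = str(int(raised.to_integral_value(rounding=ROUND_CEILING)))
    path = f"/v1/organizations/spend_limit_increase_requests/{request['id']}/approve"
    return path, {"amount": amount, "suppress_notification": suppress_notification}
```

Under this policy, a current limit of "50000" becomes "75000". The request can still be resolved by someone else between your read and your POST, so handle the "already resolved" 400 as well.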


8. Deny an increase request

POST /v1/organizations/spend_limit_increase_requests/{spend_limit_increase_request_id}/deny

Denies a pending request. Idempotent on denied: denying an already-denied request returns 200 with the existing resource. Denying an already-approved request is rejected so automation can distinguish a retry from a conflicting decision.

Requires scope: write:spend_limits.

Path parameters

| Field | Type | Description |
| --- | --- | --- |
| spend_limit_increase_request_id | string | Prefixed slir_. |

Request body

| Field | Type | Required | Default | Description |
| --- | --- | --- | --- | --- |
| suppress_notification | boolean | No | false | If true, Anthropic doesn't email the member that their request was denied. |

Response

A SpendLimitIncreaseRequest in status denied.

Example request

curl -X POST "https://api.anthropic.com/v1/organizations/spend_limit_increase_requests/slir_01AbCdEfGhIjKlMnOpQrSt/deny" \
  -H "x-api-key: $ANTHROPIC_ADMIN_KEY" \
  -H "content-type: application/json" \
  -d '{"suppress_notification": true}'

Validations

| Condition | Status | Message |
| --- | --- | --- |
| Request not found in this organization | 404 | |
| Requester is no longer a member of this organization | 404 | |
| Request already approved | 400 | spend limit increase request is already approved |
| Request already denied | 200 (idempotent, not an error) | |
| Organization is not on an Enterprise plan | 400 | this endpoint is not supported for this organization type |
| Usage credit billing not enabled | 400 | overage billing is not enabled for this organization |
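
To show how automation might tell a retry from a conflicting decision, the sketch below maps deny responses to outcomes. classify_deny and the outcome labels are hypothetical, and matching on the message text assumes the documented wording stays stable.

```python
ALREADY_APPROVED = "spend limit increase request is already approved"


def classify_deny(status, body):
    """Hypothetical helper: interpret the parsed response from the deny endpoint."""
    if status == 200:
        return "denied"  # A first denial and a retry are both successes.
    if status == 404:
        # Unknown request, requester left the organization, or an invalid key.
        return "not_found"
    # Assumption: the error message contains the documented text.
    if status == 400 and ALREADY_APPROVED in body["error"]["message"]:
        return "conflict"  # The request was approved first; retrying won't help.
    return "error"
```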
