Restrict verified-domain connectors to your Enterprise

This article explains how to prevent Claude accounts outside your Enterprise organization from connecting certain services, like Gmail and Slack, with an email address on your verified domains. Use the "Restrict verified-domain connectors to your enterprise" setting to keep company data from reaching personal Claude accounts through connectors.

This setting is available to Owners, Primary Owners, and custom roles with the Identity & Access permission set to Manage on the Enterprise plan. Your Enterprise organization needs at least one verified domain.
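
The eligibility rules above can be sketched as a simple check. This is a minimal illustration, not a Claude API: the Admin class, the can_use_setting function, and the lowercase plan, role, and permission labels are all hypothetical.

```python
from dataclasses import dataclass


# Hypothetical model for illustration only; not a Claude API.
@dataclass(frozen=True)
class Admin:
    role: str                      # assumed labels: "owner", "primary_owner", "custom", ...
    identity_access: str = "none"  # assumed label for the Identity & Access level


def can_use_setting(plan: str, verified_domains: set[str], admin: Admin) -> bool:
    """Return True if this person can use the setting under the stated rules."""
    # The organization needs the Enterprise plan and at least one verified domain.
    if plan != "enterprise" or not verified_domains:
        return False
    # Owners and Primary Owners qualify by role alone.
    if admin.role in {"owner", "primary_owner"}:
        return True
    # Custom roles qualify only with Identity & Access set to Manage.
    return admin.role == "custom" and admin.identity_access == "manage"


print(can_use_setting("enterprise", {"example.com"}, Admin("custom", "manage")))  # True
print(can_use_setting("enterprise", set(), Admin("owner")))                       # False
```

In this sketch, even an Owner is turned away until the organization has a verified domain.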

How it works

When you turn on "Restrict verified-domain connectors to your enterprise," only Claude accounts in your Enterprise organization can use an email address on your verified domains to connect a supported connector. Anyone who tries to make one of these connections from a Claude account outside your Enterprise is blocked. The setting covers your entire Enterprise: you manage it at the parent organization level, and it applies to all child organizations.
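
One way to picture the parent-level control is a lookup that always reads the value stored on the top-level organization. This is a rough sketch, assuming a simple parent/child tree; Organization, restrict_connectors, restriction_enabled, and the organization names are hypothetical.

```python
from dataclasses import dataclass
from typing import Optional


# Hypothetical organization tree for illustration only; not a Claude API.
@dataclass
class Organization:
    name: str
    parent: Optional["Organization"] = None
    restrict_connectors: bool = False  # only read on the top-level organization


def restriction_enabled(org: Organization) -> bool:
    """Walk up to the top-level organization and return its setting."""
    while org.parent is not None:
        org = org.parent
    return org.restrict_connectors


parent = Organization("Parent", restrict_connectors=True)
child = Organization("Child", parent=parent)
print(restriction_enabled(child))  # True
```

Because the lookup ignores the child's own value, one change on the parent covers every child organization.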

This check relies on the connected service sharing the account's identity during the connection process. For supported connectors, Claude can confirm the email domain of the account being connected and enforce the restriction. When a service doesn't share account identity, Claude can't perform the check and the connection proceeds normally.
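
The check described above can be sketched as a short decision function. This is a minimal sketch, not Claude's implementation: the function and parameter names are hypothetical.

```python
from typing import Optional


# Hypothetical decision logic for illustration only; not a Claude API.
def connection_allowed(
    setting_on: bool,
    connector_supported: bool,
    service_email: Optional[str],  # None when the service shares no identity
    on_verified_domain: bool,      # is that email on a verified domain?
    in_enterprise: bool,           # is the Claude account in the Enterprise?
) -> bool:
    """Return True if a new connection attempt should proceed."""
    if not setting_on or not connector_supported:
        return True
    # Without an identity the check can't run, so the connection proceeds.
    if service_email is None:
        return True
    if not on_verified_domain:
        return True
    # A verified-domain identity is allowed only from an Enterprise account.
    return in_enterprise


print(connection_allowed(True, True, "pat@example.com", True, False))  # False
print(connection_allowed(True, True, None, False, False))              # True
```

Only one path leads to a block: the setting is on, the connector is supported, the service shares an email address on a verified domain, and the Claude account is outside the Enterprise.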

This setting applies to the following connectors:

  • Airtable

  • Asana

  • Atlassian

  • Box

  • Canva

  • Figma

  • Gmail

  • Google Calendar

  • Google Docs

  • Google Drive

  • Google Sheets

  • Google Slides

  • HubSpot

  • Linear

  • Microsoft 365

  • Miro

  • Notion

  • Slack

  • Smartsheet

  • Tableau

  • ZoomInfo

You can also view the current list in Organization settings > Organization and access. Contact our support team to request additional connectors.

For example, suppose someone has two Claude accounts: a personal account registered with their personal email, and a work account registered with their work email. The work email is on a domain your Enterprise organization has verified.

When the setting is off, they can sign in to Claude with their personal account and connect the Gmail account they use for work. That moves company information outside your organization's controls.

When the setting is on, they can't connect their work Gmail from their personal account. They can still connect it from their work account. That keeps company information inside your organization's controls.
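
The two-account example can be laid out as four cases. This is a small sketch under stated assumptions: the domain, the email address, and the can_connect function are hypothetical, the work account belongs to the Enterprise, and Gmail shares the account's identity.

```python
from itertools import product

# Hypothetical values for illustration only.
VERIFIED_DOMAIN = "example.com"
WORK_GMAIL = "pat@example.com"


def can_connect(setting_on: bool, claude_account: str, gmail: str) -> bool:
    """Block only a verified-domain Gmail on the personal account with the setting on."""
    on_verified_domain = gmail.endswith("@" + VERIFIED_DOMAIN)
    return not (setting_on and on_verified_domain and claude_account == "personal")


# Try the work Gmail against every setting and Claude account combination.
outcomes = {
    (setting_on, account): can_connect(setting_on, account, WORK_GMAIL)
    for setting_on, account in product((False, True), ("personal", "work"))
}

for (setting_on, account), allowed in outcomes.items():
    state = "on" if setting_on else "off"
    result = "allowed" if allowed else "blocked"
    print(f"setting {state}, {account} account: {result}")
# setting off, personal account: allowed
# setting off, work account: allowed
# setting on, personal account: blocked
# setting on, work account: allowed
```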


Prerequisites

Before you can turn on this setting, your Enterprise organization must verify at least one domain.

Turn on the restriction

  1. In Organization settings > Organization and access, scroll to Connector domain restriction.

  2. Toggle on "Restrict verified-domain connectors to your enterprise."

You can turn off this setting at any time. It's separate from domain capture, which can't be reversed once enabled.


What people see when a connection is restricted

If someone tries to make a connection that's restricted, the connection fails at sign-in with this message:

"This corporate identity belongs to an Enterprise that manages access through their own Claude account. Sign in to your organization's Claude account to use this connection."

What the setting doesn't do

  • It doesn't restrict connections in the other direction. When the setting is on, people in your Enterprise can still connect services for personal use to their Enterprise Claude account. For example, they can connect their personal Gmail account.

  • It doesn't replace data loss prevention. It's a safeguard against accidentally connecting a work account to the wrong Claude account, not a control against deliberate data movement.

  • It doesn't disconnect existing connections. The restriction applies only to new connection attempts. Connections made before you turned on the setting stay connected.

  • It doesn't notify admins. If a connection is blocked, only the person who attempted it sees the message.
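
Two of these limits, existing connections and the reverse direction, can be shown with a small model. This is a rough sketch, not Claude's implementation: ClaudeAccount, Policy, and the email addresses are hypothetical, and every service is assumed to be supported and to share its identity.

```python
from dataclasses import dataclass, field


# Hypothetical model for illustration only; not a Claude API.
@dataclass
class ClaudeAccount:
    in_enterprise: bool
    connections: list[str] = field(default_factory=list)


@dataclass
class Policy:
    verified_domains: set[str]
    setting_on: bool = False

    def connect(self, account: ClaudeAccount, service: str, email: str) -> bool:
        """Check a new attempt; connections already recorded are never revisited."""
        domain = email.rsplit("@", 1)[-1].lower()
        restricted = self.setting_on and domain in self.verified_domains
        if restricted and not account.in_enterprise:
            return False  # only the caller learns of the failure; no admin alert
        account.connections.append(service)
        return True


policy = Policy({"example.com"})
personal = ClaudeAccount(in_enterprise=False)
work = ClaudeAccount(in_enterprise=True)

policy.connect(personal, "Slack", "pat@example.com")  # made while the setting is off
policy.setting_on = True
policy.connect(personal, "Gmail", "pat@example.com")  # new attempt, blocked
policy.connect(work, "Gmail", "pat@example.org")      # personal Gmail on the work account

print(personal.connections)  # ['Slack']
print(work.connections)      # ['Gmail']
```

The earlier Slack connection survives because turning on the setting changes only how later attempts are evaluated.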


Frequently asked questions

How is this different from domain claiming?

Domain claiming closes existing personal Claude accounts on your domain and lets each person bring what they can into your Enterprise workspace. This setting leaves Claude accounts where they are and allows only Claude accounts in your Enterprise organization to connect supported connectors with an email address on your verified domains. Learn more about claiming and migrating accounts on your domain.

What should someone do if their connection is blocked?

They should sign in to their Claude account in your organization and make the connection there. Anyone who doesn't have a Claude account in your organization should contact their admin for access.

Are all connections on a supported connector covered?

Not always. Coverage depends on the identity information each service provides. In a small number of cases, such as some Canva Education (.edu) accounts, the service doesn't share the identity details needed to apply the restriction. When the restriction can't be evaluated, the connection is allowed rather than blocked.