Enable US-only inference for your organization

This article explains what the US-only inference setting does, how to turn it on, and how it affects billing for your Enterprise organization.

US-only inference is available on usage-based Enterprise plans. Primary Owners, Owners, and members with a custom role that has the Privacy permission set to "Can manage" can change this setting.

What is US-only inference?

US-only inference keeps your organization's inference (the model processing that happens when Claude generates a response) within the United States.

When the setting is on, all inference for your organization runs on servers located in the United States. This applies to usage across all the Claude apps, including Claude Code and Claude Desktop, and covers background processing like conversation titles and memory. US-only inference increases the usage rate for newer models. See How billing works below.

When the setting is off, inference may be routed to servers in other regions for speed and availability.

Enable US-only inference

  1. Find the US-only inference setting.

  2. Turn on the toggle.

The setting applies to your entire organization. Changes should take effect immediately, but there may be some delay depending on which Claude app you're using.

Note: If your organization previously opted out of global routing or has US-only inference requirements in its contract, the setting is already on and can't be changed. Your existing pricing terms continue to apply. Contact your account team with questions.

How billing works

When US-only inference is on, your organization's usage is billed at 1.1x standard API rates for Claude Opus 4.6, Claude Sonnet 4.6, and later models. The 1.1x rate applies only to usage, so your seat fees don't change. Requests to Claude Opus 4.5, Claude Sonnet 4.5, Claude Haiku 4.5, or earlier models are billed at the standard rate.
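
To get a rough sense of how the 1.1x rate affects a bill, here's a minimal sketch of the arithmetic. It isn't the actual billing system: the function and variable names are hypothetical, the dollar amounts are made up for illustration, and it assumes that "later models" means version 4.6 or higher.

```python
from decimal import Decimal

US_ONLY_MULTIPLIER = Decimal("1.1")
# Assumption: "later models" means any version at or above 4.6.
FIRST_VERSION_AT_US_ONLY_RATE = (4, 6)


def estimate_bill(usage, seat_fees, us_only):
    """Hypothetical estimate: seat fees plus usage charges.

    usage is a list of ((major, minor), cost_at_standard_rates) pairs.
    """
    total = seat_fees  # Seat fees are never multiplied.
    for version, standard_cost in usage:
        if us_only and version >= FIRST_VERSION_AT_US_ONLY_RATE:
            total += standard_cost * US_ONLY_MULTIPLIER
        else:
            total += standard_cost
    return total


# Illustrative amounts only, not real prices.
usage = [
    ((4, 6), Decimal("1000.00")),  # for example, Claude Sonnet 4.6
    ((4, 5), Decimal("200.00")),   # for example, Claude Haiku 4.5
]
seat_fees = Decimal("500.00")

print(f"{estimate_bill(usage, seat_fees, us_only=False):.2f}")  # 1700.00
print(f"{estimate_bill(usage, seat_fees, us_only=True):.2f}")   # 1800.00
```

In this example, turning the setting on adds 10% to the usage on the 4.6 model only. The seat fees and the usage on the 4.5 model stay the same.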

What US-only inference doesn't cover

US-only inference controls only where inference runs, meaning where Claude's models process your requests.

It doesn't control:

  • Connectors and third-party services. When Claude works with a connected service like Slack or Google Drive, that service processes data on its own infrastructure, which may be located outside the US. The US-only inference setting doesn't change where third-party services operate.

  • Data storage. Where your organization's data is stored is separate from where inference runs.

Frequently asked questions

Who can see and change this setting?

Primary Owners, Owners, and members with a custom role that has the Privacy permission set to "Can manage" can change the setting. Members with Privacy set to "Can view" can see it but can't change it.
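
These rules can be sketched as a small lookup, which may help when checking what a given member should be able to do. This is an illustration rather than the product's permission logic: the function name, parameters, role strings, and return values are hypothetical.

```python
def setting_access(role, privacy=None):
    """Hypothetical check that returns "change", "view", or None if no rule above matches."""
    can_change = role in ("Primary Owner", "Owner") or (
        role == "custom" and privacy == "Can manage"
    )
    if can_change:
        return "change"
    if privacy == "Can view":
        return "view"
    return None


print(setting_access("Owner"))                         # change
print(setting_access("custom", privacy="Can manage"))  # change
print(setting_access("custom", privacy="Can view"))    # view
```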

Does this setting apply to the Claude API?

This setting applies to your Claude Enterprise organization. For inference location options on the Claude API, see the data residency documentation on Claude API Docs.

Why don't I see this setting?

US-only inference is available only on usage-based Enterprise plans. If your organization is on a Team plan or a legacy seat-based Enterprise plan, the setting won't appear.