We previously ran a promotion that allowed you to use up to 50% of your weekly subscription limit on Claude Fable 5 at no extra cost. That promotion ended on July 19, 2026 at 11:59:59 PM PT, and it applied to Fable 5 only. Claude Fable 5.2 and 5.1 were never part of it.
Fable 5.2, Fable 5.1, and Fable 5 all work the same way on a given plan. On Max plans, Ultra plans, premium seats on Team plans, and premium seats on legacy seat-based Enterprise plans, all three models are a standard part of your plan. On Pro plans, standard seats on Team plans, and standard seats on legacy seat-based Enterprise plans, all three models run on pay-as-you-go usage credits. This article explains how the models work on each plan, how to access them, and what happens when you reach your usage limits.
Claude Fable 5.2, Claude Fable 5.1, and Claude Fable 5 are available on all paid plans (Pro, Max, Ultra, Team, and Enterprise).
Note: For a limited time after the Fable 5.2 launch, subscribers on eligible paid plans get extra Fable usage. Learn more about the Claude Fable 5.2 launch offers.
How Fable models work on each plan
Max and Ultra plans, premium seats on Team plans, and premium seats on seat-based Enterprise plans: Fable models are included as a standard part of your plan. You can use up to 50% of your weekly usage limits on Fable models at no extra cost. Fable models draw from your plan's regular weekly usage limits and consume them faster than other Claude models do. When you reach your Fable limit, you can keep using Fable models with usage credits, or switch to another model to stay within your plan's usage limits.
Pro plans and standard seats on Team plans: Fable models aren't included in your plan's usage limits. You can use them with usage credits, which let you pay for usage beyond what your plan includes. Eligible Pro subscribers and standard seats on Team plans qualified for a one-time credit when Fable 5 moved to usage credits in July 2026. That credit applied to the Fable 5 change only, and there's no equivalent one-time credit for Fable 5.2 or Fable 5.1. Learn more about the Claude Fable 5 one-time free credits promotion.
Standard seats on seat-based Enterprise plans: Fable models aren't included in your plan's usage limits. You can use them if your organization has enabled usage credits, which let you pay for usage beyond what your plan includes. Standard seats on seat-based Enterprise plans don't qualify for the one-time promotional credit.
Usage-based Enterprise plans: Access to Fable models is billed at standard API rates. For current per-model pricing, see our API pricing page.
Claude API: Access to Fable models is billed at standard API rates. For current per-model pricing, see our API pricing page.
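The plan rules above can be summarized as a lookup table. This is a minimal sketch that ignores limited-time launch offers. The plan keys, seat keys, labels, and the fable_billing function are hypothetical names for illustration and aren't part of any Claude product or API.

```python
from typing import Optional

# Hypothetical labels for the three billing outcomes.
INCLUDED = "included, up to 50% of weekly limits"
CREDITS = "usage credits"
API_RATES = "standard API rates"

# Hypothetical (plan, seat) keys. Launch offers are not modeled.
FABLE_BILLING = {
    ("max", None): INCLUDED,
    ("ultra", None): INCLUDED,
    ("team", "premium"): INCLUDED,
    ("enterprise-seat", "premium"): INCLUDED,
    ("pro", None): CREDITS,
    ("team", "standard"): CREDITS,
    # Usable only if the organization has enabled usage credits.
    ("enterprise-seat", "standard"): CREDITS,
    ("enterprise-usage", None): API_RATES,
    ("api", None): API_RATES,
}


def fable_billing(plan: str, seat: Optional[str] = None) -> Optional[str]:
    """Return how Fable usage is billed, or None for an unlisted plan."""
    return FABLE_BILLING.get((plan, seat))


print(fable_billing("team", "standard"))  # usage credits
```

On Team and seat-based Enterprise plans, the seat type decides the outcome, so the table uses it as part of the key.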
How to access Claude Fable models
You can access Claude Fable models on:
Claude on the web
Claude Mobile
Claude Desktop
Claude Cowork
Claude Code
Claude Design
Claude for Microsoft 365
Claude Tag
In Claude on the web, Claude Desktop, and Claude Mobile, select "Fable 5.2," "Fable 5.1," or "Fable 5" from the model picker. In Claude Code, Fable 5.2 requires version 2.1.321 or later, Fable 5.1 requires version 2.1.255 or later, and Fable 5 requires version 2.1.170 or later. To use Fable models in Claude Cowork, you need to be on the latest version of Claude Desktop.
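To check a Claude Code version against these minimums, compare it number by number. This is a minimal sketch, assuming a purely numeric version string such as 2.1.300. The supported_models function is a hypothetical helper, and it checks only the version, not your plan or organization settings.

```python
# Minimum Claude Code versions listed in this article.
MIN_VERSION = {
    "Fable 5.2": (2, 1, 321),
    "Fable 5.1": (2, 1, 255),
    "Fable 5": (2, 1, 170),
}


def supported_models(version: str) -> list:
    """Hypothetical helper: list models whose minimum version is met."""
    # Assumes a numeric "major.minor.patch" string with no suffix.
    current = tuple(int(part) for part in version.split("."))
    return [model for model, minimum in MIN_VERSION.items() if current >= minimum]


print(supported_models("2.1.300"))  # ['Fable 5.1', 'Fable 5']
```

The sketch compares integers rather than text because a text comparison would wrongly rank 2.1.99 above 2.1.170.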
When you reach your Fable usage limit
On Max and Ultra plans, premium seats on Team plans, and premium seats on seat-based Enterprise plans, once you've used 50% of your weekly usage limits on Fable models, you can continue in one of two ways: keep using Fable models with usage credits, or switch to another Claude model to keep working within your plan's usage limits.
On Pro plans, standard seats on Team plans, and standard seats on seat-based Enterprise plans, Fable models run on pay-as-you-go usage credits from the start because they aren't included in your plan's usage limits.
This works the same way across Claude on the web, Claude Mobile, Claude Desktop, Claude Cowork, and Claude Code. Learn more about usage credits.
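The two cases in this section can be sketched as one decision. This sketch assumes you still have room in your overall weekly limit and ignores launch offers. The function, its parameters, and the returned labels are hypothetical and don't describe how billing is actually implemented.

```python
FABLE_CAP_PCT = 50  # share of the weekly limit usable on Fable models


def fable_charge(included: bool, fable_used_pct: float, credits_on: bool) -> str:
    """Hypothetical helper: what the next Fable request draws from."""
    # Assumes the overall weekly limit has not been reached.
    if included and fable_used_pct < FABLE_CAP_PCT:
        return "plan limits"
    # Past the cap, or on a plan or seat that does not include Fable models.
    if credits_on:
        return "usage credits"
    return "unavailable: switch to another model"


print(fable_charge(True, 30, False))  # plan limits
print(fable_charge(False, 0, True))  # usage credits
```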
Frequently asked questions
Why can't I see Claude Fable models?
Check the following:
You're on a paid Claude plan. Fable models aren't available on the Free plan.
If you're using Claude Code, you're on version 2.1.321 or later for Fable 5.2, 2.1.255 or later for Fable 5.1, or 2.1.170 or later for Fable 5.
If you're using Cowork, you're on the latest version of Claude Desktop.
Your organization has enabled the Fable model you're looking for. On Team and Enterprise plans, an owner controls which models are available. On Enterprise plans, Fable 5.2 is initially off until an admin enables it. Seven days after launch, unless an admin opts out first, it's added to every role that has any Fable model enabled, and any default set to a Fable model moves to Fable 5.2.
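The Enterprise rollout rule for Fable 5.2 can be sketched as follows. This is an illustration only, assuming each role has a set of enabled models and one default model, and treating the admin opt-out as a single flag. The function, its parameters, and "Other model" are hypothetical.

```python
FABLE_MODELS = {"Fable 5.2", "Fable 5.1", "Fable 5"}


def apply_rollout(models: set, default: str, days_since_launch: int,
                  opted_out: bool) -> tuple:
    """Hypothetical helper: return a role's (models, default) after rollout."""
    # Assumption: one default per role and a single opt-out flag.
    if opted_out or days_since_launch < 7:
        return models, default
    # Roles with no Fable model enabled are left unchanged.
    if not models & FABLE_MODELS:
        return models, default
    new_default = "Fable 5.2" if default in FABLE_MODELS else default
    return models | {"Fable 5.2"}, new_default


# "Other model" is a placeholder for any non-Fable model.
enabled, chosen = apply_rollout({"Fable 5", "Other model"}, "Fable 5", 7, False)
print(chosen)  # Fable 5.2
```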
Will this use my regular usage limits?
It depends on your plan. On the Max and Ultra plans, premium seats on the Team plan, and premium seats on the seat-based Enterprise plan, Fable models count toward your plan's usage limits, and you can use up to 50% of your weekly usage limits on Fable models at no extra cost. On the Pro plan, standard seats on the Team plan, and standard seats on the seat-based Enterprise plan, Fable models run on usage credits rather than your plan's usage limits.
Do I get an extra 50% on top of my weekly limit for Fable models if I'm on the Max or Ultra plan, or have a premium seat on a Team or seat-based Enterprise plan?
No. You can use up to 50% of your weekly limit on Fable models, but your use of other models draws from the same usage limits and you can never use more than your weekly limit. You can track both in your usage settings.
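A rough worked example of the shared limit, assuming usage is measured as a percentage of the weekly limit and ignoring launch offers. The fable_remaining_pct function and the sample numbers are hypothetical.

```python
def fable_remaining_pct(fable_used: float, other_used: float) -> float:
    """Hypothetical helper: included Fable usage left, in % of the weekly limit."""
    room_under_cap = 50 - fable_used              # Fable-only cap
    room_in_week = 100 - fable_used - other_used  # limit shared by all models
    return max(0, min(room_under_cap, room_in_week))


# Illustrative numbers: 10% spent on Fable models, 70% on other models.
print(fable_remaining_pct(10, 70))  # 20
```

In this example the Fable cap alone would leave 40%, but only 20% of the weekly limit remains, so the smaller number applies.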
I'm on the Pro or Team plan. Why is Fable 5 no longer included?
The earlier promotion that included Fable 5 in your plan's weekly usage limits ended on July 19, 2026 at 11:59:59 PM PT. On the Pro plan and standard seats on the Team plan, you can keep using Fable 5 by paying with usage credits or by upgrading to the Max or Ultra plan. You may also be eligible for a one-time credit. Learn more about the Claude Fable 5 one-time free credits promotion.
Fable 5.2 and Fable 5.1 work the same way on these plans: outside the limited-time launch offers, neither is included in your plan's usage limits, and neither was part of the earlier promotion.
