# Covered Models

Anthropic may designate certain models as “Covered Models” when they cross capability thresholds that warrant additional safeguards or other treatment. This page lists the models currently designated as Covered Models and describes the data handling, privacy, and access policies that apply to them.

**Note:** These policies apply only to the models listed on this page. All other Claude models continue to operate under your existing agreement and configured retention settings.

## What is a Covered Model?

A Covered Model is a Claude model whose capabilities (for example, in software engineering, agentic workflows, scientific reasoning, or cybersecurity) represent a substantial step up from prior generations and create elevated risk if misused. Because some forms of misuse become detectable only across many requests, these models require safeguards that operate over a retained window of usage data rather than on one request at a time.

When Anthropic designates a model as a Covered Model, the model is added to the list below, and the policies on this page take effect for it on every surface where it is offered.

## Current Covered Models

| **Model**         | **Designation date** | **Status**               | **Availability**                                                                                     |
| ----------------- | -------------------- | ------------------------ | ---------------------------------------------------------------------------------------------------- |
| Claude Mythos 5.2 | November 9, 2026     | Limited availability     | Limited access (approved partners)                                                                   |
| Claude Fable 5.2  | November 9, 2026     | Generally available      | Claude applications, Claude Platform, Amazon Bedrock, Google Cloud Agent Platform, Microsoft Foundry |
| Claude Mythos 5.1 | August 31, 2026      | Limited availability     | Limited access (approved partners)                                                                   |
| Claude Fable 5.1  | August 31, 2026      | Generally available      | Claude applications, Claude Platform, Amazon Bedrock, Google Cloud Agent Platform, Microsoft Foundry |
| Claude Mythos 5   | June 9, 2026         | Limited availability     | Limited access (approved partners)                                                                   |
| Claude Fable 5    | June 9, 2026         | Generally available      | Claude applications, Claude Platform, Amazon Bedrock, Google Cloud Agent Platform, Microsoft Foundry |

*We will update this list as new models are designated or as existing designations change.*
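If you track model usage internally, one way to mirror this table is a small lookup keyed on model name. The following is a minimal sketch, not an Anthropic API. It assumes the policies apply from the designation date onward, inclusive. The names `COVERED_MODELS` and `is_covered` are hypothetical, and the keys are the display names from the table rather than API model identifiers.

```python
from datetime import date

# Hypothetical local copy of the table above (display names, not API model IDs).
COVERED_MODELS = {
    "Claude Mythos 5.2": date(2026, 11, 9),
    "Claude Fable 5.2": date(2026, 11, 9),
    "Claude Mythos 5.1": date(2026, 8, 31),
    "Claude Fable 5.1": date(2026, 8, 31),
    "Claude Mythos 5": date(2026, 6, 9),
    "Claude Fable 5": date(2026, 6, 9),
}


def is_covered(model_name: str, as_of: date) -> bool:
    """Hypothetical helper: True if the model is listed and designated by `as_of`."""
    designated = COVERED_MODELS.get(model_name)
    # Assumption: the policies apply from the designation date, inclusive.
    return designated is not None and as_of >= designated
```

The check takes no platform argument because the policies follow the model on every surface. A local copy like this goes stale when the list changes, so treat this page as the source of truth.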

## Policies that apply to Covered Models

The following policies apply to every Covered Model listed above, on every platform where it is available (Claude applications, Claude Platform, Amazon Bedrock, Google Cloud Agent Platform, and Microsoft Foundry).

### Data retention

- **30-day minimum retention by default.** Prompts and model completions are retained for at least 30 days and then automatically deleted, unless they are subject to a safety investigation or we are legally required to keep them. Accordingly, zero data retention is not available in workspaces, Claude Enterprise organizations, or third-party platforms (e.g., Azure subscriptions) where Covered Models can be accessed, except under the limited-time arrangement described in “Zero data retention and Enterprise Frontier Safeguards” below. Customers who are eligible for zero data retention can continue to use prior Claude models under their existing settings and agreements. To learn more, see **[Data retention practices for Covered Models](https://support.claude.com/en/articles/15425996)**.
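The default retention rule combines a minimum window with two exceptions, and it can be sketched as a single check. This is an illustration, not a description of Anthropic’s deletion system. The function `eligible_for_deletion` and its parameters are hypothetical.

```python
from datetime import timedelta

MIN_RETENTION = timedelta(days=30)  # minimum window stated in the policy


def eligible_for_deletion(
    retained_for: timedelta,
    under_safety_investigation: bool = False,
    legally_required: bool = False,
) -> bool:
    """Hypothetical helper: True once a record may be deleted under the default rule."""
    # Either exception keeps the record, regardless of its age.
    if under_safety_investigation or legally_required:
        return False
    return retained_for >= MIN_RETENTION
```

Because the policy says “at least 30 days,” the function reports the earliest point at which deletion is possible, not the exact moment it happens.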

### Use and review of retained data

- **How retained data is used.** Information about how Anthropic uses inputs, outputs, and other information from commercial and consumer plans can be found in our Privacy Center:

  - **[Commercial Customers](https://privacy.claude.com/en/collections/10663361-commercial-customers)**

  - **[Consumers](https://privacy.claude.com/en/collections/10663362-consumers)**

- **Automated review by default.** Retained data is assessed by automated safety systems designed to flag harmful content.

### Security and privacy controls

- **Information security program.** Retained data is protected by Anthropic’s documented information security program, with breach notification in accordance with organizations’ agreements with Anthropic and our Data Processing Addendum.

### Availability and access

- **All surfaces.** These policies follow the model. They apply wherever Covered Models are offered, including third-party cloud platforms.

- **Eligibility.** Some Covered Models (such as Claude Mythos 5) are available only to approved partners under limited access programs. See the table above for current availability.

- **Enablement.** Contact your Anthropic account team to ask about limited-availability models, grants, or our security and privacy controls.

- **BAA customers.** If your organization uses Anthropic’s HIPAA-ready services under a Business Associate Agreement (BAA), see **[Covered Models under Anthropic’s BAA](https://support.claude.com/en/articles/15455031)** for which configurations can access Covered Models as Eligible Services.

## Zero data retention and Enterprise Frontier Safeguards

All commercial customers can use Claude Fable 5.2, Fable 5.1, and Fable 5 today under the standard policies described above. For organizations whose privacy or regulatory obligations make it difficult to have Anthropic retain their data, we are introducing **[Enterprise Frontier Safeguards](https://www.anthropic.com/news/enterprise-frontier-safeguards)** (EFS), which combines automated safety monitoring with the option to keep retained monitoring data in cloud infrastructure the customer controls. EFS will roll out in phases beginning in fall 2026.

To ease the transition, eligible customers will have the option to use zero data retention (ZDR) with Fable 5.2, Fable 5.1, and Fable 5 for their own internal business applications. This arrangement is available for a limited time and is intended as a bridge to EFS. Anthropic or your cloud provider will contact eligible organizations directly; you can also request consideration using **[this form](https://claude.com/form/enterprise-frontier-safeguards)**.

Certain products built on Claude may extend the option to use ZDR with these models to their own eligible business customers under terms agreed with Anthropic, and we are working to broaden product support over time.

This arrangement affects only the retention and review of stored data. The Usage Policy, real-time safety classifiers, and Anthropic's enforcement systems continue to apply to all traffic, and Anthropic may modify or withdraw the arrangement, including in response to misuse.
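The conditions in this section can be summarized as a rough checklist. This is a minimal sketch of one reading of the text, not an eligibility tool. The function `transitional_zdr_possible` and all of its inputs are hypothetical, and actual eligibility depends on Anthropic, your cloud provider, and the applicable terms.

```python
# Models named in this section (display names, not API model IDs).
TRANSITIONAL_ZDR_MODELS = {"Claude Fable 5.2", "Claude Fable 5.1", "Claude Fable 5"}


def transitional_zdr_possible(
    model_name: str,
    arrangement_active: bool,      # hypothetical: not yet ended or withdrawn
    customer_eligible: bool,       # hypothetical: eligibility has been confirmed
    internal_business_use: bool,   # hypothetical: customer's own internal application
    product_extends_option: bool,  # hypothetical: product offers ZDR under agreed terms
) -> bool:
    """Hypothetical checklist for the limited-time ZDR option."""
    if model_name not in TRANSITIONAL_ZDR_MODELS:
        return False
    if not (arrangement_active and customer_eligible):
        return False
    # The two routes described in this section.
    return internal_business_use or product_extends_option
```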