Covered Models under a Business Associate Agreement (BAA)

This article is for organizations that use Anthropic's HIPAA-ready services under a Business Associate Agreement (BAA). It explains which configurations are Eligible Services under the BAA and whether you can access Covered Models. Your organization is responsible for ensuring its use of these services complies with applicable legal obligations. Learn about Business Associate Agreements (BAA) for Commercial Customers and Covered Models.

Important: You can access Covered Models under Anthropic's BAA in these ways:

  • Through the HIPAA-ready API

  • Through Chat on HIPAA-ready Enterprise plans

  • Through Claude Code (local mode) and Cowork (local mode) on HIPAA-ready Enterprise plans, with the HIPAA configuration applied to both products and without zero data retention (ZDR) for Claude Code

Covered Models and data retention

As part of our safety work, Covered Models, like Claude Fable 5, require 30-day data retention on every platform where they're offered. As a result, they can't be accessed from organizations or workspaces with zero data retention (ZDR) enabled. Learn about data retention practices for Mythos-class models.

Access to newly released Covered Models rolls out in stages on subscription and seat-based Enterprise plans, so a model may not appear for your organization right away. You don't need to change your configuration in that case. Some Covered Models are available only to approved partners under limited access programs.
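
If a Covered Model isn't available to you, these rules give three possible reasons. Here is a minimal triage sketch. The function name, parameters, return labels, and the order of the checks are assumptions for illustration, not part of any Anthropic API, and you supply the inputs from your own records.

```python
from typing import Optional


# Hypothetical helper: names, labels, and check order are illustrative only.
def covered_model_blocker(
    zdr_enabled: bool,
    limited_access: bool,
    approved_partner: bool,
    rollout_reached: bool,
) -> Optional[str]:
    """Return the first reason a Covered Model may be unavailable, or None."""
    if zdr_enabled:
        # Covered Models require 30-day retention, which ZDR rules out.
        return "zdr"
    if limited_access and not approved_partner:
        # Some models are limited to approved partners.
        return "limited_access"
    if not rollout_reached:
        # Staged rollout: wait, no configuration change is needed.
        return "staged_rollout"
    return None


print(covered_model_blocker(True, False, False, True))    # zdr
print(covered_model_blocker(False, False, False, False))  # staged_rollout
```

The sketch checks ZDR first because waiting for the rollout won't help while ZDR is enabled.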

Coverage at a glance

Each row in the table is a configuration: a product, how you access it, and whether you're using standard retention or zero data retention. The two right-hand columns show whether that configuration is covered under Anthropic's BAA and whether it can access Covered Models. "1P" means first-party (Anthropic's own API), and "3P" means a third-party cloud provider.

Note: Coverage under Anthropic's BAA always requires (a) signing the BAA and (b) accessing Anthropic's products through their HIPAA-ready configurations. For Claude Code and the regular Claude API, zero data retention also meets requirement (b), as the table shows. Learn about HIPAA-ready API access and HIPAA-ready Enterprise plans.

| Product | How you access it | Data retention | Eligible Service under Anthropic's BAA? | Can you access Covered Models? |
| --- | --- | --- | --- | --- |
| Chat | Claude Enterprise | Standard retention | ✅ Yes | ✅ Yes |
| Claude Code | Claude Enterprise | Zero data retention (Note: ZDR is available for qualified accounts only.) | ✅ Yes | ❌ No |
| Claude Code in the terminal and in the Code tab of Claude Desktop | Claude Enterprise | Standard retention, with the HIPAA configuration applied to Claude Code (local mode) and Cowork (local mode) | ✅ Yes | ✅ Yes |
| Claude Code | Claude Enterprise | Standard retention, without the HIPAA configuration applied to Claude Code (local mode) and Cowork (local mode) | ❌ No | ✅ Yes |
| Claude Code | 1P API org | Zero data retention | ✅ Yes | ❌ No |
| Claude Code | 1P API org | Standard retention | ❌ No | ✅ Yes |
| Claude Code | 3P API (Google Vertex only)* | Standard retention | ❌ No | ✅ Yes |
| Cowork in Claude Desktop | Claude Enterprise | Standard retention, with the HIPAA configuration applied to Claude Code (local mode) and Cowork (local mode) | ✅ Yes | ✅ Yes |
| Cowork | Claude Enterprise | Standard retention, without the HIPAA configuration applied to Claude Code (local mode) and Cowork (local mode) | ❌ No | ✅ Yes |
| Claude API (1P API) | HIPAA-ready API | Standard retention | ✅ Yes | ✅ Yes |
| Claude API (1P API) | Regular API | Zero data retention | ✅ Yes | ❌ No |
| Claude API (1P API) | Regular API | Standard retention | ❌ No | ✅ Yes |

*Anthropic's BAA doesn't apply to services purchased through a third-party cloud provider. For questions about coverage on these platforms, contact your cloud provider and your Anthropic account team.

Requests to a Covered Model from a ZDR-enabled organization or workspace return an error.
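
To check a configuration before sending a request, you could encode the table as a lookup. This is a minimal sketch. The key strings, the Coverage type, and the function name are hypothetical labels for the table's rows, not Anthropic settings. It assumes the Enterprise rows refer to a HIPAA-ready plan.

```python
from typing import NamedTuple


class Coverage(NamedTuple):
    baa_eligible: bool    # Eligible Service under Anthropic's BAA?
    covered_models: bool  # Can access Covered Models?


# Hypothetical keys: (product, access, retention), one entry per table row.
# "standard_hipaa" means standard retention with the HIPAA configuration
# applied to Claude Code (local mode) and Cowork (local mode).
# Assumption: "enterprise" rows are on a HIPAA-ready Enterprise plan.
COVERAGE = {
    ("chat", "enterprise", "standard"): Coverage(True, True),
    ("claude_code", "enterprise", "zdr"): Coverage(True, False),
    ("claude_code", "enterprise", "standard_hipaa"): Coverage(True, True),
    ("claude_code", "enterprise", "standard"): Coverage(False, True),
    ("claude_code", "1p_api", "zdr"): Coverage(True, False),
    ("claude_code", "1p_api", "standard"): Coverage(False, True),
    ("claude_code", "3p_vertex", "standard"): Coverage(False, True),
    ("cowork", "enterprise", "standard_hipaa"): Coverage(True, True),
    ("cowork", "enterprise", "standard"): Coverage(False, True),
    ("api", "hipaa_ready_api", "standard"): Coverage(True, True),
    ("api", "regular_api", "zdr"): Coverage(True, False),
    ("api", "regular_api", "standard"): Coverage(False, True),
}


def covered_model_under_baa(key: tuple, baa_signed: bool) -> bool:
    """True only if the BAA is signed and both right-hand columns are Yes."""
    row = COVERAGE.get(key)  # Configurations not in the table are rejected.
    return baa_signed and row is not None and row.baa_eligible and row.covered_models


print(covered_model_under_baa(("api", "hipaa_ready_api", "standard"), True))  # True
print(covered_model_under_baa(("api", "regular_api", "zdr"), True))           # False
```

Four of the twelve rows have Yes in both columns. Rejecting unlisted configurations is a deliberately conservative choice in this sketch.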

How to access Covered Models under the BAA

To access Covered Models in configurations that are covered under the BAA:

  • For API workloads: use a HIPAA-ready API organization. This configuration operates with standard retention, so your applications can access Covered Models, including Claude Fable 5. If your organization doesn't have a HIPAA-ready API organization yet, contact your Anthropic account team to set one up. Note that Claude Code isn't an Eligible Service on a HIPAA-ready API organization. Learn more about HIPAA-ready API access.

  • For Chat: use a HIPAA-ready Claude Enterprise plan. Chat operates with standard retention, so it can access Covered Models with no configuration change. If your organization hasn't activated HIPAA readiness on its Enterprise plan, learn how in HIPAA-ready Enterprise plans.

  • For Claude Code (local mode) and Cowork (local mode): use a HIPAA-ready Enterprise plan with the HIPAA configuration applied to both products. Anthropic keeps requests from both products under standard retention, so members can use Covered Models. Learn how to get the configuration in Use Claude Code (local mode) and Cowork (local mode) on a HIPAA-ready Enterprise plan.

Important: Without the HIPAA configuration applied to Claude Code (local mode) and Cowork (local mode), the BAA covers Claude Code only with ZDR enabled. Claude Code with ZDR enabled can't use Covered Models unless Anthropic has expressly authorized it for your organization. Without the HIPAA configuration, Cowork isn't an Eligible Service under the BAA. You can still use Covered Models in Claude Code or Cowork with standard retention and no HIPAA configuration, but that use isn't covered under your BAA, so don't submit protected health information (PHI).
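
The rules for Claude Code and Cowork on an Enterprise plan can be sketched as two independent checks. The function and parameter names are hypothetical. The sketch assumes the BAA is signed, that ZDR is a Claude Code setting, and that Cowork runs with standard retention.

```python
# Hypothetical helper. Assumptions: the BAA is signed, the ZDR flags apply
# only to Claude Code, and Cowork runs with standard retention.
def local_mode_status(
    product: str,
    hipaa_config: bool,
    zdr: bool = False,
    zdr_authorized: bool = False,
) -> dict:
    """Return BAA coverage and Covered Model access for one product."""
    if product == "cowork":
        # Cowork is an Eligible Service only with the HIPAA configuration.
        return {"baa": hipaa_config, "covered_models": True}
    if product == "claude_code":
        return {
            # Either the HIPAA configuration or ZDR provides coverage.
            "baa": hipaa_config or zdr,
            # ZDR blocks Covered Models unless Anthropic expressly authorized it.
            "covered_models": not zdr or zdr_authorized,
        }
    raise ValueError(f"unknown product: {product}")


print(local_mode_status("claude_code", hipaa_config=False, zdr=True))
# {'baa': True, 'covered_models': False}
```

Keeping the two results separate matters because access to a Covered Model doesn't mean the request is covered under the BAA.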

How to access Covered Models outside the BAA

To access Covered Models in configurations that aren't covered under the BAA:

  • On a 1P API organization with zero data retention enabled, you have two options:

    • Enable standard retention in a dedicated workspace (Workspace > Manage > Privacy Controls). Your other workspaces keep ZDR. See Data retention practices for Mythos-class models for instructions.

    • Contact your Anthropic account team to remove ZDR from the organization entirely.

  • For Claude Code through Claude Enterprise with zero data retention enabled: contact your Anthropic account team to change the retention setting or to set up a separate sandbox organization. You can also access Claude Code through a 1P API organization with standard retention. To use Covered Models in Claude Code under the BAA instead, replace ZDR with the HIPAA configuration, applied to both Claude Code (local mode) and Cowork (local mode). See How to access Covered Models under the BAA in this article.

Note: These configurations are not covered under the BAA. Don't submit protected health information (PHI) through them.
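
If you choose the dedicated workspace option, your application needs to send Covered Model requests to that workspace and keep PHI out of it. Here is a minimal routing sketch. The Workspace type, the workspace names, and the contains_phi flag are hypothetical, and the sketch assumes your own process decides whether a request contains PHI.

```python
from dataclasses import dataclass


@dataclass(frozen=True)
class Workspace:
    """Hypothetical local record of a workspace in a 1P API organization."""
    name: str
    zdr: bool


def workspace_for_covered_model(workspaces: list, contains_phi: bool) -> Workspace:
    """Pick a standard-retention workspace, refusing requests flagged as PHI."""
    if contains_phi:
        # Assumption: contains_phi is set by your own review process.
        raise PermissionError("This route isn't covered under the BAA; don't send PHI.")
    for workspace in workspaces:
        if not workspace.zdr:
            return workspace
    raise LookupError("No standard-retention workspace is available.")


# Hypothetical names: one workspace keeps ZDR, one uses standard retention.
org = [Workspace("default", zdr=True), Workspace("covered-models", zdr=False)]
print(workspace_for_covered_model(org, contains_phi=False).name)  # covered-models
```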

Before you change your configuration

You may be considering a separate, non-ZDR organization for production access to Covered Models in Claude Code, Cowork, Chat, or the API. Before you set one up, keep in mind:

  • On a HIPAA-ready Enterprise plan, the Primary Owner can apply the HIPAA configuration to Claude Code (local mode) and Cowork (local mode) instead of setting up a separate organization. Your Anthropic account team turns it on first. See How to access Covered Models under the BAA in this article.

  • A standard API organization without ZDR or the HIPAA configuration is not an Eligible Service under Anthropic's BAA. Don't submit protected health information (PHI) through it.

  • HIPAA readiness and ZDR can't coexist on a single 1P API organization. If you need both HIPAA-ready production API usage and ZDR for Claude Code, you'll need separate organization IDs.

  • Cowork in Claude Desktop is an Eligible Service only with the HIPAA configuration applied to Claude Code (local mode) and Cowork (local mode). Without that configuration, don't use Cowork with PHI. The BAA doesn't cover Cowork in the cloud, which isn't available with the configuration applied.

  • If your teams work across multiple organizations with different coverage, you're responsible for ensuring PHI is only submitted through Eligible Services, configured according to the Implementation Guide for HIPAA Entities.
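
If you run several 1P API organizations, a small inventory check can help catch an invalid setup and show where PHI may go. This is a minimal sketch that assumes the BAA is signed. The ApiOrg type, the organization IDs, and the workload labels are hypothetical.

```python
from dataclasses import dataclass


@dataclass(frozen=True)
class ApiOrg:
    """Hypothetical local record of a 1P API organization."""
    org_id: str
    hipaa_ready: bool = False
    zdr: bool = False

    def __post_init__(self) -> None:
        # HIPAA readiness and ZDR can't coexist on one organization.
        if self.hipaa_ready and self.zdr:
            raise ValueError(f"{self.org_id}: use separate organization IDs")


def orgs_eligible_for_phi(orgs: list, workload: str) -> list:
    """List IDs where the workload is an Eligible Service (assumes a signed BAA)."""
    if workload == "api":
        # API usage is eligible on a HIPAA-ready or a ZDR organization.
        return [o.org_id for o in orgs if o.hipaa_ready or o.zdr]
    if workload == "claude_code":
        # Claude Code isn't eligible on a HIPAA-ready API organization.
        return [o.org_id for o in orgs if o.zdr]
    raise ValueError(f"unknown workload: {workload}")


# Hypothetical organization IDs.
orgs = [ApiOrg("prod", hipaa_ready=True), ApiOrg("dev", zdr=True), ApiOrg("sandbox")]
print(orgs_eligible_for_phi(orgs, "api"))          # ['prod', 'dev']
print(orgs_eligible_for_phi(orgs, "claude_code"))  # ['dev']
```

The standard organization ("sandbox") never appears in the results, because it has neither ZDR nor the HIPAA configuration.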
