What are customer-managed encryption keys (CMEK)?

Customer-managed encryption keys are available to eligible organizations on Enterprise plans and the Claude Platform.

A customer-managed encryption key (CMEK) is an encryption key your organization provisions in its own AWS KMS, Google Cloud KMS, or Azure Key Vault. Anthropic uses it to encrypt certain data in Claude, such as your team's chats, projects, and files. You keep full control of the key, and every operation Anthropic performs with it is recorded in your cloud provider's audit logs. CMEK is optional: your organization can enable it in place of the default encryption Anthropic provides.
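To make this arrangement concrete, here is a minimal sketch of a customer-held key: the key stays with the customer, the service asks for each encrypt or decrypt operation, and every request lands in an audit log. It is a toy model, not Anthropic's implementation or any cloud provider's API. The `CustomerKms` class, its methods, the caller name, and the log format are hypothetical. The on/off switch is an assumed example of what controlling the key can mean, and the unauthenticated XOR cipher is only a placeholder for real encryption.

```python
import hashlib
import secrets


class CustomerKms:
    """Hypothetical stand-in for a key service in the customer's cloud account."""

    NONCE_SIZE = 16  # Assumed size, chosen for this sketch.

    def __init__(self) -> None:
        # Callers go through encrypt() and decrypt() and never receive the key.
        self._key = secrets.token_bytes(32)
        # Assumption: the customer can turn the key on or off.
        self.enabled = True
        # Hypothetical log format: (caller, operation, outcome).
        self.audit_log: list[tuple[str, str, str]] = []

    def _authorize(self, caller: str, operation: str) -> None:
        # Record the request first, so denied attempts are logged too.
        outcome = "allowed" if self.enabled else "denied"
        self.audit_log.append((caller, operation, outcome))
        if not self.enabled:
            raise PermissionError("key is disabled")

    def _apply_keystream(self, nonce: bytes, data: bytes) -> bytes:
        # Toy cipher for illustration only: XOR with a SHAKE-256 keystream.
        # It has no integrity check, so do not use it to protect real data.
        stream = hashlib.shake_256(self._key + nonce).digest(len(data))
        return bytes(a ^ b for a, b in zip(data, stream))

    def encrypt(self, caller: str, plaintext: bytes) -> bytes:
        self._authorize(caller, "encrypt")
        nonce = secrets.token_bytes(self.NONCE_SIZE)
        # Prepend the nonce so decrypt() can rebuild the same keystream.
        return nonce + self._apply_keystream(nonce, plaintext)

    def decrypt(self, caller: str, blob: bytes) -> bytes:
        self._authorize(caller, "decrypt")
        nonce, body = blob[: self.NONCE_SIZE], blob[self.NONCE_SIZE :]
        return self._apply_keystream(nonce, body)


kms = CustomerKms()
stored = kms.encrypt("service", b"team chat message")  # "service" is a hypothetical caller.
recovered = kms.decrypt("service", stored)

kms.enabled = False  # The customer turns the key off.
try:
    kms.decrypt("service", stored)
except PermissionError as error:
    print(f"blocked: {error}")

for entry in kms.audit_log:
    print(entry)
```

In this sketch, the log ends up with one allowed encrypt, one allowed decrypt, and one denied decrypt. Because the service holds only the encrypted data, it can't read that data again while the customer keeps the key turned off.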

For complete details, including what's encrypted, what's disabled or changed, limitations, and setup guides for each cloud provider, see Customer-managed encryption keys on Claude API Docs.
