Use Claude Cowork on web, desktop, and mobile

Claude Cowork is available on desktop, web, mobile, and in the Claude in Chrome side panel. Your sessions and files live with your Claude account and go where you go, on any device. This article explains how to start a Cowork session and what's available on each surface.

Availability

Claude Cowork is available on paid plans (Pro, Max, Ultra, Team, and Enterprise). Availability varies by surface:

  • Claude Desktop for macOS, Windows, and Linux (beta): All paid plans. Download or update at claude.com/download.

  • Web and Claude Mobile: Pro, Max, Ultra, and Team plans (in beta on Team), and Enterprise plans when an owner enables it.

  • Claude in Chrome side panel: All paid plans. On Enterprise plans, an owner needs to enable both Claude in Chrome and Cowork in the cloud. See Claude in Chrome admin controls.
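
The availability rules above can be read as a simple lookup. Here's a minimal sketch, using made-up labels for plans, surfaces, and owner settings. The function cowork_available and the setting names are hypothetical and aren't part of any Claude API.

```python
# Hypothetical model of the availability list; not a Claude API.
PAID_PLANS = {"pro", "max", "ultra", "team", "enterprise"}

# These setting names are illustrative labels for what an
# Enterprise owner has to enable on each surface.
ENTERPRISE_REQUIREMENTS = {
    "desktop": set(),
    "web": {"cowork_in_cloud"},
    "mobile": {"cowork_in_cloud"},
    "chrome": {"claude_in_chrome", "cowork_in_cloud"},
}


def cowork_available(plan, surface, owner_enabled=()):
    """Return True if Cowork is available for this plan and surface."""
    required = ENTERPRISE_REQUIREMENTS[surface]  # KeyError on unknown surface
    if plan not in PAID_PLANS:
        return False
    if plan == "enterprise":
        # Every required setting must be among the ones the owner enabled.
        return required <= set(owner_enabled)
    return True


print(cowork_available("team", "web"))  # True
print(cowork_available("enterprise", "chrome", {"claude_in_chrome"}))  # False
```

The second call returns False because the Chrome side panel needs two owner settings on Enterprise plans, and only one is on.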

The new Claude experience, which combines chat and Cowork, is available on Pro, Max, and Ultra plans. On Team and Enterprise plans, it's available where "Chat and Cowork unified" is turned on. If your message box no longer shows "Chat" and "Cowork" options, you have the new experience, and some steps in this article may look different. Learn more in Claude Cowork and chat are one Claude.


Start a Cowork session

On desktop, web, and mobile, chat and Cowork share one home, so you start both from the same place. Find the message box, select "Cowork" in the bottom left corner, then describe your task. To go back to a regular conversation, select "Chat."

If you have the new Claude experience, there's no "Cowork" option to select. Describe your task in any conversation, and Claude takes it from there.

The Chrome side panel works differently. Opening it starts a Cowork session directly, with no selector to switch between chat and Cowork.

Here's where to start on each surface:

  • Web: Go to claude.ai and find the "Home" tab.

  • Mobile: Open the latest version of Claude for iOS or Claude for Android. If you don't see the Cowork option in the message box, update the app.

  • Desktop: Open the latest version of the Claude Desktop app. If you don't see the Cowork option in the message box, update the app. Desktop is the full Cowork experience, where Claude can also use your local files and browser.

  • Chrome: Click the Claude icon in your Chrome toolbar to open the side panel. The side panel starts a Cowork session, so there's no need to select "Cowork" first.

Note: To run a task without using or adding to your memory, turn off "Memory" in the "+" menu before you start the task.
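
The steps above differ by surface and by whether you have the new experience. This rough sketch puts those branches in one place. The function start_steps and its parameters are hypothetical.

```python
# Hypothetical checklist builder; names are illustrative, not a Claude API.
OPEN_STEP = {
    "web": 'Go to claude.ai and find the "Home" tab',
    "mobile": "Open Claude for iOS or Claude for Android",
    "desktop": "Open the Claude Desktop app",
    "chrome": "Click the Claude icon in the Chrome toolbar",
}


def start_steps(surface, new_experience=False, use_memory=True):
    """Return the ordered steps for starting a Cowork session."""
    steps = [OPEN_STEP[surface]]
    # The side panel and the new experience have no "Cowork" selector.
    if surface != "chrome" and not new_experience:
        steps.append('Select "Cowork" in the message box')
    # "Memory" has to be turned off before the task starts.
    if not use_memory:
        steps.append('Turn off "Memory" in the "+" menu')
    steps.append("Describe your task")
    return steps


for step in start_steps("desktop", use_memory=False):
    print(step)
```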


How Cowork in the cloud works

When you use Cowork in the cloud, Claude's work runs on Anthropic's servers instead of your computer, and your sessions and files are saved to your Claude account. This changes what Cowork can do:

  • Work continues in the background. Close your laptop and Claude keeps going.

  • Scheduled tasks run even when none of your devices is online.

  • The same sessions and files are available on desktop, web, and mobile.

  • On Pro, Max, and Ultra plans, new sessions run in the cloud on every surface. Tasks you started on your computer before October 6, 2026 stay there so you can finish them.

On Pro, Max, and Ultra plans, there's no setting to choose where a task runs.

For details on how cloud and local sessions are isolated and what each can access, see Claude Cowork architecture overview. For safety guidance, see Use Claude Cowork safely.


What changed for Pro, Max, and Ultra plans on October 6

As of October 6, 2026, new Cowork tasks on Pro, Max, and Ultra plans run in the cloud. The "Only on your computer" option in Settings > General was removed. If you were still set to run Cowork only on your computer, you're moved to the cloud the next time you open the desktop app, and you'll see a notice. There's nothing to set up, and you can't switch back.

Tasks you already started on your computer stay there, and you can keep working on them until they're done. Each one shows a banner saying it runs only on this computer.

Your folders stay on your computer. Claude reaches only the folders you've connected, only through the desktop app, and only while the app is open. When a task running in the cloud needs a file, Claude fetches a copy of just that file. When you delete a session, the copies Claude fetched are deleted too, per our data retention practices. The "Help improve our AI models" setting in Settings > Privacy controls whether your conversations are used to improve Claude.
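
To make those file rules concrete, here's a toy model, not a description of how Cowork is built. The CloudSession class, the paths, and the dictionary standing in for your disk are all hypothetical.

```python
from pathlib import PurePosixPath


class CloudSession:
    """Hypothetical model of a cloud session fetching local files."""

    def __init__(self, connected_folders):
        self.connected = [PurePosixPath(f) for f in connected_folders]
        self.copies = {}  # copies fetched for this session, keyed by path

    def fetch(self, path, disk, desktop_app_open):
        """Copy a single file from a connected folder into the session."""
        if not desktop_app_open:
            raise ConnectionError("the desktop app is closed")
        target = PurePosixPath(path)
        inside = any(folder in target.parents for folder in self.connected)
        # Reject ".." so a path can't climb out of a connected folder.
        if not inside or ".." in target.parts:
            raise PermissionError("file is outside the connected folders")
        self.copies[path] = disk[path]  # only this file is copied
        return self.copies[path]

    def delete(self):
        """Drop the fetched copies; the originals are left untouched."""
        self.copies.clear()


# Assumption: a dict stands in for the files on your computer.
disk = {"/work/a.txt": "alpha", "/work/b.txt": "beta"}
session = CloudSession(["/work"])
session.fetch("/work/a.txt", disk, desktop_app_open=True)
print(list(session.copies))  # ['/work/a.txt']
session.delete()
print(len(session.copies), len(disk))  # 0 2
```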

Scheduled tasks you created on your computer move to the cloud automatically. New scheduled tasks run in the cloud. See Schedule recurring tasks in Claude Cowork.
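
Taken together, these changes decide where each task runs on Pro, Max, and Ultra plans. A minimal sketch, using the October 6, 2026 date (if you were still set to run Cowork only on your computer, you're moved to the cloud the next time you open the desktop app). The function run_location is hypothetical.

```python
from datetime import date

# Tasks started on your computer before this date stay there;
# new tasks run in the cloud.
CUTOVER = date(2026, 10, 6)


def run_location(started_on, started_locally, scheduled=False):
    """Hypothetical helper: where a task runs on Pro, Max, and Ultra plans."""
    if scheduled:
        return "cloud"  # existing scheduled tasks move; new ones start there
    if started_locally and started_on < CUTOVER:
        return "this computer"  # stays local so you can finish it
    return "cloud"


print(run_location(date(2026, 10, 1), started_locally=True))  # this computer
print(run_location(date(2026, 10, 1), True, scheduled=True))  # cloud
```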

If you want tasks to run on your computer

For new tasks that run only on your computer, use Claude Code in the desktop app. It runs on your computer and keeps your folders and history there. Get Claude Code desktop. To bring a Cowork task with you:

  1. Open the task and select "Download task data."

  2. Unzip the download and open the folder in Claude Code.

  3. Run /port-task-data to pick up the task with its context.
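
Any unzip tool works for step 2. If you'd rather script it, here's a minimal sketch using Python's standard zipfile module. The helper unpack_task_data, the file name task-data.zip, and the placeholder file inside it are hypothetical; your download's name and contents may differ.

```python
import tempfile
import zipfile
from pathlib import Path


def unpack_task_data(archive):
    """Extract a .zip next to itself and return the new folder (hypothetical helper)."""
    folder = archive.with_suffix("")  # e.g. task-data.zip -> task-data
    with zipfile.ZipFile(archive) as zf:
        zf.extractall(folder)
    return folder


# Demo with a stand-in archive. Assumption: names below are placeholders.
with tempfile.TemporaryDirectory() as tmp:
    archive = Path(tmp) / "task-data.zip"
    with zipfile.ZipFile(archive, "w") as zf:
        zf.writestr("placeholder.txt", "example")
    folder = unpack_task_data(archive)
    print(folder.name)  # task-data
```

Point the helper at your real download, open the folder it returns in Claude Code, and continue with step 3.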

To keep a copy of everything, select "Export your Cowork data" from the card on the desktop app's home screen.

If you use Claude at work and at home and want them separate, use a separate account for each. Shared logins aren't supported.


What's available on each surface

Here's what you can use on each surface:

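| Feature                                         | Desktop | Web | Mobile |
|-------------------------------------------------|---------|-----|--------|
| Start, steer, and review tasks                  | ✅      | ✅  | ✅     |
| Resume a session started on another surface     | ✅      | ✅  | ✅     |
| Connectors                                      | ✅      | ✅  | ✅     |
| Skills and plugins                              | ✅      | ✅  | ✅     |
| Preview files Claude creates                    | ✅      | ✅  | ✅     |
| Scheduled tasks                                 | ✅      | ✅  | ✅     |
| Projects                                        | ✅      | ✅  | ✅     |
| Live artifacts (created before August 19, 2026) | ✅      |     |        |
| Artifacts (created August 19, 2026 or later)    | ✅      | ✅  |        |
| Local file access                               | ✅      | ✅* | ✅*    |
| Browser use                                     | ✅      | ✅* | ✅*    |
| Computer use                                    | ✅      | ✅* | ✅*    |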

A few notes on the table:

  • *Local file access, local connectors, browser use, and computer use from web and mobile work through the Claude Desktop app. A cloud session can read and write files in folders you've connected on your computer only while the desktop app is open on that computer. If the app is closed, the session keeps running but can't reach your local files.

  • Projects are available on every surface. From a project you can start a chat or a Cowork session, and Claude uses the project's knowledge as context. Projects tied to a local folder support Cowork sessions on desktop only. Cowork won't change a project's contents, so add anything you want to keep to the project yourself. For more information, see Organize your tasks with projects in Claude Cowork and Use live artifacts in Claude Cowork.

  • Artifacts created on or after August 19, 2026 are available on the desktop app and web. Live artifacts created before that date are available on the desktop app only. For more information, see Use artifacts in Claude Cowork.

  • Local connectors and plugins that include local MCP servers work through the desktop app only.

  • Scheduled tasks run in the cloud, so they no longer need your computer to be awake. For more information, see Schedule recurring tasks in Claude Cowork.

  • Computer use is available on Pro, Max, and Ultra plans. On Team and Enterprise plans, computer use is in beta and rolling out to organizations gradually. It doesn't work in tasks started with the "Cowork" option, but it works in the new Claude experience once an owner turns it on. For more information, see Let Claude use your computer in Cowork.
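
The asterisk means a feature on web or mobile depends on the desktop app being open. Here's a small sketch of that rule for a few of the features listed above. The feature keys and the function can_use are hypothetical, and plan limits (such as those on computer use) are left out.

```python
# Hypothetical encoding of part of the feature table; not a Claude API.
YES, NO, VIA_DESKTOP = "yes", "no", "via desktop app"
SURFACES = ("desktop", "web", "mobile")

FEATURES = {
    "scheduled_tasks": (YES, YES, YES),
    "live_artifacts": (YES, NO, NO),  # created before August 19, 2026
    "artifacts": (YES, YES, NO),  # created August 19, 2026 or later
    "local_files": (YES, VIA_DESKTOP, VIA_DESKTOP),
    "browser_use": (YES, VIA_DESKTOP, VIA_DESKTOP),
    "computer_use": (YES, VIA_DESKTOP, VIA_DESKTOP),
}


def can_use(feature, surface, desktop_app_open=False):
    """Return True if the feature works on this surface right now.

    Assumption: plan limits are ignored.
    """
    status = FEATURES[feature][SURFACES.index(surface)]
    if status == VIA_DESKTOP:
        return desktop_app_open  # the starred cells
    return status == YES


print(can_use("local_files", "mobile"))  # False
print(can_use("local_files", "mobile", desktop_app_open=True))  # True
```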

What requires the desktop app

Some capabilities reach things on your computer, so they need the Claude Desktop app open on your machine, even when your session runs in the cloud:

  • Local file access. Claude reads and writes files in folders you've connected on your computer. A session in the cloud reaches these files only while the desktop app is open, only for folders you've connected, and with the permissions you've already set.

  • Local connectors. This includes plugins that use local connectors.

  • Browser use. On desktop, Claude uses a browser built into the Claude Desktop app by default, or your own Chrome browser through Claude in Chrome if that's your preferred browser. When the desktop app is online, the built-in browser is also available in Cowork on web and mobile. You can steer a session started on desktop from web or mobile while the desktop app stays open. In the Chrome side panel, Claude can read the tab you're on without the desktop app, but it still needs the desktop app open to drive a browser as part of a task. Learn more in Use the built-in browser in Claude Cowork.

  • Computer use. Claude clicks, types, and navigates your screen directly.
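
Browser use has the most conditions, so here's a rough sketch of one way to read them. The function pick_browser is hypothetical. The preferred browser setting applies on desktop, web, and mobile.

```python
def pick_browser(surface, desktop_app_open, read_tab_only=False, prefer_chrome=False):
    """Hypothetical helper: return what Claude can use, or None if blocked."""
    # Reading the current tab in the side panel doesn't need the desktop app.
    if surface == "chrome" and read_tab_only:
        return "current tab"
    # Driving a browser as part of a task always needs the desktop app open.
    if not desktop_app_open:
        return None
    # The side panel is part of Claude in Chrome, and the Chrome preference
    # applies on desktop, web, and mobile.
    if surface == "chrome" or prefer_chrome:
        return "Chrome"
    return "built-in browser"


print(pick_browser("chrome", desktop_app_open=False, read_tab_only=True))  # current tab
print(pick_browser("mobile", desktop_app_open=False))  # None
print(pick_browser("mobile", desktop_app_open=True))  # built-in browser
```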

Move between surfaces

When you use Cowork in the cloud, sessions follow your account, so you can switch surfaces mid-task:

  1. Start a task on any surface.

  2. Open the same session from another surface to check progress, answer Claude's questions, or redirect the work.

  3. Pick up the finished output wherever you are.

For example, start a task in the Chrome side panel while you're looking at a dashboard, then pick it up on desktop to work with the downloaded files.
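
One way to picture this: the session belongs to your account, and each surface opens the same record. This toy sketch follows the dashboard example. The Account and Session classes and the session ID are hypothetical and don't reflect how Cowork stores data.

```python
from dataclasses import dataclass, field


@dataclass
class Session:
    """Hypothetical session record, shared by every surface."""
    task: str
    history: list = field(default_factory=list)  # (surface, action) pairs


@dataclass
class Account:
    """Hypothetical account; sessions are stored here, not on a device."""
    sessions: dict = field(default_factory=dict)

    def start(self, session_id, task, surface):
        session = Session(task, [(surface, "start")])
        self.sessions[session_id] = session
        return session

    def resume(self, session_id, surface, action):
        session = self.sessions[session_id]  # same record from any surface
        session.history.append((surface, action))
        return session


account = Account()
started = account.start("s1", "review the dashboard", "chrome")
resumed = account.resume("s1", "desktop", "work with downloaded files")
print(started is resumed)  # True
```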

When Claude finishes a task or needs your input, you'll get a notification on your phone. To get started, see Get started with Claude Cowork.
