This article explains how Enterprise-managed auth works and how admins can authorize connectors for their organization, either through their identity provider or directly with Claude-issued auth. With Enterprise-managed auth, you authorize a connector once for your entire organization, and your team inherits access automatically on first login.
Enterprise-managed auth is available for Team and Enterprise plans on Claude. IdP-managed auth is generally available, and Claude-issued auth is in beta.
What is Enterprise-managed auth?
Enterprise-managed auth is an authorization and authentication model for connectors in Claude. Instead of having every person authenticate each connector individually, admins provision connector access centrally.
Each connector uses one of two identity sources:
IdP-managed: This option requires single sign-on (SSO) to be enabled on both Claude and the connector. With that in place, your identity provider (IdP) signs the user in to the connector.
Claude-issued (beta): Claude tells the connector which user is signed in to Claude and uses that information to sign the user in to the connector, under an issuer URL that’s unique to your organization. You don’t need an identity provider or SSO.
Once you enable a connector for your organization, your team gets it automatically the first time they log in. With IdP-managed auth, identity is inherited from their existing identity provider groups and roles. With Claude-issued auth, users are matched at the connector by email address.
What you control
You decide which connectors are enabled, which groups or roles get them, and at what access level:
Authorize connectors once for your organization, and your team gets access automatically.
Use role-based permissions to choose exactly which roles get each connector, so different teams get the access that fits their work. See Choose which roles get managed auth below.
Choose which permissions Claude can request when members connect through your identity provider, and narrow that further for individual roles.
Revoke access. With IdP-managed auth, deprovisioning someone in your identity provider removes their connector access at the same time. With Claude-issued auth, removing someone from your Claude organization stops Claude from signing them in. Remove them from the connected service as well.
Require that a connector only ever connects through managed authorization so personal accounts stay out of work tools.
Note: Each connector, and your identity provider if you use one, is operated by a third party under its own terms. With IdP-managed auth, Claude relays the authorization your identity provider issues, and access decisions, scoping, and the data each connector can reach are governed by your identity provider’s policies and the connected service’s permissions, not by Anthropic. With Claude-issued auth, Claude signs the sign-in for current members of your organization.
At your instruction, Anthropic sends each member's email address and a unique identifier to the connector. Claude checks organization membership only, not SSO, MFA, or the connector's own sign-in rules. Access decisions, scoping, and the data each connector can reach are governed by your Claude settings and the connected service's permissions.
Token lifetimes and lifecycle are managed by the connected authorization server and, with IdP-managed auth, your identity provider. Existing sessions end when the connector’s access token expires or is revoked.
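The session rule can be sketched in a few lines of Python. This is a minimal illustration, not code from Claude or any connector: AccessToken and session_is_active are hypothetical names, and the times are sample data.

```python
from dataclasses import dataclass
from datetime import datetime, timedelta, timezone


@dataclass
class AccessToken:
    """Hypothetical model of a connector access token."""
    expires_at: datetime
    revoked: bool = False


def session_is_active(token: AccessToken, now: datetime) -> bool:
    # The session ends at expiry or revocation, whichever happens first.
    return not token.revoked and now < token.expires_at


issued = datetime(2025, 1, 1, 9, 0, tzinfo=timezone.utc)
# Sample expiry. The connected authorization server manages the real lifetime.
token = AccessToken(expires_at=issued + timedelta(hours=1))

print(session_is_active(token, issued + timedelta(minutes=30)))  # True
print(session_is_active(token, issued + timedelta(hours=2)))     # False
```

With Claude-issued auth, removing someone from your Claude organization stops Claude from signing them in, but access already granted at a service lasts until it expires. Remove departing users from the connected service as well.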
Choose which roles get managed auth
When you set up Enterprise-managed auth for a connector, you use role-based permissions to choose which roles inherit it. This also lets you pilot a connector with a specific team before turning it on for your whole organization.
Go to Organization settings > Connectors and select a connector.
On the Configuration tab, click "Set up" next to Managed authorization.
On the Connect step, choose an Identity source:
IdP-managed: Confirm your identity provider connection. Follow the setup guide to configure Enterprise-managed auth for this connector in your identity provider, and to enable managed auth in the connector's own admin settings. Click "Run test" to confirm the connection works.
Claude-issued: Follow the steps in Set up Claude-issued auth below.
On the Roles step, select who should get this connector automatically.
User, Admin, Owner, Primary owner: your organization's built-in roles, as a group.
Any custom role, selected individually.
To pilot a connector with one team, select only that team's custom role and leave the built-in roles unchecked. Members with the User, Admin, Owner, or Primary owner role won't get the connector until you come back and add that option.
On the Scopes step, choose which permissions Claude can request when members connect. These apply to every role you selected. To narrow permissions for a specific role, use that role's Connectors tab instead (see below).
Click "Save & turn on."
Once set up, the connector's Configuration tab shows its current state: Applied roles lists which roles connect through managed authorization, and Scopes shows what's granted. To expand a pilot, click "Edit" next to Applied roles and add "User, Admin, Owner, Primary owner" or more custom roles.
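The Roles and Scopes steps above can be modeled roughly as follows. This is a sketch that looks at one role at a time. ConnectorConfig, granted_scopes, the role names "Design" and "Contractors", and the scope names are hypothetical.

```python
from dataclasses import dataclass, field

# The built-in roles are selected together, as one option.
BUILT_IN_ROLES = {"User", "Admin", "Owner", "Primary owner"}


@dataclass
class ConnectorConfig:
    """Hypothetical model of one connector's managed authorization settings."""
    include_built_in: bool
    custom_roles: set[str]
    scopes: set[str]
    role_scopes: dict[str, set[str]] = field(default_factory=dict)


def granted_scopes(role: str, config: ConnectorConfig) -> set[str]:
    if role in BUILT_IN_ROLES:
        applied = config.include_built_in
    else:
        applied = role in config.custom_roles
    if not applied:
        return set()
    narrowed = config.role_scopes.get(role)
    if narrowed is None:
        return set(config.scopes)
    # Permissions can be narrowed further for a specific role.
    return config.scopes & narrowed


# A pilot: built-in roles unchecked, two hypothetical custom roles selected.
pilot = ConnectorConfig(
    include_built_in=False,
    custom_roles={"Design", "Contractors"},
    scopes={"read", "write"},
    role_scopes={"Contractors": {"read"}},
)

print(sorted(granted_scopes("Design", pilot)))       # ['read', 'write']
print(sorted(granted_scopes("Contractors", pilot)))  # ['read']
print(sorted(granted_scopes("Admin", pilot)))        # []
```

Setting include_built_in to True corresponds to expanding the pilot by adding "User, Admin, Owner, Primary owner" under Applied roles.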
Note: Browser sign-in and Managed authorization can be on for a connector at the same time. When they are, Claude tries Managed authorization first and prompts the user to sign in individually if that fails, so members aren't locked out while an identity provider issue gets resolved.
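The fallback order in this note, when both Browser sign-in and Managed authorization are on, might look like the sketch below. The connect function, its parameter, and its return values are hypothetical.

```python
from typing import Callable


def connect(try_managed: Callable[[], bool]) -> str:
    """Hypothetical model of the order in which sign-in methods are tried."""
    # Managed authorization is tried first.
    if try_managed():
        return "connected"
    # If it fails, the user is prompted to sign in individually.
    return "prompt individual sign-in"


print(connect(lambda: True))   # connected
print(connect(lambda: False))  # prompt individual sign-in
```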
Connector settings inside a custom role
Instead of starting from a connector, you can start from a role in Organization settings > Roles. On a custom role's Connectors tab, How members connect controls how that role's members authenticate, either across every connector at once or per connector:
Individually: members sign in with their own accounts.
Managed authorization: members connect through the identity source set for each connector.
Set per connector: choose individually for each connector.
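These three options can be read as a simple lookup. The sketch below is illustrative only: Mode, connection_mode, and the per-connector choices are assumptions, while the option labels come from the list above.

```python
from enum import Enum


class Mode(Enum):
    """Hypothetical model of the How members connect setting."""
    INDIVIDUALLY = "Individually"
    MANAGED = "Managed authorization"
    PER_CONNECTOR = "Set per connector"


def connection_mode(role_mode: Mode, per_connector: dict[str, Mode], connector: str) -> Mode:
    # Only "Set per connector" consults the individual choices.
    if role_mode is Mode.PER_CONNECTOR:
        return per_connector[connector]
    # The other two options apply to every connector at once.
    return role_mode


# Hypothetical per-connector choices for one custom role.
choices = {"Linear": Mode.MANAGED, "Notion": Mode.INDIVIDUALLY}

print(connection_mode(Mode.PER_CONNECTOR, choices, "Notion").value)  # Individually
print(connection_mode(Mode.MANAGED, choices, "Notion").value)        # Managed authorization
```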
Use Claude-issued auth
With Claude-issued auth, Claude sends a signed assertion to the connector, under an issuer URL that’s unique to your organization. The connected service uses this URL to confirm that Claude signed the sign-in for a current member of your organization, so the service has to list it as a trusted issuer.
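To show why the trusted issuer entry matters, here is a minimal sketch of the checks a connected service might make. It isn't Claude's assertion format. The issuer URL, account data, and helper function are all hypothetical.

```python
from typing import Optional


def accept_sign_in(
    issuer: str,
    email: str,
    trusted_issuers: set[str],
    accounts_by_email: dict[str, str],
) -> Optional[str]:
    """Return the matching account ID, or None if the user isn't connected."""
    # The issuer URL must be listed as trusted.
    if issuer not in trusted_issuers:
        return None
    # The user is matched to an existing account by email address.
    return accounts_by_email.get(email)


# Hypothetical issuer URL and account data.
ISSUER = "https://issuer.example.com/org-123"
accounts = {"ana@example.com": "acct-42"}

print(accept_sign_in(ISSUER, "ana@example.com", {ISSUER}, accounts))  # acct-42
print(accept_sign_in(ISSUER, "ana@example.com", set(), accounts))     # None
```

The second call fails because the service doesn't list the issuer. The sketch leaves out confirming that Claude signed the assertion.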
You don’t need an identity provider or SSO, although we still recommend enforcing SSO for your Claude organization. Claude checks organization membership only, not SSO, MFA, or the connector's own sign-in rules.
Note: Claude-issued auth is in beta.
Before you start
A supported connector: Only connectors whose provider supports Claude-issued auth can use it. See Connectors below.
An admin of the connected service: You need someone who can add a trusted issuer to your workspace. This might be you.
Matching email addresses: Users are matched by email, so each user’s Claude email must match the email on their account in the connected service.
The provider’s own requirements: Some providers have their own requirements, such as SSO on their side. Check the provider’s setup guide.
Each connector uses one identity source at a time. You can switch later on the same setup screen.
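You can check the matching email requirement ahead of time by comparing two lists of addresses. This is a rough sketch that compares your Claude members' emails with the account emails in the connected service. The unmatched_users helper and sample addresses are hypothetical.

```python
def unmatched_users(claude_emails: list[str], service_emails: list[str]) -> list[str]:
    """Hypothetical preflight check: Claude emails with no account in the service."""
    known = set(service_emails)
    return sorted(email for email in claude_emails if email not in known)


# Hypothetical email lists from Claude and from the connected service.
claude_members = ["ana@example.com", "bo@example.com", "cy@example.com"]
service_accounts = ["ana@example.com", "bo@example.com", "cy.old@example.com"]

print(unmatched_users(claude_members, service_accounts))  # ['cy@example.com']
```

Anyone the check returns needs a matching email in the connected service before they can be connected automatically.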
Set up Claude-issued auth
Set up Claude-issued auth once for each connector.
Go to Organization settings > Connectors and select a connector.
On the Configuration tab, click "Set up" next to Managed authorization.
On the Connect step, select "Claude-issued" under Identity source.
Copy the issuer URL.
In the connected service’s admin console, add the URL as a trusted issuer for your workspace. Follow the provider’s setup guide, linked from the Connect step. If you’re not an admin of that service, share the URL and the guide with someone who is.
If the connected service gives you a workspace or tenant ID, paste it into the tenant field in Claude.
Back in Claude, click "Test connection" to run the connection test, then click "Enable and continue."
Choose who gets the connector. All roles get it by default.
If the test fails, check that the issuer URL is trusted in the correct workspace, that the tenant ID is correct, and that the workspace has an account with your email address.
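Those three checks can be written as a short checklist function. This is a sketch of the troubleshooting logic, not the connection test itself: Workspace, failed_checks, and the sample values are assumptions.

```python
from dataclasses import dataclass
from typing import Optional


@dataclass
class Workspace:
    """Hypothetical view of your workspace in the connected service."""
    trusted_issuers: set[str]
    account_emails: set[str]
    tenant_id: Optional[str] = None  # Not every service provides one.


def failed_checks(
    workspace: Workspace, issuer_url: str, tenant_field: Optional[str], my_email: str
) -> list[str]:
    problems = []
    if issuer_url not in workspace.trusted_issuers:
        problems.append("issuer URL is not trusted in this workspace")
    # The tenant check applies only when the service gives you an ID.
    if workspace.tenant_id is not None and tenant_field != workspace.tenant_id:
        problems.append("tenant ID is incorrect")
    if my_email not in workspace.account_emails:
        problems.append("no account with your email address")
    return problems


# Hypothetical values.
issuer = "https://issuer.example.com/org-123"
workspace = Workspace({issuer}, {"admin@example.com"}, tenant_id="T-100")

print(failed_checks(workspace, issuer, "T-999", "admin@example.com"))  # ['tenant ID is incorrect']
```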
To turn off Claude-issued auth, open the connector’s Managed authorization settings and choose "Disable." Users then connect to the service themselves.
What users see
The connector is already connected the first time a user needs it, with no sign-in page or consent screen. A user whose email doesn’t match an account in the connected service isn’t connected automatically and sees the usual Connect prompt.
Before you announce the connector to your organization, ask two or three users to confirm that it’s connected and run a real request.
When someone leaves your organization
Claude signs in only current members of your organization. When you remove someone, Claude stops signing them in to connected services, but access already granted at a service lasts until it expires. Remove them from each connected service before their email address is reused. Otherwise, a new person with that address could be signed in to the old account.
If you use directory sync (SCIM), check that the person no longer appears in your member list. Claude removes a member when your directory deletes them, but not when your directory only suspends them or marks them inactive.
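The offboarding rules above can be sketched as a follow-up list for one departing person. The helper names, status strings, and sample data are hypothetical, and the sketch assumes you can export member lists from Claude and from each connected service.

```python
def members_after_sync(members: set[str], directory_status: dict[str, str]) -> set[str]:
    # Only a deletion in the directory removes a member.
    # Suspended or inactive users stay in the member list.
    return {email for email in members if directory_status.get(email) != "deleted"}


def offboarding_tasks(
    email: str, members: set[str], service_accounts: dict[str, set[str]]
) -> list[str]:
    """Hypothetical helper: list what still has to be removed by hand."""
    tasks = []
    if email in members:
        tasks.append("remove from Claude organization")
    for service in sorted(service_accounts):
        if email in service_accounts[service]:
            tasks.append(f"remove from {service}")
    return tasks


# Hypothetical data: one user was suspended and another was deleted.
status = {"ana@example.com": "suspended", "bo@example.com": "deleted"}
members = members_after_sync({"ana@example.com", "bo@example.com"}, status)
services = {"Linear": {"ana@example.com", "bo@example.com"}, "Notion": {"bo@example.com"}}

print(offboarding_tasks("ana@example.com", members, services))
# ['remove from Claude organization', 'remove from Linear']
print(offboarding_tasks("bo@example.com", members, services))
# ['remove from Linear', 'remove from Notion']
```

An empty list means no old account in the exported services still uses that email address.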
What works with Enterprise-managed auth
Enterprise-managed auth works with the connectors your teams use day to day. With IdP-managed auth, your identity provider controls who gets access. With Claude-issued auth, Claude signs in current members of your organization.
Identity providers
IdP-managed auth requires SSO with a supported identity provider. Okta is supported, with more identity providers coming soon. See Okta’s documentation for more details.
Claude-issued auth doesn’t use an identity provider, so no identity provider setup is needed.
Connectors
Currently, you can provision these connectors through Enterprise-managed auth:
Amplitude (see Amplitude’s documentation)
Asana (see Asana’s documentation)
Atlassian (see Atlassian’s documentation)
Canva (see Canva’s documentation)
Crossbeam
Datadog (see Datadog’s documentation)
Figma (see Figma’s documentation)
Granola (see Granola’s documentation)
Linear (see Linear’s documentation)
Lovable (see Lovable’s documentation)
Monday.com (see Monday’s documentation)
Notion (see Notion’s documentation)
Slack (see Slack’s documentation)
Supabase (see Supabase’s documentation)
Unblocked
Claude-issued auth works only with connectors whose provider supports it. The beta includes Amplitude, Apollo.io, Atlassian, Datadog, Dropbox, Figma, Granola, HubSpot, Linear, Mixpanel, Notion, PagerDuty, Semrush, and Supabase.
Any MCP provider can add support for Enterprise-managed auth. See Enterprise-Managed Authorization for more details.
Personal connectors
Your team can still add personal connectors on top of what you provision. Enterprise-managed auth handles the connectors you enable for your organization, while individuals can connect additional services for their own use.
