# What is Claude Tag?

**[Claude in Slack](https://claude.com/product/tag)** switched over to the new Claude Tag experience on August 3, 2026. To integrate Claude and Slack, use Claude Tag instead. Learn how to **[set up Claude Tag](https://claude.com/docs/claude-tag/admins/setup-overview)** or **[migrate from the earlier Claude in Slack](https://claude.com/docs/claude-tag/admins/migrate-from-earlier)**.

Claude Tag is a new way to work with Claude: tag @Claude into a conversation and it takes on real work, using your organization's tools and the shared context around it. Claude works under its own identity, builds context by remembering relevant information from the channels it’s in, and can follow up on its own.

Claude Tag is available in beta on Team and Enterprise plans, and it works in Slack today.

Claude Tag brings Claude's capabilities directly into your team's Slack workspace. You can work with Claude without leaving Slack through three surfaces:

- **Channel tagging:** Tag @Claude in any channel to hand it a task, and follow along as it works in the thread.

- **Direct message with Claude:** Start a private conversation with @Claude.

- **AI assistant panel:** Click the Claude icon in Slack's AI assistant header to open a panel on the right side of your Slack window, allowing you to access Claude from anywhere in the Slack app.

When you tag @Claude in a channel, Claude works through the task while the whole exchange stays visible to everyone in the channel. Everyone in a channel works with the same Claude, so anyone can steer it or pick up where it left off. Claude can also check in on its own, like posting when a job finishes or tagging you when a thread stalls. To learn more, see the **[Claude Tag overview](https://claude.com/docs/claude-tag/overview)**.

In direct messages and the assistant panel, Claude has the capabilities you've enabled in your own Claude account, like web search and your connected tools. Channel tagging works differently: Claude acts under your organization's identity, using the tools and access an admin set up for that channel, and the work is billed to your organization rather than to you.
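
The difference between channel tagging and direct messages can be sketched as a small routing rule. This is a minimal illustration, not Claude Tag's implementation or API: `Surface`, `RequestContext`, `resolve_context`, and the tool names are all hypothetical.

```python
from dataclasses import dataclass
from enum import Enum


# Hypothetical names for two of the Slack surfaces.
class Surface(Enum):
    CHANNEL = "channel"
    DIRECT_MESSAGE = "direct_message"


# Hypothetical record of who Claude acts as, what it can use, and who pays.
@dataclass(frozen=True)
class RequestContext:
    identity: str
    tools: frozenset
    billed_to: str


def resolve_context(surface, user_tools, channel_tools):
    """Pick identity, tools, and payer from the surface a request arrives on."""
    if surface is Surface.CHANNEL:
        # Channel tagging uses the organization's identity and the channel's tools.
        return RequestContext("organization", frozenset(channel_tools), "organization")
    # Direct messages use the person's own account.
    return RequestContext("user", frozenset(user_tools), "user")


# Hypothetical tool names, for illustration only.
context = resolve_context(Surface.CHANNEL, {"web_search"}, {"team_repo"})
print(context.billed_to)  # organization
```

In this sketch the two tool sets never mix: the surface alone decides which one applies.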

---

## Set up Claude Tag

After the Claude app is installed, a Primary Owner or Owner sets up Claude Tag by provisioning Claude's identity, connecting your organization's tools and repositories, and choosing which channels Claude Tag can work in. Once a channel is ready, people on your team don't need to set up anything individually. For the full walkthrough, see the **[Claude Tag setup guide](https://claude.com/docs/claude-tag/admins/setup-overview)**.

**Important:** Only a Primary Owner or Owner can set up Claude Tag's access and channels. The Admin role can't.

---

## Control who can use Claude Tag

In **Organization settings > Claude Tag**, Member Access has three modes: open to anyone in the Slack workspace, open to any member of your Claude organization, or open only to members whose role allows it. The third mode is role-based access and is available on the Claude Enterprise plan. To restrict by role, set Member Access to "Only members whose role allows it" and grant the "Claude Tag in Slack" capability to a custom role. Member Access applies to both channel mentions and direct messages. To set member access, see **[Restrict where Claude Tag operates](https://claude.com/docs/claude-tag/admins/restrict-access)**.
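
The three Member Access modes can be read as progressively narrower checks. Here is a minimal sketch of that logic. `MemberAccess`, `Person`, and `can_use_claude_tag` are hypothetical names; only the "Claude Tag in Slack" capability name comes from this article.

```python
from dataclasses import dataclass
from enum import Enum


# Hypothetical labels for the three Member Access modes.
class MemberAccess(Enum):
    ANYONE_IN_WORKSPACE = "anyone_in_workspace"
    ORG_MEMBERS = "org_members"
    ROLE_BASED = "role_based"


# Hypothetical view of a person; capabilities come from their custom role.
@dataclass(frozen=True)
class Person:
    in_slack_workspace: bool
    in_claude_org: bool
    capabilities: frozenset = frozenset()


def can_use_claude_tag(mode, person):
    """Apply the same check to channel mentions and direct messages."""
    if not person.in_slack_workspace:
        return False
    if mode is MemberAccess.ANYONE_IN_WORKSPACE:
        return True
    if mode is MemberAccess.ORG_MEMBERS:
        return person.in_claude_org
    # Role-based mode: the person's role must carry the capability.
    return "Claude Tag in Slack" in person.capabilities


member = Person(in_slack_workspace=True, in_claude_org=True)
print(can_use_claude_tag(MemberAccess.ORG_MEMBERS, member))  # True
print(can_use_claude_tag(MemberAccess.ROLE_BASED, member))   # False
```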

**[Watch the video on YouTube](https://www.youtube.com/embed/JhipXUs1Y98?rel=0)**

## Manage spend limits for Claude Tag

Claude Tag is consumption-based: spend depends on usage, not on the number of people. As a Primary Owner or Owner, you control spend from the usage settings in your admin console.

- **Organization-wide limit:** a hard cap on total Claude Tag spend across every channel. Spend can't exceed it.

- **Per-channel limits:** set a limit on any individual channel, on top of the organization-wide cap. New channels inherit a default limit.

- **Threshold alerts:** admins are notified at 75% and 95% of any limit.

- **Usage analytics:** a per-channel spend breakdown lives on the same page.

**Note:** Work that would go over a limit is declined, never silently cut short. A blocked user can request more budget from their admin without leaving Slack, and the alert says whether the limit or the available balance caused the block.

Tagging Claude in a channel is billed to your organization. Direct messages are billed to your own Claude account instead.

To set limits, see **[Set spend limits for Claude Tag](https://claude.com/docs/claude-tag/admins/restrict-access#set-spend-limits)**.

## Set access and permissions for Claude Tag

You decide what Claude Tag can reach by setting credentials and repository access at three levels. Each level inherits the permissions and memory of the one above it.

- **Organization-wide:** credentials and repositories that apply everywhere Claude Tag is installed.

- **Workspace:** access that applies to every public channel inside a Slack workspace. Inherits organization-wide permissions and memory.

- **Private channel:** extra credentials or repositories on top of what the workspace already grants. Use a private channel to keep sensitive connections to a smaller group. For example, a channel set up for legal work keeps its tools and memory separate from an engineering channel.
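
The three levels above behave like a tree in which access flows down from parent to child but not between siblings. This minimal sketch assumes inheritance is a plain union of grants; `Scope`, `effective`, and the credential and repository names are hypothetical and aren't part of Claude Tag's configuration.

```python
from dataclasses import dataclass
from typing import Optional


# Hypothetical model of one access level.
@dataclass(frozen=True)
class Scope:
    name: str
    grants: frozenset
    parent: Optional["Scope"] = None

    def effective(self):
        """Return this level's grants plus everything inherited from above."""
        # Assumption: inheritance only adds access, so a set union is enough.
        inherited = self.parent.effective() if self.parent else frozenset()
        return inherited | self.grants


# Hypothetical credentials and repositories at each level.
org = Scope("organization", frozenset({"repo:handbook"}))
workspace = Scope("workspace", frozenset({"tool:issue-tracker"}), parent=org)
legal = Scope("legal", frozenset({"tool:contracts"}), parent=workspace)
engineering = Scope("engineering", frozenset({"repo:backend"}), parent=workspace)

print(sorted(legal.effective()))
# ['repo:handbook', 'tool:contracts', 'tool:issue-tracker']
print("tool:contracts" in engineering.effective())  # False
```

Both private channels share what the organization and workspace grant, while the legal channel's extra connection stays out of the engineering channel's reach.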

To configure access, see **[Claude Tag identity and access](https://claude.com/docs/claude-tag/concepts/agent-identity)**.

### Channels with guests

Channels that include Slack guests have a separate **Allow Claude to respond to guests** setting that controls whether Claude responds there and what access it has when it does. Choose **Restrict** (the default, which blocks Claude from those channels entirely), **Channel only** (Claude replies, but while a guest is present it runs with channel-only access), or **Allow** (Claude replies with the full access configured for it, as in any other channel). For the full guide, see **[Restrict guest channels](https://claude.com/docs/claude-tag/admins/restrict-access#restrict-guest-channels)**.
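
The guest setting can be sketched as a short decision function. This is an illustration for a channel that includes a Slack guest, with channel-only access supplied as its own, smaller set. `GuestSetting`, `access_for_channel`, and the access names are hypothetical.

```python
from enum import Enum


# Hypothetical labels for the three choices; Restrict is the default.
class GuestSetting(Enum):
    RESTRICT = "restrict"
    CHANNEL_ONLY = "channel_only"
    ALLOW = "allow"


def access_for_channel(full_access, channel_only_access,
                       setting=GuestSetting.RESTRICT):
    """Return the access Claude runs with while a guest is present, or None if it does not respond."""
    if setting is GuestSetting.RESTRICT:
        return None
    if setting is GuestSetting.CHANNEL_ONLY:
        return channel_only_access
    # Allow: same access as any other channel.
    return full_access


# Hypothetical access sets.
full = {"channel", "org_repo"}
limited = {"channel"}
print(access_for_channel(full, limited))  # None
print(access_for_channel(full, limited, GuestSetting.CHANNEL_ONLY))  # {'channel'}
```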

## Review memory and activity for Claude Tag

Claude Tag keeps context per channel and per workspace. Owners can view, edit, and delete that memory.

The Activity page at **Organization settings > Claude Tag > Activity** lists every scheduled and one-time task across your organization, along with all network calls made using Agent Identity. Only Owners can open this page. Each action is also traceable in the tool where it happened: posts come from the Claude app in Slack, and commits and pull requests show the Claude GitHub App as the author, with a link back to the Slack thread that started them. In any channel, you can ask "@Claude what triggers do you have set up here?" to see and turn off standing work.

---

## Privacy and data

### Data storage

Your Slack conversations with Claude are kept separate from your Claude chat history.

### Data visibility

- Conversations initiated in Slack are not visible in **[your Claude chat history](https://claude.ai/recents)**.

- Conversations initiated in the Claude web app are not accessible in Slack.

- Each platform maintains separate conversation histories.

### Data deletion

- Conversations are automatically deleted from Claude within 30 days if you disconnect the integration or uninstall the app.

- Your conversations in Slack follow your organization's Slack retention policies.

### Claude Tag memory

Claude Tag remembers context to do its work, so channel and workspace memory is retained rather than discarded after each task. Memory and activity respect channel boundaries, and admins can review or delete what Claude remembers. Channel work is attributed to your organization's Claude identity, while work done in a direct message runs on your own account.

---

## Frequently asked questions

### How is Claude Tag different from the Claude in Slack I already use?

Claude Tag is the next generation of that experience, and it still lives in Slack. The familiar ways of working still apply, and Claude can now do more: it remembers context across days, schedules its own follow-ups, checks in proactively, and acts under its own identity. Your organization's Primary Owner or Owner opts in to make the move.

### Who can set up Claude Tag, and who pays for it?

Only an organization's Primary Owner or Owner can set up Claude Tag's access and channels. Tagging Claude in a channel is billed to your organization. Direct messages are billed to the person’s own Claude account instead.