# See your monthly recap

Your monthly recap shows how you’ve been using Claude: the topics you spent time on, when you tend to reach for it, and where you might try something new. It’s designed to reflect your patterns back without judgment so you can decide what, if anything, you’d like to change.

The monthly recap is available to users with Free, Pro, Max, and Ultra plans on the web, Claude Desktop, and Claude for iOS and Android. Your recap only appears when memory is turned on, and it isn't available on Team or Enterprise plans. It's available in all regions where Claude is offered.

## Open your recap

1. Open Claude on the web or Claude Desktop.

2. Go to **Settings > Wellbeing** and, under **Reflect**, select "View" (or go to **Settings > Reflect** in the older Settings layout).

3. Your recap loads for the past month. To see a different range (past 3 months, past 6 months, or past year), click the "Past month" dropdown at the top and select another option. Each range ends with the last full month. If you had no activity last month, "Past month" shows the current month so far.

4. To regenerate the recap for the current range, click the refresh icon next to the dropdown. Your recap is saved, so you normally see the same recap for a given period on all your devices.

On iOS or Android: tap the menu button at the top left, tap your picture or initials at the bottom of the menu to open Settings, then tap "Reflect."

**Note:** This feature is rolling out gradually. If you don’t see it yet, check back later.
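
The date ranges in the dropdown can be sketched as a small calculation. This is a minimal illustration of the rule that each range ends with the last full month, not Claude's actual code. The function `recap_range` and its parameters are hypothetical, and it assumes each range starts on the first day of a month and ignores time zones.

```python
from datetime import date, timedelta


def recap_range(today: date, months: int, active_last_month: bool = True) -> tuple[date, date]:
    """Hypothetical helper: return the inclusive (start, end) dates of a range."""
    first_of_month = today.replace(day=1)

    # "Past month" falls back to the current month so far if last month was empty.
    if months == 1 and not active_last_month:
        return first_of_month, today

    # The range ends on the last day of the previous (last full) month.
    end = first_of_month - timedelta(days=1)

    # Assumption: the range starts on day 1, `months` whole months back.
    # Counting months from year 0 lets divmod handle year boundaries.
    year, month_index = divmod(today.year * 12 + (today.month - 1) - months, 12)
    return date(year, month_index + 1, 1), end
```

Under these assumptions, choosing the past 3 months on March 10, 2025 covers December 1, 2024 through February 28, 2025.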

---

## What your recap shows

### Opening summary

A short headline and paragraph describing your month with Claude. It names the actual work and themes from your conversations rather than offering generic praise.

### Your time with Claude

Three headline stats: your **most active day**, your **peak hour**, and your **total conversations**. Below them, a daily activity chart shows how your conversations were spread across the period.

To set quiet hours and breaks, go to **Settings > Wellbeing** (in the older Settings layout, click "Set quiet hours and breaks" below the chart). See **[Set break reminders and quiet hours](https://support.claude.com/en/articles/15672868)** for details.

### What you used Claude for

A proportional breakdown of the themes and topics you brought to Claude over the period, each with a short description and percentage.

### Expanding your skills

Under "Where you're working well with Claude," you see short notes on habits that are working for you, each with a check mark. Under "2 things to try" (or "One thing to try") you see one or two cards, each with a suggestion from your activity and a button to act on it, such as "Copy a prompt" or "Connect this tool." Either list can be absent. Select "Learn more" to read about AI fluency.

A recap that was saved in the older layout shows cards under the AI fluency skills (up to four on the web and Claude Desktop, up to three on iOS and Android), until you regenerate it.

Observations drawn from your own conversations, framed around four AI fluency skills:

- **Delegation**: what to hand off, and what to keep

- **Description**: the context you give Claude

- **Discernment**: weighing what comes back

- **Diligence**: how you represent AI use in your work

Each card pairs an observation with a concrete next step you can take, like creating a skill or a project. Click “Learn more” to read more about the framework.

### A moment to reflect

Three questions on iOS and Android. Selecting one opens a new chat with that question.

### Goals

On Pro, Max, and Ultra plans, you can type a goal, and Claude schedules a check-in with you about it.

### Decide when Claude is off

On iOS and Android, and in the older Settings layout on the web: a shortcut to your quiet hours and break reminders.

### At the bottom of the page

Thumbs-up and thumbs-down buttons for rating the recap, a sentence about memory, and the "Delete stored reflections" option.

---

## What’s included in your recap

Claude builds your recap from your recent chats and from Claude Code sessions and Cowork tasks that run in the cloud. A line on the page says which of these your recap used, for example: "Based on your Claude chats, cloud Claude Code sessions, and cloud Cowork tasks, not sessions or tasks that run only on your computer."

Your recap only appears when memory is on. Turning memory off hides your stored recaps but doesn't delete them. To remove them, use "Delete stored reflections" on the Reflect page, which works whether memory is on or off.

Chats from all your devices are included.

### Content from connected services

When Claude pulls content from a connected service like Gmail or Google Drive into a chat, your recap doesn't incorporate the raw email or file. It may incorporate anything Claude wrote in the chat about it. For example, if you ask Claude in a chat to summarize your inbox, the emails themselves aren't pulled into your recap, but the summary Claude wrote is.

### Conversations and sessions that are left out

Your recap is designed to leave out some conversations and sessions, including:

- Incognito chats

- Conversations that use a health integration, such as Apple Health or Health Connect

- Conversations that used your linked accounts in Personal Finance, including their titles

- Claude Code sessions and Cowork tasks that run only on your computer

- Cloud sessions where we can tell Claude used a tool on your computer, phone or browser

- Sessions that use a health integration or your linked accounts in Personal Finance.

- We still record the time you have Claude open during them.

Learn more about **[memory](https://support.claude.com/en/articles/11817273)**, **[incognito chats](https://support.claude.com/en/articles/12260368)**, and health features on **[iOS](https://support.claude.com/en/articles/11869619-use-claude-with-ios-apps#h_21f4b10d6d)** and **[Android](https://support.claude.com/en/articles/11869629-use-claude-with-android-apps#h_62b72ef926)**.
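
The exclusions above can be read as a filter: any single matching condition leaves an item out. Here is a minimal sketch, assuming each chat, session, or task can be described by a few yes-or-no flags. The `Activity` class and its field names are hypothetical, and the list of exclusions may not be exhaustive.

```python
from dataclasses import dataclass


@dataclass
class Activity:
    """Hypothetical record for one chat, Claude Code session, or Cowork task."""
    incognito: bool = False
    uses_health: bool = False       # e.g. Apple Health or Health Connect
    uses_finance: bool = False      # linked accounts in Personal Finance
    local_only: bool = False        # session or task that runs only on your computer
    used_device_tool: bool = False  # cloud session with detected tool use on computer, phone, or browser


def is_left_out(item: Activity) -> bool:
    """Return True if any listed exclusion applies to this item."""
    return (
        item.incognito
        or item.uses_health
        or item.uses_finance
        or item.local_only
        or item.used_device_tool
    )


def recap_inputs(items: list[Activity]) -> list[Activity]:
    """Keep only the items that no exclusion applies to."""
    return [item for item in items if not is_left_out(item)]
```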

---

## How your recap handles sensitive topics

People bring all kinds of things to Claude, and some conversations touch on difficult or personal subjects. These are handled with care in your recap:

- Recaps are designed not to lead with sensitive or distress-related topics, or to itemize them with counts or percentages.

- Where appropriate, support resources appear alongside your recap.

---

## Delete your stored recaps

Your recaps are stored until you delete them, a chat or session they used is deleted, or you delete your account. A new recap can also replace or remove the one for the same months. Recaps of earlier months can be found in your data export.

To delete your stored recaps, open your recap, select "Delete stored reflections" at the bottom of the page, then select "Delete." This removes the stored recaps of the account you're using, for all periods and on all your devices, and can't be undone. In some cases, a recap can stay stored for longer. Learn more about **[our data retention practices](https://privacy.claude.com/en/articles/10023548-how-long-do-you-store-my-data)**.

Deleting recaps doesn't delete your chats, your goals, the ratings and notes you sent as feedback, or the record of the time you have Claude open. With memory on, a new recap may be generated the next time you open the page.

---

## Turn your recap off

Your recap is available by default for eligible accounts where memory is on.

To disable it, turn off **Generate memory from chats** in **Settings > Your Claude** (or **Settings > Memory** in the older Settings layout). There is no dedicated toggle for the recap, so whenever the memory setting is on, the recap is enabled too.

Even with memory on, your recap is only generated when you open it (**Settings > Wellbeing**, then "View" under **Reflect**, or the **Settings > Reflect** page in the older Settings layout). If you don't open it, Claude won't create a recap for you.

Turning memory off hides your stored recaps but doesn't delete them. To remove them, use "Delete stored reflections" on the Reflect page, which works whether memory is on or off.

Turning the recap off doesn't affect your chat history or any break reminders or quiet hours you've already set in **Settings > Wellbeing** (or **Settings > Time and focus** in the older Settings layout). We still record the time you have Claude open.
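
The difference between a recap being enabled and being generated can be sketched as two checks. This is a simplified model, not Claude's implementation: the function and parameter names are hypothetical, it ignores the gradual rollout, and it assumes a saved recap is reused until you refresh it.

```python
ELIGIBLE_PLANS = {"free", "pro", "max", "ultra"}  # Team and Enterprise are excluded


def is_enabled(plan: str, memory_on: bool) -> bool:
    """Hypothetical check: there is no recap toggle, so memory decides."""
    return plan.lower() in ELIGIBLE_PLANS and memory_on


def should_generate(plan: str, memory_on: bool, opened: bool,
                    has_saved: bool = False, refresh: bool = False) -> bool:
    """Hypothetical check: a recap is only generated when you open the page."""
    if not (is_enabled(plan, memory_on) and opened):
        return False
    # Assumption: a saved recap is reused unless you ask to regenerate it.
    return refresh or not has_saved
```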

---

## Frequently asked questions

### Does viewing my recap use my plan’s usage?

Viewing your recap doesn’t count toward your usage limits. If you start a conversation from a suggestion on the page, that conversation counts toward your usage like any other chat.

### Why don’t I see Reflect in Settings?

Check that you're on a Free, Pro, Max, or Ultra plan. The recap isn't available on Team or Enterprise plans.

On iOS and Android, update the app to its newest version. On iPhone and iPad, it needs iOS 26 or later for now. The monthly recap isn't on every account yet, so accounts on the same plan may not all see it. On the web and Claude Desktop, in the updated Settings layout, your recap is under **Settings > Wellbeing**.

### Why does a percentage or stat look off?

Claude generates your recap's summary and topic breakdown from your chats and your cloud sessions and tasks, so the proportions or the narrative summary can occasionally be inaccurate. Use the thumbs feedback on the page to let us know if something looks wrong. If you use more than one Claude account, each account’s recap covers that account only.

### Why is some of my Claude Code or Cowork work missing?

Your recap reads sessions and tasks that run in the cloud. Work can be missing for these reasons:

- If you ran many sessions or tasks, only the newest are read, so older ones can be missing.

- For a long session, only the start is read, and in a few cases a long session is left out.

- A session can also be missing if it couldn't be read when your recap was made.

- A recap that was saved before November 24 doesn't include sessions until you regenerate it.

- Work that runs only on your computer isn't included, nor are cloud sessions where we can tell Claude used a tool on your computer, phone, or browser.

### Is my recap in my data export?

Yes. Your saved recaps are included, even ones the Reflect page doesn't show because memory is off or because they cover earlier months. Recaps you deleted aren't included, and neither are recaps the app hides for other reasons, for example because a chat, session, or task they used was deleted, or because a newer recap for the same months replaced them. In some cases, a recap of a deleted chat, session, or task can stay stored for longer, and may appear in your data export until it's removed.

Data exports don't include the record of the time you have Claude open, the list of chats that a recap used, or your break reminder and quiet hours settings. You can export your data on the web or Claude Desktop.
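
The export rules can be summarized in a short sketch that separates "not shown on the page" from "not exported." The `StoredRecap` class and its fields are hypothetical, and the sketch leaves out the cases where a recap stays stored for longer.

```python
from dataclasses import dataclass


@dataclass
class StoredRecap:
    """Hypothetical record for one saved recap."""
    hidden_by_memory_off: bool = False  # not shown on the page, still exported
    from_earlier_month: bool = False    # not shown on the page, still exported
    deleted_by_you: bool = False
    source_deleted: bool = False        # a chat, session, or task it used was deleted
    replaced: bool = False              # a newer recap for the same months replaced it
    otherwise_hidden: bool = False      # any other recap that the app hides


def in_export(recap: StoredRecap) -> bool:
    """Simplified rule: recaps you deleted and other recaps the app hides stay out of the export."""
    return not (
        recap.deleted_by_you
        or recap.source_deleted
        or recap.replaced
        or recap.otherwise_hidden
    )
```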