Set break reminders and quiet hours

Break reminders and quiet hours are optional controls you can enable in your Claude settings. A break reminder gives you a gentle nudge after you’ve spent a set amount of time with Claude in a day. Quiet hours add light friction by showing a reminder if you open Claude during time you’ve set aside for something else. Neither is a hard lock, so you can always continue past them.

Break reminders and quiet hours are in beta on Free, Pro, Max, and Ultra plans. You set them in Claude on the web or Claude Desktop, and they apply across the web, Claude Desktop, and Claude Mobile.

Set a break reminder

  1. Go to Settings > Wellbeing (or Settings > Time and focus in the older Settings layout).

  2. Under Break reminders, use the dropdowns to choose how much daily time with Claude should pass before you get a nudge.

When you reach the amount of time you set, Claude shows a reminder. You can stop there, snooze the reminder, or dismiss it and keep going.

Set quiet hours

  1. Go to Settings > Wellbeing (or Settings > Time and focus in the older Settings layout).

  2. Under Quiet hours, click the days of the week you want quiet hours to apply.

  3. Choose the start and end times for those days.

If you open Claude during your quiet hours, you’ll see a reminder that you set this time aside. You can choose “Continue” to proceed, or come back later.

Change or remove a setting

Return to Settings > Wellbeing (or Settings > Time and focus in the older Settings layout) to edit your break reminder or quiet hours. To remove a break reminder, clear the dropdowns. To remove quiet hours from a day, click that day to deselect it.

How these relate to your monthly recap

In the older Settings layout, you can also reach these controls through the “Set quiet hours and breaks” link on your monthly recap (Settings > Reflect), but they work independently of the recap. You can set them without ever opening your recap, and turning the recap off doesn’t clear them. Learn more about the monthly recap.

Note: Break reminders and quiet hours are boundaries you choose for yourself. They’re separate from your plan’s usage limits. For information on plan usage, see “How do usage and length limits work?”
