Manage model access for your organization

This guide explains how to control which Claude models members of your organization can use, and how to cap the effort level members can select on each model. Model access and effort limits can be set for your whole organization or for specific custom roles.

Model access settings are available for Enterprise plan organizations. Primary Owners, Owners, and members whose custom role grants the Identity & Access permission can manage them in Organization settings > Models.

To choose which model new conversations start with, see Set a default model for your organization.


How model access works

Model access and effort limits are determined at two levels:

  • Organization level: each model is enabled or disabled for everyone in your organization. Disabling a model here removes it for every member, including Owners and Admins. You can also set a maximum effort level for each enabled model, which applies to every member.

  • Custom role level: for members on custom roles, each role grants access to a subset of the models enabled at the organization level. A role can also cap the maximum effort level members can select on each model, at or below the organization's cap for that model.

The organization setting is the ceiling. A role can't grant access to a model that's disabled for the organization, and a role can't allow an effort level higher than the organization's cap. When the feature first becomes available, every model is enabled and set to its highest effort level for both the organization and custom roles, so nothing changes for your members until you adjust these settings.

Note: Haiku models are always available to every member and can’t be disabled. This guarantees members always have at least one model to fall back to.
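
The ceiling rule can be pictured as a simple check of a role against the organization settings. This is a minimal sketch, not Claude's implementation: the function name, model names, and the three effort levels are hypothetical, and Haiku models are left out because they can't be disabled.

```python
# Hypothetical effort names, lowest to highest (real levels vary by model).
EFFORT_ORDER = ["low", "medium", "high"]


def check_role(org_caps, role_caps):
    """Hypothetical helper: list the ways a role exceeds the organization ceiling.

    Both arguments map an enabled (or granted) model name to its effort cap.
    """
    problems = []
    for model, cap in role_caps.items():
        if model not in org_caps:
            # The role can't grant a model the organization has disabled.
            problems.append(f"{model}: disabled for the organization")
        elif EFFORT_ORDER.index(cap) > EFFORT_ORDER.index(org_caps[model]):
            # The role can't allow more effort than the organization does.
            problems.append(f"{model}: cap above {org_caps[model]}")
    return problems


org = {"model-a": "medium"}  # placeholder names; "model-b" is disabled
role = {"model-a": "high", "model-b": "low"}
print(check_role(org, role))
# ['model-a: cap above medium', 'model-b: disabled for the organization']
```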

Who each level affects

  • Disabling a model or capping its effort level at the organization level affects every member, including Primary Owners, Owners, Admins, and Users.

  • Role-level model access and effort limits affect only members whose role is set to "Custom." Members with the User, Admin, or Owner roles can use every model enabled at the organization level, up to the organization's effort cap for that model.
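
As a rough sketch of this split, a member's role type decides whether role-level settings are consulted at all. The function, model names, and effort levels below are hypothetical, and the always-available Haiku models are omitted for brevity.

```python
# Hypothetical effort names, lowest to highest.
EFFORT_ORDER = ["low", "medium", "high"]


def effective_caps(role_type, org_caps, custom_caps):
    """Hypothetical helper: map each usable model to the member's effort cap."""
    if role_type != "Custom":
        # Non-custom roles follow the organization settings only.
        return dict(org_caps)
    # Custom roles get the granted models that are also enabled for the
    # organization, limited by the lower of the two caps.
    return {
        model: min(cap, org_caps[model], key=EFFORT_ORDER.index)
        for model, cap in custom_caps.items()
        if model in org_caps
    }


org = {"model-a": "high", "model-b": "medium"}  # placeholder names
custom = {"model-a": "low"}
print(effective_caps("Admin", org, custom))   # {'model-a': 'high', 'model-b': 'medium'}
print(effective_caps("Custom", org, custom))  # {'model-a': 'low'}
```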


Enable or disable a model for your organization

  1. In Organization settings > Models, under Model access, find the model you want to change.

  2. To enable a model, switch the toggle next to it on, then click the role dropdown to select the roles that can access it.

  3. To disable a model, click the role dropdown and deselect the roles before switching the toggle off.

  4. Click "Save."

If any custom role uses the model you’re disabling as its default, you’ll be prompted to change that role’s default before the change can be saved.
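
The sketch below illustrates two conditions that stop a model from being disabled: it's a Haiku model, or a custom role still uses it as its default. The function, role names, and model names are hypothetical.

```python
HAIKU_MODELS = {"haiku"}  # placeholder name


def disable_model(model, enabled, role_defaults):
    """Hypothetical helper: return the enabled set without `model`."""
    if model in HAIKU_MODELS:
        raise ValueError("Haiku models can't be disabled")
    # Roles that still default to this model must be changed first.
    blocking = sorted(r for r, default in role_defaults.items() if default == model)
    if blocking:
        raise ValueError("Change the default for: " + ", ".join(blocking))
    return enabled - {model}


enabled = {"haiku", "model-a", "model-b"}  # placeholder names
defaults = {"Support": "model-a"}

try:
    disable_model("model-a", enabled, defaults)
except ValueError as err:
    print(err)  # Change the default for: Support

print(sorted(disable_model("model-b", enabled, defaults)))  # ['haiku', 'model-a']
```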


Limit the maximum effort level for your organization

Effort limits determine how much computation members can apply per response on each model. Higher effort levels produce more thorough responses but consume more usage. An organization-level effort cap applies to every member and is the highest level any custom role can allow.

  1. In Organization settings > Models, under Model access, find the model you want to change.

  2. Click the effort level dropdown to select the maximum level.

  3. Click "Save."

If any custom role has an effort cap higher than the new organization cap for that model, the role's cap is lowered to match. Members see only effort levels at or below the organization cap in their model menu. Available effort levels differ depending on the model, and some models don't support effort level settings at all. For an explanation of each level, see Change the model, effort, and thinking settings.
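
A minimal sketch of how lowering the organization cap carries down to custom roles for one model, assuming three hypothetical effort levels and made-up role names:

```python
# Hypothetical effort names, lowest to highest.
EFFORT_ORDER = ["low", "medium", "high"]


def apply_org_cap(new_cap, role_caps):
    """Hypothetical helper: lower any role cap above the new organization cap."""
    return {
        role: min(cap, new_cap, key=EFFORT_ORDER.index)
        for role, cap in role_caps.items()
    }


role_caps = {"Research": "high", "Support": "low"}  # placeholder roles
print(apply_org_cap("medium", role_caps))
# {'Research': 'medium', 'Support': 'low'}
```

In this sketch, a role that's already at or below the new cap keeps its setting.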


Set model access for a custom role

  1. Click the role you want to edit, or click "Add role" to create one.

  2. Select the "Models" tab.

  3. Under Model access, switch each model on or off. Models disabled at the organization level appear but can’t be enabled until you turn them on for the organization.

  4. Click "Save."

Only models the role grants access to can be selected as that role’s default model.
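
One way to picture the "Models" tab for a role is sketched below: every model is listed, only organization-enabled models can be switched on, and only granted models qualify as the default. The function and model names are hypothetical.

```python
def role_model_options(all_models, org_enabled, role_granted):
    """Hypothetical helper: return (switchable toggles, default choices)."""
    # Every model appears, but disabled ones can't be switched on.
    toggles = {model: model in org_enabled for model in all_models}
    # A default must be granted by the role and enabled for the organization.
    default_choices = sorted(set(role_granted) & set(org_enabled))
    return toggles, default_choices


toggles, choices = role_model_options(
    all_models=["model-a", "model-b", "model-c"],  # placeholder names
    org_enabled={"model-a", "model-b"},
    role_granted={"model-b"},
)
print(toggles)  # {'model-a': True, 'model-b': True, 'model-c': False}
print(choices)  # ['model-b']
```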


Limit the maximum effort level for a custom role

Effort limits determine how much computation members on a role can apply per response on each model. Higher effort levels produce more thorough responses but consume more usage. A role's effort cap can't be higher than the organization's cap for that model.

  1. Click the role you want to edit.

  2. Select the "Models" tab.

  3. Next to a model, click the gear icon and choose a level.

  4. Click "Save."

Members on the role see only effort levels at or below the role's cap in their model menu. Available effort levels differ depending on the model, and some models don't support effort level settings at all. For an explanation of each level, see Change the model, effort, and thinking settings.
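
To show how a cap filters the menu, here's a small sketch. The effort names, the levels each model supports, and the model names are all assumptions for illustration.

```python
# Hypothetical effort names and their rank, lowest to highest.
RANK = {"low": 0, "medium": 1, "high": 2}

# Hypothetical per-model support; "model-b" has no effort settings.
SUPPORTED_LEVELS = {"model-a": ["low", "medium", "high"], "model-b": []}


def effort_menu(model, org_cap, role_cap):
    """Hypothetical helper: list the effort levels a role member can pick."""
    # The lower of the two caps is the limit.
    limit = min(RANK[org_cap], RANK[role_cap])
    return [level for level in SUPPORTED_LEVELS[model] if RANK[level] <= limit]


print(effort_menu("model-a", "high", "medium"))  # ['low', 'medium']
print(effort_menu("model-b", "high", "medium"))  # []
```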


How access combines across multiple roles

If a member belongs to multiple groups with different custom roles, model settings combine like other role permissions:

  • Model access is additive. The member can use every model granted by any of their roles, as long as it’s enabled at the organization level.

  • Effort limits take the highest cap. For each model, the member gets the highest maximum effort level any of their roles allows, never exceeding the organization's cap for that model.
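
These two rules can be sketched together as follows, assuming hypothetical effort levels, role names, and model names:

```python
# Hypothetical effort names, lowest to highest.
EFFORT_ORDER = ["low", "medium", "high"]


def combine_roles(org_caps, roles):
    """Hypothetical helper: merge several roles into one model-to-cap map."""
    combined = {}
    for role_caps in roles:
        for model, cap in role_caps.items():
            if model not in org_caps:
                continue  # disabled at the organization level
            # Never exceed the organization's cap.
            cap = min(cap, org_caps[model], key=EFFORT_ORDER.index)
            # Keep the highest cap granted by any role so far.
            best = combined.get(model, cap)
            combined[model] = max(best, cap, key=EFFORT_ORDER.index)
    return combined


org = {"model-a": "medium", "model-b": "high"}  # placeholder names
support = {"model-a": "low", "model-c": "high"}
research = {"model-a": "high", "model-b": "low"}
print(combine_roles(org, [support, research]))
# {'model-a': 'medium', 'model-b': 'low'}
```

Here "model-a" takes the higher role cap but stops at the organization's "medium", and "model-c" drops out because the organization hasn't enabled it.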

For how default models are chosen across multiple roles, see Set a default model for your organization.

For details on creating roles and assigning them to groups, see Manage custom roles on Enterprise plans.


What members see

In every product where these settings apply, the model picker shows only the models the member has access to. Effort levels above the member's cap, whether it comes from the organization or from a role, don't appear in the effort menu.

Model availability also depends on the product. Each product supports a different set of models, so an enabled model appears only in the products that support it.
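
Put another way, the picker shows the overlap between what the member can access and what the product supports. In this minimal sketch, the product names, model names, and supported sets are made up.

```python
# Hypothetical products and the models each one supports.
PRODUCT_MODELS = {
    "product-x": {"model-a", "model-b"},
    "product-y": {"model-b", "model-c"},
}


def picker_models(product, member_access):
    """Hypothetical helper: models both accessible and supported here."""
    return sorted(PRODUCT_MODELS[product] & member_access)


access = {"model-a", "model-b"}
print(picker_models("product-x", access))  # ['model-a', 'model-b']
print(picker_models("product-y", access))  # ['model-b']
```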

If you disable a model a member is using in an open conversation or session, that conversation falls back to the member's default model the next time they open it. If the member sends a message while you're making the change, they'll see an error that the model isn't available and be prompted to switch. If you lower a model's effort cap while a member has a higher level selected, their next message on that model uses the new maximum.
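
The three outcomes for an in-progress conversation can be sketched like this. The helper names, error text, model names, and effort levels are hypothetical.

```python
# Hypothetical effort names, lowest to highest.
EFFORT_ORDER = ["low", "medium", "high"]


def model_on_reopen(current, caps, default):
    """Hypothetical helper: fall back to the default if `current` was disabled."""
    return current if current in caps else default


def effort_on_send(model, selected, caps):
    """Hypothetical helper: effort level used for the next message."""
    if model not in caps:
        # The model was disabled mid-session, so the member must switch.
        raise LookupError(f"{model} isn't available")
    # A lowered cap replaces any higher level the member had selected.
    return min(selected, caps[model], key=EFFORT_ORDER.index)


caps = {"model-b": "medium"}  # placeholder: "model-a" was just disabled
print(model_on_reopen("model-a", caps, "model-b"))  # model-b
print(effort_on_send("model-b", "high", caps))      # medium
```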


Where model access settings apply

Model access settings are enforced across these products:

| Product                                         | Model access settings apply     |
|-------------------------------------------------|---------------------------------|
| Chat (web, desktop, mobile)                     | ✅                              |
| Claude Cowork                                   | ✅                              |
| Claude Code (terminal, cloud sessions, desktop) | ✅ CLI version 2.1.199 or later |
| Claude for Microsoft 365                        | ✅                              |
| Claude Tag                                      | ✅                              |
| Claude Design                                   | ✅                              |
| Claude in Chrome                                | Not yet supported               |
| Claude Security                                 | Not yet supported               |

Note: Members on Claude Code CLI versions earlier than 2.1.199 still see disabled models and effort levels in the picker, but requests using them are rejected.
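
If you track which CLI versions your members run, a check like this sketch can flag installs that are older than 2.1.199. The helper name is hypothetical, and it assumes versions are plain dot-separated numbers with no suffix.

```python
MIN_VERSION = (2, 1, 199)


def hides_disabled_models(version):
    """Hypothetical helper: True if the CLI version is 2.1.199 or later."""
    # Assumption: the version looks like "major.minor.patch" with digits only.
    return tuple(int(part) for part in version.split(".")) >= MIN_VERSION


print(hides_disabled_models("2.1.199"))  # True
print(hides_disabled_models("2.1.20"))   # False
```

Comparing the parts as numbers matters here, because a plain text comparison would sort "2.1.20" after "2.1.199".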

Model access and Claude Code managed settings

If your organization also configures Claude Code through managed-settings.json, the availableModels setting and model access work together. In the Claude Code CLI and IDE, members see only models that appear in availableModels and are enabled by their model access settings. A model removed by either one is unavailable.

Managed settings for models apply only to local Claude Code sessions in your terminal or IDE, not to cloud sessions or to Claude Code in Claude Desktop. For consistent behavior across all Claude Code surfaces, we recommend using model access settings alone. For more on managed settings, see Claude Code settings.
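
The sketch below shows why the same member can see different models on different surfaces when both controls are in use. It reads the availableModels list from managed settings; the helper, surface labels, and model names are hypothetical.

```python
import json

# availableModels is a list (placeholder values here).
managed = json.loads('{"availableModels": ["model-a", "model-b"]}')

# Hypothetical labels for the local sessions that managed settings cover.
LOCAL_SURFACES = {"terminal", "ide"}


def visible_models(surface, member_access, settings):
    """Hypothetical helper: models a member sees on a Claude Code surface."""
    allowed = set(member_access)
    listed = settings.get("availableModels")
    if surface in LOCAL_SURFACES and listed is not None:
        # Locally, a model must pass both controls.
        allowed &= set(listed)
    return sorted(allowed)


access = ["model-b", "model-c"]
print(visible_models("terminal", access, managed))  # ['model-b']
print(visible_models("cloud", access, managed))     # ['model-b', 'model-c']
```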
