# Using Claude for Legal Work: Privilege, Confidentiality, and How to Think About Configuration

Lawyers and legal teams increasingly want to use Claude for research, drafting, contract review, and litigation prep. One of the most common questions we hear is some version of: *can I do that without putting privilege or client confidentiality at risk?* We think the answer is yes, with the right configuration and practices, and we want to be transparent about both how Claude is built and where the law currently stands.

This is Anthropic's perspective on our own products and the public record; it isn't legal advice, and the right answer for your practice depends on your jurisdiction, your clients, and your matters.

## The legal profession has been here before—mostly.

When email and cloud storage arrived, bar regulators initially worried that routing client confidences through a third party's servers was a confidentiality problem. The consensus that emerged (ABA Formal Op. 99-413 on email, the state cloud opinions of 2010-12, ABA Formal Op. 477R, and the 2012 amendments to Model Rules 1.1 and 1.6) was that lawyers may use these technologies if they take reasonable care in selecting and supervising the vendor. Generative AI is following the same arc: ABA Formal Op. 512 (2024) and the state and local bar opinions since (Florida, D.C., New York City, Pennsylvania, Texas, Oregon, and Alaska, among others) apply the existing duties of competence, confidentiality, supervision, and verification rather than prohibiting use.

## Where the courts are.

The first widely discussed decision, *United States v. Heppner* (S.D.N.Y. Feb. 2026), held that a criminal defendant's *own* use of a consumer AI account, without his lawyers' involvement, was neither privileged nor protected work product. The court's reasoning turned on the consumer privacy terms and the absence of attorney direction. It said nothing about lawyers using enterprise tools, and its citations to *United States v. Adlman* and *United States v. Kovel* left open the possibility that use of an enterprise-level AI tool at an attorney's direction may be privileged.

While *Heppner* declined to find attorney-client privilege or work product in the absence of attorney involvement, subsequent decisions involving AI use by both pro se litigants and attorneys have gone the other way on work product. *Warner v. Gilbarco* (E.D. Mich.), *Morgan v. V2X* (D. Colo.), *Tate Group Automotive v. Legacy Automotive Capital* (Tex. Bus. Ct.), and *Assini v. Hayward* (N.Y. Sup. Ct.) each held that AI-assisted litigation preparation is protected work product and that disclosing inputs to an AI tool does not, by itself, waive that protection. *Morgan* in particular approved protective-order language permitting parties to upload confidential information into an AI tool where the provider is contractually barred from training on, retaining, or disclosing confidential data beyond what's necessary to render the service. Likewise, *Warner* emphasized that work-product protection can be waived by disclosure to an adversary but typically is not waived by disclosure to a third party subject to a duty of confidentiality. We think that's the right line, and it's the line our commercial terms are built around.

Work-product protection is generally tied to litigation, and its scope varies by jurisdiction. For work that isn't litigation-related, the focus shifts to attorney-client privilege, where it applies, and to our contractual no-training and confidentiality commitments. Neither depends on litigation.

This area of law is moving quickly. None of these is an appellate decision, courts in other jurisdictions may see the issue differently, and we'd encourage anyone making deployment decisions to discuss them with their own counsel.

## How Claude is built, and the choices you have.

There are two questions worth separating: *what does Anthropic see*, and *what protections survive even when a vendor sees something*.

On the first question, our **[Trust Center](https://trust.anthropic.com/)** and our **[data retention practices article](https://support.claude.com/en/articles/15425996)** cover the details, but in short:

- **We do not train on your content by default.** Under our commercial terms, **[by default](https://privacy.claude.com/en/articles/7996868-is-my-data-used-for-model-training)**, customer content from Team and Enterprise plans, the Claude Platform, and the API is not used to train our models.

- **Retention is configurable.** **[Enterprise plan](https://support.claude.com/en/articles/10440198-configure-custom-data-retention-controls-for-enterprise-plans)** Primary Owners and Owners can set an organization-wide retention period. **[API](https://privacy.claude.com/en/articles/7996866-how-long-do-you-store-my-organization-s-data)** customers can use our standard 30-day retention or, on eligible endpoints and models, **[Zero Data Retention](https://privacy.claude.com/en/articles/8956058-i-have-a-zero-data-retention-agreement-with-anthropic-what-products-does-it-apply-to)**. For our most **[capable models](https://support.claude.com/en/articles/15425996-data-retention-practices-for-mythos-class-models)**, where safety monitoring requires it, we retain prompts and outputs for 30 days in a governed store, after which they are automatically deleted; the serving path itself is stateless.

- **Human review is a very narrow exception.** Retained data is processed by automated safety systems solely to detect potential harm, and only content those systems flag can be reached by a human reviewer. When content is flagged for potential serious harm, review is performed by a small, designated set of safeguards personnel under contractual confidentiality, with need-to-know scoping and two-person approval for regulated data categories.

- **You can verify this.** Every human read is recorded in a tamper-proof log entry that customers with **[Access Transparency](https://platform.claude.com/docs/en/manage-claude/access-transparency)** can retrieve.

- **Customer-managed encryption** is available for **[qualifying customers](https://platform.claude.com/docs/en/manage-claude/cmek)**, putting the encryption keys for the retention store in your own key management system (KMS). This controls key custody, not the narrow safety review described above.

- **In-tenancy options.** Claude is also available via AWS Bedrock and Google Cloud Vertex AI for organizations whose policy is that data stay within their own cloud environment. This changes where your data resides and whom you contract with; it does not by itself switch off the safety monitoring described above.
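
For technically minded readers, the human-review conditions above can be sketched as a series of gates. This is a minimal illustration of the logic as described here, not how our systems are implemented. `Record`, `human_read`, and every field and reviewer name are hypothetical, and a plain list stands in for the tamper-proof log.

```python
from dataclasses import dataclass, field


@dataclass
class Record:
    """Hypothetical stand-in for one piece of retained content."""
    record_id: str
    flagged: bool = False    # set by automated safety systems
    regulated: bool = False  # falls in a regulated data category
    need_to_know: set[str] = field(default_factory=set)


def human_read(
    record: Record,
    reviewer: str,
    approvers: set[str],
    designated: set[str],
    log: list[tuple[str, str]],
) -> bool:
    """Return True and log the read only if every gate passes (illustrative)."""
    # Gate 1: unflagged content is not reachable by a human reviewer.
    if not record.flagged:
        return False
    # Gate 2: the reviewer must be designated and have a need to know.
    if reviewer not in designated or reviewer not in record.need_to_know:
        return False
    # Gate 3: regulated data categories need two-person approval.
    if record.regulated and len(approvers) < 2:
        return False
    # Every permitted read is recorded; a list stands in for the real log.
    log.append((record.record_id, reviewer))
    return True


designated = {"alice", "bob"}  # hypothetical reviewer names
log: list[tuple[str, str]] = []
routine = Record("r1")
sensitive = Record("r2", flagged=True, regulated=True, need_to_know={"alice"})

print(human_read(routine, "alice", set(), designated, log))               # False
print(human_read(sensitive, "alice", {"alice"}, designated, log))         # False
print(human_read(sensitive, "alice", {"alice", "bob"}, designated, log))  # True
print(log)  # [('r2', 'alice')]
```

Neither key custody nor hosting location appears as an input in this sketch, which mirrors the point that those options do not by themselves switch off safety monitoring.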

On the second question (what survives even when a vendor sees something), two doctrines do the work: attorney-client privilege protects confidential lawyer-client communications about legal advice, and the work-product doctrine protects material prepared by a lawyer in anticipation of litigation. Neither is waived by disclosure to a non-adversary vendor bound to confidentiality. That is the same footing on which lawyers use e-discovery platforms, document-review vendors, court reporters, and translators today, and the one the post-*Heppner* courts have applied to AI. Keeping a lawyer visibly directing the work, so that AI output is the attorney's draft and not a substitute for advice, strengthens that footing. The same line keeps AI use clear of the unauthorized-practice concerns now surfacing where people use these tools in place of a lawyer rather than under one.

## What we'd suggest you consider.

- Whether you're on commercial terms (with a data processing addendum, or DPA, and the no-training commitment), which is the baseline expectation for legal technology.

- Whether the sensitivity of the matter calls for Zero Data Retention (ZDR) or an in-tenancy deployment.

- How you'll keep a lawyer in the loop, verify output against primary sources, and document your AI use. These are the same supervision and competence duties that apply to any tool, and the same posture keeps the work on the right side of unauthorized-practice questions.

- Your own client-consent and engagement-letter practices, which several bar opinions (including ABA 512) address.
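
Teams that track matter intake in software could capture these considerations as a simple checklist. This is a minimal sketch: `MatterReview`, `open_items`, and all field names are hypothetical, and reducing sensitivity to a single yes-or-no flag is a simplifying assumption.

```python
from dataclasses import dataclass


@dataclass
class MatterReview:
    """Hypothetical intake record; every field name is illustrative."""
    commercial_terms: bool = False   # includes the DPA and no-training commitment
    high_sensitivity: bool = False   # assumption: counsel's yes-or-no judgment
    zdr_or_in_tenancy: bool = False
    lawyer_in_loop: bool = False
    output_verified: bool = False    # checked against primary sources
    use_documented: bool = False
    consent_reviewed: bool = False   # client consent and engagement letter


def open_items(review: MatterReview) -> list[str]:
    """List the considerations that are still unresolved for a matter."""
    checks = [
        (review.commercial_terms, "confirm commercial terms"),
        # Only raised when the matter is marked as highly sensitive.
        (not review.high_sensitivity or review.zdr_or_in_tenancy,
         "consider ZDR or in-tenancy deployment"),
        (review.lawyer_in_loop, "keep a lawyer in the loop"),
        (review.output_verified, "verify output against primary sources"),
        (review.use_documented, "document AI use"),
        (review.consent_reviewed, "review consent and engagement letter"),
    ]
    return [label for resolved, label in checks if not resolved]


matter = MatterReview(
    commercial_terms=True,
    high_sensitivity=True,
    lawyer_in_loop=True,
    output_verified=True,
    consent_reviewed=True,
)
print(open_items(matter))
# ['consider ZDR or in-tenancy deployment', 'document AI use']
```

The function returns open questions rather than a pass-or-fail verdict, so the judgment on each item stays with the supervising lawyer.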

## Our view.

We believe lawyers can configure Claude's commercial offerings in a way that maintains privilege and confidentiality, and that the legal profession's experience with email and cloud (initial caution, then a reasonable-care standard, then mainstream adoption) is the likely arc here too. We also think it matters that it goes that way: technology competence is now part of the duty of competence. Rules that scare lawyers away from capable tools don't protect clients; they make representation slower and more expensive in a system where most people already can't afford a lawyer. We'll keep publishing how our systems work, keep our commercial terms aligned with what professional responsibility guidance requires, and keep engaging in the public conversation as the law develops.

---

*This document describes Anthropic's products and Anthropic's perspective on publicly available legal authorities as of June 2026. It is not legal advice. Whether any particular configuration meets your confidentiality, privilege, or regulatory obligations is a question for your own counsel.*