# Use Claude Code CLI with a screen reader

The screen reader mode brings Claude Code back to the basic terminal experience: plain, sequential text with added labels and cues, and without visual embellishments. It was built with and for screen reader users, and it's also useful to anyone who wants plain output for braille displays, slow connections, or transcripts.

## Turn on the screen reader mode

The screen reader mode requires Claude Code version 2.1.181 or later. You can enable it in three ways:

- For one session: run `claude --ax-screen-reader`

- For every session in a terminal: set the environment variable `CLAUDE_AX_SCREEN_READER=1`

- Permanently: add `"axScreenReader": true` to your Claude Code settings file (`~/.claude/settings.json`)
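
The three options above can be sketched as shell commands. This is a minimal sketch, assuming a POSIX shell such as bash or zsh. The flag, environment variable, settings key, and file path come from this article; `enable_screen_reader_setting` is a hypothetical helper name, not part of Claude Code.

```shell
# One session: pass the flag. Commented out so this snippet does not start a session.
# claude --ax-screen-reader

# Every session in this terminal: commands started from this shell inherit exported variables.
export CLAUDE_AX_SCREEN_READER=1

# Permanently: hypothetical helper that creates the settings file only if it is missing.
# The optional argument overrides the default path.
enable_screen_reader_setting() {
  settings="${1:-$HOME/.claude/settings.json}"
  if [ -e "$settings" ]; then
    # Do not overwrite existing settings; ask for a manual edit instead.
    echo "Add \"axScreenReader\": true to $settings by hand." >&2
    return 1
  fi
  mkdir -p "$(dirname "$settings")"
  printf '{\n  "axScreenReader": true\n}\n' > "$settings"
}
```

Run `enable_screen_reader_setting` with no arguments to use the default path. The helper leaves an existing file untouched so that your other settings are not lost.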

The first line of the session announces that the screen reader mode is on. In Claude Code version 2.1.206 and later, the announcement names the method you used: `[Screen Reader Mode: on via flag]` (or `via env` or `via settings`).
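
If you are unsure what your installed version supports, you can compare it against the two version numbers in this section. This is a sketch, assuming your `sort` supports version ordering with `-V`; `version_at_least` and `check_screen_reader_support` are hypothetical helper names, and their messages are illustrative rather than Claude Code output.

```shell
# Hypothetical helper: succeeds when version $1 is greater than or equal to version $2.
# Assumption: sort supports -V. If $2 sorts first (or ties), then $1 meets the minimum.
version_at_least() {
  [ "$(printf '%s\n%s\n' "$1" "$2" | sort -V | head -n 1)" = "$2" ]
}

# Hypothetical helper: reports what to expect from a given Claude Code version.
check_screen_reader_support() {
  if ! version_at_least "$1" "2.1.181"; then
    echo "not supported"
  elif version_at_least "$1" "2.1.206"; then
    echo "supported, announcement names the method"
  else
    echo "supported"
  fi
}
```

For example, run `check_screen_reader_support "$(claude --version | awk '{print $1}')"`, assuming the version number is the first word that `claude --version` prints.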

## What to expect

- **Your prompts and Claude's responses are labeled.** Your messages start with `you:` and Claude's replies start with `claude:`. Tool activity starts with `tool:` and permission prompts with `Permission Required:`. The labels are also searchable, so you can use your terminal's search to jump between parts of the conversation.

- **Menus become numbered lists.** Instead of moving a highlight with the arrow keys, you hear each option as a numbered line, then type the number of the option you want and press Enter. For yes-or-no prompts, type `y` or `n` and press Enter.

- **Visual decorations are removed.** Spinners, progress animations, and in-place redraws become plain text that reads in order, and decorative characters such as box-drawing lines are removed.

- **A terminal bell tells you when Claude needs you.** You'll hear your terminal's alert sound when Claude finishes a reply, when a permission prompt appears, and when a long-running tool finishes. If you don't hear it, check the bell setting in your terminal application, because some terminals keep the alert sound off by default. You can set Claude Code's own notification channel with `/config`, under notifications.
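
Two of the behaviors above, the bell and the searchable labels, can be tried from the shell. This is a minimal sketch, assuming you have saved a conversation as a plain-text file in which each label starts its line; `ring_bell`, `list_labeled_lines`, and the file name `session.txt` are hypothetical.

```shell
# Hypothetical helper: sends the ASCII bell character to the terminal.
ring_bell() {
  printf '\a'
}

# Hypothetical helper: prints each labeled line of a transcript with its line number.
# Assumption: labels appear at the very start of a line in the saved text.
list_labeled_lines() {
  grep -nE '^(you:|claude:|tool:|Permission Required:)' "$1"
}
```

If `ring_bell` makes no sound, the bell is likely turned off in your terminal application. Running `list_labeled_lines session.txt` gives a short outline of the conversation.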

For full documentation on line markers, list navigation, and current limitations, see the **[Accessibility section of the Claude Code guide](https://code.claude.com/docs/en/accessibility)**.

## Report an issue

If something doesn't work with your screen reader or terminal, open an issue at **[the Claude Code GitHub repository](https://github.com/anthropics/claude-code/issues)** and mention your screen reader in the title. Please include your operating system, terminal application, and screen reader name and version.

**Note:** `CLAUDE_CODE_ACCESSIBILITY=1` is easy to confuse with the screen reader mode, but it is an unrelated setting. It keeps the terminal cursor visible for screen magnifiers and does not turn on the screen reader mode. For a screen reader, use the methods above.
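
The details requested for an issue report can be gathered in one step, along with the values of both environment variables so you can see which one is set. This is a sketch, assuming a POSIX shell; `collect_report_details` is a hypothetical helper name, and `TERM_PROGRAM` is set by some terminal applications but not all.

```shell
# Hypothetical helper: prints details to paste into an issue.
# Pass your screen reader name and version as the first argument.
collect_report_details() {
  echo "Operating system: $(uname -sr)"
  # Assumption: the terminal sets TERM_PROGRAM; if it does not, fill this in by hand.
  echo "Terminal: ${TERM_PROGRAM:-unknown}"
  echo "Screen reader: ${1:-unknown}"
  # Turns on the screen reader mode when set to 1.
  echo "CLAUDE_AX_SCREEN_READER: ${CLAUDE_AX_SCREEN_READER:-unset}"
  # Unrelated setting that keeps the cursor visible for screen magnifiers.
  echo "CLAUDE_CODE_ACCESSIBILITY: ${CLAUDE_CODE_ACCESSIBILITY:-unset}"
}
```

For example, run `collect_report_details "ExampleReader 1.0"`, replacing the placeholder with your screen reader's name and version.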