Claude for Teachers: your data and our terms

Overview

Claude for Teachers is free for verified US K-12 educators through July 30, 2028, whether you sign up as an individual teacher or your school or district sets up an organization for everyone. This offering includes free access to Claude Pro features, teaching skills built for lesson planning and differentiation, a connection to curriculum mapped to academic standards in all 50 states, and terms written for K-12.

Who is this for?

Claude for Teachers is for educators working in US K-12 schools and districts: classroom teachers, instructional coaches, specialists, interventionists, librarians, counselors, and other certificated staff.

It's available two ways:

  • Individual educators verify with a school email for free access, and accept the K-12 terms themselves.

  • Schools and districts have an authorized administrator set up a free Claude Enterprise organization. Teachers join through district single sign-on, and the school or district accepts the K-12 terms once for everyone, including the DPA and, for public schools and districts, the Public Sector Addendum.

What you get

Claude for Teachers comes with Pro-level features, including Claude Code and Claude Cowork. It also includes:

  • The Learning Commons connector, which gives Claude academic standards in all 50 states, the prerequisite skills beneath them, and curriculum context

  • Teaching skills for lesson planning and differentiation, grounded in learning science

  • Education connectors from partners including MagicSchool, TeachFX, and Canva for Education

  • FERPA-aligned protections

Important: Claude for Teachers is an educator-only offering and is not for students. If you're a student over 18, or you're using Claude outside your work as an educator, your use of Claude is governed by our Consumer Terms of Service instead.

If your district has set up a Claude for Teachers organization, the K-12 terms your district accepted govern your use of Claude within that organization.

K-12 privacy and terms

We don't train on your conversations

Anthropic will not use your inputs or outputs to train our models. You keep all rights to your inputs, and you own your outputs.

Protect your data

When you create a Claude for Teachers account, you are the “Controller” of the data you submit. You control how the data is used and may access or delete it at any time. Anthropic acts as a “Processor” of the data on your behalf: we process it only as you instruct, in order to provide the Claude service. This means:

  • Student data stays under your (or your district's) control, and Anthropic uses it only to provide the service.

  • Anthropic doesn't sell or share student data, and doesn't use it for advertising, marketing, or to build a profile of a student.

  • Anthropic doesn't collect student data directly from students. Student accounts aren't part of Claude for Teachers.

  • Requests from students or parents about their information are forwarded to you or your district to handle, and Anthropic helps you respond.

Note: Claude for Teachers provides a FERPA-configured setting to process student data. Whether and how identifiable student information may be used in Claude for Teachers is determined by your school or district's policies, not by Anthropic. If you're on an individual teacher account and have not received school or district authorization to make that decision, don't include identifiable student information in Claude for Teachers.

Security

Your data is encrypted with AES-256 at rest and with TLS 1.2 or later in transit. Every system holding your data requires multi-factor authentication, and access is limited to staff who need it. Anthropic undergoes annual third-party audits and penetration testing, and its certifications, including SOC 2, are available at our Trust Center. Anthropic gives advance notice before adding a new subprocessor, with 15 days to object, and districts can audit Anthropic's controls once a year.
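
For district IT staff who want to see what the in-transit requirement looks like from the client side, here is a minimal sketch using Python's standard ssl module. It refuses any connection older than TLS 1.2 and reports the version a server negotiates. The function names are hypothetical, and the sketch illustrates the TLS floor only; it doesn't describe how Anthropic configures its own systems.

```python
import socket
import ssl


def make_context() -> ssl.SSLContext:
    """Hypothetical helper: a client context that requires TLS 1.2 or later."""
    # The default context verifies certificates and checks hostnames.
    context = ssl.create_default_context()
    # Handshakes that can only use TLS 1.1 or older will fail.
    context.minimum_version = ssl.TLSVersion.TLSv1_2
    return context


def negotiated_version(host: str, port: int = 443):
    """Hypothetical helper: connect to host and return the TLS version in use."""
    with socket.create_connection((host, port), timeout=10) as sock:
        with make_context().wrap_socket(sock, server_hostname=host) as tls:
            return tls.version()
```

Calling negotiated_version with a hostname returns a string such as "TLSv1.3" when the handshake succeeds, and raises an ssl.SSLError when the server can't meet the minimum. Encryption at rest can't be checked this way from outside.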

Delete your data

You control your conversations and can delete your chats at any time from your dashboard. For more information on data deletion, see "Can you delete data that I sent via Team and Enterprise plans?"

Your district's admins can also delete any member's data through the Compliance API when district policy requires it. If your district leaves Claude, Anthropic returns your district's data on request and deletes its copies within 30 days, except where the law requires retention.

About your Claude for Teachers account

Individual teacher accounts

When you verify, your account moves onto a Claude for Teachers plan—a free Claude for Teams plan for verified educators. It comes with educator-specific terms and a data processing agreement, your chats and files aren't used to train our models, and student-data protections are built in. Your usage limits are higher than a standard free account—enough for everyday classroom work like lesson planning, quizzes, and parent communication.

Some Team plan features are turned off for Claude for Teachers. You won't see billing and seat purchasing, member invitations and management, roles and permissions, SSO and domain capture, spend controls, usage credits, or premium seats. For questions, reach out to our Support team.

School and district organizations

When your school or district sets up Claude for Teachers, teachers are members of a Claude Enterprise organization that the district owns and manages.

What's different from an individual Claude for K-12 Teachers account:

  • One set of terms. Your district accepts the K-12 terms and DPA once for everyone.

  • District sign-in. You sign in with your district login (single sign-on) rather than creating your own account. Once your district verifies its email domain, new personal Claude accounts can't be created with a district email address.

  • Admin controls. Your district's admins decide which features, models, and connectors you can use, and can manage members and roles.

  • Admin access to content. Your district's primary owner can turn on the Compliance API and use it to read or delete any member's chats, files, and projects.

  • Same usage allowance. You get the same rolling five-hour and weekly limits as an individual Claude for Teachers account.

Note: Public schools, districts, and charter schools also accept the US K-12 Public Sector Addendum, which adapts the terms for public entities. For example, your state's law governs, and arbitration and indemnification will not apply when prohibited by state law. The addendum doesn't change how student data is handled, and it doesn't apply to individual teacher accounts.

Get started

Teachers, schools, and districts can all get started at Claude for Teachers, which is free through July 30, 2028.
