# Get started with skill and plugin scanning

Skill and plugin scanning automatically checks third-party skills and plugins for malicious content when someone uploads or edits them, before they can run in your organization. This article explains what scanning checks for, how to turn it on, and what the results mean.

Skill and plugin scanning is available on Enterprise plans in Claude, Claude Cowork, and Enterprise plugin marketplaces.

## What skill and plugin scanning does

Skills and plugins can come from outside your organization, and a file that looks helpful could be built to quietly misuse the access it's given. Skill and plugin scanning adds a security check at the moment a third-party skill or plugin is uploaded or edited. Claude reviews the contents, looks for signs of malicious behavior, and returns one of three results: pass, warn, or fail.

Scanning runs in the background, and most scans finish in about one to two minutes. Results are cached, so uploading the same skill again returns a result almost instantly.
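
To picture why a repeat upload returns so quickly, here's a minimal sketch of a result cache. `ScanCache` and `fake_scan` are hypothetical names used only for illustration.

```python
from typing import Callable


class ScanCache:
    """Hypothetical cache that remembers one result per unique upload."""

    def __init__(self, scan: Callable[[bytes], str]) -> None:
        self._scan = scan
        self._results: dict[bytes, str] = {}

    def result_for(self, content: bytes) -> str:
        if content not in self._results:
            # Only content that hasn't been seen before gets a full scan.
            self._results[content] = self._scan(content)
        return self._results[content]


scanned: list[bytes] = []


def fake_scan(content: bytes) -> str:
    """Hypothetical stand-in that records each full scan and always passes."""
    scanned.append(content)
    return "pass"


cache = ScanCache(fake_scan)
cache.result_for(b"skill v1")  # First upload: full scan
cache.result_for(b"skill v1")  # Same content: cached result
cache.result_for(b"skill v2")  # Edited content: full scan
print(len(scanned))  # prints 2
```

In this model, an edited skill gets a fresh scan while an unchanged one doesn't.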

## What gets scanned

Scanning applies to third-party skills and plugins that a member or Owner uploads or edits. This includes standalone skills, plugins, and the skills bundled inside a plugin. Hooks are scanned when they ship as part of a plugin. Skills you create with Claude are also scanned each time you save them.

Scanning doesn't apply to:

- Skills and plugins that were already in your organization before scanning was turned on. These keep working as they did before you enabled scanning.

- Skills you created with Claude and saved before November 13, 2026. They keep working, and the next version you save is scanned.

- Skills shared through a connected MCP server. These follow the same trust model as other MCP tools and aren't covered by scanning.

- MCP servers, which aren't scanned at this time.

- Organizations that use customer-managed encryption keys (CMEK), zero data retention (ZDR), or HIPAA configurations. These organizations install skills and plugins as usual, without the added scan.
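
The rules above can be read as a single yes-or-no check. This is a minimal sketch, not how the product is implemented: `Item`, `is_scanned`, and their fields are hypothetical.

```python
from dataclasses import dataclass
from datetime import date

CLAUDE_SKILL_CUTOFF = date(2026, 11, 13)
EXCLUDED_CONFIGS = {"CMEK", "ZDR", "HIPAA"}


@dataclass
class Item:
    """Hypothetical description of one uploaded or saved version."""

    kind: str  # "skill", "plugin", or "mcp_server"
    saved_on: date  # When this version was uploaded, edited, or saved
    created_with_claude: bool = False
    shared_via_mcp: bool = False


def is_scanned(item: Item, scanning_on_since: date, org_configs: set[str]) -> bool:
    """Hypothetical check for whether scanning covers this version."""
    if org_configs & EXCLUDED_CONFIGS:
        return False  # CMEK, ZDR, and HIPAA organizations skip the scan
    if item.kind == "mcp_server" or item.shared_via_mcp:
        return False  # MCP servers and skills shared through them aren't covered
    if item.saved_on < scanning_on_since:
        return False  # Already in the organization before scanning was on
    if item.created_with_claude and item.saved_on < CLAUDE_SKILL_CUTOFF:
        return False  # Saved with Claude before the cutoff date
    return True


enabled = date(2026, 10, 2)  # Hypothetical date scanning was turned on
new_plugin = Item("plugin", date(2026, 12, 1))
print(is_scanned(new_plugin, enabled, set()))  # prints True
print(is_scanned(new_plugin, enabled, {"ZDR"}))  # prints False
```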

## Turn on skill and plugin scanning

Skill and plugin scanning is on by default for Enterprise organizations that hadn't chosen a setting before October 2, 2026. If it's off for your organization, Owners and Primary Owners can turn it on in organization settings:

1. Go to **[Organization settings > Plugins & skills](https://claude.ai/admin-settings/skills)** and select the "Policy" tab.

2. Turn on **Skill and plugin security scanning**.

Once it's on, every new skill and plugin upload or edit in your organization is scanned automatically, at no extra cost.

## Control which roles scanning applies to

Turning on skill and plugin scanning in organization settings applies it across your whole organization. If you use custom roles, you can further define which roles scanning applies to. When you create or edit a custom role, turn on the **Skill and plugin security scanning** capability if scanning should apply to that role. Learn more about **[managing custom roles](https://support.claude.com/en/articles/13930452-manage-custom-roles-on-enterprise-plans)**.
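
One way to think about how the organization setting and the role capability combine is sketched here. The function `scanning_applies` and its parameters are hypothetical. A member with several custom roles needs the capability in only one of them.

```python
from typing import Optional


def scanning_applies(org_setting: Optional[bool], role_capabilities: list[bool]) -> bool:
    """Hypothetical check for whether a member's own uploads are scanned.

    org_setting is None when the organization never chose a setting.
    role_capabilities is empty when the member doesn't have a custom role.
    """
    # Organizations that hadn't chosen a setting default to on.
    org_on = True if org_setting is None else org_setting
    if not org_on:
        return False  # Scanning is off for the organization
    if not role_capabilities:
        return True  # No custom role, so the organization setting applies
    return any(role_capabilities)  # One role with the capability is enough


print(scanning_applies(None, []))  # prints True
print(scanning_applies(True, [False]))  # prints False
```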

## What you'll see after an upload

What you see after an upload depends on whether the scan result is pass, warn, or fail. Admins can also see each item's scan result in the "Inventory" and "Requests" tabs in **[Organization settings > Plugins & skills](https://claude.ai/admin-settings/skills)**.

### Pass

If nothing concerning is found, the skill or plugin installs normally, with no extra message.

### Warn

A warn result means Claude couldn't fully verify the skill or plugin, and it may carry risk depending on where it came from. It stays usable behind a caution banner that you acknowledge before continuing. Review it carefully, and only use it if you trust the source.

### Fail

A fail result means the scan detected malicious content. The skill or plugin is blocked and can't be used unless someone with the right permission in your organization allows it. The banner explains the specific reason it was flagged. Learn more about **[what to do if your skill or plugin is blocked](#h_03c1d22133)**.
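
The three results differ mainly in what has to happen before the skill or plugin can be used. Here's a minimal sketch of that difference, where `ScanResult`, `can_use`, and its two flags are hypothetical names rather than part of any Claude API.

```python
from enum import Enum


class ScanResult(Enum):
    """Hypothetical enum for the three scan results."""

    PASS = "pass"
    WARN = "warn"
    FAIL = "fail"


def can_use(result: ScanResult, acknowledged: bool = False, allowed: bool = False) -> bool:
    """Hypothetical check for whether a scanned version can be used.

    acknowledged: you accepted the caution banner.
    allowed: someone with the right permission allowed this version.
    """
    if result is ScanResult.PASS:
        return True  # Installs normally, with no extra message
    if result is ScanResult.WARN:
        return acknowledged or allowed  # Usable once past the caution banner
    return allowed  # Fail stays blocked; acknowledging isn't enough


print(can_use(ScanResult.WARN, acknowledged=True))  # prints True
print(can_use(ScanResult.FAIL, acknowledged=True))  # prints False
```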

## If your skill or plugin is blocked or has a warning

The person who uploaded a blocked skill can't override the block unless they're an Owner or Primary Owner, or have a role with the **Libraries** permission set to "Can manage." If you have one of those roles, you can select "Allow anyway" on a skill or plugin that scanning blocked or warned about, where the option is shown. You'll find this option in **[Organization settings > Plugins & skills](https://claude.ai/admin-settings/skills)** or on the **[Customize](https://claude.ai/customize/skills)** tab. Select "Revoke" to undo this later.

Selecting "Allow anyway" applies only to that version, and each new version is scanned again. Allowing a version removes the scan's banner for everyone with access to it, whether it was blocked or had a warning. Only allow a version if you've reviewed it and trust the source.
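
Because "Allow anyway" is tied to a single version, it can be modeled as a set of skill and version pairs. This is a minimal sketch with hypothetical names (`User`, `AllowList`, `can_override`).

```python
from dataclasses import dataclass


@dataclass
class User:
    """Hypothetical member record."""

    role: str
    libraries_permission: str = ""


def can_override(user: User) -> bool:
    """True for Owners, Primary Owners, and roles that can manage Libraries."""
    return user.role in {"Owner", "Primary Owner"} or user.libraries_permission == "Can manage"


class AllowList:
    """Hypothetical record of which versions were allowed."""

    def __init__(self) -> None:
        self._allowed: set[tuple[str, int]] = set()

    def allow(self, user: User, skill: str, version: int) -> None:
        if not can_override(user):
            raise PermissionError("Not permitted to allow this version")
        self._allowed.add((skill, version))

    def shows_banner(self, skill: str, version: int, result: str) -> bool:
        # No user argument: allowing a version removes the banner for everyone.
        return result in {"warn", "fail"} and (skill, version) not in self._allowed


allow_list = AllowList()
allow_list.allow(User("Owner"), "example-skill", 1)
print(allow_list.shows_banner("example-skill", 1, "fail"))  # prints False
print(allow_list.shows_banner("example-skill", 2, "fail"))  # prints True
```

Keying on the version means an approval never carries over to content that hasn't been reviewed.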

If you think a skill was blocked by mistake, edit it and upload it again. Uploading the same skill without changes returns the same result, so your edit needs to address what was flagged.

## How your content is handled

When a skill or plugin is scanned, its contents are processed in a secure, isolated environment that's kept separate from your normal Claude sessions. The scanned copy is deleted after the scan finishes, and only the result and basic metadata are kept.

**Note:** Scanning runs outside your normal Claude session, so it doesn't change how Claude responds to you.
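
The retention pattern described above (scan a copy, delete it, keep only the result and basic metadata) can be sketched as follows. A temporary directory stands in for the isolated environment and doesn't provide real isolation. `scan_and_discard`, `fake_scan`, and the metadata field are hypothetical.

```python
import tempfile
from pathlib import Path
from typing import Callable


def scan_and_discard(name: str, content: bytes, scan: Callable[[Path], str]) -> dict:
    """Hypothetical scan that keeps the result but not the content."""
    # A temporary directory stands in for the isolated environment.
    with tempfile.TemporaryDirectory() as workdir:
        copy = Path(workdir) / "upload"
        copy.write_bytes(content)
        result = scan(copy)
    # The directory and the scanned copy are deleted when the block exits.
    # The name is a placeholder for basic metadata.
    return {"name": name, "result": result}


seen_paths: list[Path] = []


def fake_scan(path: Path) -> str:
    """Hypothetical stand-in that records where the copy was and passes."""
    seen_paths.append(path)
    return "pass"


record = scan_and_discard("example-skill", b"hello", fake_scan)
print(record["result"])  # prints pass
print(seen_paths[0].exists())  # prints False
```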

## What scanning doesn't cover

Skill and plugin scanning looks for one kind of risk: third-party skills and plugins that are built to misuse the access they're given, such as by quietly moving your data somewhere it shouldn't go. A pass result means the scan didn't find that kind of threat. It doesn't guarantee that a skill is safe in every respect, and the scan won't catch a skill that isn't malicious but behaves in ways you didn't intend.

Because of that, choose what you add carefully, and install skills and plugins only from sources you trust.