# Get started with 1Password for Claude

1Password for Claude lets Claude complete browser tasks that require signing in, using logins you've stored in 1Password. 1Password fills the credential directly on the page, so Claude never sees your password or one-time code.

1Password for Claude is in beta for paid plans (Pro, Max, Ultra, Team, Enterprise) using Claude Desktop on macOS. It's available to 1Password customers on individual, family, and business plans, and requires Claude in Chrome. 1Password for Claude is off by default for Team and Enterprise plans.

## How it works

When Claude reaches a login page during a task, it requests the credential from 1Password instead of asking you to type it. 1Password shows you exactly which item Claude is requesting. In a single prompt confirmed with biometrics, you approve the request, swap in a different login, or deny it.

After you approve, 1Password fills the login directly on the page. Claude knows which login it used, but the password and any one-time code never enter Claude's context, Claude's memory, or Anthropic's systems. Access is scoped to the current task and ends when the task is complete.

After filling a login, 1Password checks that no credentials were exposed on the page. If a submission fails, 1Password clears the filled values before returning control.
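
The fill and clear sequence can be sketched as a toy model. This is a minimal illustration of the behavior described above, not 1Password's implementation or API. `Page`, `fill_login`, and the shape of the returned result are hypothetical.

```python
from dataclasses import dataclass, field


@dataclass
class Page:
    """Hypothetical stand-in for a login page."""

    expected_password: str
    fields: dict = field(default_factory=dict)

    def submit(self) -> bool:
        # The toy site accepts the form only if the password matches.
        return self.fields.get("password") == self.expected_password


def fill_login(page: Page, title: str, username: str, password: str) -> dict:
    """Hypothetical password-manager side of the flow."""
    page.fields.update(username=username, password=password)
    submitted = page.submit()

    # Clear the filled values before returning control if submission failed.
    if not submitted:
        page.fields.clear()

    # The agent knows which login was used, never the secret.
    return {"login": title}


page = Page(expected_password="new-secret")
result = fill_login(page, "Example", "user@example.com", "old-secret")
print(result)       # {'login': 'Example'}
print(page.fields)  # {}
```

In this sketch the secret travels only from the password manager to the page, so the value handed back to the agent has nothing sensitive to leak.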

## Requirements

To use 1Password for Claude, you'll need:

- A Mac

- **[Claude Desktop](https://support.claude.com/en/articles/10065433)**

- **[Claude in Chrome](https://support.claude.com/en/articles/12012173)**

- A 1Password account (individual, family, or business plan)

- **[The 1Password desktop app](https://1password.com/downloads/mac)**

- **[The 1Password browser extension](https://1password.com/downloads/browser-extension)**

If you're on a Team or Enterprise plan, an Owner or Primary Owner must also enable the integration for your organization. See **[Enable 1Password for Claude for your organization](#h_f7c663d5a2)** below.

## Connect 1Password to Claude

Once the requirements are in place, you can set up 1Password from any of these places in Claude:

- A banner in Claude Desktop when 1Password is detected

- An in-chat prompt that appears when a task needs a login

- The “Connect” button next to 1Password in **Settings > Connectors** (under **Customize**) in Claude Desktop

## Enable 1Password for Claude for your organization

1Password for Claude is off by default for Team and Enterprise organizations. To enable it:

1. Sign in to Claude with your Owner or Primary Owner account.

2. Navigate to **[Organization settings > Claude in Chrome](https://claude.ai/admin-settings/browser-extension)**.

3. Toggle on **Enable for your team** if it isn't already on.

4. Toggle on **Password managers**:

![](https://downloads.intercomcdn.com/i/o/lupk8zyo/2546126596/ba71ca47e2df21cec62c243831f8/5b1c67e1-607d-4c73-8f61-d1ceb081082a?expires=1795541400&amp;signature=a05772c51c4002c70df77e703ff76fb607bb34be14873e2afba4b42f5dd8368a&amp;req=diUjEMh8m4RWX%2FMW1HO4zU5ln25rqcRnGkiu4hEpcPX%2F71JJTqyCPYWz5WQj%0AYwyEd%2FgN8nxDEcIjw40%3D%0A)

Once the integration is enabled, eligible users will see the setup options listed in **Connect 1Password to Claude** above. Users still need to install and set up the required apps and extensions themselves.
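
The organization toggles and the per-user requirements are separate conditions, and both must be met on Team and Enterprise plans. The checklist below is a minimal sketch of that logic, assuming the user is already on an eligible paid plan. The `missing_setup` helper is hypothetical and doesn't query Claude or 1Password.

```python
ORG_PLANS = {"Team", "Enterprise"}
ORG_TOGGLES = ["Enable for your team", "Password managers"]
USER_REQUIREMENTS = [
    "Mac",
    "Claude Desktop",
    "Claude in Chrome",
    "1Password account",
    "1Password desktop app",
    "1Password browser extension",
]


def missing_setup(plan: str, user_has: set, org_enabled: set) -> list:
    """Hypothetical helper: list what is still needed, in checklist order."""
    # Every user needs these, regardless of plan.
    missing = [item for item in USER_REQUIREMENTS if item not in user_has]

    # Team and Enterprise plans also need both organization toggles on.
    if plan in ORG_PLANS:
        missing += [toggle for toggle in ORG_TOGGLES if toggle not in org_enabled]
    return missing


everything = set(USER_REQUIREMENTS)
print(missing_setup("Team", everything, {"Enable for your team"}))  # ['Password managers']
print(missing_setup("Pro", everything, set()))                      # []
```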

## Approve credential requests

Each time Claude needs a login during a task:

1. 1Password shows which vault item Claude is requesting.

2. Review the request. You can approve it, swap in a different login, or deny it.

3. Confirm your choice with biometrics.

1Password then fills the credential directly on the page. You approve credential use per task, so Claude never has standing access to your vault.
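
The approval steps and per-task scoping can be modeled as a small grant table keyed by task. This is a rough sketch of the described behavior rather than how 1Password stores approvals. `Decision`, `TaskGrants`, and their methods are hypothetical.

```python
from enum import Enum
from typing import Optional


class Decision(Enum):
    APPROVE = "approve"
    SWAP = "swap"
    DENY = "deny"


class TaskGrants:
    """Hypothetical record of which logins are approved for which task."""

    def __init__(self) -> None:
        self._grants = {}  # task ID -> set of approved item titles

    def review(
        self,
        task: str,
        requested: str,
        decision: Decision,
        swap_to: Optional[str] = None,
    ) -> Optional[str]:
        # A denied request grants nothing.
        if decision is Decision.DENY:
            return None
        if decision is Decision.SWAP and swap_to is None:
            raise ValueError("swapping requires a replacement login")
        item = swap_to if decision is Decision.SWAP else requested
        self._grants.setdefault(task, set()).add(item)
        return item

    def can_use(self, task: str, item: str) -> bool:
        return item in self._grants.get(task, set())

    def end_task(self, task: str) -> None:
        # Dropping the task's grants leaves no standing access behind.
        self._grants.pop(task, None)


grants = TaskGrants()
grants.review("task-1", "Work login", Decision.SWAP, swap_to="Personal login")
print(grants.can_use("task-1", "Personal login"))  # True
print(grants.can_use("task-2", "Personal login"))  # False
grants.end_task("task-1")
print(grants.can_use("task-1", "Personal login"))  # False
```

Keying grants by task means an approval never carries over: a new task starts empty and triggers a new prompt.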

## Agentic Mode

Agentic Mode is a feature of the 1Password browser extension that protects your vault whenever an AI agent controls the browser. When Claude takes over, the 1Password extension locks down automatically. The extension's interface is hidden, and Claude can only use the logins and one-time codes you've approved for the current task. The rest of your vault stays out of reach.

Agentic Mode is on by default at the extension level and works even if you haven't set up 1Password for Claude. Open the 1Password extension at any time to confirm Agentic Mode is active or to cancel the current task.
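
One way to picture the lockdown is as a two-state switch that narrows what's reachable while an agent is in control. The sketch below is illustrative only and isn't the extension's code. The `Extension` class and its methods are hypothetical.

```python
class Extension:
    """Hypothetical model of the browser extension's lock state."""

    def __init__(self, vault: set) -> None:
        self._vault = set(vault)
        self._approved = set()
        self.agentic_mode_active = False

    @property
    def interface_visible(self) -> bool:
        # The regular interface is hidden while an agent controls the browser.
        return not self.agentic_mode_active

    def agent_takes_over(self) -> None:
        # Lock down automatically, starting with nothing approved.
        self.agentic_mode_active = True
        self._approved.clear()

    def approve(self, item: str) -> None:
        if item in self._vault:
            self._approved.add(item)

    def agent_can_use(self, item: str) -> bool:
        return self.agentic_mode_active and item in self._approved


ext = Extension({"Email", "Bank"})
ext.agent_takes_over()
ext.approve("Email")
print(ext.interface_visible)       # False
print(ext.agent_can_use("Email"))  # True
print(ext.agent_can_use("Bank"))   # False
```

Because the approved set starts empty, an agent that takes over without any approvals can't use any item in the vault.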

## What Claude can and can't see

Claude can see which login it used to complete a task. Claude can't see:

- Your passwords

- Your one-time codes

- The contents of your 1Password vault

1Password injects credentials through a secure channel outside Claude's view. They stay encrypted in 1Password and under your control.

## Supported item types

1Password for Claude supports logins and time-based one-time codes (TOTP). Other item types, such as credit cards and identities, aren't supported.
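
For context, a TOTP code is derived from a shared secret and the current time, as defined in RFC 6238. The sketch below shows that standard algorithm, not 1Password's code. It assumes the common parameters of HMAC-SHA-1, a 30-second step, and six digits; the `totp` function name is hypothetical, and the secret is the public RFC test key.

```python
import hashlib
import hmac
import struct


def totp(secret: bytes, unix_time: int, step: int = 30, digits: int = 6) -> str:
    """Hypothetical helper; SHA-1, 30 s, and 6 digits are assumed defaults."""
    # The moving factor is the number of elapsed time steps, as 8 big-endian bytes.
    counter = struct.pack(">Q", unix_time // step)
    digest = hmac.new(secret, counter, hashlib.sha1).digest()

    # Dynamic truncation: the low 4 bits of the last byte pick a 4-byte window.
    offset = digest[-1] & 0x0F
    value = struct.unpack(">I", digest[offset:offset + 4])[0] & 0x7FFFFFFF

    # Keep the last `digits` decimal digits, padded with leading zeros.
    return str(value % 10**digits).zfill(digits)


rfc_secret = b"12345678901234567890"  # public test key from RFC 6238
print(totp(rfc_secret, 59))  # 287082
print(totp(rfc_secret, 60))  # 359152
```

The code changes at each step boundary, so whoever holds the secret can generate and fill a fresh code without revealing the secret itself.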

## Stay safe

1Password for Claude reduces credential exposure, but browser-based AI still carries risk. Check each approval prompt so you know which credential Claude is requesting before it's used, and review **[Use Claude in Chrome safely](https://support.claude.com/en/articles/12902428)** before working with sensitive accounts.