Inference hooks overview

Inference hooks let your compliance team inspect and enforce policy on every prompt, tool call response, and uploaded file's text before it reaches Claude.

Inference hooks are generally available on Enterprise plans and cover Claude, Claude Code, Cowork, and all other Claude Enterprise products. Owners and Primary Owners can turn them on and manage them. Hooks also run in Claude Duet. Test your policy there before you rely on it to block requests.

When you turn on inference hooks, Claude sends every prompt to a server you host before it starts generating a response. With the "Validate tool calls" setting on, it also sends tool calls to that server before they run. Your server checks what it receives against your policy, then answers allow or deny. Claude waits for that answer before it continues.

If your server can't be reached, returns an error, or doesn't answer in time, your "Failure handling" setting decides what happens. By default, the request goes ahead without a check. To block it instead, set "Mode" to "Block the request" under "Failure handling."
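Here's a minimal sketch of that decision logic, showing how the server's answer and the "Failure handling" setting combine. It models the behavior described above and isn't Claude's actual code. Every name in it (`request_proceeds`, `ask_server`, `HookServerError`, `block_on_failure`) is hypothetical.

```python
from enum import Enum


class Verdict(Enum):
    ALLOW = "allow"
    DENY = "deny"


class HookServerError(Exception):
    """Hypothetical: stands in for your server returning an error."""


def request_proceeds(ask_server, prompt, block_on_failure=False):
    """Hypothetical model: return True if the request goes ahead.

    block_on_failure=True stands in for "Mode" set to "Block the request".
    """
    try:
        # Wait for the server's answer before continuing.
        verdict = ask_server(prompt)
    except (ConnectionError, HookServerError, TimeoutError):
        # Unreachable, error, or timeout: failure handling decides.
        return not block_on_failure
    return verdict is Verdict.ALLOW


def slow_server(prompt):
    """Hypothetical server that never answers in time."""
    raise TimeoutError


print(request_proceeds(lambda p: Verdict.DENY, "hi"))              # False
print(request_proceeds(slow_server, "hi"))                         # True
print(request_proceeds(slow_server, "hi", block_on_failure=True))  # False
```

The last two lines show the trade-off. The default keeps people working during an outage but lets requests through unchecked, while blocking means an outage on your server stops requests.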

Because this check happens inside Claude’s infrastructure rather than on someone's device, it doesn't rely on anything installed on employees' devices. One setup covers your whole organization: Claude, Claude Code, Cowork, and more, including tool calls made through skills, plugins, and connected tools.

Common uses include preventing data loss, archiving transcripts in real time, and enforcing your organization’s own policies.
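As a rough sketch, the policy step on your server could combine all three uses: match a sensitive-data pattern, apply an in-house rule, and record each request. The `handle_hook` function and both rules are for illustration. The sketch leaves out HTTP handling, the request and response format, and signature verification.

```python
import re

# Hypothetical data loss rule: text shaped like a US Social Security number.
SSN_LIKE = re.compile(r"\b\d{3}-\d{2}-\d{4}\b")

# Hypothetical in-house rule: lowercase terms that shouldn't be sent.
RESTRICTED_TERMS = ("internal-only",)


def handle_hook(text: str, archive: list) -> str:
    """Hypothetical handler: check one request's text, archive it, and answer."""
    denied = bool(SSN_LIKE.search(text)) or any(
        term in text.lower() for term in RESTRICTED_TERMS
    )
    decision = "deny" if denied else "allow"

    # An in-memory list stands in for durable archive storage.
    archive.append({"text": text, "decision": decision})
    return decision


log = []
print(handle_hook("My number is 123-45-6789", log))
# deny
```

If a handler like this fails on unexpected input and your server returns an error, your "Failure handling" setting applies, so it's worth testing malformed requests as well as policy matches.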

Check files when they're uploaded

On Enterprise plans, your server can also check files that users upload to Claude before the files are stored. File checks are off by default.

For setup steps and limits, see the File checks docs.

Technical documentation

For the full technical documentation, including configuring and monitoring the hook, implementing an endpoint, verifying request signatures, and the API reference, see Inference hooks.
