How Claude marks AI-generated content

Anthropic has signed the EU AI Act’s Article 50(2) Code of Practice on Transparency of AI-Generated Content as a provider of both generative AI models and generative AI systems. This article describes how we’re putting those commitments into practice, how marking works, and what its limitations are. We’ll update this article and publish more detailed technical guidance as it becomes available.

Anthropic’s commitments under the EU AI Act’s Code of Practice on Transparency of AI-Generated Content

What our marking commitments mean for Claude:

  • New models will mark AI-generated content from day one. Claude models launched in the EU on or after August 2, 2026 will support machine-readable marking at launch. Generated text will carry embedded watermarks, and generated files will include Content Credentials (C2PA) where supported.

  • Marking works everywhere you use Claude. Marks will apply to output from supported Claude models across Claude Platform (API), Claude, Claude Code, Claude Cowork, and Claude Tag, and wherever Claude is offered, worldwide. Some platforms or features may not support certain marking types.

  • Existing models are in progress. The law includes a transition period for AI systems launched before August 2, 2026, and we’re working to add marking support for earlier Claude models. See Which Claude models support watermarking below.

  • Watermark detection is in private preview. Consistent with our commitments under the EU Code of Practice, it’s currently available to eligible organizations (such as regulators, law enforcement, media, fact-checkers, independent researchers, educational organizations, and EU civil society groups). It’s also available to select enterprises that need to check marks on their own Claude outputs to meet their obligations under the Act. We plan to expand access to the detection API over time. To register interest, use the Claude Watermark Detector Access Request Form.

More details about our marking plans are below.


Machine-readable marks in Claude-generated content

As AI-generated content becomes commonplace, greater transparency and signals about where content comes from can give people useful context about the information they consume. To support transparency and comply with our legal obligations, Anthropic is working to include machine-readable marks in content that Claude generates.

What’s covered

  • Models. Claude models launched on or after August 2, 2026 support marking at launch, and we’re working to add marking support to other Claude models released before that date. See Which Claude models support watermarking below for the current list.

  • Products. Claude’s marks cover output from supported models everywhere you use Claude, including Claude Platform (API), Claude, Claude Code, Claude Cowork, and Claude Tag. Embedded watermarks will apply to all text generated by supported models. Content Credentials (C2PA) will apply where Claude supports processing files.

  • Cloud partners. When supported Claude models are accessed through AWS, Google Cloud, or Microsoft Foundry, their text output will carry watermarks. Content Credentials (C2PA) are added when Claude creates a file, so they apply only where a platform offers Claude’s file generation features: in the Claude apps and the Claude Platform (API), including Claude Platform on AWS and Claude in Microsoft Foundry.

  • Regions. Marking will apply to output from supported models wherever Claude is offered, worldwide.
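
The coverage rules above can be summarized as a small lookup. This is a minimal sketch, not an Anthropic API: Surface, available_marks, and the mark labels are hypothetical names, and OTHER_CLOUD is an assumed stand-in for cloud partner access that doesn’t offer Claude’s file generation features.

```python
from enum import Enum


class Surface(Enum):
    """Hypothetical labels for the places Claude can be accessed."""
    CLAUDE_APPS = "Claude apps"
    CLAUDE_PLATFORM = "Claude Platform (API)"
    PLATFORM_ON_AWS = "Claude Platform on AWS"
    MICROSOFT_FOUNDRY = "Claude in Microsoft Foundry"
    # Assumption: cloud access without Claude's file generation features.
    OTHER_CLOUD = "other cloud partner access"


# Surfaces the article lists as offering file generation.
FILE_GENERATION_SURFACES = frozenset({
    Surface.CLAUDE_APPS,
    Surface.CLAUDE_PLATFORM,
    Surface.PLATFORM_ON_AWS,
    Surface.MICROSOFT_FOUNDRY,
})


def available_marks(model_supported: bool, surface: Surface) -> set:
    """Return the mark types you might expect (hypothetical helper)."""
    if not model_supported:
        return set()
    marks = {"text_watermark"}  # applies to text from any supported model
    if surface in FILE_GENERATION_SURFACES:
        marks.add("c2pa")  # only where Claude can create files
    return marks


print(sorted(available_marks(True, Surface.OTHER_CLOUD)))  # ['text_watermark']
```

Region isn’t an input here because marking applies worldwide. The sketch also ignores per-model exceptions, which are listed in the model table.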

Which Claude models support watermarking

| Model | Text watermarks in Claude output (first-party surfaces) | Text watermarks in cloud partner output (AWS, Google Cloud, Microsoft Foundry) | Content Credentials (C2PA) in files |
| --- | --- | --- | --- |
| Claude Fable 5.2 | ✅ | ✅ | ✅ |
| Claude Fable 5.1 | ✅ | ✅ | ✅ |
| Claude Fable 5 | ✅ | ✅ | ✅ |
| Claude Mythos 5.2 | ✅ | ✅ | ✅ |
| Claude Mythos 5.1 | ✅ | ✅ | ✅ |
| Claude Mythos 5 | ✅ | ✅ | ✅ |
| Claude Opus 5.5 | ✅ | ✅ | ✅ |
| Claude Opus 5 | ✅ | ✅ | ✅ |
| Claude Opus 4.8 | ✅ | ✅ | ✅ |
| Claude Opus 4.7 | ✅ | ✅ | ✅ |
| Claude Opus 4.6 | ✅† | ✅† | ✅ |
| Claude Opus 4.5 | ✅† | ✅† | ✅ |
| Claude Opus 3 | ✅† | | ✅ (first-party surfaces only) |
| Claude Sonnet 5.5 | ✅ | ✅ | ✅ |
| Claude Sonnet 5 | ✅ | ✅ | ✅ |
| Claude Sonnet 4.6 | ✅† | ✅† | ✅ |
| Claude Sonnet 4.5 | ✅† | ✅† | ✅ |
| Claude Haiku 5.5 | ✅ | ✅ | ✅ |
| Claude Haiku 4.5 | ✅† | ✅† | ✅ |

† For Opus 4.6, Opus 4.5, Opus 3, Sonnet 4.6, Sonnet 4.5, and Haiku 4.5, outputs may not reliably carry the text watermark when temperature, top_p, or top_k is set to a non-default value.
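
If you call one of the † models programmatically, a pre-flight check can flag requests whose output may not reliably carry the watermark. This is a minimal sketch: watermark_risks is a hypothetical helper, the model names are the display names from the footnote rather than API model IDs, and it assumes any explicitly set sampling parameter might be non-default, since the default values aren’t listed in this article.

```python
# Display names from the footnote (assumption: not real API model IDs).
SAMPLING_SENSITIVE_MODELS = frozenset({
    "Opus 4.6", "Opus 4.5", "Opus 3", "Sonnet 4.6", "Sonnet 4.5", "Haiku 4.5",
})
SAMPLING_PARAMS = ("temperature", "top_p", "top_k")


def watermark_risks(model: str, request_params: dict) -> list:
    """List sampling parameters that may weaken the watermark (hypothetical helper)."""
    if model not in SAMPLING_SENSITIVE_MODELS:
        return []
    # Conservative assumption: any explicitly set value counts as non-default.
    return [name for name in SAMPLING_PARAMS if name in request_params]


print(watermark_risks("Sonnet 4.5", {"temperature": 0.2}))  # ['temperature']
print(watermark_risks("Sonnet 5", {"max_tokens": 1024}))  # []
```

Leaving these parameters unset is the simplest way to keep them at their defaults.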

Consistent with our commitments under the Code, Anthropic is adding watermarks to outputs from models released before August 2, 2026.

How Claude marks content

Claude uses two complementary techniques to mark content it generates or processes: (1) watermarks embedded in text, and (2) Content Credentials (C2PA) attached to files.

1. Embedded watermarks in text

When a supported Claude model generates text, it weaves an imperceptible watermark directly into the text itself. You won’t see it, and it doesn’t change the meaning, quality, or readability of Claude’s response.

Because the watermark is part of the text, it will travel with the text when it’s copied and pasted elsewhere, and may persist through some editing. Watermarking will be applied at the model level, which means it will be present no matter which Claude product or surface the text comes from.
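
To see how a mark can live in the words themselves, here is a toy "green list" statistical watermark, a generic technique used purely for illustration. This article doesn’t describe the method Claude uses, so don’t read this as Claude’s implementation. The key, the vocabulary, the four random candidates standing in for a model’s likely next words, and all function names are assumptions.

```python
import hashlib
import hmac
import math
import random

KEY = b"hypothetical-secret-key"  # assumption: held by generator and detector
VOCAB = [f"w{i}" for i in range(500)]  # assumption: toy vocabulary


def is_green(prev: str, word: str) -> bool:
    """A keyed hash labels about half of all word pairs as green."""
    digest = hmac.new(KEY, f"{prev}|{word}".encode(), hashlib.sha256).digest()
    return digest[0] % 2 == 0


def generate(length: int, rng: random.Random, watermark: bool) -> str:
    """Toy generator; random candidates stand in for a model's likely words."""
    words = [rng.choice(VOCAB)]
    while len(words) < length:
        candidates = rng.sample(VOCAB, 4)
        choice = candidates[0]
        if watermark:
            # Prefer a green candidate; keep the first one if none is green.
            choice = next((c for c in candidates if is_green(words[-1], c)), choice)
        words.append(choice)
    return " ".join(words)


def z_score(text: str) -> float:
    """Standard deviations above the 50% green rate expected by chance."""
    words = text.split()
    pairs = list(zip(words, words[1:]))
    if not pairs:
        return 0.0
    green = sum(is_green(prev, word) for prev, word in pairs)
    return (green - 0.5 * len(pairs)) / math.sqrt(0.25 * len(pairs))


marked = generate(200, random.Random(0), watermark=True)
plain = generate(200, random.Random(0), watermark=False)
excerpt = " ".join(marked.split()[50:150])  # simulates copying part of the text
print(z_score(marked), z_score(excerpt), z_score(plain))
```

The detector needs only the words and the key, with no metadata, which is why a mark of this kind survives copy and paste.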

2. Content Credentials (C2PA)

When Claude generates a supported file type, such as a PNG or JPEG, it will attach signed provenance metadata. This metadata is called a Content Credential and follows the Coalition for Content Provenance and Authenticity (C2PA) open standard, which is used across the industry to record information about content provenance. If a Claude-issued Content Credential is present, it signals that the file was processed by Claude.
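
The core idea of signed provenance metadata is to bind a claim to a file’s contents and then sign that claim. The sketch below shows only that idea and is not the C2PA format: it swaps in a shared-key HMAC where C2PA uses certificate-based public-key signatures, and it keeps the manifest in a dictionary instead of embedding it in the file. The key, field names, and function names are hypothetical.

```python
import hashlib
import hmac
import json

# Assumption: a shared HMAC key stands in for C2PA's certificate-based signing.
SIGNING_KEY = b"hypothetical-signing-key"


def _sign(claim: dict) -> str:
    """Sign a deterministic JSON encoding of the claim."""
    payload = json.dumps(claim, sort_keys=True).encode()
    return hmac.new(SIGNING_KEY, payload, hashlib.sha256).hexdigest()


def make_manifest(file_bytes: bytes, generator: str) -> dict:
    """Bind a provenance claim to the file's hash (hypothetical fields)."""
    claim = {"generator": generator, "sha256": hashlib.sha256(file_bytes).hexdigest()}
    return {"claim": claim, "signature": _sign(claim)}


def verify(file_bytes: bytes, manifest: dict) -> bool:
    """True only if the claim is untampered and still matches these bytes."""
    claim = manifest["claim"]
    signature_ok = hmac.compare_digest(manifest["signature"], _sign(claim))
    hash_ok = claim["sha256"] == hashlib.sha256(file_bytes).hexdigest()
    return signature_ok and hash_ok


image = b"placeholder image bytes"
manifest = make_manifest(image, generator="example-generator")
print(verify(image, manifest))  # True
print(verify(image + b"edited", manifest))  # False
```

Because the metadata accompanies the content rather than being part of it, removing the metadata leaves nothing to verify.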

Detect Claude’s marks

Detection checks whether a piece of text or a file carries a supported Claude mark. If a supported mark is found, it indicates that the content may have been generated or processed by Claude.
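
If you surface detection results to your own users, the wording should match what a result can actually show. This is a minimal sketch that assumes a detector returns a simple yes or no; DetectionResult and describe are hypothetical names, not the schema of the detection API.

```python
from dataclasses import dataclass


@dataclass(frozen=True)
class DetectionResult:
    """Hypothetical result shape; the real API response may differ."""
    content_kind: str  # for example "text" or "file"
    mark_found: bool


def describe(result: DetectionResult) -> str:
    """Turn a result into a label that doesn't overstate the finding."""
    if result.mark_found:
        # A mark is a signal of involvement, not proof of authorship.
        return f"This {result.content_kind} may have been generated or processed by Claude."
    # A missing mark is inconclusive, so avoid labeling the content human-made.
    return f"No Claude mark was found in this {result.content_kind}; its origin is unknown."


print(describe(DetectionResult("text", mark_found=True)))
```

Neither branch gives a definitive verdict, for the reasons covered under Limitations.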

To check whether a file contains a Claude-issued Content Credential, use the free Claude Content Checker. To learn more about how Claude marks files and how to verify Claude-issued Content Credentials, see Content Credentials on generated files.

Watermark detection is currently in private preview. It is available to eligible organizations as required under EU law (such as regulators, law enforcement, media, fact-checkers, independent researchers, educational organizations, and EU civil society groups), and to select enterprises that need to verify watermarking for their own compliance with the Act. We plan to expand access to the detection API over time. To register interest, use the Claude Watermark Detector Access Request Form.

Limitations

Machine-readable marks provide important signals about content, but it’s worth understanding their limitations across all content types.

  • A detected mark is a signal, but it is not conclusive. Detecting a Claude mark tells you that the content may have been processed by Claude. It does not, on its own, confirm the full provenance of the content. For example:

    • Claude may not be the original author. People often use Claude to proofread, translate, summarize, or convert files. The output can carry a Claude mark even if the underlying ideas, text, or data came from another source.

    • The content may have changed after Claude processed it. Marked content can be modified, excerpted, or combined with other material.

  • Lack of a detected mark doesn’t mean the content wasn’t AI-generated or processed. Content generated by Claude may not carry a detectable mark if, for example:

    • It was generated by a model before marking was supported for that model;

    • The text has been heavily edited, paraphrased, translated, or mixed into other writing;

    • The passage is very short, leaving too little text for a reliable signal;

    • A file’s metadata was stripped through format conversion, re-saving, screenshots, or other means;

    • It was produced through a platform, feature, or file type where a particular marking type wasn’t supported;

    • It was generated by certain models (see the table Which Claude models support watermarking above) with a non-default temperature, top_p, or top_k.
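
A rough calculation suggests why short or heavily edited passages are hard to detect. It assumes a generic statistical watermark, not necessarily the method Claude uses, and every symbol and number is an illustrative assumption: n is the number of words scored, G is how many of them match a hidden pattern, γ is the match rate expected by chance, p is the match rate in marked text, and f is the fraction of words that still carry the mark after editing.

```latex
% Assumed generic scheme: score = standard deviations above chance
z = \frac{G - \gamma n}{\sqrt{n\,\gamma(1-\gamma)}},
\qquad
\mathbb{E}[G] = n\,\bigl(f p + (1-f)\gamma\bigr)

% Substituting E[G] into z:
\mathbb{E}[z] = \frac{f\,(p-\gamma)\sqrt{n}}{\sqrt{\gamma(1-\gamma)}}

% Illustrative values: gamma = 0.5, p = 0.7
n = 400,\ f = 1:    \quad \mathbb{E}[z] = 8
n = 25,\ f = 1:     \quad \mathbb{E}[z] = 2
n = 400,\ f = 0.25: \quad \mathbb{E}[z] = 2
```

Under these assumptions, the signal grows only with the square root of the length and shrinks in proportion to how much of the text was rewritten, so a very short passage and a long but mostly rewritten one can look equally weak.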

If you build with Claude

If you deploy Claude in your own product, you should independently assess what Article 50 requires of your products and services. Consistent with our commitments under the EU Code, our goal is to support you in meeting your own transparency obligations, and we'll share technical guidance on our marking and detection approach as it becomes available.
