# Set up Claude for Teachers for your school or district

**[Claude for Teachers](https://claude.com/solutions/teachers)** is free for verified US K-12 educators through July 30, 2028, whether you sign up as an individual teacher or your school or district sets up an organization for everyone.

This guide explains how an authorized administrator sets up a free Claude Enterprise organization for their teachers and what comes with it. It's written for district technology leaders and school IT staff.

## What you get

At no cost, your school staff get the full Enterprise product (Claude on web, desktop, and mobile, plus Claude Code, Cowork, and Claude Design), the K-12 teaching plugin, and the Learning Commons connector (state standards, underlying learning components and progressions, and high-quality curricula). They also get the same usage allowance as an individual Claude for Teachers account. Admins choose which features, models, and connectors are enabled.

Your organization gets one set of **[K-12 terms and a data processing agreement](https://support.claude.com/en/articles/15926041-claude-for-teachers-your-data-and-our-terms)** accepted once for everyone, standard Enterprise admin controls (verified domains, SSO, automatic account creation, roles, usage, and the Compliance API), and a way to bring existing teacher accounts on your domain into the organization.

**Note:** Claude for Teachers is for educators, not students. Student accounts aren't part of this offering.

## Who can apply

US K-12 schools and districts qualify. The person applying must be authorized to set up technology for the school or district, and must apply with a school or district email address.

**Important:** Only one application can be open per email domain at a time, so coordinate within your district to make sure the right person applies. This should be an administrator who can accept the K-12 terms on behalf of all district staff. If you have any issues with your application, **[contact Support](https://support.claude.com/en/articles/9015913-how-to-get-support)**.

## Set up your organization

You'll need your school or district email, a document showing your role (such as an employee ID), access to your domain's DNS records, and access to your identity provider.

1. **Apply and accept the K-12 terms.** Go to **[claude.ai/k12districts](https://claude.ai/k12districts)**, confirm you're authorized, and accept the **[US K-12 Terms of Service](https://www.anthropic.com/legal/k12-terms)**, **[US K-12 Public Sector Addendum](https://anthropic.com/legal/k12-addendum)**, and **[US K-12 Data Processing Agreement](https://www.anthropic.com/legal/k12-dpa)**.

2. **Verify your school or district.** Our partner Goodstack confirms your affiliation. Once you're approved, you'll get an email with a link to your new organization.

3. **Verify your email domain.** Add your district's email domain, publish the DNS TXT record shown on the page, and click "Verify." Seats open and the free Claude for Teachers plan applies automatically.

4. **Set up SSO and automatic account creation.** Connect your identity provider, then turn on "Require SSO" and either just-in-time (JIT) or SCIM provisioning. Also turn on "Restrict organization creation" so district emails can't create personal Claude accounts. Once automatic account creation is on, email invitations are disabled. See **[Set up JIT or SCIM provisioning](https://support.claude.com/en/articles/13133195-set-up-jit-or-scim-provisioning)**.

5. **Bring your teachers in.** Before you start the migration, make sure you have enough seats for everyone you expect to migrate. Your organization starts with a limit of 500 seats. To ask for more, go to **[Organization settings > Members](https://claude.ai/admin-settings/members)** and click "Request more seats."

   Click "Migrate accounts" using your domains to start a 30-day window. The owner of every existing Claude account on your domain, including individual Claude for Teachers accounts, is notified and can choose to bring what they can, start fresh, or do nothing. Not everything can move. If the owner does nothing, the account closes at the deadline and is deleted, along with its data, per our **[data retention practices](https://privacy.claude.com/en/articles/10023548-how-long-do-you-store-my-data)**.

   Ask teachers to export and download their data from **[Organization settings > Data and privacy](https://claude.ai/admin-settings/data-privacy-controls)** before the deadline. If they can't export, they should **[contact Support](https://support.claude.com/en/articles/9015913-how-to-get-support#h_d6fc679aa4)** before the deadline. Teachers who join later sign in with SSO and land in your organization directly.

   For more information, see **[Claim and migrate accounts on your domain](https://support.claude.com/en/articles/14625619-claim-and-migrate-accounts-on-your-domain)**. Teachers can read **[Respond to an Enterprise domain claim on your Claude account](https://support.claude.com/en/articles/14625626-respond-to-an-enterprise-domain-claim-on-your-claude-account)**.
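
For step 3, it can help to confirm that your TXT record is visible in DNS before you verify the domain. Here is a minimal sketch, assuming the `dig` command-line tool is installed. The helper names and the sample record value are hypothetical, so use the record name and value shown on your verification page.

```python
import shlex
import subprocess


def parse_txt_records(dig_output: str) -> list[str]:
    """Hypothetical helper: turn `dig +short TXT` output into one string per record."""
    records = []
    for line in dig_output.splitlines():
        line = line.strip()
        # TXT data is printed in quotes; this skips other lines, such as CNAME targets.
        if line.startswith('"'):
            # One record can be printed as several quoted chunks, so join them.
            records.append("".join(shlex.split(line)))
    return records


def txt_record_published(name: str, expected: str) -> bool:
    """Hypothetical helper: return True if `expected` is a TXT record on `name`."""
    # Assumption: `dig` is installed and on the PATH.
    result = subprocess.run(
        ["dig", "+short", "TXT", name],
        capture_output=True,
        text=True,
        check=True,
        timeout=30,
    )
    return expected in parse_txt_records(result.stdout)


# Offline example with made-up output; the second value is a placeholder.
sample = '"v=spf1 -all"\n"example-verification=" "abc123"\n'
print(parse_txt_records(sample))  # ['v=spf1 -all', 'example-verification=abc123']
```

To run a live check, call `txt_record_published` with your own record name and value. DNS resolvers cache answers, so a new record may take some time to appear.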
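
For step 5, you can estimate your seat needs and deadline before you start the migration. This minimal sketch uses the 500-seat starting limit and the 30-day window, and it assumes one seat per unique address on your domains and a window counted in calendar days. The helper names, addresses, and start date are hypothetical.

```python
from datetime import date, timedelta

STARTING_SEAT_LIMIT = 500  # starting limit for a new organization
MIGRATION_WINDOW_DAYS = 30  # length of the migration window


def extra_seats_needed(emails, domains, seat_limit=STARTING_SEAT_LIMIT):
    """Hypothetical helper: seats to request beyond the current limit."""
    wanted = {domain.lower() for domain in domains}
    accounts = set()  # a set drops duplicate addresses
    for email in emails:
        address = email.strip().lower()
        local, _, domain = address.rpartition("@")
        # Assumption: each unique address on a listed domain needs one seat.
        if local and domain in wanted:
            accounts.add(address)
    return max(0, len(accounts) - seat_limit)


def estimated_deadline(start):
    """Hypothetical helper: assumes the window is counted in calendar days."""
    return start + timedelta(days=MIGRATION_WINDOW_DAYS)


# Made-up roster: 520 staff, one duplicate, and one address on another domain.
staff = [f"teacher{i}@example.org" for i in range(520)]
staff += ["Teacher0@example.org", "vendor@example.com"]

print(extra_seats_needed(staff, ["example.org"]))  # 20
print(estimated_deadline(date(2026, 9, 1)))  # 2026-10-01
```

A staff list from your identity provider could serve as the roster. Treat the date as an estimate for planning export reminders, not as the official deadline.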

## Manage your organization

Your organization comes with the standard Enterprise admin controls, all in **Organization settings**. You can manage members and assign roles that control which features, models, and connectors each teacher can use; require district SSO and provision members through SCIM; verify domains and block personal accounts on them; choose which connectors teachers can reach (none are on by default); set a default model and organization-wide instructions; and track usage.

For the full set of admin articles, see the **[Admin management](https://support.claude.com/en/collections/9811449-admin-management)** collection and **[What is the Enterprise plan?](https://support.claude.com/en/articles/9797531-what-is-the-enterprise-plan)**

## Get help

For setup questions, **[contact Support](https://support.claude.com/en/articles/9015913-how-to-get-support)**. Districts working with an Anthropic account team can also reach out to their contact for procurement paperwork, security reviews, or multi-organization setups.