# Get started with Claude Science

Claude Science (beta) adds scientific research tools to Claude for tasks like writing and running analysis code, searching scientific databases, and connecting to remote compute. Each result is saved with a record of how it was made. Access is moving from the standalone desktop app into Claude, so you can use it at **[claude.ai/science](https://claude.ai/science)**.

Claude Science is rolling out on Pro, Max, Ultra, Team, and Enterprise plans. On Team and Enterprise plans, an Owner or Primary Owner needs to turn it on in **[Organization settings > Claude Science](https://claude.ai/admin-settings/claude-science)**.

If you used the standalone Claude Science app before, see the **[migration FAQs](https://claude.com/docs/claude-science/migration-faq)** to bring your work over. For everything else, see the **[Claude Science documentation](https://claude.com/docs/claude-science-in-claude/overview)**.