# Understanding your Pro, Max, or Ultra plan invoices

This article explains the invoices you'll receive for a Pro, Max, or Ultra plan, where to find them, and how to read the charges on them.

It applies to Pro, Max, and Ultra plans purchased on the web. If you subscribed through Claude for iOS or Claude for Android, Anthropic doesn't issue your invoices. The Apple App Store or Google Play bills you directly, and your receipts are available in your app store account.

## Types of invoices you may receive

**Subscription invoices.** You'll receive an invoice each time your plan renews: every month on a monthly plan, or once a year on an annual plan. Your subscription renews automatically until you cancel it.

**Plan change invoices.** If you upgrade your plan in the middle of a billing cycle, your billing cycle resets and you receive an invoice for the change immediately instead of at your next renewal. For example, upgrading from Pro to Max charges you for one full month of Max, less the unused value of your current Pro billing cycle.
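
To show how a reset can move your renewal date, here is a minimal sketch for a monthly plan. It assumes the new cycle starts on the day you upgrade and that a renewal falls on the same day of the next month. The dates and the `add_one_month` helper are hypothetical.

```python
from datetime import date


def add_one_month(day: date) -> date:
    """Hypothetical helper: return the same day of the following month."""
    year = day.year + day.month // 12  # December rolls over to the next year
    month = day.month % 12 + 1
    return date(year, month, day.day)


last_renewal = date(2025, 3, 1)   # hypothetical date
upgrade_date = date(2025, 3, 16)  # hypothetical date

renewal_without_upgrade = add_one_month(last_renewal)
# Assumption: the reset cycle starts on the upgrade date.
renewal_after_upgrade = add_one_month(upgrade_date)

print(renewal_without_upgrade)  # 2025-04-01
print(renewal_after_upgrade)    # 2025-04-16
```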

Learn more about **[signing up for the Max or Ultra plan](https://support.claude.com/en/articles/11049752)**.

**Usage credit receipts.** If you've enabled usage credits, each usage credit purchase is charged separately from your subscription and has its own receipt. This includes purchases made automatically by auto-reload and any usage bundles you buy.

Learn more about **[managing usage credits for paid Claude plans](https://support.claude.com/en/articles/12429409)**.

## Find your invoices

After each charge, we automatically email the invoice to your billing email address. To find a past invoice in your inbox, search for the subject line "Your receipt from Anthropic."

You can also open any invoice from your account:

1. Go to **[Settings > Billing](https://claude.ai/settings/billing)**.

2. Find the **Invoices** section.

3. Click "View" next to the invoice you want to open.

## Read your invoice

**Prorated charges.** When you upgrade in the middle of a billing cycle, you're charged for one full billing cycle of the new plan, less a prorated amount for the unused value of your old plan. Your next renewal invoice charges the new plan's full price.
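
If you want to estimate this charge yourself, the sketch below shows one way to do the arithmetic. It leaves out tax, so the amount on your invoice may differ. The prices and function names are hypothetical.

```python
from decimal import Decimal


def unused_value(old_price: Decimal, days_left: int, days_in_cycle: int) -> Decimal:
    """Hypothetical helper: value left in the old plan's current cycle."""
    return old_price * days_left / days_in_cycle


def upgrade_charge(
    new_price: Decimal, old_price: Decimal, days_left: int, days_in_cycle: int
) -> Decimal:
    """Hypothetical helper: one full new cycle less the unused value, before tax."""
    return new_price - unused_value(old_price, days_left, days_in_cycle)


# Hypothetical prices, with 10 days left in a 30-day cycle.
charge = upgrade_charge(Decimal("90.00"), Decimal("30.00"), 10, 30)
print(charge)  # 80.00
```

With these numbers, a third of the old cycle is unused, so 10.00 comes off the 90.00 price of the new plan.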

**Credits.** For some mid-cycle plan changes, one cycle of the new plan costs less than the value remaining in your old plan's current cycle. In that case, the excess is stored as a credit on your account and applied automatically to future invoices.
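
As a rough illustration of when a plan change produces a credit instead of a charge, this sketch compares the two amounts. It assumes both are before tax and that nothing is charged when the remaining value covers the new cycle. The amounts and the `settle_plan_change` name are hypothetical.

```python
from decimal import Decimal

ZERO = Decimal("0.00")


def settle_plan_change(
    new_price: Decimal, remaining_value: Decimal
) -> tuple[Decimal, Decimal]:
    """Hypothetical helper: return (charge, credit), both before tax."""
    difference = new_price - remaining_value
    if difference >= 0:
        return difference, ZERO  # the new cycle costs at least as much: no credit
    # Assumption: nothing is charged, and the excess becomes account credit.
    return ZERO, -difference


# Hypothetical amounts: 150.00 left on the old plan, 90.00 for one new cycle.
charge, credit = settle_plan_change(Decimal("90.00"), Decimal("150.00"))
print(charge, credit)  # 0.00 60.00
```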

**Tax.** Tax is calculated based on your billing address, which is the address on your payment method. Learn more about **[your billing address and tax calculation](https://support.claude.com/en/articles/12997130)**.

**Applied balance.** An "Applied balance" line means a credit already on your account was used to pay part or all of the invoice. It's not a new charge and not a discount on that invoice.

**Amount due.** The invoice total minus any applied balance. This is what your payment method was charged.
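
The relationship between the invoice total, the applied balance, and the amount due can be sketched as follows. It assumes a credit is applied up to the invoice total and that any leftover carries forward to the next invoice. The amounts and the `apply_balance` name are hypothetical.

```python
from decimal import Decimal


def apply_balance(
    total: Decimal, balance: Decimal
) -> tuple[Decimal, Decimal, Decimal]:
    """Hypothetical helper: return (applied balance, amount due, balance left)."""
    # Assumption: use as much credit as possible, but no more than the total.
    applied = min(total, balance)
    return applied, total - applied, balance - applied


balance = Decimal("60.00")                           # hypothetical account credit
invoice_totals = [Decimal("45.00"), Decimal("45.00")]  # hypothetical totals

amounts_due = []
for total in invoice_totals:
    applied, due, balance = apply_balance(total, balance)
    amounts_due.append(due)
    print(f"total={total} applied={applied} due={due} left={balance}")
# total=45.00 applied=45.00 due=0.00 left=15.00
# total=45.00 applied=15.00 due=30.00 left=0.00
```

In this example, both invoices have the same total. Only the amount charged to the payment method changes.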

![](https://downloads.intercomcdn.com/i/o/lupk8zyo/2629072970/c514f489b65072ccad08e803864f/e8c7a7de-905f-4a40-815f-c9c66edcdbf6?expires=1796734800&amp;signature=d108732912edd61c62db8de88555822949b8704a87688fb8f099654d0e3bca90&amp;req=diYlH8l5n4hYWfMW1HO4zdWraRc47VAWPZYKVlMiWEXbcjisZAhMqx3e6uad%0AVs1f3piqjDgXRak70h8%3D%0A)

## Billing details on your invoice

The name and address on an invoice come from your payment method at the time the invoice was issued. To show a different name, such as a company name, check "Use a different name on invoices" when you add or update your payment method in **[Settings > Billing](https://claude.ai/settings/billing)**.

You can also add a tax or VAT ID. Learn more about **[adding a tax or VAT ID to your paid Claude account](https://support.claude.com/en/articles/9889408)**.

For help updating your payment method or other billing details, see **[Paid plan billing FAQs](https://support.claude.com/en/articles/8325618)**.

Changes to your billing details apply to future invoices only. Once an invoice has been issued, we can't edit or reissue it.

## Frequently asked questions

### Why doesn't my invoice match my plan price?

The two most common reasons are a plan change in the middle of a billing cycle, which is charged at a prorated amount, and a credit or applied balance that reduced the amount due. Each appears as its own line on the invoice.

### Why did I get two receipts in the same month?

Usage credit purchases are billed separately from your subscription. If you use usage credits, one receipt is for your plan and the other is for the credits added to your account, whether you bought them yourself or auto-reload did.

### Can you correct the details on an invoice I already received?

No. Issued invoices can't be changed. Update your billing details in **[Settings > Billing](https://claude.ai/settings/billing)** and the changes will appear on your next invoice.

### Can I be invoiced in a different currency?

Some subscribers pay in a different currency than the one (or ones) currently offered to new subscribers in their region. To change your subscription currency, first set your plan to cancel at the end of the current term, then wait for the term to end. When you purchase a new Pro, Max, or Ultra plan, you'll get the same currency (or currency options) as new subscribers in your region.

### Where can I see my monthly API credits?

In the Claude Console. All credits appear under **[Settings > Billing](https://platform.claude.com/settings/billing)** in your linked Console organization, with their amount and expiry date. Usage is never charged to your Claude plan. Learn more about **[monthly API credits for Max, Ultra, and Team plans](https://support.claude.com/en/articles/17154008)**.