This article explains the invoices your organization receives for a Team plan, where to find them, and how to read the charges on them.
This article covers Team plans purchased directly on the web.
Types of invoices your organization may receive
Subscription invoices. Your organization is invoiced at the start of each billing cycle, every month or once a year depending on your billing interval, for the seats on your plan at that time.
Seat change invoices. When an owner adds members or upgrades seats in the middle of a billing cycle, your organization is invoiced right away for the rest of the cycle. Added seats are charged at their prorated cost, and upgrading a seat from Standard to Premium charges the prorated price difference. Removing members doesn't generate an invoice or a credit; the seat stays available to assign to someone else.
Learn more about how your Team plan bill is calculated.
Usage credit receipts. If your organization has enabled usage credits, each usage credit purchase is charged separately from your subscription and has its own receipt. This includes purchases made automatically by auto-reload and any usage bundles an owner buys.
Learn more about managing usage credits for Team and seat-based Enterprise plans.
Credit notes. If we refund part of an invoice after it's been issued (for example, the tax, once your organization is marked tax-exempt), you'll receive a credit note that references the original invoice.
Find your invoices
After each charge, we automatically email the invoice to your organization's billing email address(es). To find a past invoice in that inbox, search for the subject line "Your receipt from Anthropic."
An organization owner can also open and download any invoice from your organization's account:
1. Find the Invoices section.
2. Click "View" next to the invoice you want to open. A new Stripe tab opens.
3. Click "Download invoice."
To change the billing email address or add more recipients, contact our Support team. Learn more in Team plan billing FAQs.
Read your invoice
Seat charges. A renewal invoice charges the full seat price for each seat on your plan at the start of the cycle. On a monthly plan, that's the monthly seat price times the number of seats. On an annual plan, it's the monthly seat price times 12, times the number of seats.
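To check the seat charge on a renewal invoice yourself, the calculation can be sketched in a few lines of Python. The function name, the 20.00 seat price, and the eight seats are hypothetical values for illustration only; use the monthly seat price that applies to your own plan and billing interval.

```python
from decimal import Decimal


def renewal_seat_charge(monthly_price: Decimal, seats: int, interval: str) -> Decimal:
    """Hypothetical helper: seat charge on a renewal invoice, before tax."""
    # A monthly plan bills one month at a time; an annual plan bills 12 months.
    months = {"monthly": 1, "annual": 12}[interval]
    return monthly_price * months * seats


# Assumed example values, not real pricing.
example_price = Decimal("20.00")
monthly_charge = renewal_seat_charge(example_price, 8, "monthly")
annual_charge = renewal_seat_charge(example_price, 8, "annual")

print(monthly_charge)  # 160.00
print(annual_charge)   # 1920.00
```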
Prorated charges. A seat change invoice charges only for the part of the billing cycle that's left when the seats are added or upgraded, so each seat costs less than its full price for the cycle. For a worked example, see How is my Team plan bill calculated?
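As a rough sketch of how proration works, the example here charges only for the part of the cycle that's left. The function name, both seat prices, and the fraction of the cycle left are hypothetical.

```python
from decimal import Decimal


def prorated_charge(cycle_price: Decimal, seats: int,
                    fraction_left: Decimal) -> Decimal:
    """Hypothetical helper: charge for the remaining part of the cycle, before tax."""
    return cycle_price * seats * fraction_left


# Assumed example prices per seat for one cycle, not real pricing.
standard_price = Decimal("20.00")
premium_price = Decimal("50.00")

# Three Standard seats added with 40% of the cycle left.
added_seats = prorated_charge(standard_price, 3, Decimal("0.4"))

# One seat upgraded at the same point: only the price difference is prorated.
upgraded_seat = prorated_charge(premium_price - standard_price, 1, Decimal("0.4"))

print(f"{added_seats:.2f}")    # 24.00
print(f"{upgraded_seat:.2f}")  # 12.00
```

With these values, each added seat costs 8.00 instead of 20.00, but the total for three seats is still more than the full price of a single seat.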
Applied balance. An "Applied balance" line means a credit already on your organization's account was used to pay part or all of the invoice. It's not a new charge and not a discount on that invoice. Credits come from a credit note or an overpayment on an earlier invoice, and they're applied to your next invoices automatically.
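A credit that is larger than one invoice can show up as an applied balance on more than one invoice. This minimal sketch assumes the credit is used as fully as possible on each invoice, in the order the invoices are issued. The function name and amounts are hypothetical.

```python
from decimal import Decimal


def apply_balance(credit: Decimal, invoice_totals: list) -> tuple:
    """Hypothetical helper: applied balance per invoice, plus the credit left over."""
    applied = []
    for total in invoice_totals:
        # Assumption: use as much credit as possible, up to the invoice total.
        used = min(credit, total)
        credit -= used
        applied.append(used)
    return applied, credit


# Assumed example: a 200.00 credit and two invoices of 160.00 each.
applied, remaining = apply_balance(
    Decimal("200.00"), [Decimal("160.00"), Decimal("160.00")]
)

print(applied[0])  # 160.00
print(applied[1])  # 40.00
print(remaining)   # 0.00
```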
Tax. Tax is calculated from your organization's billing address. Learn more about your billing address and tax calculation. If your organization is tax-exempt, see Team plan billing FAQs for how to have tax removed.
Amount due. This is the invoice total minus any applied balance, and it's the amount charged to your organization's payment method.
Note: The Projected total shown in Organization settings > Billing doesn't include tax, so it will be lower than the total on your invoice whenever tax applies.
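Putting these invoice lines together, the amount due can be sketched as follows. Your actual tax depends on your billing address. The function name and all amounts are hypothetical.

```python
from decimal import Decimal


def invoice_summary(subtotal: Decimal, tax: Decimal, credit: Decimal) -> dict:
    """Hypothetical helper: tax, total, applied balance, and amount due."""
    total = subtotal + tax
    # The credit pays part or all of the total; it does not lower the total itself.
    applied = min(credit, total)
    return {"tax": tax, "total": total,
            "applied_balance": applied, "amount_due": total - applied}


# Assumed example values, not real pricing or tax amounts.
summary = invoice_summary(Decimal("160.00"), Decimal("16.00"), Decimal("30.00"))

print(summary["tax"])         # 16.00
print(summary["total"])       # 176.00
print(summary["amount_due"])  # 146.00
```

In this example, a pre-tax figure of 160.00 is lower than the 176.00 invoice total, and the payment method is charged 146.00 once the 30.00 credit is applied.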
Billing details on your invoice
The name and address on an invoice come from your organization's payment method at the time the invoice was issued. To show a different name on invoices, an owner can check "Use a different name on invoices" when adding or updating the payment method in Organization settings > Billing.
Changes to your billing details apply to future invoices only. Once an invoice has been issued, we can't edit or reissue it.
Frequently asked questions
Why did we receive an invoice in the middle of our billing cycle?
An owner added members or upgraded seats. Those changes are invoiced immediately at a prorated amount rather than being added to your next renewal invoice.
We removed members. Why didn't our invoice go down?
Removing a member frees up the seat but doesn't reduce your bill or generate a credit. You're charged for the seats on your plan at the start of each billing cycle, so to lower your next invoice, an owner needs to reduce your plan's total seat allocation before it renews.
Learn more about purchasing and managing seats on Team plans.
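The difference between members and seats can be illustrated with a simplified model of a monthly plan. The class, its fields, and the price are hypothetical and don't correspond to a real API; the point is that the renewal charge depends on the seat allocation, not on how many members fill those seats.

```python
from dataclasses import dataclass
from decimal import Decimal


@dataclass
class Plan:
    """Hypothetical model of a monthly Team plan, for illustration only."""
    seat_price: Decimal
    seats: int
    members: int

    def next_renewal_charge(self) -> Decimal:
        # Renewal is billed per seat; the member count is not used.
        return self.seat_price * self.seats


# Assumed example values, not real pricing.
plan = Plan(seat_price=Decimal("20.00"), seats=8, members=8)

plan.members -= 2  # Removing two members frees their seats.
after_removing_members = plan.next_renewal_charge()

plan.seats -= 2  # Reducing the seat allocation before renewal lowers the charge.
after_reducing_seats = plan.next_renewal_charge()

print(after_removing_members)  # 160.00
print(after_reducing_seats)    # 120.00
```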
Why did we get two receipts in the same month?
If your organization has enabled usage credits, those purchases are billed separately from your subscription. One receipt is for your seats and the other is for the usage credits, whether an owner bought them or auto-reload did.
Can you correct the details on an invoice we already received?
No. Issued invoices can't be changed. An owner can update your billing details in Organization settings > Billing, and the changes will appear on your next invoice.
Where can we see our team's monthly API credits?
In the Claude Console. All credits appear under Settings > Billing in your linked Console organization, with their amount and expiry date. Usage is never charged to your Claude plan. Learn more about monthly API credits for Max, Ultra, and Team plans.
