Understanding your Claude API invoices

This article explains the invoices and receipts you'll receive for Claude API and Console usage, where to find them, and how to read the line items on them.

Types of invoices you may receive

Usage invoices. If your organization is on a paid usage contract, we aggregate your usage across API calls, playground chats, and other services on your account. You'll receive an invoice for that usage from Stripe at the end of every calendar month.

Credit purchase receipts. If your organization uses prepaid billing, you'll receive a receipt for each usage credit purchase, including purchases made automatically by auto-reload.

For details on how billing works, see How do I pay for my Claude API usage?

Find your invoices

After each charge, we automatically email the invoice to your registered billing email address. To find a past invoice in your inbox, search for the subject line "Your receipt from Anthropic."

Invoices are also available in the Console to users with the Admin or Billing role:

  1. Log in to the Console with an Admin or Billing role.

  2. Find the Invoice history section.

  3. Click "Download" to save the invoice directly, or click "View" to open it in a new Stripe tab and download it from there.

Expired credit grants also appear in Invoice history, even though they aren't charges. For help accessing older receipts and invoices that aren't available in the Console, contact our Support team.

Read your invoice

Applied balance. An "Applied balance" line means an existing balance on your account was automatically applied to the invoice, reducing the amount due. A negative applied balance is credit being used, not a new charge or a discount. It comes from one of two places:

  • A previous invoice totaled less than the minimum amount our billing system can charge ($0.50), so its amount rolled forward into this invoice.

  • Your account carried a credit (for example, from a credit note or an overpayment) that was applied automatically.

Amount due. The invoice total minus any applied balance. This is what your payment method is charged, or what you pay if your organization pays by bank transfer.
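
If you want to check the amount due yourself, here's a minimal sketch of the arithmetic for an invoice with a credit applied. It assumes the applied balance is entered as a signed number, with credit shown as a negative amount. The function name amount_due and the dollar figures are hypothetical and only for illustration.

```python
from decimal import Decimal


def amount_due(invoice_total: Decimal, applied_balance: Decimal) -> Decimal:
    """Hypothetical helper: estimate the amount due on an invoice."""
    # Assumption: applied_balance is signed, and credit is negative.
    # Adding a negative credit is the same as subtracting the credit amount.
    return invoice_total + applied_balance


# Hypothetical figures: a $40.00 invoice with $5.00 of credit applied.
print(amount_due(Decimal("40.00"), Decimal("-5.00")))  # prints 35.00
```

The sketch uses Decimal rather than floating-point numbers so that cent amounts stay exact.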

Billing details on your invoice

The name, address, and tax information on an invoice come from your billing details at the time the invoice was issued. If you update your billing details, the changes apply only to future invoices; issued invoices can't be modified. To update your details, go to Console Settings > Billing.

Frequently asked questions

Why is my invoice still past due after I paid?

If you pay by bank transfer, the payment must match the invoice amount exactly. A payment that's short by even a few cents won't be applied, and the invoice stays past due until the remaining amount arrives. Once the full amount is received, the invoice is marked paid automatically. This can take around five business days to process.
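
To work out whether a transfer fell short, you can compare the amounts received against the invoice amount. This is a minimal sketch, assuming you know the amount that arrived from each transfer and that all amounts are in the same currency. The function name remaining_amount and the figures are hypothetical, and the sketch doesn't model processing time or overpayments.

```python
from decimal import Decimal


def remaining_amount(invoice_amount: Decimal, received: list) -> Decimal:
    """Hypothetical helper: how much is still owed on an invoice."""
    # Assumption: `received` holds the Decimal amount that arrived per transfer,
    # all in the same currency as the invoice.
    return invoice_amount - sum(received, Decimal("0.00"))


invoice = Decimal("1250.00")  # hypothetical invoice amount

# One transfer that is three cents short: the invoice stays past due.
print(remaining_amount(invoice, [Decimal("1249.97")]))  # prints 0.03

# After the missing three cents arrive, nothing remains.
print(remaining_amount(invoice, [Decimal("1249.97"), Decimal("0.03")]))  # prints 0.00
```

A result above zero is the amount that still needs to arrive before the invoice can be marked paid.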

Why didn't I receive an invoice for a small amount of usage?

Invoices below $0.50 aren't charged on their own. The amount rolls forward and appears as an applied balance on your next invoice.

Can you correct the details on an invoice I already received?

No. Issued invoices can't be changed. If you update your billing details in Console Settings > Billing, the changes will appear on future invoices.
