# Claude Team plan for scientists

## What is the Claude Team plan for scientists?

The **[Claude Team plan for scientists](https://claude.com/programs/team-plan-for-scientists)** gives academic and nonprofit research groups and labs discounted access to a Claude Team subscription. Standard seats are free, and Premium seats are $15 per user per month. The discounted pricing lasts 12 months and is offered to a limited number of verified research groups. Final pricing is confirmed after verification at sign-up; **[terms apply](https://anthropic.com/legal/team-plan-for-scientists-terms)**.

A principal investigator (PI) can sign up directly, verify their eligibility, and then invite their whole group.

## What’s included?

Every seat includes everything in Claude Team:

- Claude Science, Claude Code, and Claude Cowork

- Central billing and administration

- Single sign-on (SSO)

Claude Science is included, but an Owner or Primary Owner needs to turn it on in **[Organization settings > Claude Science](https://claude.ai/admin-settings/claude-science)**.

Compared with Standard seats, Premium seats provide five times more usage and higher limits for long-running analyses.

Claude Max, Ultra, and Team plans include monthly credits for the Claude API. On the Team plan for scientists, you’ll receive $20 USD per Standard seat and $100 USD per Premium seat. Credits for all seats are pooled into one monthly balance, capped at $500. Learn more about **[monthly API credits for Max, Ultra, and Team plans](https://support.claude.com/en/articles/17154008)**.
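
To estimate your group’s pooled balance, here is a minimal sketch of the arithmetic above. The function name and seat counts are hypothetical, and it assumes the $500 cap applies to the simple sum of per-seat credits.

```python
STANDARD_CREDIT_USD = 20   # monthly API credit per Standard seat
PREMIUM_CREDIT_USD = 100   # monthly API credit per Premium seat
POOL_CAP_USD = 500         # cap on the pooled monthly balance


def monthly_api_credits(standard_seats: int, premium_seats: int) -> int:
    """Hypothetical helper: estimate the pooled monthly API credit in USD."""
    # Assumption: per-seat credits are summed first, then the cap is applied.
    total = standard_seats * STANDARD_CREDIT_USD + premium_seats * PREMIUM_CREDIT_USD
    return min(total, POOL_CAP_USD)


print(monthly_api_credits(5, 2))   # 300: $100 + $200, below the cap
print(monthly_api_credits(10, 4))  # 500: $200 + $400 = $600, reduced to the cap
```

Under this assumption, five Premium seats or 25 Standard seats are enough to reach the cap, and further seats don’t increase the balance.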

## What does it cost?

- **Standard seats: $0 per user per month**

- **Premium seats: $15 per user per month**, or $180 per user per year with annual billing

This discounted pricing is available for 12 months from when you sign up. After 12 months, seats renew at the then-current price for this plan. We’ll notify workspace admins before that happens. **[Terms apply](https://anthropic.com/legal/team-plan-for-scientists-terms)**.
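
As a rough budgeting aid, the sketch below totals seat costs at the discounted rates. The function name and seat counts are hypothetical, and it assumes a fixed seat mix for the whole period with no taxes or other charges.

```python
STANDARD_MONTHLY_USD = 0    # per Standard seat, per month
PREMIUM_MONTHLY_USD = 15    # per Premium seat, per month
DISCOUNT_MONTHS = 12        # length of the discounted period


def seat_costs(standard_seats: int, premium_seats: int) -> tuple[int, int]:
    """Hypothetical helper: return (monthly cost, 12-month cost) in USD."""
    # Assumption: seat counts stay constant and taxes are excluded.
    monthly = standard_seats * STANDARD_MONTHLY_USD + premium_seats * PREMIUM_MONTHLY_USD
    return monthly, monthly * DISCOUNT_MONTHS


print(seat_costs(6, 3))  # (45, 540)
```

Because $15 × 12 = $180, a Premium seat comes to the same 12-month total on monthly or annual billing.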

## Who is eligible?

Principal investigators (PIs), or those in an equivalent role, can apply if they’re at an accredited university or nonprofit research institute and work in the natural sciences, mathematics, computer science, engineering, or a related field. Your eligibility as a PI is verified when you sign up. Once verified, you can add group members, including postdocs, graduate students, and researchers.

If you’re at a for-profit company, contract research organization, or industry R&D team, this plan isn’t the right fit. Visit **[our pricing page](https://claude.com/pricing)** to compare our standard Team and Enterprise plans instead.

## How do I sign up?

1. Go to **[the program page](https://claude.com/programs/team-plan-for-scientists)** and start an application as the PI or lab lead.

2. Verify your eligibility. You’ll confirm your institutional affiliation. Most applications are reviewed within seven business days.

3. Once approved, you’ll get an email and can set up your workspace and invite your group right away.

## How many seats can I have?

Each group can have from 1 to 25 seats.

## Frequently asked questions

### I’m already on the discounted Team plan. What changes?

If your workspace was already on the discounted Team plan before August 27, 2026, it moves to the new pricing automatically for charges billed after that date. You don’t need to do anything. Any seats you add after August 27, 2026 are also billed at the new pricing. Your workspace admin will get an email with the details.

If you’re applying the discount to a standard Team plan for the first time, see **[Can I apply the discounted Team plan pricing to my existing Team plan?](#h_80d427d957)** below instead.

### My university already has a Claude Enterprise agreement. Should I use this?

Check with your institution first. If your campus has a Claude agreement, contact your account administrator. This plan is for small research groups whose institutions don’t have an enterprise agreement in place. If you’re an institution interested in Claude Enterprise, please **[contact us](https://claude.com/contact-sales)** and a member of our team will get in touch.

### What if my group stops using it?

If a group has no activity for 90 days, we may return it to standard Team pricing so that discounted seats go to active researchers. We’ll email the workspace admin before that happens.

### What if my project needs more than a seat provides?

AI for Science is Anthropic’s grant program for ambitious research projects that need more capacity than a seat provides. It’s application-based and reviewed on merit. Learn more about the program and how to apply here: **[Introducing Anthropic's AI for Science Program](https://www.anthropic.com/news/ai-for-science-program)**.

### Does Claude train on my data?

By default, Anthropic doesn’t train its models on user data from Team and Enterprise plans. If you explicitly opt in or submit feedback, those conversations may be used to improve our models or products.

### Can I apply the discounted Team plan pricing to my existing Team plan?

Yes. First, complete the **[application flow](https://claude.ai/labs-verification/attestation)** to verify your eligibility for the discounted plan. Once you’re verified, go to **Settings > Account** and, under **Program verifications**, apply the discounted pricing to an existing plan that you manage.

If your existing Team plan is billed annually and you apply the discounted pricing partway through your annual term, your plan switches to monthly billing at the discounted rate. The unused portion of your prepaid annual term becomes a credit on your workspace’s billing account, and it’s applied automatically to your future monthly invoices until it’s used up. This is an account credit, not a refund to your original payment method.

**Note:** If all your seats are Standard seats ($0 per user per month), your monthly invoices will be $0. The credit stays on your account until a charge is generated, for example when you add Premium seats.
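
The way the credit is drawn down can be sketched as follows. The function name, the $100 starting credit, and the invoice amounts are hypothetical, and the sketch assumes the credit covers as much of each invoice as it can, in order.

```python
def apply_credit(credit: int, invoices: list[int]) -> tuple[list[int], int]:
    """Hypothetical helper: return (amount due per invoice, credit left) in USD."""
    amounts_due = []
    for invoice in invoices:
        # Assumption: the credit covers as much of each invoice as it can.
        used = min(credit, invoice)
        credit -= used
        amounts_due.append(invoice - used)
    return amounts_due, credit


# Hypothetical: two months with only Standard seats ($0),
# then three months with three Premium seats ($45 per month).
print(apply_credit(100, [0, 0, 45, 45, 45]))  # ([0, 0, 0, 0, 35], 0)
```

In this example, the $0 months leave the credit untouched, and the first out-of-pocket charge appears only once the remaining credit is smaller than the invoice.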