Set up browser use in Claude Cowork for Team and Enterprise plans

Claude can use the web in Claude Cowork in two ways: a browser built into the Claude Desktop app, or your users' own Chrome browser through the Claude in Chrome extension. This article explains the difference, how to enable each one for your organization, and what your users see when both are on.

Browser controls for Cowork are available on Team and Enterprise plans. The built-in browser works in the Claude Desktop app on macOS, Windows, and Linux (beta). It's rolling out gradually this week, so the Built-in browser setting may not appear in Organization settings until the rollout reaches your organization. When the desktop app is open and online, the built-in browser is also available in Cowork on web and mobile.

Two ways for Claude to use the web

  • Built-in browser. Claude works in its own browser, which opens in the Claude side panel in Cowork within the Claude Desktop app. There's nothing to install. It's separate from users' own browsers, so Claude doesn't see their logins unless they choose to import them. The desktop app must be open and online.

  • Claude in Chrome. Claude works in the user's own Chrome browser through the Claude in Chrome extension, on the page they're already on, with the accounts they're already signed in to. The extension must be deployed to or installed in each user's browser. Cowork sessions on web and mobile can also use Claude in Chrome when it's the user's preferred browser.

Both options use the same safety layers: per-site permission prompts before Claude acts on a new site, a blocklist for high-risk sites, and safety checks on every action. Learn more in Use the built-in browser in Claude Cowork and Use Claude in Chrome safely.
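
To picture how the three layers could combine, here's a minimal sketch in Python. It isn't Claude's implementation: the function and parameter names are hypothetical.

```python
from typing import Callable, Set


def may_act(
    site: str,
    action: str,
    blocklist: Set[str],
    approved_sites: Set[str],
    ask_user: Callable[[str], bool],
    action_is_safe: Callable[[str], bool],
) -> bool:
    """Hypothetical gate that combines the three safety layers."""
    if site in blocklist:
        return False
    # A site that hasn't been approved yet triggers a permission prompt.
    if site not in approved_sites:
        if not ask_user(site):
            return False
    # The safety check runs on every action, including on approved sites.
    return action_is_safe(action)
```

In this sketch, a site in `approved_sites` skips only the prompt. Each action on that site still has to pass its own safety check.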

You can enable one, both, or neither.

Enable or disable the built-in browser

  • Team plans: On by default as it rolls out.

  • Enterprise plans: Off by default at launch. Starting September 10, 2026, it turns on by default unless you've turned it off.
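
These defaults can be expressed as a small rule. The sketch is illustrative only: the function, its parameters, and the plan strings are hypothetical, and it assumes the rollout has already reached your organization.

```python
from datetime import date
from typing import Optional

# Date the Enterprise default changes from off to on.
ENTERPRISE_DEFAULT_ON = date(2026, 9, 10)


def built_in_browser_on(
    plan: str, today: date, admin_setting: Optional[bool] = None
) -> bool:
    """Hypothetical helper. Assumes the rollout has reached the organization.

    admin_setting is None when no Owner or Primary Owner has changed the setting.
    """
    # An explicit on/off choice takes precedence over the plan default.
    if admin_setting is not None:
        return admin_setting
    if plan == "team":
        return True
    if plan == "enterprise":
        return today >= ENTERPRISE_DEFAULT_ON
    raise ValueError(f"unsupported plan: {plan}")
```

The sketch treats "never changed" and "turned off" as different states, because on Enterprise plans only the first one switches to on when the default changes.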

To turn the built-in browser on or off for your organization:

  1. Sign in to Claude as an Owner or Primary Owner.

  2. In Organization settings, find Built-in browser and turn it on or off.

When the built-in browser is off, users can't open it and Claude can't use it. This setting doesn't affect Claude in Chrome or the browser in Claude Code.

Note: On Enterprise plans, users aren't notified automatically when you turn the built-in browser on. You may want to communicate availability through your internal channels.

Enable or disable Claude in Chrome

Claude in Chrome is managed separately, in Organization settings > Claude in Chrome. It's on by default on Team plans and off by default on Enterprise plans. Site allowlists and blocklists you configure there apply when Claude works in the extension. For setup, deployment, and pilot guidance, see Claude in Chrome admin controls.

When both are enabled

If your organization has both the built-in browser and Claude in Chrome turned on, each user chooses which one Claude uses with the Preferred browser toggle in Settings > Cowork. Users who already use Claude in Chrome keep it as their preferred browser. Users who don't have the extension get the built-in browser.
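
A minimal sketch of how a user's preference resolves when both browsers are on. The function, its parameters, and the "chrome" and "built-in" labels are hypothetical.

```python
from typing import Optional


def preferred_browser(user_choice: Optional[str], uses_claude_in_chrome: bool) -> str:
    """Hypothetical helper. Returns "chrome" or "built-in".

    user_choice is None until the user changes the Preferred browser toggle.
    """
    # A choice made in Settings > Cowork takes precedence over the default.
    if user_choice is not None:
        return user_choice
    # Users who already use Claude in Chrome keep it; otherwise the built-in browser is the default.
    return "chrome" if uses_claude_in_chrome else "built-in"
```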

Claude uses the preferred browser for web tasks. If the preferred browser isn't available when a task needs one:

  • If the user asked Claude to use a browser without naming one, Claude tells them their preferred browser is offline and continues with the other one.

  • If the user asked for a specific browser by name, Claude tells them it's unavailable and asks before using the other one.
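
The fallback rules above can be sketched as a single decision. All names in the sketch are hypothetical.

```python
from dataclasses import dataclass
from typing import Optional, Set


@dataclass(frozen=True)
class Decision:
    """Hypothetical result type for the browser choice."""

    browser: str  # "chrome" or "built-in"
    notify_user: bool  # tell the user the wanted browser is unavailable
    ask_first: bool  # wait for confirmation before using the other browser


def choose_browser(
    preferred: str, available: Set[str], named: Optional[str] = None
) -> Decision:
    """Hypothetical helper. named is set when the user asked for a specific browser."""
    # A browser requested by name is used for that task instead of the preference.
    wanted = named or preferred
    if wanted in available:
        return Decision(wanted, notify_user=False, ask_first=False)

    other = "built-in" if wanted == "chrome" else "chrome"

    # Switch automatically for a general request; ask first for a named browser.
    return Decision(other, notify_user=True, ask_first=named is not None)
```

Both fallback paths notify the user. The only difference between them is whether Claude waits for confirmation before switching.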

The Preferred browser setting also applies to Cowork sessions on web and mobile. A session started on web or mobile uses the built-in browser when it's the user's preference and the desktop app is open and online. If Claude in Chrome is the preference, the session uses the extension. In that case the session must be connected to a desktop, but the desktop app doesn't have to be open.
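
The two browsers have different requirements on web and mobile, which a short sketch makes easier to compare. The function, its flags, and the browser labels are hypothetical, and it assumes the preferred browser is turned on for the organization and, for Chrome, that the extension is installed.

```python
def remote_session_can_use(
    preferred: str, desktop_connected: bool, app_open: bool, app_online: bool
) -> bool:
    """Hypothetical check for a Cowork session started on web or mobile.

    Assumes the preferred browser is enabled for the organization and,
    for "chrome", that the extension is installed.
    """
    if preferred == "built-in":
        # The built-in browser needs the desktop app open and online.
        return app_open and app_online
    if preferred == "chrome":
        # The extension needs a connected desktop; the app may be closed.
        return desktop_connected
    raise ValueError(f"unknown browser: {preferred}")
```

Under these assumptions, a session that's connected to a desktop while the app is closed can use Claude in Chrome but not the built-in browser.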