Claude Cowork and chat are one Claude

We're introducing a new way to use Claude that merges Cowork and chat into a single entry point, so you don't need to decide which one suits your task before you start. Ask Claude for what you need, and it can decide which tool to use. Claude can answer a quick question, or it can take on more complex work, like research, reports, spreadsheets, and presentations, and hand it back as finished files you can edit.

With the new Claude experience, you ask for all of this in the same conversation, with no mode to choose. Work you could previously do only in Claude Cowork is now available from any conversation.

The new Claude experience is available on Pro, Max, and Ultra plans on web, desktop, and mobile. On Team and Enterprise plans, it's available where "Chat and Cowork unified" is turned on.

Why you might not have it yet

We're rolling out the new experience in stages, so even accounts on the same plan will see the changes at different times. You don't need to do anything to enable it. If you're on a Pro, Max, or Ultra plan and your message box still shows "Chat" and "Cowork" options, you don't have it yet. Until you do, keep using chat and Claude Cowork as you do today. They already cover most of what's in this article.

Your chats, tasks, projects, and settings come with you when your account moves over. On Pro, Max, and Ultra plans, once you have the new experience, you can't switch back to separate "Chat" and "Cowork" options.
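
If it helps to see the availability rules in one place, here is a minimal sketch. It's only an illustration, not part of any Claude product or API: the function name, its parameters, and the plan strings are hypothetical. It also assumes that on Pro, Max, and Ultra plans, a message box without the two options means you have the new experience.

```python
# Hypothetical helper: restates this article's availability rules.
INDIVIDUAL_PLANS = {"pro", "max", "ultra"}
ORG_PLANS = {"team", "enterprise"}


def has_new_experience(plan: str, shows_mode_options: bool = False,
                       unified_enabled: bool = False) -> bool:
    plan = plan.lower()
    if plan in INDIVIDUAL_PLANS:
        # Assumption: no "Chat" and "Cowork" options means the rollout reached you.
        return not shows_mode_options
    if plan in ORG_PLANS:
        # Team and Enterprise depend on "Chat and Cowork unified" being on.
        return unified_enabled
    # Other plans aren't covered here, so the sketch doesn't guess.
    raise ValueError(f"Plan not covered: {plan}")


print(has_new_experience("pro", shows_mode_options=True))  # False
print(has_new_experience("team", unified_enabled=True))    # True
```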

What Claude can do

Hand Claude a whole task

Describe the outcome you want, and Claude works through the steps on its own: searching the web, reading your files, running code, and putting the results together. You don't need to break the work into steps or pick a mode first. A quick question still gets a quick answer, and you can have several tasks running at the same time.

Try: "Go through these five interview notes and pull out the top themes, with a quote for each."

Step away while Claude works

More involved tasks keep running in the cloud even if you close your laptop or leave the page. Come back when the task is done, and the result is waiting in the conversation. Tasks that use files or apps on your computer need Claude Desktop to stay open.

Try: "Research the top project management tools for small teams and write up a comparison. I'll check back later."

Get finished files back

Claude can create documents, spreadsheets with working formulas, and presentations you can open in PowerPoint. Download them and use them anywhere, or ask Claude to keep refining them.

Try: "Turn this analysis into a 10-slide deck I can present on Monday."

Create designs, decks, and docs

Claude can build charts, diagrams, and interactive visuals right in the conversation. Learn more in Custom visuals in chat and Cowork.

On paid plans, you can also ask for a design, deck, or doc for work you'll put in front of others. Claude Design makes on-brand visuals and mockups, Claude Slides makes presentations, and Claude Docs makes living documents you write with Claude and your team. Edit the result yourself or tell Claude what to change, then share it by link or export it. Learn more in What are artifacts and how do I use them?

Try: "Make a one-page visual summary of this launch plan."

Use the apps you've connected

Apps you've connected to Claude (like Google Drive, Gmail, Microsoft 365, or Slack) stay available while Claude carries out a task, so it can pull in what it needs as it goes. Connect apps in Customize > Connectors.

Try: "Find last quarter's board deck in my Drive and summarize what changed since."

Work on the web and on your computer

  • Files and folders: In Claude Desktop, give Claude access to a folder on your computer so it can read, organize, and create files there.

  • Browsing: Claude can open sites, read pages, click, and fill in forms, using the browser built into Claude Desktop or your own Chrome browser through Claude in Chrome. Learn more in Use the built-in browser in Claude Cowork.

  • Computer use: On Pro, Max, and Ultra plans, Claude can use apps on your computer directly by clicking, typing, and navigating your screen. On Team and Enterprise plans, computer use is rolling out to organizations gradually in beta and works once an owner turns it on. Learn more in Let Claude use your computer in Cowork.

Local files, the built-in browser, and computer use are available to Claude only while Claude Desktop is open. By default, Claude asks before permanently deleting files in folders you've connected. That protection doesn't cover computer use or the files a task keeps for itself, whether in the cloud or on your computer.

Try: "Organize my Downloads folder by file type and date."
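
The two rules in this section, what needs Claude Desktop open and when Claude asks before deleting, can be sketched as simple checks. This is a reading aid under default settings, not how Claude is built. The function names, capability labels, and location labels are all hypothetical, and Claude in Chrome is left out.

```python
# Hypothetical labels for the capabilities that need Claude Desktop open.
DESKTOP_ONLY = {"local_files", "built_in_browser", "computer_use"}


def blocked_capabilities(needed: set[str], desktop_open: bool) -> set[str]:
    """Return the needed capabilities Claude can't reach right now."""
    return set() if desktop_open else needed & DESKTOP_ONLY


def asks_before_delete(location: str, via_computer_use: bool) -> bool:
    """Default behavior only. 'connected_folder' is a hypothetical label."""
    # Computer use and a task's own files fall outside this protection.
    return location == "connected_folder" and not via_computer_use


# Organizing a Downloads folder needs local files, so Desktop must be open.
print(blocked_capabilities({"local_files", "web_search"}, desktop_open=False))
# {'local_files'}
print(asks_before_delete("connected_folder", via_computer_use=False))  # True
```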

Schedule recurring work

Ask Claude to run a task on a schedule, like a summary of your inbox every Monday morning. Scheduled tasks can run in the cloud, so they keep going when your computer is off. Learn more in Schedule recurring tasks in Claude Cowork.

Try: "Every weekday at 8 AM, summarize new messages in my team's Slack channels."
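
You don't need code to schedule a task, but a short sketch shows what "every weekday at 8 AM" usually means in practice. The function name is hypothetical, and the sketch assumes a Monday to Friday week in a single local time zone. It doesn't describe Claude's own scheduler.

```python
from datetime import datetime, time, timedelta


def next_weekday_run(now: datetime, at: time = time(8, 0)) -> datetime:
    """Hypothetical helper: the next Monday to Friday run strictly after `now`."""
    candidate = datetime.combine(now.date(), at)
    if candidate <= now:
        # Today's slot has already passed, so start from tomorrow.
        candidate += timedelta(days=1)
    while candidate.weekday() >= 5:
        # weekday() returns 5 for Saturday and 6 for Sunday.
        candidate += timedelta(days=1)
    return candidate


# After Friday's run, the next one lands on Monday.
print(next_weekday_run(datetime(2024, 1, 5, 9, 0)))  # 2024-01-08 08:00:00
```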

Check in from your phone

A task you start at your desk shows up in Claude Mobile too, so you can see how it's going, answer questions from Claude, and redirect the work from anywhere. You can also start a task from your phone, and Claude keeps working in the cloud.

Make Claude your own

  • Skills: Teach Claude how you like a task done, and it follows those steps whenever the task comes up. Learn more in Use skills in Claude.

  • Plugins: Add plugins that bundle skills and connectors for your role. Learn more in Use plugins in Claude.

Choose how much Claude checks with you

A permission setting in the message box controls how independently Claude works:

  • Auto (rolling out as the default on Pro, Max, Ultra, and Team plans): Claude keeps working without stopping to ask about each step, and automated safety checks run before it takes most actions.

  • Manual (default on Enterprise plans, except in the Cowork side panel in Chrome): Claude asks before it takes actions, and you choose whether to allow each one.

You can change the setting at any time, and you can stop or redirect Claude while it works. The setting applies to the whole conversation. For work with real consequences, like sending messages or changing important files, stay close and review what Claude does. Learn more in Use Claude Cowork safely.

You can also set a connector tool to "Always ask." Claude is built to ask before each use of that tool. Learn more in Have Claude always ask before using a connector tool.
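
One way to see how the permission setting and "Always ask" fit together is the minimal sketch here. The names are hypothetical and don't match any Claude API. It assumes the Auto default has already reached your plan, that the Cowork side panel in Chrome defaults to Auto on Enterprise plans, and that "Always ask" applies in both modes.

```python
from enum import Enum


class Mode(Enum):
    AUTO = "auto"
    MANUAL = "manual"


def default_mode(plan: str, chrome_side_panel: bool = False) -> Mode:
    """Hypothetical helper for the defaults listed in this article."""
    if plan.lower() == "enterprise" and not chrome_side_panel:
        return Mode.MANUAL
    # Assumption: Auto has rolled out, and the Enterprise side panel uses it.
    return Mode.AUTO


def asks_first(mode: Mode, tool_always_ask: bool = False) -> bool:
    # Assumption: "Always ask" on a connector tool also applies in Auto.
    return mode is Mode.MANUAL or tool_always_ask


print(asks_first(default_mode("pro")))                        # False
print(asks_first(default_mode("pro"), tool_always_ask=True))  # True
print(asks_first(default_mode("enterprise")))                 # True
```

Under these assumptions, you could leave a conversation on Auto and still review each use of a sensitive tool.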

Pick up where you left off

  • One conversation list: Your quick questions and longer tasks live together in Recents.

  • Memory: Claude uses what it remembers from your chats in the tasks it works on for you.

  • Projects: Keep files, instructions, and context together for related work. Projects work in every conversation.

  • Instructions for Claude: Set preferences that apply to every conversation in Settings > Your Claude (or Settings > Account in the older Settings layout).

What happened to Claude Cowork?

In the new experience, everything Claude Cowork does is available from any conversation. Your existing Cowork tasks, projects, connectors, skills, artifacts, and files carry over, and your Cowork tasks open as they did before, so you can continue them. On Enterprise plans, tasks that ran on your computer need Cowork turned on for both your role and your organization. If your admin turns Cowork off for either one, those tasks open read-only. The model picker and the "Code" tab haven't moved.
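
The Enterprise rule depends on two settings at once, so a small sketch may make it easier to check. The function, its parameters, and the returned labels are hypothetical and only restate the rule in this section.

```python
def task_access(plan: str, ran_on_computer: bool,
                cowork_on_for_role: bool, cowork_on_for_org: bool) -> str:
    """Hypothetical helper: how an existing Cowork task opens."""
    if plan.lower() == "enterprise" and ran_on_computer:
        # Both settings must be on. Either one off makes the task read-only.
        if not (cowork_on_for_role and cowork_on_for_org):
            return "read-only"
    # Every other existing task opens as before and can be continued.
    return "continue"


print(task_access("enterprise", True, True, False))  # read-only
print(task_access("enterprise", True, True, True))   # continue
```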

What's in a new place

  • Cowork tasks: Together with your chats in Recents.

  • Global instructions: The Cowork Global instructions setting is now part of Instructions for Claude in Settings > Your Claude (or Settings > Account in the older Settings layout). Review your instructions there to confirm they say what you want.

  • Web search: There's no web search toggle. Claude searches the web when it helps.

  • Research: Type /deep-research, or click the "+" button below the chat input and choose "Research."

  • Files: Files Claude creates appear alongside the conversation. In Claude Desktop, the folder Cowork saved its work to is still there. Look for Storage folder in Settings. Folders you gave Cowork access to are listed under Trusted folders.

  • Memory from local tasks: Memory from Cowork tasks that ran only on your computer stays with those tasks.

How usage works

Everything you do with Claude counts toward your plan's usage limits. Longer agentic tasks that search the web, run code, or create files generally use more of your limit than a quick question does. While the new experience rolls out, usage may be measured slightly differently for accounts that have it and accounts that don't. Check your current usage in Settings > Usage, and learn more in Usage limit best practices.

Get started

Open Claude and describe what you need, the way you'd brief a colleague. You'll get better results when you include:

  • Your desired outcome: what you want to end up with, like "a one-page summary" or "a spreadsheet with a tab for each region."

  • The format: how you want the result delivered, like a Word document, a slide deck, or a message you can paste into Slack.

  • Inputs Claude will need: the files, links, or apps Claude should work from.
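
If you send similar requests often, you could keep these three parts in a small template. This is a minimal sketch: the function name, the labels, and the example file name are hypothetical, and Claude doesn't require any particular wording.

```python
def build_brief(outcome: str, fmt: str, inputs: list[str]) -> str:
    """Hypothetical helper: combine outcome, format, and inputs into one message."""
    lines = [f"Outcome: {outcome}", f"Format: {fmt}"]
    if inputs:
        # List the inputs only when there are any to mention.
        lines.append("Work from: " + ", ".join(inputs))
    return "\n".join(lines)


# "launch-plan.pdf" is a made-up file name.
print(build_brief("a one-page summary", "a Word document", ["launch-plan.pdf"]))
# Outcome: a one-page summary
# Format: a Word document
# Work from: launch-plan.pdf
```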

Not sure where to start? Ask Claude what it can help with.

Current limitations

  • Add from GitHub isn't supported.

  • Branching a conversation from an earlier point isn't available.

  • Incognito chats still work, but Claude can't create files or run code in them.

  • Search covers your chats and new conversations, but not older Cowork tasks. You can still find older tasks by name in Recents. If you have the new look, you can find them in Library.
