Public links for shared chats

When you share a chat with a public link, anyone who has the link can view a snapshot of that chat. This article covers who can see it, what's included, and how public links interact with search engines like Google.

Public links are available on Free, Pro, Max, and Ultra plans. Team and Enterprise members can share chats only inside their organization. For instructions on turning sharing on and off, see Share and unshare chats.

What a public link does

  • It shares a snapshot of the chat as of the moment you shared it. Messages you send afterward stay private unless you update the snapshot.

  • Anyone with the link can open it. No Claude account is required.

  • It's view-only. Viewers can't continue the chat.

  • Files you attached to the chat are not included.

  • If Claude used your linked accounts in Personal Finance, anyone with the link can see any account figures that appear in your messages or in Claude's responses. They can also see any chart or artifact Claude made, including the figures in it. Learn more in Use Personal Finance in Claude.

  • You can turn it off at any time from the Share menu or from Settings > Privacy > Shared chats. Once it's off, the link stops working.
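If it helps to see these rules as code, here is a minimal sketch of the snapshot behavior. It is an illustration, not how Claude is built: the Chat and PublicLinks classes and their methods are the sketch's own.

```python
import secrets
from dataclasses import dataclass, field
from typing import Optional


@dataclass
class Chat:
    """Hypothetical chat record, not Claude's actual data model."""
    messages: list[str] = field(default_factory=list)
    attachments: list[str] = field(default_factory=list)


class PublicLinks:
    """Hypothetical store that maps link tokens to frozen snapshots."""

    def __init__(self) -> None:
        self._snapshots: dict[str, tuple[str, ...]] = {}

    def share(self, chat: Chat) -> str:
        # A long random string stands in for the real link.
        token = secrets.token_urlsafe()
        # Copy the messages as they are now; attachments are never copied.
        self._snapshots[token] = tuple(chat.messages)
        return token

    def view(self, token: str) -> Optional[tuple[str, ...]]:
        # No account check: holding the token is enough.
        # The tuple is immutable, so a viewer can't add to the chat.
        return self._snapshots.get(token)

    def turn_off(self, token: str) -> None:
        # The link stops resolving; copies made earlier are unaffected.
        self._snapshots.pop(token, None)


chat = Chat(messages=["Hi", "Hello!"], attachments=["budget.xlsx"])
links = PublicLinks()
token = links.share(chat)

chat.messages.append("A later message")
saved_copy = links.view(token)
print(saved_copy)         # ('Hi', 'Hello!')

links.turn_off(token)
print(links.view(token))  # None
print(saved_copy)         # ('Hi', 'Hello!')
```

In this sketch the later message and the attachment never reach the viewer, but the copy taken before the link was turned off survives.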

Can Google or other search engines index my shared chat?

We ask them not to. Every shared chat page carries a "noindex" instruction, which is the standard way to tell Google and other search engines not to show a page in search results. We also don't publish a directory or sitemap of shared chats, and each link is a long random string that can't be guessed.

There are things we can't control:

  • Where the link gets posted. If you (or someone you sent it to) post the link on a public site like a forum, social feed, or blog, anyone who finds it there can open it.

  • Copies. Anyone who can view the page can copy, screenshot, or repost what's in it. Third-party archive and scraping services may save their own copy, and those copies aren't governed by our noindex instruction.

  • Every search engine. Major search engines honor noindex, but we can't guarantee that every crawler on the internet does.
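The last point follows from how noindex works: it's a request the crawler reads after fetching the page, not a lock on the page. The sketch below shows roughly what a well-behaved crawler might check, using the two standard places the instruction can appear (a robots meta tag or an X-Robots-Tag response header). The function names and sample pages are hypothetical, which of the two forms shared chat pages use isn't specified here, and crawler-specific rules are ignored to keep it short.

```python
from html.parser import HTMLParser


def split_directives(value: str) -> set[str]:
    """Turn 'noindex, nofollow' into {'noindex', 'nofollow'}."""
    return {part.strip().lower() for part in value.split(",") if part.strip()}


class RobotsMetaParser(HTMLParser):
    """Hypothetical helper: collects directives from <meta name="robots">."""

    def __init__(self) -> None:
        super().__init__()
        self.directives: set[str] = set()

    def handle_starttag(self, tag, attrs):
        values = dict(attrs)
        if tag == "meta" and (values.get("name") or "").lower() == "robots":
            self.directives |= split_directives(values.get("content") or "")


def may_index(html: str, x_robots_tag: str = "") -> bool:
    """Hypothetical check a polite crawler runs before indexing a page.

    Simplification: crawler-specific rules (e.g. 'googlebot: noindex')
    are not handled.
    """
    parser = RobotsMetaParser()
    parser.feed(html)
    parser.close()
    directives = parser.directives | split_directives(x_robots_tag)
    # Google documents "none" as equivalent to "noindex, nofollow".
    return directives.isdisjoint({"noindex", "none"})


# Hypothetical sample pages.
tagged = '<head><meta name="robots" content="noindex, nofollow"></head>'
plain = "<head><title>Example</title></head>"

print(may_index(tagged))                         # False
print(may_index(plain, x_robots_tag="noindex"))  # False
print(may_index(plain))                          # True
```

By the time this check runs, the crawler already has the page's contents. One that skips the check can keep or republish them anyway.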

The simple rule: treat a public link as public. If you wouldn't post the contents on the open web, don't put them behind a public link.

Frequently asked questions

Does someone need a Claude account to open a public link?

No. Anyone with the link can view the snapshot.

I only sent the link to one person. Is it still public?

Yes. A link sent privately won't land in search results on its own, but whoever has it can forward or post it, and there's no way to limit a public link to specific people.

One of my shared chats showed up in search results. What should I do?

Turn off sharing for that chat (Share menu > set to Private, or Settings > Privacy > Shared chats). The link stops working immediately, so nobody can click through and read the chat. Search engines drop dead and noindexed pages on their own recrawl schedule, so the listing may linger for a while after the link stops working. For Google, you can speed this up with its Remove outdated content tool. If a third-party site saved a copy, you'll need to contact that site directly.

If I turn off a public link, are copies deleted too?

No. Turning it off disables the link on claude.ai, but it can't remove copies, screenshots, or archives someone else already made.

Can Team or Enterprise members create public links?

No. On Team and Enterprise plans, shared chats are visible only to signed-in members of the same organization.
