Share a chat with specific people

You can share a chat with specific people by inviting them by email. This is the default way to share a chat and keeps it private to the people you choose. Invited people can view a snapshot of the chat but can't reply, copy it into their own account, or continue the conversation.

Sharing with specific people is available on all plans (Free, Pro, Max, Ultra, Team, and Enterprise) on claude.ai. If you want anyone with the link to be able to view a chat instead, see Public links for shared chats.

Invite people to a chat

  1. Open the chat and click "Share" in the upper right corner. If you don't see it, click the arrow next to the chat's title and select "Share session" or "Share chat."

  2. Under People with access, enter one or more email addresses.

  3. Click "Send."

Each person gets an email with your name, the chat title, and a link to open the chat. The invite works only for the email address you entered. If someone forwards the email, the link won't open for anyone else.

Note: There's a limit on how many people you can invite in a day. If you hit it, you'll see a message in the share dialog and can try again later.

What invited people can see

Sharing creates a snapshot of the chat at the moment you share it. People you invite see:

  • All messages in the chat up to that point, including artifacts

  • Your name as the person who shared it

They don't see:

  • Messages you send after sharing (unless you update the shared chat, as described in Update a shared chat below)

  • Files you attached to the chat (unless you shared the chat within your organization)

  • Raw data from connectors or MCP tool calls (they see only Claude's final responses)

Shared chats are view-only. Recipients can't continue the chat, copy it to their account, or download files from it.
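
If it helps to see these visibility rules as logic, here is a minimal sketch that filters a chat down to what an invited person would see. It's an illustration only: the Item type, its kind labels, and visible_items are hypothetical names, not part of any Claude API.

```python
from dataclasses import dataclass


# Hypothetical model for illustration; these names are not a Claude API.
@dataclass(frozen=True)
class Item:
    kind: str      # "message", "artifact", "file", or "tool_data"
    position: int  # order of the item in the chat


def visible_items(items, shared_at, within_org):
    """Return the items an invited person would see in the snapshot."""
    visible = []
    for item in items:
        if item.position > shared_at:
            continue  # added after the snapshot was taken
        if item.kind == "tool_data":
            continue  # raw connector or MCP output stays hidden
        if item.kind == "file" and not within_org:
            continue  # attachments show only for sharing within the org
        visible.append(item)
    return visible


chat = [
    Item("message", 1),
    Item("file", 2),
    Item("tool_data", 3),
    Item("artifact", 4),
    Item("message", 5),
]
```

In this example, sharing at position 4 with someone outside your organization shows only the first message and the artifact. Sharing within your organization also shows the attached file.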

If the person doesn't have a Claude account

You can invite any email address. If the person doesn't have a Claude account yet, the invite email takes them to the sign-up page with that email address already filled in. A free account is enough to view the chat. Once they finish signing up, they land on the chat you shared.

A few things to know:

  • The invite shows as Pending in your share dialog until they open it. You can remove a pending invite at any time.

  • Pending invites expire after 30 days if they aren't opened.

  • The person needs to sign up with the exact email address you invited. If they sign in with Google or Apple using a different address, they'll see "You need access."
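
The points above can be sketched as a single check that runs when someone clicks the invite link. This is a simplified model, not how Claude implements it. The Invite type, open_invite, and the result labels are hypothetical.

```python
from dataclasses import dataclass
from datetime import date, timedelta

PENDING_LIFETIME = timedelta(days=30)


# Hypothetical model for illustration; these names are not a Claude API.
@dataclass
class Invite:
    email: str
    sent_on: date
    opened: bool = False   # False means the invite still shows as Pending
    removed: bool = False


def open_invite(invite, signed_in_email, today):
    """Return a label for what happens when the invite link is clicked."""
    if invite.removed:
        return "removed"
    # Pending invites expire after 30 days if they aren't opened.
    if not invite.opened and today - invite.sent_on >= PENDING_LIFETIME:
        return "expired"
    if signed_in_email != invite.email:
        return "needs access"  # a different email sees "You need access."
    invite.opened = True
    return "view chat"
```

In this model, an invite opened with the right address no longer counts as pending, so the 30-day limit stops applying to it.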

Change who has access or stop sharing

To remove someone:

  1. Click "Share" on the chat. If you don't see it, click the arrow next to the chat's title and select "Share session" or "Share chat."

  2. Under People with access, find the person and remove them.

To stop sharing the chat entirely, click "Turn off" in the share dialog. The link stops working for everyone right away.

You can also review everything you've shared from Settings > Privacy under Shared chats. This lists each shared chat with the date and who has access, and lets you turn off sharing per chat.

Update a shared chat

People you invite see the chat as it was when you shared it. If you keep chatting and want them to see the new messages, open the share dialog and click "Update shared chat." This replaces the old snapshot with the current one for everyone who has access.
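
One way to picture this is as a frozen copy of the conversation that changes only when you update it. The sketch below is an illustration under that assumption; the SharedChat class and its methods are hypothetical, not a Claude API.

```python
# Hypothetical model for illustration; these names are not a Claude API.
class SharedChat:
    def __init__(self, messages):
        self.messages = list(messages)        # the live chat only you see
        self.snapshot = tuple(self.messages)  # frozen copy taken when sharing

    def send(self, message):
        """Keep chatting: the live chat grows and the snapshot stays as is."""
        self.messages.append(message)

    def update_shared_chat(self):
        """Replace the old snapshot with a copy of the current messages."""
        self.snapshot = tuple(self.messages)

    def recipient_view(self):
        """Everyone with access reads the same single snapshot."""
        return self.snapshot
```

Because this model keeps just one snapshot, a single update changes what every invited person sees.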

Sharing on Team and Enterprise plans

On Team and Enterprise plans, sharing stays inside your organization unless an admin turns on external sharing:

  • You can invite members of your organization. You can invite people outside it only if an admin has turned on Share chats externally.

  • Under General access, you can choose "Anyone at [your organization]" so any signed-in member with the link can view the chat, unless an admin has turned this option off.

  • Public links aren't available.

  • A coworker who isn't yet a member of your organization counts as outside it, so you can invite them only if an admin has turned on Share chats externally.

  • On Enterprise plans, admins can export audit logs that include sharing activity.
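
The invite and link rules in this list can be summarized in a short sketch. It assumes chat sharing is turned on for the organization and treats membership as a plain set of email addresses. The function names, parameters, and addresses are hypothetical and are not a Claude API.

```python
# Hypothetical helpers for illustration; these names are not a Claude API.
# Assumption: chat sharing is on, and members is a set of email addresses.
def can_invite(email, members, share_externally):
    """Members can be invited; anyone else needs external sharing turned on."""
    return email in members or share_externally


def link_options(org_wide_link_allowed):
    """Link-based choices on Team and Enterprise; public links never appear."""
    return ["Anyone at your organization"] if org_wide_link_allowed else []


members = {"ana@example.com", "ben@example.com"}
```

What matters here is membership. A coworker such as new.hire@example.com uses the same email domain but isn't in the members set, so can_invite treats them like any other outside person.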

Admins control chat sharing in Organization settings > Data and privacy, in the Sharing section:

  • Share chats: Turns chat sharing on or off for your organization. The two settings below apply only while this is on. Turning it off also turns off Share chats externally, so people outside your organization lose access and don't get it back when you turn sharing on again.

  • Share chats with everyone in your organization: On by default. When it's off, members can share only with specific people and groups. Until you turn it back on, chats already shared with everyone open only for the specific people and groups they were shared with.

  • Share chats externally: Off by default. When it's on, members can invite anyone outside your organization by email. Each person signs in with the invited email address and sees a view-only snapshot of that chat. If you turn it off, people outside your organization lose access to shared chats, and turning it back on doesn't restore their access. This setting isn't available for HIPAA-ready organizations or organizations that use customer-managed encryption keys. If you don't see this setting, it isn't available for your organization.
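
These three settings differ in whether switching them off can be undone. Here is a minimal sketch of that interaction, not a description of Claude's internals. The OrgSharing class and its methods are hypothetical, and it assumes Share chats starts on and that external sharing is available for the organization.

```python
from dataclasses import dataclass, field


# Hypothetical model for illustration; these names are not a Claude API.
@dataclass
class OrgSharing:
    share_chats: bool = True          # assumption: starts on in this example
    share_with_everyone: bool = True  # on by default
    share_externally: bool = False    # off by default
    outside_viewers: set = field(default_factory=set)

    def set_share_externally(self, on):
        self.share_externally = on
        if not on:
            self.outside_viewers.clear()  # access is dropped, not paused

    def set_share_chats(self, on):
        self.share_chats = on
        if not on:
            self.set_share_externally(False)  # also turns off external sharing

    def invite_outsider(self, email):
        if not (self.share_chats and self.share_externally):
            raise PermissionError("external sharing is off")
        self.outside_viewers.add(email)

    def outsider_can_view(self, email):
        return email in self.outside_viewers

    def org_wide_link_opens(self):
        # Turning sharing with everyone back on restores organization-wide access.
        return self.share_chats and self.share_with_everyone
```

In this model, turning off sharing with everyone only pauses organization-wide access, while turning off external sharing empties the list of outside viewers for good.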

Open a chat someone shared with you

Click the link in the invite email and sign in with the email address the invite was sent to. If you see "You need access," check which account you're signed in to. The page shows your current account so you can switch if needed.

Frequently asked questions

Can people I invite forward the chat to someone else?

No. The link opens only for the invited email address. They'd need to ask you to add the other person.

Can I give someone edit access or let them continue the chat?

No. Shared chats are view-only.

Does the person I invite know I checked whether they have an account?

Sending an invite doesn't let you check this. We never tell you whether an email address has a Claude account, and every invite looks the same on your end until it's opened.

What happens if I delete the chat?

The shared snapshot is removed and the link stops working.

Can I share from the mobile app?

Not yet. Sharing with specific people is available on claude.ai on the web. You can open a chat shared with you on any device.
