Surveys let admins ask users short, in-product questions about how they're using Claude and review the aggregated answers in the Admin console. This article explains how to create a survey, choose who sees it, and review the results.
Surveys are available in beta for Enterprise plans. Primary Owners, Owners, Admins, and users on custom roles that grant Analytics view access can create and view surveys. While the feature is in beta, organizations using customer-managed encryption keys (CMEK) can't use surveys.
How surveys work
Surveys appear in the Analytics section. Usage analytics show how much your team uses Claude; surveys tell you what people are doing with it and what's getting in their way.
Users see a survey as a small card in Cowork or chat at a natural break in their work. The card shows your organization's name, and each user sees a given survey once. A survey takes about 90 seconds to complete.
Create a survey
To create and schedule a survey:
1. Navigate to Analytics > Surveys.
2. Click the “New survey” button in the upper-right corner.
3. Name your survey. The name is internal only, so users never see it.
4. Set a start and end date. The survey runs for that window and closes automatically.
5. Choose your audience: all members, or one or more groups. To narrow a survey to a specific department or team, select the group or groups that match it. Click “Manage groups” to open your organization's group settings.
6. Choose where the survey appears: Cowork, Chat, or both.
7. Review the questions. You can add or remove questions before the survey goes live.
8. Check the preview and the estimated reach panel, which shows how many users are in your selected audience, how many are active in Cowork or chat, and how many responses to expect.
9. Schedule the survey, or save it as a draft.
The following questions are included by default:
- “What’s the most valuable thing you’ve done with Claude recently? How could you tell the outcome was better than it would have been without Claude?” (text)
- “For the work you described, what (if anything) did Claude change about the time it took?” (multi-select)
- “What’s one way you use Claude that a teammate should copy? Describe it so they could start tomorrow: the setup, habit, or way of prompting they wouldn’t know to do.” (text)
- “If your team lost access to Claude tomorrow, what would break or slow down first?” (text)
What users see
When a survey is live, users in the audience see a card at a natural break in their work: between tasks in Cowork, or after a reply in chat. A survey never interrupts a running task.
The card shows your organization's name and explains that answers go to your organization's admins, not to Anthropic.
Users answer one question at a time.
Dismissing the card declines the survey.
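If you're working out why a user did or didn't see a survey, it can help to read the display rules in this article as a single checklist. The following is a minimal sketch of that checklist, not the product's logic: the `Survey` class and the `should_show_card` function are hypothetical names used for illustration.

```python
from dataclasses import dataclass, field


@dataclass
class Survey:
    """Hypothetical model of a survey's settings."""
    live: bool  # True while the survey's status is Live
    audience: set
    surfaces: set  # for example {"cowork", "chat"}
    seen_by: set = field(default_factory=set)  # users already shown the card


def should_show_card(survey, user, surface, at_natural_break):
    """Hypothetical check: return True only if every display rule is met."""
    return (
        survey.live
        and user in survey.audience
        and surface in survey.surfaces
        and at_natural_break  # between Cowork tasks or after a chat reply
        and user not in survey.seen_by  # each user sees a survey once
    )


# Placeholder users.
survey = Survey(True, {"ana", "ben"}, {"chat"})

print(should_show_card(survey, "ana", "chat", True))    # True
print(should_show_card(survey, "ana", "cowork", True))  # False
```

The second call returns False because this example survey was set to appear only in chat.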
Review results
The Surveys table lists every survey by status (Live, Scheduled, or Closed), along with its audience, window, response count, and response rate.
Open a survey to see its results, which are aggregated while the survey is live:
- Total responses and response rate
- The split between Cowork and chat responses
- Bar charts for multi-select questions
- A feed of written responses tagged by group, surface, and date. Filter the feed by group to read the responses from a single department or team.
You can also close a survey early from the results page.
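As a rough illustration of the headline numbers on the results page, this sketch computes total responses and the Cowork and chat split. The `summarize` function and the sample values are hypothetical.

```python
from collections import Counter


def summarize(response_surfaces):
    """Hypothetical summary; takes one surface name per response."""
    total = len(response_surfaces)
    # Share of responses that came from each surface.
    split = {s: n / total for s, n in Counter(response_surfaces).items()}
    return {"total": total, "split": split}


# Placeholder data: five responses.
responses = ["cowork", "chat", "chat", "cowork", "chat"]
print(summarize(responses))
# {'total': 5, 'split': {'cowork': 0.4, 'chat': 0.6}}
```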
Export responses
You can export each survey as a CSV file from Analytics > Surveys. The export has one row per response, with columns for the submission time, the user's email, their group, and the surface where they responded, plus one column per question. Multi-select answers are separated by semicolons.
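If you analyze the export yourself, split multi-select cells on semicolons before counting them. The following minimal sketch tallies the options for one question, optionally for a single group. The column headers, option labels, sample rows, and the `count_options` function are assumptions for illustration, so check the header row of your own export and adjust the names to match.

```python
import csv
import io
from collections import Counter

# Placeholder export; every header and value here is hypothetical.
SAMPLE = """submitted_at,email,group,surface,valuable_work,time_impact
2025-01-06,a@example.com,Sales,chat,"Drafts, summaries",Option A; Option B
2025-01-07,b@example.com,Support,cowork,Triage,Option B
2025-01-08,c@example.com,Sales,cowork,Research,Option A
2025-01-09,d@example.com,Sales,chat,Planning,
"""


def count_options(csv_file, column, group=None):
    """Hypothetical helper: count multi-select options, optionally per group."""
    counts = Counter()
    for row in csv.DictReader(csv_file):
        if group is not None and row["group"] != group:  # assumed header name
            continue
        # Split on semicolons, trim spaces, and skip blank answers.
        options = (part.strip() for part in row[column].split(";"))
        counts.update(option for option in options if option)
    return dict(counts)


print(count_options(io.StringIO(SAMPLE), "time_impact", group="Sales"))
# {'Option A': 2, 'Option B': 1}
```

The sketch uses Python's `csv` module rather than splitting lines on commas because written answers can contain commas. To read a downloaded file, pass in a file object opened with `newline=""`, as the `csv` documentation recommends.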
Privacy and data handling
Surveys run under your organization's name, and responses go to your organization's admins. Your surveys are treated as your data, so Anthropic accesses them only as necessary to operate the service. CMEK protections are coming soon, but CMEK customers can't use surveys while the feature is in beta. Regulated customers, including HIPAA customers, should not put regulated data, such as protected health information (PHI), into survey responses.
Learn more about viewing usage analytics for Team and Enterprise plans.
