Assign a program to workspaces in Claude Console

Anthropic offers several programs, including verification programs such as the Cyber Verification Program and access to models that might not be generally available. To gain access, go to our Verification Portal, see which programs are available to you, and apply.

Once you’ve applied and been approved for a program, Anthropic issues a “program” to your organization. In order for it to be used, you must assign it to a group of people within the organization. In the Claude Console, a program applies to workspaces, either automatically (for programs like the Cyber Verification Program) or by assignment.

This article covers how to enable programs for the Console.

Before you start

  • Your organization must already have a grant. A grant appears only after Anthropic issues it to your organization. To apply to a specific program, go to our Verification Portal to see which programs are available.

  • In the Console, you need to be an organization Admin. Other roles cannot view or manage grants.

Give a Console workspace access

In the Console, programs are issued to your organization and apply to workspaces. Some programs, such as the Cyber Verification Program, apply automatically to every workspace that meets their requirements. Others need workspaces assigned. A program only applies to API traffic from workspaces that meet its requirements.
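
If it helps to see this rule written out, here is a minimal sketch of it in Python. It is an illustration only, not how the Console is implemented and not an Anthropic API. The class, function, workspace, and requirement names (such as "data_retention") are all hypothetical.

```python
from dataclasses import dataclass, field


# Hypothetical model for illustration; not an Anthropic API.
@dataclass
class Program:
    name: str
    automatic: bool  # True if the program needs no workspace assignment
    requirements: set[str]  # hypothetical requirement labels
    assigned: set[str] = field(default_factory=set)  # assigned workspace names


# Hypothetical model for illustration; not an Anthropic API.
@dataclass
class Workspace:
    name: str
    satisfied: set[str]  # requirements this workspace currently meets


def unmet_requirements(program: Program, workspace: Workspace) -> set[str]:
    """Return the requirements the workspace does not meet yet."""
    return program.requirements - workspace.satisfied


def applies(program: Program, workspace: Workspace) -> bool:
    """A program applies if the workspace is in scope and meets every requirement."""
    in_scope = program.automatic or workspace.name in program.assigned
    return in_scope and not unmet_requirements(program, workspace)


# "data_retention" and the workspace names are hypothetical labels.
cyber = Program("Cyber Verification Program", True, {"data_retention"})
print(applies(cyber, Workspace("research", {"data_retention"})))  # True
print(applies(cyber, Workspace("staging", set())))  # False
```

In this sketch, assignment alone is not enough: an assigned workspace with an unmet requirement still does not get the program.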

Follow these steps:

  1. Sign in to the Console as an organization Admin. Go to Organization settings > Programs. The program card shows whether it applies automatically or needs workspaces assigned.

  2. Select the program to open its page. The Workspaces table shows each workspace's status. A workspace marked with an issue does not meet a requirement yet.

    Hover over the issue to see which requirement is not met.

  3. To give a workspace access, make sure it meets the program's requirements. Open the workspace, select "Manage," then "Programs," and check the Qualifications panel.

  4. Fix each unmet requirement. For the Cyber Verification Program, select "Manage," then "Privacy controls," and turn on data retention. Then select "Rerun."

  5. Confirm that the program shows Active for the workspace.

Troubleshooting

  • The Grants page is missing. Your organization does not have a grant yet, or you are not an organization Admin. Contact your Anthropic account team or your admin.

  • The workspace shows as inactive. Open the workspace, select "Manage," then "Programs," and check the Qualifications panel for an unmet requirement. Fix each unmet requirement and try again.

  • The grant is over its seat limit. Some programs have a seat cap. Assigned workspaces lose access until your organization is back under the limit. Reduce the number of members counted toward the grant, then check again.

  • You are trying to use the default Console workspace. Some programs can't be assigned to the default workspace. If the default workspace isn’t working, assign a different workspace or create a new one.
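
The troubleshooting cases above can be sketched as a checklist you fill in by hand from what you see in the Console. This is a rough illustration rather than an Anthropic tool: the function and its parameters are hypothetical, and it assumes a seat cap of None means the program has no cap.

```python
from typing import Optional


# Hypothetical helper for illustration; not an Anthropic API.
def troubleshoot(
    has_grant: bool,
    is_admin: bool,
    unmet: list[str],  # unmet items from the Qualifications panel
    seats_used: int,
    seat_cap: Optional[int],  # assumption: None means no seat cap
    is_default_workspace: bool,
    allows_default_workspace: bool,
) -> list[str]:
    """Return the suggested fixes that match the observed state."""
    # Without a grant or the Admin role, the Grants page is missing,
    # so the remaining checks are skipped.
    if not has_grant or not is_admin:
        return ["Contact your Anthropic account team or your admin."]

    fixes = [f"Fix unmet requirement: {item}" for item in unmet]
    if seat_cap is not None and seats_used > seat_cap:
        over = seats_used - seat_cap
        fixes.append(f"Reduce members counted toward the grant by {over}.")
    if is_default_workspace and not allows_default_workspace:
        fixes.append("Assign a different workspace or create a new one.")
    return fixes


# Hypothetical values: 12 members counted against a cap of 10.
for fix in troubleshoot(True, True, ["data retention"], 12, 10, False, True):
    print(fix)
```

The sketch collects every matching fix instead of stopping at the first, since more than one issue can affect the same workspace.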
