# Turn on data retention for a Workspace in a zero data retention organization

This article shows you how to turn on 30-day data retention for a Workspace in your Claude Console organization when your organization uses zero data retention (ZDR).

This setting is available only to organizations on the Claude API that use zero data retention. Organizations that already retain data for 30 days don't have it.

## Why a Workspace needs data retention

**[Covered Models](https://support.claude.com/en/articles/15425695-covered-models)**, such as Claude Fable 5.1, require 30-day data retention and aren't available under zero data retention unless Anthropic has expressly authorized it for your organization (for example, under Enterprise Frontier Safeguards). Without that authorization, you need to turn on data retention to use them. Data retention is configured at the Workspace level, so turn it on for each Workspace where you want to use Covered Models.

Requests to Covered Models from a Workspace with retention off return an error like this one:

"In order to access this model, your organization or Workspace must have data retention enabled."

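If you want your application to recognize this error, one option is to look for a distinctive part of the message. The following is a minimal sketch, assuming the response body is JSON with the text at `error.message` and that the wording matches the example message. The `is_retention_error` helper and `RETENTION_HINT` constant are hypothetical names used for illustration.

```python
import json

# Assumption: the live message contains this phrase from the example message.
RETENTION_HINT = "must have data retention enabled"


def is_retention_error(body: str) -> bool:
    """Hypothetical helper: return True if the body looks like the retention error."""
    try:
        payload = json.loads(body)
    except json.JSONDecodeError:
        return False  # Not JSON, so there is no message field to inspect.

    # Assumption: the message is nested under error.message.
    error = payload.get("error") if isinstance(payload, dict) else None
    message = error.get("message") if isinstance(error, dict) else None

    # Compare in lowercase so a change in capitalization doesn't break the match.
    return isinstance(message, str) and RETENTION_HINT in message.lower()


sample_body = json.dumps({
    "error": {
        "message": "In order to access this model, your organization or "
                   "Workspace must have data retention enabled."
    }
})
print(is_retention_error(sample_body))  # prints True
```

Matching on message text stops working if the wording changes, so it's better suited to logging a helpful hint than to driving critical logic.
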
## Before you begin

Make sure that:

- You're an Admin, Owner, or Primary Owner of the organization. Users with other roles who are members of the Workspace can see the setting but can't change it.

- You're working in a Workspace other than the default Workspace. Retention for the default Workspace is managed at the organization level, so create a new Workspace if you need one. Learn more about **[creating and managing Workspaces](https://support.claude.com/en/articles/9796807)**.
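
These prerequisites, together with the requirement that your organization uses zero data retention, can be written as a short checklist. This is an illustrative sketch, not a Console API: the `retention_blockers` function and its parameters are hypothetical, and spelling the roles as plain strings is an assumption.

```python
# Assumption: roles are represented by the display names used in this article.
ROLES_THAT_CAN_EDIT = {"Admin", "Owner", "Primary Owner"}


def retention_blockers(role: str, is_default_workspace: bool, org_uses_zdr: bool) -> list:
    """Hypothetical helper: list the reasons you can't change the setting."""
    blockers = []
    if not org_uses_zdr:
        # Organizations already on 30-day retention don't have the setting.
        blockers.append("organization does not use zero data retention")
    if role not in ROLES_THAT_CAN_EDIT:
        # Other roles can view the setting but can't change it.
        blockers.append("role cannot change the setting")
    if is_default_workspace:
        # The default Workspace follows the organization-level setting.
        blockers.append("default Workspace is managed at the organization level")
    return blockers


print(retention_blockers("Admin", is_default_workspace=False, org_uses_zdr=True))  # prints []
```

An empty list means none of these prerequisites is in your way.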

## Turn on data retention for a Workspace

The setting is on your organization's **Data retention** page, where a dropdown menu at the top of the page lets you pick the organization or a Workspace.

To turn on data retention for a Workspace:

1. Log in to the **[Claude Console](https://platform.claude.com/login)**.

2. Go to the **[Data retention](https://platform.claude.com/settings/privacy)** page.

3. Select the Workspace from the dropdown menu at the top of the page.

4. Select "Standard data retention (30-day retention)" and click "Save."

5. Review and accept the terms in the confirmation dialog. By accepting, you acknowledge that Section F of the **Service Specific Terms** applies to this Workspace and supplements your organization's agreement with Anthropic. Data retention turns on for the Workspace only after you accept.
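
After you accept the terms, one way to confirm the change is to send a small request to a Covered Model with an API key from that Workspace. This is a minimal sketch, using the Messages API endpoint `https://api.anthropic.com/v1/messages` and the `anthropic-version` value `2026-10-21`. The function names and the `WORKSPACE_API_KEY` and `COVERED_MODEL_ID` environment variables are hypothetical, and you supply the model ID yourself.

```python
import json
import os
import urllib.error
import urllib.request

# Messages API endpoint and version header value.
API_URL = "https://api.anthropic.com/v1/messages"
API_VERSION = "2026-10-21"


def build_check_request(api_key: str, model: str) -> urllib.request.Request:
    """Hypothetical helper: build a small POST request for the given model."""
    body = {
        "model": model,
        "max_tokens": 16,
        "messages": [{"role": "user", "content": "Hello"}],
    }
    return urllib.request.Request(
        API_URL,
        data=json.dumps(body).encode("utf-8"),
        headers={
            "x-api-key": api_key,
            "anthropic-version": API_VERSION,
            "content-type": "application/json",
        },
        method="POST",
    )


def check_access(api_key: str, model: str) -> tuple:
    """Hypothetical helper: send the request and return (status code, body)."""
    request = build_check_request(api_key, model)
    try:
        with urllib.request.urlopen(request, timeout=60) as response:
            return response.status, response.read().decode("utf-8")
    except urllib.error.HTTPError as error:
        # Error responses carry a body too; return it so you can read the message.
        return error.code, error.read().decode("utf-8")


# Hypothetical variable names. The request is sent only when both are set.
workspace_key = os.environ.get("WORKSPACE_API_KEY")
model_id = os.environ.get("COVERED_MODEL_ID")
if workspace_key and model_id:
    print(*check_access(workspace_key, model_id))
```

Use a harmless prompt for this check, because it's retained like any other request once retention is on.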

## See which Workspaces have retention on

To check a Workspace's retention setting, go to the **[Workspaces](https://platform.claude.com/settings/workspaces)** page and click the menu button to the right of that Workspace. Select "Data retention" to see whether the Workspace uses **Zero data retention** or **30 day retention**.

## What changes after you turn it on

- The change usually applies to new requests right away. In rare cases, it can take up to an hour.

- Inputs, Outputs, and other data from this Workspace are retained for 30 days by default and may be accessed by Anthropic for safety and security purposes.

- The change isn't retroactive. It applies only to requests sent after you turn on retention.

- Your organization's zero data retention no longer applies to this Workspace while retention is on. Other Workspaces aren't affected.

- Requests to Covered Models from this Workspace's API keys now succeed, as long as your organization already has access to the model. You don't need new API keys.
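
For your own records, the timing and scope rules in this list can be modeled as a lookup by Workspace and send time. This is a rough sketch, assuming you track when retention was turned on for each Workspace and that it hasn't been turned off since. The `retention_status` function, its labels, and the Workspace names are hypothetical, and treating the first hour as retained is a cautious assumption.

```python
from datetime import datetime, timedelta, timezone

# The change can take up to an hour in rare cases.
ROLLOUT_DELAY = timedelta(hours=1)


def retention_status(enabled_at: dict, workspace: str, sent_at: datetime) -> str:
    """Hypothetical helper: label which policy likely covered a request.

    enabled_at maps a Workspace name to the time retention was turned on.
    Assumption: retention has stayed on since that time.
    """
    turned_on = enabled_at.get(workspace)
    if turned_on is None or sent_at < turned_on:
        # Other Workspaces and earlier requests aren't affected.
        return "zero data retention"
    if sent_at < turned_on + ROLLOUT_DELAY:
        # Assumption: treat the first hour as retained, to be cautious.
        return "assume retained"
    return "30-day retention"


noon = datetime(2025, 1, 1, 12, 0, tzinfo=timezone.utc)
enabled = {"research": noon}  # Hypothetical Workspace name and time.

print(retention_status(enabled, "research", noon - timedelta(minutes=5)))  # prints zero data retention
print(retention_status(enabled, "research", noon + timedelta(hours=2)))    # prints 30-day retention
print(retention_status(enabled, "billing", noon + timedelta(hours=2)))     # prints zero data retention
```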

**Important:** This setting covers API requests and responses from the Workspace. It doesn't cover features that need to store data to work, such as the Batch API, the Files API, and Claude Managed Agents sessions. Learn more about **[which features are eligible for zero data retention](https://platform.claude.com/docs/en/manage-claude/api-and-data-retention#feature-eligibility)**.

## Turn off data retention for a Workspace

You can turn retention off again from the **[Data retention](https://platform.claude.com/settings/privacy)** page, unless the Workspace uses customer-managed encryption keys. If a program on the Workspace requires retention, turning retention off removes that program.
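
Before you turn retention off, it may help to preview the outcome of these two rules. This is an illustrative sketch, not a Console API: the `Workspace` class, its fields, the program names, and `preview_turn_off` are all hypothetical, and it assumes you already know which programs require retention.

```python
from dataclasses import dataclass, field


@dataclass
class Workspace:
    """Hypothetical record of the details that affect turning retention off."""
    uses_customer_managed_keys: bool
    # Assumption: maps a program name to whether it requires retention.
    programs: dict = field(default_factory=dict)


def preview_turn_off(workspace: Workspace) -> tuple:
    """Return (allowed, programs that would be removed)."""
    if workspace.uses_customer_managed_keys:
        # Retention can't be turned off, so no programs are removed.
        return False, []
    removed = [name for name, required in workspace.programs.items() if required]
    return True, removed


example = Workspace(False, {"program-a": True, "program-b": False})
print(preview_turn_off(example))  # prints (True, ['program-a'])
```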