Get started with Claude Docs

Claude Docs lets you write living documents with Claude and the people you work with. Ask for a doc in any conversation, and Claude drafts it in front of you, asks clarifying questions up front, and leaves comments explaining its choices. You can edit the doc yourself, ask Claude for the next pass, and share it by link, without moving your work into another tool.

This guide covers creating your first doc, editing it with Claude and your team, and sharing or exporting it when it's ready.

Claude Docs is available on Free, Pro, Max, Ultra, Team, and Enterprise plans. It's on by default, with one exception: on Enterprise plans, it turns on by default on October 15, 2026, and owners can turn it on before then in Organization settings > Artifacts.


How Claude Docs works

A doc is a rich-text document saved to your Claude account. It can include headings, tables, and other formatting, and it can have more than one tab, like sections of a notebook. Every doc you create is saved in the Artifacts tab, so you can find it again from any conversation.

Claude starts from the context it already has. When you ask for a doc, Claude can draw on your files, memory, projects, skills, and the apps you've connected, so you don't start from a blank page.

The person who creates a doc is its owner. Anyone the owner shares it with can view, comment on, or edit it, depending on the access level they're given. Claude works on a doc only when a signed-in person asks it to, and it can't do anything that person doesn't have permission to do. Every change is attributed to whoever made it, whether that's a person or Claude.
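
If it helps to see these rules as logic, here's a minimal sketch of how Claude borrows the permissions of the person who asks and how each change is attributed. It's an illustration, not how Claude Docs is built: the Doc class, its fields, the level names, and the people are all hypothetical.

```python
from dataclasses import dataclass, field

# Hypothetical model for illustration only; this isn't a Claude Docs API.
CAN_EDIT = {"owner", "editor"}


@dataclass
class Doc:
    access: dict  # maps each signed-in person to their access level
    text: str = ""
    history: list = field(default_factory=list)  # who made each change

    def edit(self, person, new_text, via_claude=False):
        # The check uses the person's access even when Claude makes the edit.
        # Someone who isn't signed in (None) has no entry, so the check fails.
        if self.access.get(person) not in CAN_EDIT:
            raise PermissionError("This person can't edit the doc")
        self.text = new_text
        # Attribute the change to whoever made it.
        self.history.append("Claude" if via_claude else person)


doc = Doc(access={"ana": "owner", "ben": "viewer"})
doc.edit("ana", "First draft", via_claude=True)
doc.edit("ana", "Second draft")
```

In this sketch, Claude has no access level of its own, so asking it to edit on behalf of a viewer fails the same way a direct edit would.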

Create a doc

From a conversation

Ask Claude for a doc in any conversation. For example:

  • "Turn the plan we just worked through into a product spec I can share with the team."

  • "Draft this week's status report from my notes and last week's numbers."

  • "Write an onboarding guide for new hires from the benefits deck in my Google Drive."

  • "Pull my notes on this account into a one-page brief for tomorrow's call."

Claude asks a few questions before it starts, then drafts the doc on screen. You can also start your request with /docs, or select "Output" and then "Docs" in the message box.

From the Artifacts tab

  1. Go to the Artifacts tab. If you see your library instead, open it and, if it has tabs, select "Artifacts." If there are no templates on the page, click "New" in the top right.

  2. Select a Docs template from the gallery.

  3. Describe the doc you want.

Where you can create docs

You can ask for a doc wherever you talk to Claude:

  • Claude on web and desktop: Ask in any conversation, or start from the Artifacts tab.

  • Claude Code: Ask Claude to turn the session you're in into a spec, runbook, or readout. On desktop, the doc opens in the side panel. In the terminal, Claude gives you a link to open the doc on the web.

  • Claude app for iOS and Android: Ask for a doc in any conversation and check back later for the result. Open it from the Artifacts tab to view it full screen. You can also edit docs in the app.

Tips for better results

A good request says what the doc is for, who will read it, and what it should cover. "A two-page launch brief for our sales team covering pricing, timing, and the top three customer questions" gets you further than "a launch brief." If the content lives somewhere specific, name the file or connected app Claude should use.

Edit your doc

Nothing is locked while Claude works. You can edit alongside Claude at any time, and the final say is always yours.

Edit directly

Click into the doc and type. Your changes save automatically and appear right away for everyone who has the doc open.

Ask Claude

Ask for changes in the conversation, like "Tighten the intro and add a risks section." Claude edits the doc and tells you what changed.

Use comments

Select text and leave a comment for your collaborators. To ask Claude for an edit, mention @Claude in a comment. Claude replies in the thread, makes the change, and explains what it did and why. Claude also leaves its own comments while drafting, to explain its choices or ask you a question.

Add charts and visuals

Instead of pasting in screenshots, ask Claude to add a chart, diagram, graph, or timeline to your doc. Claude pulls the data from your connected apps and builds the chart in the doc. Charts and diagrams don't update on their own, even when the data comes from a connected app like Salesforce or Google Sheets. To refresh one, ask Claude to pull the latest data.

Work on a doc with your team

People with edit access can work on the same doc at the same time as you and Claude, and everyone's edits appear in real time. Claude always acts with the permissions of the person who asked, so it can't edit a doc for someone who only has view access.


Use Claude Docs with a keyboard

To get into and out of the artifact panel, see Use artifacts with a keyboard or screen reader. That article also explains what focus means, what to do on a Mac laptop or in Safari, and how shortcuts are written. For the full list of shortcuts, including the keys for tables, images, links, and the list of doc tabs, see Claude Docs keyboard shortcuts.

This section refers to a doc's tabs as "doc tabs" so they aren't confused with the Tab key.

Open the list of keyboard shortcuts

Claude Docs has its own list of shortcuts. To open it, press Cmd+/ (Ctrl+/ on Windows) with focus anywhere inside a doc. This works while you're typing and in a doc you can only view. When focus isn't in a text box, pressing ? on its own also opens the list. Escape closes it and returns you to where you were. From the panel's header, Cmd+/ (Ctrl+/ on Windows) instead opens the shortcut list for Claude itself, which doesn't cover artifacts.

Note: On keyboards where / is typed with Shift+7, such as German, Italian, and Nordic layouts, Cmd+/ (Ctrl+/ on Windows) is the numbered list shortcut, so it doesn't open the shortcut list. Press Escape to leave the text, and then press ?.
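
Here's a small sketch that sums up which keys open the Docs shortcut list. The function and its parameters are hypothetical, and it assumes focus is inside a doc and no pop-up is showing.

```python
# Hypothetical helper for illustration only; this isn't a Claude Docs API.
# Assumes focus is inside a doc and no pop-up is showing.
def keys_to_open_shortcut_list(on_windows, in_text, slash_is_shift_7):
    """Return the keys to press, in order, to open the Docs shortcut list."""
    if slash_is_shift_7:
        # Cmd+/ (Ctrl+/) is the numbered list shortcut on these layouts,
        # so leave the text first if needed, then press ? on its own.
        return ["Escape", "?"] if in_text else ["?"]
    # On other layouts, one shortcut works whether or not you're typing.
    return ["Ctrl+/" if on_windows else "Cmd+/"]


# Typing in a doc on Windows with a German layout.
keys = keys_to_open_shortcut_list(True, True, True)
print(keys)  # ['Escape', '?']
```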

Move into and out of the text

In a doc's text, Tab works the way it does in a word processor: it indents a list item, moves to the next table cell, or moves between the title and the body. It doesn't leave the text.

To move into the text:

  1. Press Tab from the panel's header to reach the doc's toolbar. If you can only view or comment on the doc and the list of doc tabs is shown beside the text, the toolbar may have no buttons for you, and Tab then goes to that list.

  2. Keep pressing Tab. You pass the list of doc tabs (if it's shown beside the text) and the comments (if the doc has any), and then reach the text. The number of presses depends on what the doc contains.

To leave the text:

  1. Press Escape. If the formatting toolbar or another pop-up is showing, this closes it.

  2. Press Escape again if you need to. Focus moves to the doc tabs button at the start of the doc's toolbar, which shows the name of the doc tab you're on. If the list of doc tabs is shown beside the text, the button just says "Tabs." In a doc you can only view or comment on, there's no button while the list is shown, and focus moves into the list instead: to the doc tab you're on, or to the row you were last on.

  3. Press Tab to go back toward the text, or keep pressing Escape to reach the artifact panel. On the way back to the text, you pass the list of doc tabs (if it's shown beside the text and you aren't already in it), then the comments (if the doc has any).
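
The steps for moving into and out of the text can be sketched as two small functions: one for the areas Tab passes through, and one for where Escape leaves focus. Both functions and their parameters are hypothetical, and each area is treated as a single step even though it may take several presses to cross.

```python
# Hypothetical helpers for illustration only; these aren't a Claude Docs API.
def areas_from_header(toolbar_has_buttons, tab_list_shown, has_comments):
    """Return the areas Tab passes through, from the panel's header to the text."""
    areas = []
    if toolbar_has_buttons:
        areas.append("toolbar")
    if tab_list_shown:
        areas.append("list of doc tabs")
    if has_comments:
        areas.append("comments")
    areas.append("text")  # the text always comes last
    return areas


def focus_after_escape(popup_showing, can_edit, tab_list_shown):
    """Return where focus lands after one Escape press in the text."""
    if popup_showing:
        return "text"  # this press only closes the pop-up
    if tab_list_shown and not can_edit:
        return "list of doc tabs"  # there's no doc tabs button in this case
    return "doc tabs button"


# An editor in a doc with comments and no list of doc tabs beside the text.
print(areas_from_header(True, False, True))  # ['toolbar', 'comments', 'text']
print(focus_after_escape(False, True, False))  # doc tabs button
```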

Format text

The usual shortcuts work in the text, such as Cmd+B (Ctrl+B on Windows) for bold, and a screen reader announces the result. To use the formatting toolbar instead:

  1. Select some text.

  2. Press Cmd+F6 (Ctrl+F6 on Windows). Focus moves to the formatting toolbar.

  3. Press the Left arrow or Right arrow key to move between its buttons.

  4. Press Return or Space to use a button. To open a button's drop-down, such as text style or list type, press the Down arrow key.

  5. Press Escape or Tab to go back to the text. Your selection is kept.

Focus stays in the toolbar after you use a formatting button, so you can apply more than one format. Tab from the text never reaches this toolbar.

In a doc, move to the formatting toolbar with Cmd+F6 (Ctrl+F6 on Windows) before you use its buttons. If your screen reader's own cursor lands on the toolbar another way, some of its buttons, such as "Comment" and "Link," ask you to press the shortcut first.

Comment in a doc

To add a comment:

  1. Select the text you want to comment on.

  2. Press Cmd+Option+M (Ctrl+Alt+M on Windows). The "Add a comment" box opens with focus in it.

  3. Type your comment. Shift+Return makes a new line, and @ mentions someone.

  4. Press Return to post. Focus moves to your new comment.

Press Escape in the box to discard the draft and go back to the text with your selection kept. Where Claude is available in the doc, a "Send to Claude" checkbox comes before the send button. It starts selected, and after that it stays the way you last left it in that doc.

To read the comments on a doc, press Escape to leave the text, and then press Tab until you reach them (if the list of doc tabs is shown beside the text, you pass it first).

What you reach depends on how wide the panel is:

  • Beside a conversation, the panel is usually narrow, and comments show as icons in the margin. Each press of Tab moves to the next icon, and Return opens it. Comments also show as icons when the doc's page width is set to Wide, or when the list of doc tabs beside the text leaves no room for them.

  • Otherwise, in a wider panel, comments sit beside the text, and Tab moves onto them once. Press the Down arrow or Up arrow key to move between them, and Return or Space to open one.

In an open comment, Return moves into its reply field, and Escape closes it.
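
As a rough sketch of the two layouts, the functions here pick a layout and count how many Tab stops the comments take up. The function names, parameters, and layout labels are hypothetical.

```python
# Hypothetical helpers for illustration only; these aren't a Claude Docs API.
def comment_layout(panel_is_narrow, page_width_is_wide, tab_list_leaves_no_room):
    """Return how comments are shown."""
    # Any one of these conditions turns comments into margin icons.
    if panel_is_narrow or page_width_is_wide or tab_list_leaves_no_room:
        return "icons"
    return "beside text"


def comment_tab_stops(layout, comment_count):
    """Return how many Tab stops the comments take up."""
    if layout == "icons":
        return comment_count  # each icon is its own Tab stop
    # Beside the text, the comments share one stop; arrow keys move between them.
    return min(comment_count, 1)


narrow = comment_layout(True, False, False)
wide = comment_layout(False, False, False)
print(comment_tab_stops(narrow, 4))  # 4
print(comment_tab_stops(wide, 4))  # 1
```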


Share a doc

Docs start private to you. Share a doc the way you share any artifact: open it and click "Share." Learn more about sharing artifacts.

A few things are different for docs:

  • Access levels: People you share a doc with can view, comment on, or edit it, depending on the access level you give them. They can export most docs at any access level, even if you invited them from outside your organization.

  • Outside your organization: Where your plan and your organization's settings allow it, you can invite people by email or turn on "Anyone with the link." People you invite sign in to Claude to open the doc. Learn more about opening an artifact you were invited to. People who use the link can only view the doc. They can open most docs created after 4 PM PT on December 14, 2026, without signing in, but older docs require sign-in. People who aren't signed in won't see comments, charts, diagrams, or some other parts of the doc. Free plans can't send invitations, and email invitations are off by default on Enterprise plans.

  • People you invite from outside your organization: They can ask their own Claude to work on the doc, within the access you gave them. Learn more about what people you invite can do.

Who you can share with

  • Team and Enterprise plans: Invite specific people or a group, or share with everyone in your organization. You can also share outside your organization when an Owner allows it.

  • Free, Pro, Max, and Ultra plans: Share with anyone who has the link. On Pro, Max, and Ultra plans, you can also invite people by email.

People you invite, and people in your organization, need a Claude account to open a doc. Most docs created after 4 PM PT on December 14, 2026 and shared with "Anyone with the link" open without one.
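
Here's a minimal sketch of the sign-in rule, which also shows where the cutoff falls in UTC. The function and the route names are hypothetical. Most docs created after the cutoff and shared by link open without sign-in, so the sketch returns "usually not" for them.

```python
from datetime import datetime, timedelta, timezone

# Pacific Time is UTC-8 in December, so 4 PM PT is midnight UTC on December 15.
PACIFIC_STANDARD = timezone(timedelta(hours=-8))
CUTOFF = datetime(2026, 12, 14, 16, 0, tzinfo=PACIFIC_STANDARD)


# Hypothetical helper for illustration only; this isn't a Claude Docs API.
def needs_sign_in(route, created_at):
    """route is "invite", "organization", or "link"; created_at has a time zone."""
    if route != "link":
        return "yes"  # invited people and organization members need an account
    if created_at <= CUTOFF:
        return "yes"  # older docs need sign-in
    return "usually not"  # most docs created after the cutoff open without sign-in


older = datetime(2026, 12, 14, 23, 0, tzinfo=timezone.utc)  # 3 PM PT
newer = datetime(2026, 12, 15, 1, 0, tzinfo=timezone.utc)  # 5 PM PT
print(needs_sign_in("link", older))  # yes
print(needs_sign_in("link", newer))  # usually not
```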

Access levels

  • Viewers can read the doc.

  • Commenters can read and comment on the doc.

  • Editors can read, edit, and comment on the doc.

People can export most docs you share with them, at any access level. That includes people you invite from outside your organization. Viewers, Commenters, and people from outside your organization are asked to confirm each export.

Only the owner can rename or delete a doc.

Important: Deleting a doc is permanent. There's no trash, and the doc becomes unavailable to everyone you shared it with after you delete it.
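
The access levels can be sketched as a lookup table, with a separate check for who's asked to confirm an export. The names are hypothetical, and the sketch assumes the doc is one that can be exported and that the owner can do everything an Editor can.

```python
# Hypothetical model for illustration only; this isn't a Claude Docs API.
# Assumes the doc can be exported (true of most docs).
VIEWER = {"read", "export"}
COMMENTER = VIEWER | {"comment"}
EDITOR = COMMENTER | {"edit"}
# Assumption: the owner has Editor access plus the owner-only actions.
OWNER = EDITOR | {"rename", "delete"}

ACTIONS = {
    "viewer": VIEWER,
    "commenter": COMMENTER,
    "editor": EDITOR,
    "owner": OWNER,
}


def can(level, action):
    """Return True if this access level allows the action."""
    return action in ACTIONS[level]


def confirms_export(level, outside_organization):
    """Return True if this person is asked to confirm each export."""
    return outside_organization or level in {"viewer", "commenter"}


print(can("editor", "delete"))  # False
print(confirms_export("editor", outside_organization=True))  # True
```

Each level builds on the one before it, which is why export appears at the lowest level and carries through to the rest.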

Export a doc

To export a doc, click "Export" and choose a format:

  • Word (.docx)

  • PDF (.pdf)

  • Markdown (.md)

  • HTML (under "More formats")

  • Plain text (under "More formats")

  • Google Docs

You can also ask Claude to turn a doc into a presentation with Claude Slides.


Usage

Claude Docs counts toward your plan's usage limits, like the rest of your work with Claude. Larger requests, like drafting a long doc from several sources, use more of your limit than a typical message. Learn more about how usage and length limits work.


Turn on Claude Docs for your organization

This section is for Owners and Primary Owners on Team and Enterprise plans.

Owners turn Claude Docs on or off in Organization settings > Artifacts. On Enterprise plans, owners can also limit it to specific groups with custom roles. Learn more in the Artifacts admin guide for Team and Enterprise plans, which also covers offboarding and the Compliance API.


Current limitations

A few things to be aware of:

  • Version history: When the artifact panel is too narrow to show version history beside the text, it opens over the text instead, and Tab from the doc's toolbar doesn't reach it yet.

  • Charts and diagrams: Charts and diagrams don't update automatically. Ask Claude to pull the latest data from your connected apps.

  • Compliance logging: Activity inside a doc, like edits and comments, isn't recorded in the Compliance API yet.

  • Mobile: You can't change sharing settings in the Claude app for iOS and Android.

  • VoiceOver and typing: In Chrome versions 150 to 152, and in Claude Desktop, VoiceOver doesn't read text as you type or move through it in a doc. Use Chrome 153 or later. Safari works for docs too.

  • Zero data retention (ZDR) for Claude Code: In organizations with zero data retention for Claude Code, Claude Docs isn't available in Claude Code. It's available in chat and Cowork, but it isn't covered by zero data retention.
