# Let team members run smart reports for specific groups

Smart reports show how your organization uses Claude. By default, only Primary Owners, Owners, Admins, and members in custom roles with analytics view access can create and view smart reports. With delegated access, you can let team leads or department heads run smart reports without making them admins. These delegates can report only on the groups, departments, or cost centers you choose, and they see only the reports they ran or that others share with them.

Smart reports are available on Claude Enterprise plans. They aren’t available for organizations using customer-managed encryption keys (CMEK), a HIPAA configuration, or a hybrid deployment. Smart reports are also unavailable for Claude Code for Claude Enterprise organizations that use zero data retention.

**Important:** Smart reports help you understand adoption and plan your investment in Claude. They aren't designed for, and should not be used for, evaluating individual performance or making employment decisions.

## Who can manage access for smart reports

To manage access to smart reports, you must be an Owner or Primary Owner, or in a custom role with both the **Analytics** permission and the **Identity & Access** permission. If you don’t have one of these roles, you won’t see the **Manage access** button.
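
If it helps to see the rule as logic, here is a minimal Python sketch. It isn't a Claude API: the function and parameter names are hypothetical, and it assumes both permissions must come from the same custom role.

```python
# Hypothetical model of the rule above, not a Claude API.
BUILT_IN_MANAGERS = {"Owner", "Primary Owner"}
REQUIRED_PERMISSIONS = {"Analytics", "Identity & Access"}


def can_manage_access(built_in_role: str, custom_roles: list[set[str]]) -> bool:
    """Return True if this member should see the Manage access button."""
    if built_in_role in BUILT_IN_MANAGERS:
        return True
    # Assumption: a single custom role must include both permissions.
    return any(REQUIRED_PERMISSIONS <= perms for perms in custom_roles)
```

Under this reading, a custom role with only the **Analytics** permission isn't enough to manage access.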

## Before you begin

- Your organization must be on a Claude Enterprise plan with "Smart reports" turned on in **Organization settings > Capabilities > Analytics**.

- The people you add must be on the **Custom roles** access level, which is set per member in **Organization settings > Members**.

## Step 1: Open Manage access

Go to **[Analytics > Smart reports](https://claude.ai/analytics/insights)** and click "Manage access." The **Who can run reports** screen opens.

The line at the top tells you which roles can run reports. Admins and owners can always run reports.

## Step 2: Add a person

Under **Add people**, type a name or email and pick the person.

Users who aren't on the **Custom roles** access level appear greyed out with the label **Not on Custom roles**. Change their access level in **[Organization settings > Members](https://claude.ai/admin-settings/members)**, then close and reopen **Manage access** and add them.

## Step 3: Choose what they can report on

The person appears under **People with access**, with the columns **Person** and **Can run reports on**. Nothing is saved for them until you choose a scope.

1. If your organization has more than one kind of scope, select **Group**, **Department**, or **Cost center** in the first dropdown menu.

  1. Groups come from **[Organization settings > Groups](https://claude.ai/admin-settings/groups)**.

  2. Departments and cost centers are offered only if your identity provider provisions members through SCIM with those attributes.

2. Select the group, department, or cost center values in the second dropdown menu.

Each change is saved as soon as you make it, and the screen shows "Saved."

If you click "Close" while someone still has no scope, or their last change couldn't be saved, the screen asks "Close without saving?" and explains that their access isn't saved.
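
The two conditions that trigger this prompt can be sketched in Python. The `Row` type, its fields, and the sample names are hypothetical stand-ins for a row under **People with access**, not part of the product.

```python
from dataclasses import dataclass, field


# Hypothetical stand-in for one row under People with access.
@dataclass
class Row:
    person: str
    scope: set[str] = field(default_factory=set)  # values chosen so far
    last_save_ok: bool = True  # False if the last change couldn't be saved


def unsaved_people(rows: list[Row]) -> list[str]:
    """List the people whose access isn't saved yet."""
    return [r.person for r in rows if not r.scope or not r.last_save_ok]


rows = [
    Row("ana", {"Sales"}),
    Row("ben"),  # added, but no scope chosen
    Row("cy", {"Support"}, last_save_ok=False),
]
# A non-empty list corresponds to the "Close without saving?" prompt.
print(unsaved_people(rows))  # ['ben', 'cy']
```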

Keep in mind:

- You can select up to 50 values of each kind (groups, departments, or cost centers) per person.

- A delegate (a person you add here) can run reports only on what you assign. They never get a whole-organization option.
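
The scope rules in this step can be sketched as a small check. This is an illustration, not how the product validates input: the function, kind names, and messages are hypothetical.

```python
MAX_PER_KIND = 50  # up to 50 of each kind per person
SCIM_KINDS = {"department", "cost_center"}  # hypothetical kind names


def scope_problems(scope: dict[str, set[str]], scim_attributes: set[str]) -> list[str]:
    """Return the reasons a scope isn't valid (empty if it's fine)."""
    # Departments and cost centers need matching SCIM attributes.
    offered = {"group"} | (SCIM_KINDS & scim_attributes)
    problems = []
    if not any(scope.values()):
        problems.append("no scope chosen")
    for kind, values in scope.items():
        if kind not in offered:
            problems.append(f"{kind} is not offered")
        elif len(values) > MAX_PER_KIND:
            problems.append(f"too many values for {kind}")
    return problems


# Departments aren't offered when SCIM doesn't provide that attribute.
print(scope_problems({"department": {"Finance"}}, set()))
# ['department is not offered']
```

A whole-organization scope isn't one of the offered kinds, so this check rejects it too.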

**Note:** People you give access to aren’t notified. They can view smart reports by clicking their name in the lower-left corner of Claude, then going to **[Analytics > Smart reports](https://claude.ai/analytics/insights)**.

## What happens automatically

The first time you save a delegate, smart reports creates two things in your organization:

- A group named **Smart Reports delegates**

- A custom role named **Smart Reports delegates**, assigned to that group, with the **Smart Reports delegated admin** permission

Every person you add is placed in this group, which is how they get permission to run reports. We recommend that you don’t edit these roles manually.
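
The path from person to group to role to permission can be sketched in Python. The group, role, and permission names come from this article; the `Org` and `Role` types and both functions are hypothetical and only approximate the behavior.

```python
from dataclasses import dataclass, field

NAME = "Smart Reports delegates"  # used for both the group and the role
PERMISSION = "Smart Reports delegated admin"


# Hypothetical data model, not a Claude API.
@dataclass
class Role:
    group: str  # simplification: each role is assigned to one group
    permissions: set[str]


@dataclass
class Org:
    groups: dict[str, set[str]] = field(default_factory=dict)
    roles: dict[str, Role] = field(default_factory=dict)


def save_delegate(org: Org, person: str) -> None:
    """Create the group and role on the first save, then add the person."""
    if NAME not in org.groups:
        org.groups[NAME] = set()
        org.roles[NAME] = Role(group=NAME, permissions={PERMISSION})
    org.groups[NAME].add(person)


def has_permission(org: Org, person: str) -> bool:
    """Check whether any role on one of the person's groups grants the permission."""
    return any(
        PERMISSION in role.permissions and person in org.groups.get(role.group, set())
        for role in org.roles.values()
    )
```

In this model, removing the permission from the automatic role takes it away from everyone who relies on that role, which is one reason manual edits are risky.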

The following badges can appear on a person's row:

- **Not on Custom roles**: the person's access level changed after you added them. Change it back in **[Organization settings > Members](https://claude.ai/admin-settings/members)**.

- **Needs the permission**: the person doesn’t hold any role that grants permission to run smart reports (for example, they were removed from the **Smart Reports delegates** group). Click **Add to the Smart Reports delegates role** on their row to add them back. If the automatic role itself lost the permission, restore it in **[Organization settings > Roles](https://claude.ai/admin-settings/roles)** first.
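
As a troubleshooting aid, this sketch maps a badge on a person's row to its fix. The function and parameters are hypothetical.

```python
def badge_fix(badge: str, auto_role_has_permission: bool) -> str:
    """Return the fix for one badge. Hypothetical helper."""
    if badge == "Not on Custom roles":
        return "Change the access level in Members"
    if badge == "Needs the permission":
        if auto_role_has_permission:
            return "Add to the Smart Reports delegates role"
        # If the automatic role itself lost the permission, restore it first.
        return "Restore the permission in Roles first"
    raise ValueError(f"unknown badge: {badge}")
```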

## What a delegate sees and can do

- In **Analytics**, delegates see only **Smart Reports**. Their list is titled **Your reports** and contains only the reports they ran.

- When they click "New report," the **People in scope** menu offers only the groups, departments, or cost centers you assigned. All of them are selected to start, and the delegate can narrow the selection.

- Delegates can share their reports with other members of your organization and download them, the same way admins can.

- The attributed view, which shows user emails and session IDs, appears only when your organization's **Allow attribution to individual users** setting is on.

- The same privacy guardrails apply to reports delegates run. Learn more about **[privacy guardrails in smart reports](https://support.claude.com/en/articles/16893491-get-started-with-smart-reports#h_7b22bb48c1)**.

- Reports run by delegates count toward your organization's monthly smart reports limit and share the same limit on reports running at once.

Delegates cannot:

- Run a report on the whole organization, or on anything outside their assigned scope

- See reports other people ran, unless someone shares the report with them

- Rename, archive, or delete reports

- Open **Manage access** or change who can run reports
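
The run and view limits above come down to a subset check and an ownership check, sketched here in Python. The `Report` type, the `(kind, value)` representation of a scope, and the sample names are hypothetical.

```python
from dataclasses import dataclass, field

Scope = set[tuple[str, str]]  # hypothetical: (kind, value) pairs


@dataclass
class Report:
    run_by: str
    shared_with: set[str] = field(default_factory=set)


def can_run(selection: Scope, assigned: Scope) -> bool:
    """A delegate may narrow their assigned scope but never widen it."""
    return selection <= assigned


def can_view(person: str, report: Report) -> bool:
    """Delegates see reports they ran and reports shared with them."""
    return person == report.run_by or person in report.shared_with


assigned = {("group", "Sales"), ("group", "Support")}
print(can_run({("group", "Sales")}, assigned))  # True
print(can_run({("group", "Legal")}, assigned))  # False
```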

## Change or remove access

- **To change what someone can report on**, open **Manage access** and change their selections. The new selection replaces their previous scope. Reports they already ran stay available to them.

- **To remove someone**, click the "✕" (**Remove**) button on their row. Their access is removed right away, and you'll see a confirmation that they can no longer run reports. If only the automatic role uses the **Smart Reports delegates** group, they are also removed from that group. Otherwise, remove them from the group yourself in **Organization settings > Groups**. Once they no longer hold the permission, they can't open smart reports, including the reports they ran. Reports they already downloaded aren't affected.

- **When a user is removed from your organization**, they can no longer run reports. Their saved scope is usually removed at the same time. If your identity provider removes users through SCIM, remove them in **Manage access** first so their old scope isn't kept if they're added back later.

- **When a group is deleted, or a department or cost center value no longer exists**, it disappears from the person's row and from their selections. If a delegate tries to run a report with a selection that no longer exists, the report is refused and they can pick again. You can also open their row and choose new values.
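
Two of these cases, removing someone and handling deleted values, can be sketched as follows. The functions and their parameters are hypothetical simplifications of the behavior described above, not a Claude API.

```python
AUTO_ROLE = "Smart Reports delegates"


def remove_delegate(person: str, scopes: dict[str, set[str]],
                    group_members: set[str], roles_using_group: set[str]) -> bool:
    """Remove access. Return True if you still need to edit the group by hand."""
    scopes.pop(person, None)  # the saved scope is dropped right away
    if roles_using_group == {AUTO_ROLE}:
        group_members.discard(person)  # only the automatic role uses the group
    return person in group_members


def current_scope(assigned: set[str], existing: set[str]) -> set[str]:
    """Values that no longer exist drop out of the person's scope."""
    return assigned & existing


def report_allowed(selection: set[str], assigned: set[str],
                   existing: set[str]) -> bool:
    """Refuse a report whose selection includes a value outside the current scope."""
    return selection <= current_scope(assigned, existing)
```

When another role also uses the group, `remove_delegate` leaves the person in it and returns `True`, which corresponds to the manual step in **Organization settings > Groups**.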

## Frequently asked questions

### Can I grant the permission through my own roles instead of the automatic one?

Yes. In **Organization settings > Roles**, the **Smart Reports delegated admin** permission appears under **Product controls**. Adding it to a role isn't enough on its own: each person still needs a scope. Open **Manage access** on the smart reports page, add each person, and choose what they can report on.
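
A minimal sketch of the combined requirements, with hypothetical function and parameter names. It assumes the permission counts no matter which custom role grants it, and it includes the **Custom roles** access level that custom roles require.

```python
PERMISSION = "Smart Reports delegated admin"


def delegate_can_run_reports(access_level: str, role_permissions: list[set[str]],
                             scope: set[str]) -> bool:
    """Hypothetical check: all three conditions must hold."""
    on_custom_roles = access_level == "Custom roles"
    # Assumption: any custom role can grant it, automatic or your own.
    has_permission = any(PERMISSION in perms for perms in role_permissions)
    return on_custom_roles and has_permission and bool(scope)


# The permission alone isn't enough without a scope.
print(delegate_can_run_reports("Custom roles", [{PERMISSION}], set()))  # False
```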

### Why is someone greyed out when I try to add them?

They aren't on the **Custom roles** access level, which custom roles (including the automatic one) require. Change it in **Organization settings > Members**, or in your identity provider if it sets access levels.

### Can a delegate see individual users' names or emails?

Only if your organization's **Allow attribution to individual users** setting is on. It is off by default.