Set up Salesforce in Claude for your organization

Salesforce in Claude is a plugin built by Salesforce that brings your organization's Salesforce data and workflows into Claude. This article walks admins through enabling the plugin and connecting Salesforce for your organization.

For end-user instructions, see Use Salesforce in Claude.

Salesforce in Claude is available in beta on all paid plans for organizations that Salesforce approves through its beta sign-up. It currently works in chat and in Claude Cowork (web and desktop).

What's included

Salesforce in Claude bundles:

  • 37 sales skills built by Salesforce, covering workflows like renewal prep, quarterly business review (QBR) decks, pipeline coverage, and meeting follow-up.

  • The Salesforce and Slack connectors, so the plugin works without connecting each service separately.

  • A setup skill that runs the first time a user opens the plugin. It learns the user's role and book of business and personalizes the skills to them.

Before you begin

To be eligible for the beta, your organization needs access to the latest Sales Cloud Enterprise Edition.

Step 1: Request access to the Salesforce in Claude plugin (Salesforce admins)

Before you can install the Salesforce in Claude plugin, an admin on your Salesforce account needs to request access through AgentExchange:

  1. Fill out the form to request access to the Salesforce in Claude plugin. Once Salesforce approves the request, admins receive an acceptance email that links to a Salesforce help article with setup instructions.

  2. Complete the setup instructions linked in your acceptance email.

Step 2: Enable Salesforce in Claude for your organization (Claude admins)

After you complete step 1, choose your installation preference and activate the Salesforce Model Context Protocol (MCP) connector. You need Primary Owner or Owner access to the Claude organization to complete these steps.

To choose your installation preference:

  1. Find Salesforce Marketplace.

  2. Choose an installation preference for the groups that should use the plugin: installed by default, available for install, or required. Learn more about controlling plugin distribution.

To activate and configure the Salesforce MCP connector:

  1. Your Salesforce admin follows Salesforce's setup guide to turn on the Salesforce MCP server.

  2. The admin sends you the External Client App's consumer key and consumer secret.

  3. In Claude, go to Organization settings > Connectors and select "Salesforce (Beta)." Enter the consumer key in the OAuth client ID field and the consumer secret in the OAuth client secret field, then save.

After that, each member signs in to Salesforce with their own account the first time they use the plugin.

Step 3: Activate the Salesforce in Claude plugin (members of your organization)

After you complete steps 1 and 2, members of your organization can turn on and use the plugin.

If you're a member of an organization and want to learn how to use the plugin, see Use Salesforce in Claude.

What Claude can see and do in Salesforce

Claude signs in with each user's own Salesforce account and sees only what that user's existing Salesforce permissions already allow. By default, Claude asks the user to approve each proposed change before writing it to Salesforce.
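
The two rules above (access limited to the user's permissions, and approval before each write) can be modeled with a minimal sketch. It is an illustration, not how Claude or Salesforce implement these checks: the User class, the per-record permission sets, the approve callback, and the sample records are all hypothetical, and real Salesforce permissions are more granular.

```python
from dataclasses import dataclass


@dataclass
class User:
    """Hypothetical model: permissions simplified to sets of record IDs."""
    name: str
    readable: set
    writable: set


def visible_records(user, records):
    """Return only the records this user is allowed to read."""
    return {rid: rec for rid, rec in records.items() if rid in user.readable}


def apply_change(user, records, record_id, updates, approve):
    """Write updates only if permissions allow it and the user approves."""
    if record_id not in user.writable:
        return "denied"      # no write permission, so no approval prompt
    if not approve(record_id, updates):
        return "rejected"    # the user declined, so nothing is written
    records[record_id].update(updates)
    return "written"


# Hypothetical sample data.
records = {"opp-1": {"stage": "Proposal"}, "opp-2": {"stage": "Discovery"}}
rep = User("Example Rep", readable={"opp-1"}, writable={"opp-1"})

# The lambda stands in for a user clicking approve.
result = apply_change(rep, records, "opp-1", {"stage": "Negotiation"},
                      approve=lambda rid, updates: True)
```

In this model, approval is an extra check on top of permissions: it can stop a change the user is allowed to make, but it can't grant access the user doesn't have.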