This guide is for Owners and Primary Owners of Team and Enterprise plans. It explains how to turn on artifacts for your organization, choose which templates users can start from, control who has access, and manage whether artifacts can be shared outside your organization.
Turn on artifacts for your organization
To change organization settings, you need to be an Owner or Primary Owner, or in a custom role (Enterprise plans) with the appropriate admin permissions.
First, turn on "Cloud code execution and file creation" in Organization settings > Capabilities.
Navigate to Organization settings > Artifacts.
Turn on Artifacts.
This lets users create and publish artifacts to a shareable Anthropic-hosted page, and share artifacts within your organization.
Important: Turning Artifacts off stops everyone, including the users who made them, from opening, editing, downloading, or sharing your organization's artifacts in Claude. Links they already shared, including public links and links for people invited by email, stop working until you turn Artifacts back on. Turning Artifacts off doesn't delete anything, but nobody can open an artifact to restart it. Legacy artifacts and live artifacts keep working, and so do links already shared to them or to chat or Cowork files. However, links shared by republishing one of these as an artifact do stop working.
Choose which templates users can start from
Templates are the starting points users pick when they create an artifact.
| Template | What users can do with it |
| --- | --- |
| Slides | Start decks they can present, restyle with a design system, and export to PowerPoint |
| Design | Lay out screens, flows, and graphics as artboards they can edit by hand |
| Design systems | Capture colors, fonts, and components once so Claude applies them to new decks and designs |
| Docs | Start docs their team reads, comments on, and edits in place while Claude keeps them current |
| Data | Build dashboards, data stories, narrated short videos, and letters from a data warehouse or connected apps, with each chart showing its query and when it was last refreshed |
| Motion (beta) | Make animated explainers, charts, and walkthroughs from their content, and export them as MP4 video. Team and Enterprise plans only |
| Sheets (beta) | Build spreadsheets with Claude, with formulas across tabs, and edit the same cells together |
| Whiteboards (beta) | Think through ideas with Claude on a shared board |
To enable a template:
Navigate to Organization settings > Artifacts.
Under Templates, turn on the templates you want to make available.
Note: Turning a template off doesn't affect artifacts users already made with that template.
Defaults:
Docs, Slides, and Design: On by default on Team plans. On Enterprise plans, they turn on by default on October 15, 2026. Turn any of them off before then if you don't want them on.
Motion: On by default on Team plans, and off by default on Enterprise plans.
Data: On by default on Team plans. On Enterprise plans, it turns on by default on November 20, 2026. You can turn it on sooner.
Sheets and Whiteboards (beta): On by default on Team plans, and off on Enterprise plans until an Owner turns them on.
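
The defaults above depend on both the plan and the date, so a small lookup can help when planning a rollout. This is a minimal sketch, not a Claude API: the function, the dictionary, and the plan labels are hypothetical, and it assumes nobody has changed a setting and that a default takes effect on the listed date itself. Design systems is left out because the list above doesn't give a default for it.

```python
from datetime import date

# Hypothetical lookup built from the defaults listed above.
# None means the list above gives the template as off by default on Enterprise plans.
ENTERPRISE_ON_DATE = {
    "Docs": date(2026, 10, 15),
    "Slides": date(2026, 10, 15),
    "Design": date(2026, 10, 15),
    "Data": date(2026, 11, 20),
    "Motion": None,
    "Sheets": None,
    "Whiteboards": None,
}


def is_on_by_default(template, plan, today):
    """Return the default state, assuming nobody changed the setting."""
    on_date = ENTERPRISE_ON_DATE[template]  # KeyError for unlisted templates
    if plan == "team":
        return True  # every listed template defaults to on for Team plans
    # Assumption: the default applies starting on the listed date.
    return on_date is not None and today >= on_date


print(is_on_by_default("Data", "enterprise", date(2026, 11, 1)))  # False
print(is_on_by_default("Docs", "enterprise", date(2026, 11, 1)))  # True
```
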
Manage Claude Data beta features
Certified queries and live sharing have their own settings under Data in Templates. These settings are hidden when Data is off. Both are on by default on Team plans and off by default on Enterprise plans.
| Setting | What it controls |
| --- | --- |
| Certified queries | Whether users can certify queries so Claude reuses them across your organization |
| Live sharing | Whether people in your organization who don't have a dashboard's connector can see results from the connection of the editor who shared it |
When you turn on Certified queries, pick the marketplace and plugin that store your certified queries. If you clear that choice, existing certifications go away. They come back if you select the same plugin again.
If you turn off Live sharing, people who open a dashboard are asked to connect the data source themselves.
Learn more in Get started with Claude Data.
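
One way to picture why certifications go away and come back is that they stay tied to the marketplace and plugin that store them. The sketch below is a hypothetical model of that behavior, not how Claude stores them: the class, its methods, and the sample names are made up, and it assumes only the selected plugin's certifications are in effect.

```python
class CertifiedQueries:
    """Hypothetical model: certifications are kept per (marketplace, plugin)."""

    def __init__(self):
        self._stored = {}  # (marketplace, plugin) -> set of query names
        self._selected = None

    def select(self, marketplace, plugin):
        self._selected = (marketplace, plugin)

    def clear_selection(self):
        # Only the choice is cleared; the stored sets are left untouched.
        self._selected = None

    def certify(self, query):
        if self._selected is None:
            raise ValueError("select a marketplace and plugin first")
        self._stored.setdefault(self._selected, set()).add(query)

    def in_effect(self):
        # Assumption: only the selected plugin's certifications apply.
        return sorted(self._stored.get(self._selected, set()))


store = CertifiedQueries()
store.select("example-marketplace", "example-plugin")  # hypothetical names
store.certify("monthly_revenue")
store.clear_selection()
print(store.in_effect())  # []
store.select("example-marketplace", "example-plugin")
print(store.in_effect())  # ['monthly_revenue']
```
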
Standalone Claude Design at claude.ai/design
Standalone Claude Design at claude.ai/design closes on December 14, 2026. Until then, it has its own setting in Organization settings > Claude Design, separate from the Design template. Users' existing projects stay at claude.ai/design until it closes, and up to 60 of them also appear in the Artifacts tab.
A project or design system that moves to Claude becomes an artifact. To let users move their projects and design systems, keep Artifacts and Design systems on for your organization. On Enterprise plans with custom roles, each user's role needs both as well. Learn more in Move from standalone Claude Design to Claude.
Manage sharing outside your organization
Two separate settings control what users can share outside your organization. Turning on one doesn't turn on the other. For what users see and which artifacts can't leave your organization, see Share artifacts.
External sharing
External sharing lets users share artifacts with anyone who has the link.
Navigate to Organization settings > Artifacts.
Turn on External sharing.
Important: Turning External sharing off also stops existing public links from working until you turn it back on, except for artifacts you allow individually.
Allow external sharing for a single artifact
While External sharing is off, you can still let a specific artifact be shared with anyone who has the link.
Navigate to Organization settings > Artifacts.
Under Published artifacts, find the artifact. It must already be shared with your organization or invited people to appear here.
Open the artifact's menu and select "Allow external sharing."
Confirm by selecting "Allow external sharing."
The artifact's owner can then share it with anyone who has the link. External sharing stays off for every other artifact in your organization.
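
The rules above for when a public link works can be sketched as a single check. The class, function, and parameter names are hypothetical, and the sketch leaves out legacy artifacts, live artifacts, and artifacts that can't leave your organization at all.

```python
from dataclasses import dataclass


@dataclass
class Artifact:
    """Hypothetical record; these fields are illustrative only."""
    shared_by_link: bool
    individually_allowed: bool = False


def public_link_works(artifact, artifacts_on, external_sharing_on):
    if not artifacts_on:
        return False  # turning Artifacts off stops links already shared
    if not artifact.shared_by_link:
        return False  # allowing an artifact doesn't share it; its owner does
    return external_sharing_on or artifact.individually_allowed


allowed = Artifact(shared_by_link=True, individually_allowed=True)
other = Artifact(shared_by_link=True)
print(public_link_works(allowed, True, False))  # True
print(public_link_works(other, True, False))  # False
```
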
Email invitations outside your organization
This setting lets users invite specific people outside your organization to an artifact by email. It's separate from External sharing, so turning on one doesn't turn on the other.
Navigate to Organization settings > Artifacts.
Turn on Email invitations outside your organization.
Important: Turning off Email invitations outside your organization blocks access for people users already invited, until you turn it back on. Accepted invitations aren't deleted, and pending ones still expire 30 days after they were sent.
People invited to a doc made with Claude Docs can also ask their own Claude to work on it, within the access they were given. What their Claude reads becomes part of a chat in their account, and Claude may save short facts from it to their memory. There's no separate setting for this: turning off Email invitations outside your organization blocks both the invited people and their Claude from opening the doc.
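
The invitation rules above can be sketched as follows, to show that turning the setting off blocks access without pausing the 30-day expiry. The function and the state names are hypothetical.

```python
from datetime import date, timedelta

PENDING_LIFETIME = timedelta(days=30)


def invitation_state(sent_on, accepted, setting_on, today):
    """Hypothetical helper; the returned labels are illustrative only."""
    # Pending invitations expire whether the setting is on or off.
    if not accepted and today >= sent_on + PENDING_LIFETIME:
        return "expired"
    if not setting_on:
        return "blocked"  # kept, but unusable until the setting is back on
    return "active" if accepted else "pending"


sent = date(2026, 3, 1)
print(invitation_state(sent, True, False, date(2026, 4, 15)))  # blocked
print(invitation_state(sent, False, False, date(2026, 4, 15)))  # expired
```
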
See and remove outside access
Navigate to Organization settings > Artifacts.
Under Published artifacts, find an artifact marked Shared outside.
Open the artifact's menu and select "Manage outside access."
Select the remove button next to the person, then confirm with "Remove access" or "Remove invitation."
Owners can remove people here but can't change their access level.
What stays inside your organization
Some artifacts can't leave your organization even with these settings on:
Artifacts that connect to other websites
Artifacts with an uploaded file that's still being checked or didn't pass the check
Other artifacts, including docs and artifacts that use connected apps or ask Claude questions, can leave your organization when these settings allow it:
By link: When External sharing is on, or you've allowed it for that artifact, anyone with the link can open it. Most artifacts shared this way open without a Claude account or sign-in. Docs and sheets open only for people signed in to Claude, who can only view them. Legacy artifacts shared from a chat also need a Claude account, and some other artifacts show part or all of their content only after the visitor signs in. Connected apps and Claude features don't work for people who open the link from outside your organization or without signing in.
By email invitation: When Email invitations outside your organization is on, people you invite sign in to Claude with the invited address. This setting is on by default on Team plans and off by default on Enterprise plans. Some organizations can't invite people outside the organization, including those with HIPAA-ready configurations, CMEK, education or K-12 terms, zero data retention with redaction, or a hybrid deployment.
To keep artifacts inside your organization, leave External sharing and Email invitations outside your organization off. An artifact you've allowed individually can still be shared by link.
Learn more about sharing artifacts.
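
Putting this section together, the sketch below lists the ways an artifact could leave your organization. All names are hypothetical, and it assumes that allowing an artifact individually doesn't override the two restrictions that keep an artifact inside.

```python
def ways_to_leave(
    connects_to_websites,
    uploads_passed_check,
    external_sharing_on,
    individually_allowed,
    email_invitations_on,
    org_can_invite_outside,
):
    """Hypothetical helper returning the outside sharing routes available."""
    # Assumption: these restrictions win over every setting, including an
    # individual allowance. Pass True for uploads_passed_check if there are
    # no uploads; pass False while a check is still running.
    if connects_to_websites or not uploads_passed_check:
        return []
    routes = []
    if external_sharing_on or individually_allowed:
        routes.append("link")
    if email_invitations_on and org_can_invite_outside:
        routes.append("email invitation")
    return routes


# Both settings are off, but this artifact was allowed individually.
print(ways_to_leave(False, True, False, True, False, True))  # ['link']
```

The example shows why turning both settings off isn't enough on its own: check Published artifacts for any you allowed individually.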
Let users see who else has an artifact open
Artifact presence lets users see who else in your organization has an artifact open, along with live activity in it. Turn it on or off in Organization settings > Artifacts.
It's on by default on Team and Enterprise plans, and it only applies while Artifacts is on for your organization.
Note: Turning Artifact presence off applies to new page loads right away, and to tabs that are already open within an hour.
Let artifacts use connected apps
The Enable artifact connectors setting lets users work with artifacts that read from and write to their connected apps. Each user connects their own apps, even in a shared artifact. The exception is a dashboard shared with live sharing, which shows results from the connection of the editor who shared it. You can turn artifact connectors on or off for your whole organization, but you can't limit which apps artifacts can reach.
Navigate to Organization settings > Capabilities.
Under Visuals, turn on Enable artifact connectors.
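
The sketch below shows whose connection a shared artifact uses. The function and its parameters are hypothetical.

```python
def connection_used(viewer, sharing_editor, *, viewer_in_org, opened_by_link,
                    live_shared, viewer_connected):
    """Hypothetical helper: return whose connection is used, or None."""
    if opened_by_link and not viewer_in_org:
        return None
    if live_shared and viewer_in_org:
        return sharing_editor
    # Otherwise each user relies on their own connection, if they have one.
    return viewer if viewer_connected else None


print(connection_used("viewer", "editor",
                      viewer_in_org=True, opened_by_link=False,
                      live_shared=True,
                      viewer_connected=False))  # editor
```
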
Control installing artifacts as apps (beta)
You can control apps in two places: organization settings and device policy (MDM). Where they differ, the stricter one applies. When you turn a setting off, open apps close and the programs they started stop, except in the cases under Limits below. Installed apps and the permissions people gave are kept, and work again if you turn the setting back on.
Organization settings (Team and Enterprise plans)
Go to Organization settings > Artifacts. If these settings aren't there yet, the beta hasn't reached your organization.
| Setting | What it allows | Team default | Enterprise default |
| --- | --- | --- | --- |
| Install as app | Users can install artifacts as apps. Requires Artifacts. | On | Off |
| App permissions | Apps can ask for notifications, keyboard shortcuts, a menu bar or system tray item, and floating over other windows. Requires Install as app. | On | Off |
| Full access to the computer | Apps can ask to run programs and to read, change, or delete files without asking each time. Requires Install as app. | Off | Off |
A change takes up to about an hour to take effect.
These settings apply only while your organization is selected in Claude. To cover personal accounts on company computers too, use device policy.
Organizations with customer-managed encryption keys (CMEK) or organization-wide zero data retention (ZDR) start with all three settings off. Zero data retention, organization-wide or for Claude Code, doesn't cover these apps.
Organizations with HIPAA-ready configurations or a hybrid deployment can't turn them on.
K-12 organizations can't turn on Full access to the computer, and some start with all three settings off.
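
The defaults, prerequisites, and exceptions above can be sketched as two checks: where each setting starts, and whether it can be turned on. The setting keys, trait labels, and functions are hypothetical, and the sketch doesn't model the K-12 organizations that start with all three settings off.

```python
# Hypothetical keys for the three settings in the table above.
PLAN_DEFAULTS = {
    "team": {"install": True, "permissions": True, "full_access": False},
    "enterprise": {"install": False, "permissions": False, "full_access": False},
}
START_OFF = {"cmek", "zdr"}  # zdr here means organization-wide ZDR
LOCKED_OFF = {"hipaa", "hybrid"}  # these organizations can't turn them on


def initial_settings(plan, traits):
    defaults = PLAN_DEFAULTS[plan]
    if traits & (START_OFF | LOCKED_OFF):
        return {name: False for name in defaults}
    return dict(defaults)


def can_turn_on(setting, current, artifacts_on, traits):
    if traits & LOCKED_OFF:
        return False
    if setting == "full_access" and "k12" in traits:
        return False
    if setting == "install":
        return artifacts_on
    # The other two settings require Install as app, which requires Artifacts.
    return artifacts_on and current["install"]


settings = initial_settings("enterprise", set())
print(can_turn_on("permissions", settings, True, set()))  # False
print(can_turn_on("install", settings, True, set()))  # True
```
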
Device policy (MDM)
Set a key to false (macOS) or DWORD 0 (Windows). The keys apply to every account on the computer, and can only turn features off.
| Key | Turns off |
| --- | --- |
| | Installed apps |
| | App permissions and full access |
| | Full access |
macOS: Use the domain `com.anthropic.claudefordesktop` in a computer-level profile. If a computer-level and a user-level profile both set a key, the computer-level value applies.
Windows: Use `HKLM\SOFTWARE\Policies\Claude`. Once `HKLM` holds a Claude value, Claude ignores values under `HKCU`, so keep all your Claude keys in `HKLM`.
The keys need Claude Desktop 6.6395.1 or later on macOS, and 6.6395.0 or later on Windows. Update before you add them: on Windows, an older version that doesn't know them can turn off computer use.
Turning a key off takes up to about five minutes to take effect. Turning it back on requires restarting Claude Desktop.
Setting any key marks the computer as managed. Among other changes, this hides the Release channel setting, and turns off some features, such as WSL sessions, unless you allow them.
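
As a minimal sketch of what those values look like on each platform, the code below builds a property list for the macOS domain and the text of a Windows registry file. `REPLACE_WITH_POLICY_KEY` is a placeholder, not a real key, and the function names are hypothetical. It assumes your MDM tool wraps the macOS property list in a computer-level profile for you.

```python
import plistlib

MACOS_DOMAIN = "com.anthropic.claudefordesktop"  # enter this in your MDM tool
WINDOWS_KEY = r"HKEY_LOCAL_MACHINE\SOFTWARE\Policies\Claude"


def macos_plist(keys):
    """Return XML plist text that sets each key to false."""
    # Assumption: the MDM tool adds the profile wrapper around these values.
    return plistlib.dumps({key: False for key in keys}).decode("utf-8")


def windows_reg(keys):
    """Return .reg file text that sets each key to DWORD 0 under HKLM."""
    lines = ["Windows Registry Editor Version 5.00", "", f"[{WINDOWS_KEY}]"]
    lines += [f'"{key}"=dword:00000000' for key in keys]
    return "\r\n".join(lines) + "\r\n"


keys_to_turn_off = ["REPLACE_WITH_POLICY_KEY"]  # placeholder, not a real key
print(macos_plist(keys_to_turn_off))
print(windows_reg(keys_to_turn_off))
```
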
Learn more about Enterprise configuration for Claude Desktop.
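
The precedence rules in this section differ by platform, and the result still has to be combined with the organization setting. The sketch below is one reading of those rules, not Claude Desktop's implementation: the functions and the key names `example_key` and `other_key` are hypothetical, and it assumes a key that isn't set leaves the organization setting in charge.

```python
def macos_policy(computer_level, user_level):
    # Per key: the computer-level value wins when both profiles set it.
    return {**user_level, **computer_level}


def windows_policy(hklm, hkcu):
    # All or nothing: any Claude value in HKLM means HKCU is ignored.
    return dict(hklm) if hklm else dict(hkcu)


def is_allowed(org_setting_on, device_policy, key):
    # The stricter source wins, so a key can only turn a feature off.
    # Assumption: an unset key places no restriction.
    return org_setting_on and bool(device_policy.get(key, True))


# Hypothetical key names. The HKCU value is ignored because HKLM isn't empty.
policy = windows_policy(hklm={"other_key": 0}, hkcu={"example_key": 0})
print(is_allowed(True, policy, "example_key"))  # True
print(is_allowed(True, policy, "other_key"))  # False
```

The Windows case shows why all Claude keys belong in HKLM: a restriction left in HKCU stops applying once HKLM holds a Claude value.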
Limits
A computer that's offline can keep its last organization setting.
A program that an app started can keep running if it separated itself from the app, or when the user selects another organization.
On Enterprise plans, there's no separate capability for apps. Users in custom roles without the Artifacts capability can't use them.
Opening an app and access checks are logged as artifact views in the Compliance API. Installs, permission answers, what an app does on the computer, and changes to these three settings aren't logged.
If an app is owned by another organization the user belongs to, it can't get app permissions or full access until the user selects that organization and installs the app again. App permissions allowed earlier can stay until the app's next version.
If you limit sign-in to listed organizations (`forceLoginOrgUUID`), an app that was installed before still opens.
Limit access to specific groups on Enterprise plans
On Enterprise plans, custom roles let you turn a feature on for specific groups instead of your whole organization. The organization setting is the main switch, and custom roles are the per-user switches underneath it. If a feature is off at the organization level, no custom role can grant access to it.
The capabilities that cover artifacts are:
| Capability | What it grants |
| --- | --- |
| Artifacts | Creating artifacts from chat on the web and in Claude Desktop, creating and publishing artifacts from Claude Code and Cowork, and sharing chat and Cowork artifacts within the organization |
| Design | Starting artifacts from the Design template |
| Design systems | Creating and editing design systems |
| Docs | Starting artifacts from the Docs template |
| Slides | Starting artifacts from the Slides template |
| Claude Design [standalone] | Access to standalone Claude Design at claude.ai/design |
| Data | Starting artifacts from the Data template |
| Motion | Starting artifacts from the Motion template |
| Sheets (beta) | Starting spreadsheets with formulas and formatting that users and Claude edit together |
| Whiteboards (beta) | Starting boards where teams and Claude sketch and arrange ideas together |
Users without the Artifacts capability can still open artifacts shared with them, comment on them, and change their data, at the sharing level they were given, up to Contributor. Contributor lets someone use an artifact, save what they enter in it, and comment, without editing the artifact itself. If an artifact is shared with one of these users as an Editor, they get Contributor access at most. They can't create, edit, publish, or share artifacts, and they may find "New artifact" grayed out on the web and in Claude Desktop, with the tooltip "Contact your admin to request access to this feature."
Learn more about managing custom roles on Enterprise plans and setting up role-based permissions on Enterprise plans.
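
The two rules in this section, the main switch above per-user switches and the Contributor cap, can be sketched as follows. The functions and the `Level` ordering are hypothetical.

```python
from enum import IntEnum


class Level(IntEnum):
    """Hypothetical ordering of sharing levels."""
    CONTRIBUTOR = 1
    EDITOR = 2


def can_use(feature, org_enabled, role_capabilities):
    # A role can't grant a feature that is off for the organization.
    return feature in org_enabled and feature in role_capabilities


def effective_level(granted, has_artifacts_capability):
    # Without the Artifacts capability, access is capped at Contributor.
    if has_artifacts_capability:
        return granted
    return min(granted, Level.CONTRIBUTOR)


print(can_use("Slides", {"Artifacts"}, {"Artifacts", "Slides"}))  # False
print(effective_level(Level.EDITOR, False).name)  # CONTRIBUTOR
```
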
Manage your organization's design systems
Design systems shared with everyone in your organization are listed in Organization settings > Artifacts, under Design systems, with their owner and when they were last updated. Users see these when they start a new artifact, and the default is preselected.
Restrict who can manage design systems
In Artifacts, any user with access to design systems can create one, share it with specific people, and delete one they own. Only an Owner or Primary Owner can share a design system with everyone in your organization, set the organization default, or delete a design system that's shared with everyone.
To share someone else’s design system with everyone, an Owner or Primary Owner first needs its creator to invite them in the Share dialog at the highest access level. A design system must be shared with everyone before it can be set as the organization default.
On Enterprise plans, custom roles control who can create design systems. Turn Design systems on or off under Artifacts in a role’s Capabilities tab.
Design systems moved from standalone Claude Design can arrive already shared with everyone. Published design systems that weren’t private there are shared with everyone in your organization, and if your organization’s default design system moves, it becomes the default in Artifacts too, unless you’ve already set one.
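
The design system rules above can be sketched as three checks. The class, fields, and functions are hypothetical, and `is_org_owner` stands for an Owner or Primary Owner.

```python
from dataclasses import dataclass, field


@dataclass
class DesignSystem:
    """Hypothetical record; these fields are illustrative only."""
    owner: str
    shared_with_everyone: bool = False
    highest_access_invitees: set = field(default_factory=set)


def can_share_with_everyone(user, is_org_owner, system):
    # Someone else's design system needs an invite at the highest level first.
    has_access = user == system.owner or user in system.highest_access_invitees
    return is_org_owner and has_access


def can_set_default(is_org_owner, system):
    return is_org_owner and system.shared_with_everyone


def can_delete(user, is_org_owner, system):
    # Only an Owner or Primary Owner can delete one that's shared with everyone.
    if system.shared_with_everyone:
        return is_org_owner
    return user == system.owner


brand = DesignSystem(owner="creator")
print(can_share_with_everyone("org_owner", True, brand))  # False
brand.highest_access_invitees.add("org_owner")
print(can_share_with_everyone("org_owner", True, brand))  # True
```
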
In standalone Claude Design
The Claude Design Admin permission applies only to the standalone Claude Design app. It doesn't let anyone share, set as default, or delete a design system created in Artifacts. In standalone Claude Design, Enterprise plans can reserve the following actions for users in custom roles with the permission set to "Can manage":
Publish a design system: make it available across your organization so anyone can attach it to a project.
Set the organization default: choose the design system new projects use automatically.
Delete a design system: permanently remove it from your organization.
Everyone else can still create, edit, and use any published design system. If a user without the permission tries to publish, set the default, or delete, they'll see a note directing them to contact their administrator.
To grant the permission:
Navigate to Organization settings > Roles and create or edit a custom role.
In the “Admin permissions” tab, find Claude Design Admin under Product admin and set it to “Can manage.”
Assign the role to a group. Users in that group inherit the permission.
Set each user's role to “Custom.”
Learn more about setting up your design system.
Usage and billing
Artifacts, including designs, decks, and docs, count toward each user's existing usage limits, shared with the rest of Claude, including Claude Code. There's no separate allowance to provision.
Team and seat-based Enterprise plans: Usage draws from each user's seat usage limits, including session and weekly limits. Admins can purchase usage credits for users who need more.
Usage-based Enterprise plans: Usage bills from your organization's consumption at standard API rates. Organization, group, and per-user spend limits apply.
Monitor usage
Compliance API: Artifacts made in conversations and the Artifacts tab are recorded at the artifact level. For docs, events for the doc itself are recorded, but activity inside a doc, like edits and comments, isn't recorded yet.
Claude Data: You can see every shared Claude Data artifact with its owner and visibility. In Organization settings > Artifacts, under Published artifacts, filter Type to Data. The Compliance API records when Claude Data artifacts are created, viewed, edited, or deleted, but doesn't include their content.
Analytics: Design analytics cover claude.ai/design only, and don't include designs made in conversations or the Artifacts tab.
Audit logs: Standalone Claude Design doesn't support audit logs.
Learn more about viewing usage analytics for Team and Enterprise plans.
Data handling and privacy
When users create designs and docs, they may upload design assets, brand guidelines, screenshots, and other materials.
Uploaded assets are stored persistently, and fall under the same data retention and deletion policies as other Anthropic products for organizations.
A custom retention period set on an Enterprise plan can cover artifacts, including projects and design systems moved from standalone Claude Design. An artifact can be permanently deleted if nobody opens it for that period. For a moved project or design system, the period starts on the day of the move and restarts when someone opens or edits the artifact. Learn more in Configure custom data retention controls for Enterprise plans.
Claude Design doesn't currently support data residency requirements.
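
The retention rule above for a moved project or design system works like a timer that restarts on activity. This is a minimal sketch of that arithmetic: the function, the dates, and the 90-day period are hypothetical, and counting in whole calendar days is an assumption.

```python
from datetime import date, timedelta


def earliest_deletion(moved_on, activity_dates, retention_days):
    """Hypothetical helper: first day the artifact could be deleted."""
    # The period starts on the move and restarts on each open or edit.
    period_start = max([moved_on, *activity_dates])
    # Assumption: the period is counted in whole calendar days.
    return period_start + timedelta(days=retention_days)


moved = date(2026, 11, 1)  # example date
print(earliest_deletion(moved, [], 90))  # 2027-01-30
print(earliest_deletion(moved, [date(2026, 12, 10)], 90))  # 2027-03-10
```
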
When someone leaves your organization
Removing someone from your organization, including through your identity provider, removes their access to artifacts at the same time.
When an artifact is shared with a group, access follows current group membership. Someone removed from the group, including through your identity provider, loses access through that group shortly after the change syncs. They keep access if the artifact also reaches them another way, such as being shared with them directly or through another group.
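
These rules mean a member has access as long as at least one path still reaches them. The sketch below shows that check with hypothetical names and sample data. It assumes group changes have already synced, and it leaves out organization-wide sharing, links, and email invitations.

```python
def has_access(user, org_members, direct_shares, shared_groups, groups):
    """Hypothetical helper; groups maps a group name to its current members."""
    if user not in org_members:
        return False  # removal from the organization removes access
    if user in direct_shares:
        return True
    # Assumption: membership reflects changes that have already synced.
    return any(user in groups.get(name, set()) for name in shared_groups)


members = {"sam"}  # sample data
groups = {"design": set(), "marketing": {"sam"}}  # sam has left "design"
print(has_access("sam", members, set(), ["design"], groups))  # False
print(has_access("sam", members, set(), ["design", "marketing"], groups))  # True
```
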
Organizations with special configurations
HIPAA-ready configurations: An Owner can turn on Claude Docs, Slides, Design, Data, and Motion in Organization settings > Artifacts after accepting the terms. These aren't covered under your Business Associate Agreement (BAA), so keep protected health information (PHI) out of them.
CMEK: Artifacts are available.
Zero data retention (ZDR) for Claude Code: Artifacts are available in chat and Cowork, and aren’t covered by ZDR. They aren’t available in Claude Code.
Education and K-12 organizations: Email invitations aren't available.
Third-party platform availability
Artifacts are available in Claude on web and desktop, in Claude Code, and at claude.ai/design for standalone Claude Design until it closes. In Claude for iOS and Claude for Android, users can ask for an artifact, view the result, and edit docs, decks, designs, and sheets. Artifacts aren't available through third-party cloud platforms.
Frequently asked questions
Do I need to turn a feature on for the whole organization if only some users need it?
Yes. The organization setting must be on before custom roles can control per-user access. If a feature is off at the organization level, no one can use it regardless of their role.
Can I restrict templates to specific departments?
Yes, on Enterprise plans, with custom roles. Each template has its own capability, and standalone Claude Design has a separate capability from the Design template.
What's the difference between external sharing and email invitations?
External sharing lets users publish an artifact that anyone outside your organization can open with a link. Email invitations outside your organization lets users invite named people outside your organization to a specific artifact. Each has its own setting.
Who can share a design system with everyone, set the default, or delete one?
In Artifacts, an organization Owner or Primary Owner can share a design system with everyone in your organization and set or remove the organization default. Members with the User role, the Admin role, or a custom role can't. A design system's owner, normally the person who created it, can delete it, and an organization Owner or Primary Owner can delete one that's shared with everyone.
The Claude Design Admin permission applies only in the standalone Claude Design app. It doesn't let anyone share, set as default, or delete a design system created in Artifacts.
Can users export what they make?
Yes. For more information, see the "View and export" section of What are artifacts and how do I use them?
