A pooled group budget gives a group one shared monthly amount that all its members draw from, on top of each user's own monthly spend limit. This article explains how pooled budgets work and how to set, prioritize, and monitor them.
Pooled group budgets are in beta for Enterprise plan organizations. Primary Owners, Owners, and custom roles with the Billing permission set to "Can manage" can set pooled budgets in Organization settings > Usage. To share feedback on the beta, contact your Anthropic account team.
How pooled budgets work
A group spend limit applies to each group member separately, so every member gets the same monthly limit. A pooled budget adds one shared amount for the whole group.
Every request counts against both the user's own monthly spend limit and the group's pooled budget. A user's usage stops when their own limit runs out, or when every pooled budget they can use is used up. When a pooled budget is used up, usage pauses for every group member who has no other pooled budget to draw from, until you raise the budget or it resets for the new month. After you raise it, group members can send messages again right away.
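The sketch below models this double check: a request goes through only if the user and at least one pooled budget have room, and its cost is then counted against both. Budget and try_request are hypothetical names, not a product API, and letting a request through whenever any amount remains is an assumption.

```python
from dataclasses import dataclass


@dataclass
class Budget:
    """Hypothetical model of a monthly amount (a user limit or a pooled budget)."""
    limit: int
    spent: int = 0

    def has_room(self):
        return self.spent < self.limit


def try_request(cost, user, pools):
    """Hypothetical helper: return True and record the cost if the request is allowed."""
    if not user.has_room():
        return False  # the user's own monthly limit has run out
    # Assumption: pools is already in the order in which the budgets pay.
    pool = next((p for p in pools if p.has_room()), None)
    if pools and pool is None:
        return False  # every pooled budget the user can use is used up
    user.spent += cost  # the request counts against the user's limit...
    if pool is not None:
        pool.spent += cost  # ...and against the pooled budget that pays
    return True


team = Budget(limit=100)
ana, ben = Budget(limit=80), Budget(limit=80)
print(try_request(70, ana, [team]))  # True
print(try_request(30, ben, [team]))  # True, and the pool is now used up
print(try_request(5, ben, [team]))   # False, although Ben is under his own limit
team.limit = 150                     # an admin raises the pooled budget
print(try_request(5, ben, [team]))   # True
```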
Note: A pooled budget isn't an equal share for each person. If you set the member monthly limit to the pooled budget divided by the number of group members, you're back to per-person limits and lose the benefit of a shared budget, because no one can use another member's unspent share. Set the member monthly limit as a guardrail against unusually high use by one person.
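A minimal sketch with made-up numbers shows why an equal split wastes the pool. The function name total_spend and all dollar amounts are hypothetical.

```python
def total_spend(demands, member_limit, pool):
    """Hypothetical helper: what the group can spend under both caps."""
    # Each member is capped by the member monthly limit.
    capped = [min(demand, member_limit) for demand in demands]
    # The group as a whole is capped by the pooled budget.
    return min(sum(capped), pool)


demands = [600, 100, 100, 100]  # illustrative: one heavy user, three light users
pool = 1000

print(total_spend(demands, pool // len(demands), pool))  # 550 (equal split, $250 each)
print(total_spend(demands, 750, pool))                   # 900 (higher member limit)
```

With the equal split, the heavy user stops at $250 while $450 of the pool goes unused. With a higher member limit, all four users finish their work inside the same $1000.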
Before you start
Check the following before you set a pooled budget:
The group exists in Organization settings > Groups. Learn more about managing groups and group spend limits on Enterprise plans.
The group has a monthly spend limit. A pooled budget sits on top of this limit.
You've picked a group to start with. A single team with a clear owner is a good first choice.
Choose starting amounts
Base your first amounts on last month's actual spend, not an estimate. When you edit a group's limits, amounts are suggested automatically. You can also verify them in Analytics, using two numbers for the group:
Last month's spend for the group: In Analytics, filter the members table to the group and add up the spend.
The group's top spender: The first row when you sort that table by spend, highest first.
A good starting point is a pooled budget of about three times last month's group spend, and a member monthly limit of about three times the top spender's spend.
For example, if a group spent $1450 last month and its top spender used $310, set the pooled budget to $2900 and the member monthly limit to about $950. With these amounts, requests for more should be rare and the pooled budget should last the month.
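If you have each member's spend for last month, a short sketch can apply the three-times starting point for you. The name starting_amounts, its parameters, and the sample figures are hypothetical, and this isn't necessarily how the product computes its own suggestions.

```python
def starting_amounts(member_spend, pool_factor=3, member_factor=3):
    """Hypothetical helper: return (pooled budget, member monthly limit)."""
    group_spend = sum(member_spend)  # last month's spend for the group
    top_spend = max(member_spend)    # the group's top spender
    return pool_factor * group_spend, member_factor * top_spend


# Illustrative spend per member, in dollars: $500 in total, $200 for the top spender.
print(starting_amounts([200, 150, 100, 50]))  # (1500, 600)
```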
Set a pooled budget
Set the pooled budget and the member monthly limit together from the group's row in the spend limits table.
Navigate to Organization settings > Usage.
Scroll to Spend limits and select the "By group/tier" tab.
Find the group, click the menu button to the right, and select "Edit limits."
Under Pooled monthly budget, select "Set amount." A suggested amount based on the group's recent usage is filled in, and you can change it.
Under Member monthly limit, click "Use" to apply the suggested limit, or enter your own.
Click "Save."
If the member monthly limit is too low for the pooled budget, you'll see a warning with an option to raise it.
Change, freeze, or turn off a pooled budget
Change the amount: Select "Edit limits" in the group's row menu and enter a new amount.
Freeze the group: Set the pooled budget to $0. Group members can no longer spend from this pooled budget.
Pause the pooled budget: Select "Paused." The amount is kept but not enforced until you select "Set amount" again.
Turn off the pooled budget: Select "No pooled budget" to remove it.
Remove the group's spend limit: This also removes the group's pooled budget.
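Freezing and pausing are easy to confuse, so here is a rough sketch of how the options above differ. PooledBudget and enforced_cap are hypothetical names, and using None for "no cap is enforced" is an assumption made for illustration.

```python
from dataclasses import dataclass
from typing import Optional


@dataclass
class PooledBudget:
    """Hypothetical model of a group's pooled budget setting."""
    amount: Optional[int] = None  # None stands for "No pooled budget"
    paused: bool = False

    def enforced_cap(self):
        """Return the enforced amount, or None if nothing is enforced."""
        if self.amount is None or self.paused:
            return None
        return self.amount


print(PooledBudget(amount=3000).enforced_cap())               # 3000 (amount set)
print(PooledBudget(amount=0).enforced_cap())                  # 0 (frozen)
print(PooledBudget(amount=3000, paused=True).enforced_cap())  # None (paused, amount kept)
print(PooledBudget().enforced_cap())                          # None (no pooled budget)
```

A frozen budget enforces a cap of $0, so nothing can be spent from it. A paused budget enforces no cap but keeps its amount for later.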
Set the budget priority for users in several groups
If a user belongs to more than one group with a pooled budget, the largest pooled budget pays first by default. When it is used up, the next largest with budget remaining pays. To choose the order yourself:
Navigate to Organization settings > Usage.
In the Pooled budget priority card, select "Custom order."
Use the arrows to put the groups in order, with the most specific team first.
Click "Save order."
With a custom order, the first pooled budget in your list with budget remaining pays.
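The default and custom orders can be sketched as one selection rule. The function paying_pool, the group names, and the amounts are hypothetical, and reading "largest" as the budget amount rather than the amount remaining is an assumption.

```python
def paying_pool(pools, custom_order=None):
    """Hypothetical helper: name of the pooled budget that pays, or None.

    pools maps each of the user's groups to a (budget, spent) pair.
    """
    if custom_order is None:
        # Default order. Assumption: "largest" means the budget amount.
        order = sorted(pools, key=lambda name: pools[name][0], reverse=True)
    else:
        # Custom order, limited to the groups this user belongs to.
        order = [name for name in custom_order if name in pools]
    for name in order:
        budget, spent = pools[name]
        if spent < budget:
            return name  # first pooled budget with budget remaining
    return None  # every pooled budget is used up


pools = {"Engineering": (5000, 1200), "Platform": (1500, 300)}
print(paying_pool(pools))                               # Engineering
print(paying_pool(pools, ["Platform", "Engineering"]))  # Platform
```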
Note: Budget priority only decides the order in which pooled budgets pay. To choose which group's member monthly limit applies to a user in more than one group, use the Member limit from groups setting under Spending defaults.
Monitor pooled budgets
Check pooled budget usage at any time in the Pooled budget column on the "By group/tier" tab in Organization settings > Usage. The column shows each group's pooled budget and how much of it has been used this month. The bar turns amber at 75% and red at 90%. A dash means the group has no pooled budget.
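As a minimal sketch, the column's display rule looks roughly like this. The name bar_state and the label "normal" are hypothetical, and treating each threshold as inclusive is an assumption.

```python
def bar_state(spent, budget):
    """Hypothetical helper: what the Pooled budget column shows for a group."""
    if budget is None:
        return "dash"  # the group has no pooled budget
    # Assumption: the color changes when usage reaches the threshold exactly.
    if spent * 100 >= budget * 90:
        return "red"
    if spent * 100 >= budget * 75:
        return "amber"
    return "normal"  # placeholder label for usage below 75%


print(bar_state(1500, 2000))  # amber (75%)
print(bar_state(1800, 2000))  # red (90%)
```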
When a pooled budget reaches 50%, 75%, 95%, and 100% of its monthly amount, everyone with the Billing permission gets an email, and a notice for the group appears on the admin home page. Click "View group" in the notice to go to the group's row, then dismiss the notice once you've acted on it.
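To work out which of these thresholds a stretch of usage passes, a small sketch is enough. The name thresholds_crossed and the amounts are hypothetical, and it only lists thresholds; it says nothing about how many emails are sent when several are passed at once.

```python
ALERT_PERCENTS = (50, 75, 95, 100)  # notification thresholds


def thresholds_crossed(before, after, budget):
    """Hypothetical helper: thresholds reached as spend goes from before to after."""
    # A threshold counts if spend was below it and is now at or above it.
    return [p for p in ALERT_PERCENTS if before * 100 < p * budget <= after * 100]


# Spend on a $2000 pooled budget goes from $900 (45%) to $1600 (80%).
print(thresholds_crossed(900, 1600, 2000))  # [50, 75]
```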
To tell whether your amounts are right, also check the number of requests under Review requests. If a pooled budget is 75% used before the 20th of the month, consider raising it by 50%. If users keep requesting more, raise the member monthly limit.
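The 75% guideline can be written as a quick check. This is a sketch for your own review; suggested_budget and the sample amounts are hypothetical.

```python
def suggested_budget(spent, budget, day_of_month):
    """Hypothetical helper: the pooled budget to consider after a mid-month check."""
    # At least 75% used before the 20th: consider raising the budget by 50%.
    if day_of_month < 20 and spent * 100 >= budget * 75:
        return budget * 1.5
    return budget  # otherwise leave the amount as it is


print(suggested_budget(1500, 2000, 14))  # 3000.0
print(suggested_budget(1500, 2000, 25))  # 2000
```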
What users see
Nothing changes for users until they reach their own monthly spend limit or until every pooled budget they can use is used up. At that point, a message appears in the message box with a "Request more" button. If the pooled budget is used up, the message says their team's shared budget has run out.
Requests from users appear under Review requests. Users never see the group's name or the pooled budget amount.
Beta limitations
The Billing permission applies across your whole organization, so anyone who can edit one group's pooled budget can edit every group's pooled budget.
Pooled budgets can only be managed in Organization settings. They aren't available through the Admin API.
