What is a limit reset?

Limit resets are occasionally offered on eligible plans. When you use one, it restores your usage according to the type of reset.

How a limit reset works

  • What gets restored depends on the type of limit reset shown:

    • Five-hour reset. Your five-hour session limit goes back to full right away.

    • Weekly reset. Your weekly usage limit goes back to full right away.

    • Fable limit reset. You get back the weekly usage you’ve spent on Fable models. Usage you’ve spent on other models stays where it is. If your account has a five-hour limit, it’s fully refilled, including usage spent on other models. Learn more in Claude Fable 5.2 launch offers.

  • Your weekly limits still reset on their usual day and time.

  • Some Team plans also have shared daily and weekly limits on the whole team's total usage. A limit reset doesn't clear those limits.

  • You don’t have to wait until you reach a limit to use a reset.

  • Once you use a reset, you can’t undo it.

  • If your limit reset has an expiry date, it’s shown in Settings > Usage.

A reset doesn't refund extra usage you've already been billed for, and it doesn't change your usage credit balance.

Once a cancellation or downgrade takes effect, any reset you haven't used is no longer available on the Free plan or the lower plan. Even if you return to the same plan or a higher one before the reset expires, we can't guarantee you'll get it back. Check Settings > Usage: if the reset is listed there, you can use it.
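
To compare the three reset types side by side, the rules above can be sketched as a small model. This is only an illustration, not how Claude actually tracks usage: the names (Usage, ResetType, apply_reset), the fields, and the numbers are all hypothetical.

```python
from dataclasses import dataclass, replace
from enum import Enum
from typing import Optional


class ResetType(Enum):
    """Hypothetical labels for the three kinds of limit reset."""
    FIVE_HOUR = "five_hour"
    WEEKLY = "weekly"
    FABLE = "fable"


@dataclass(frozen=True)
class Usage:
    """Hypothetical account snapshot; field names and units are assumptions."""
    five_hour_used: Optional[int]  # None if the account has no five-hour limit
    weekly_fable_used: int         # weekly usage spent on Fable models
    weekly_other_used: int         # weekly usage spent on other models
    weekly_resets_at: str          # usual weekly reset time, never moved by a reset
    team_shared_used: int          # shared Team usage, never cleared by a reset
    billed_extra_usage: int        # already billed, never refunded by a reset
    credit_balance: int            # never changed by a reset


def apply_reset(usage: Usage, kind: ResetType) -> Usage:
    """Return a new snapshot with the usage this reset type restores set to zero."""
    # Refilling the five-hour limit only applies if the account has one.
    refilled = None if usage.five_hour_used is None else 0

    if kind is ResetType.FIVE_HOUR:
        # Five-hour reset: the five-hour session limit goes back to full.
        return replace(usage, five_hour_used=refilled)
    if kind is ResetType.WEEKLY:
        # Weekly reset: the weekly usage limit goes back to full.
        return replace(usage, weekly_fable_used=0, weekly_other_used=0)
    # Fable reset: clear weekly Fable usage and refill the whole five-hour limit,
    # while weekly usage on other models stays where it is.
    return replace(usage, weekly_fable_used=0, five_hour_used=refilled)


# Made-up example values.
before = Usage(
    five_hour_used=80,
    weekly_fable_used=30,
    weekly_other_used=25,
    weekly_resets_at="Mon 09:00",
    team_shared_used=60,
    billed_extra_usage=5,
    credit_balance=10,
)
after = apply_reset(before, ResetType.FABLE)
print(after.five_hour_used, after.weekly_fable_used, after.weekly_other_used)  # prints: 0 0 25
```

In this sketch, the weekly reset time, shared Team usage, billed extra usage, and credit balance carry over unchanged no matter which reset type is applied.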

Use your limit reset

To use your reset:

  1. Go to Settings > Usage in Claude on the web, Claude Desktop, or Claude Mobile.

  2. Click "Reset for free" in the Limit resets section.

  3. Confirm by clicking "Reset for free."

The same "Reset for free" button appears on the message you see when you reach a limit.

Note: An unused reset expires on the day and time listed on the offer. The "Reset for free" button isn’t currently available in Claude Code in your terminal or IDE, so use Claude in a browser, on Claude Desktop, or on the mobile apps instead. Your usage limits are shared across your Claude account, so the usage a reset restores also applies in Claude Code.
