# What is a limit reset?

Limit resets are occasionally given to eligible plans. Using one restores usage you've already spent, and the type of reset determines which usage you get back.

## How a limit reset works

- What a reset restores depends on the type shown:

  - **Five-hour reset:** your five-hour session limit goes back to full right away.

  - **Weekly reset:** your weekly usage limit goes back to full right away.

  - **Fable limit reset:** you get back the weekly usage you’ve spent on Fable models. Usage you’ve spent on other models stays where it is. If your account has a five-hour limit, it’s fully refilled, including usage spent on other models. Learn more in **[Claude Fable 5.2 launch offers](https://support.claude.com/en/articles/17506494)**.

- Your weekly limits still reset on their usual day and time.

- You don’t have to wait until you reach a limit to use a reset.

- Once you use a reset, you can’t undo it.

- If your limit reset expires, its expiry date is shown in **[Settings > Usage](https://claude.ai/settings/usage)**.

A reset doesn't change your usage credit balance or refund extra usage you've already been billed for. If you downgrade or cancel your plan before using your reset, the reset is no longer available.
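The rules above can be sketched as a small model that shows which values the five-hour reset and the Fable limit reset clear. This is a minimal illustration, not how Claude tracks usage: every name, field, number, and date below is hypothetical.

```python
from dataclasses import dataclass, replace
from datetime import datetime, timezone
from enum import Enum
from typing import Optional


# All names, fields, and values here are hypothetical, for illustration only.
class ResetType(Enum):
    FIVE_HOUR = "five-hour"
    FABLE = "fable"


@dataclass(frozen=True)
class Usage:
    five_hour_used: Optional[int]  # None means the account has no five-hour limit
    weekly_fable_used: int         # weekly usage spent on Fable models
    weekly_other_used: int
    next_weekly_reset: datetime    # never changed by a reset
    credit_balance: int            # never changed by a reset


@dataclass
class LimitReset:
    kind: ResetType
    expires_at: Optional[datetime] = None  # None means no expiry
    used: bool = False


def use_reset(usage: Usage, reset: LimitReset, now: datetime,
              downgraded_or_canceled: bool = False) -> Usage:
    """Return the usage after applying the reset, and mark the reset as used."""
    if reset.used:
        raise ValueError("reset was already used")
    if downgraded_or_canceled:
        raise ValueError("reset is no longer available")
    if reset.expires_at is not None and now >= reset.expires_at:
        raise ValueError("reset has expired")

    # There is no check for having reached a limit: a reset can be used early.
    reset.used = True  # one-way: nothing sets this back to False
    refilled = None if usage.five_hour_used is None else 0

    if reset.kind is ResetType.FIVE_HOUR:
        return replace(usage, five_hour_used=refilled)
    # Fable reset: clear weekly Fable usage and refill the whole five-hour limit.
    return replace(usage, weekly_fable_used=0, five_hour_used=refilled)


now = datetime(2030, 1, 1, tzinfo=timezone.utc)  # made-up dates and amounts
before = Usage(
    five_hour_used=80,
    weekly_fable_used=40,
    weekly_other_used=30,
    next_weekly_reset=datetime(2030, 1, 4, tzinfo=timezone.utc),
    credit_balance=10,
)
after = use_reset(before, LimitReset(ResetType.FABLE), now)
print(after.five_hour_used, after.weekly_fable_used, after.weekly_other_used)
# prints "0 0 30"
```

In this example, the Fable limit reset clears the five-hour usage and the weekly Fable usage. The weekly usage on other models, the weekly reset time, and the credit balance stay the same.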

## Use your limit reset

To use your reset:

1. Go to **[Settings > Usage](https://claude.ai/settings/usage)** in Claude on the web, Claude Desktop, or Claude Mobile.

2. Click "Reset for free" in the **Limit resets** section.

3. Click "Reset for free" again to confirm.

The same "Reset for free" button appears on the message you see when you reach a limit.

**Note:** If an offer lists an expiry day and time, an unused reset expires then. The "Reset for free" button isn’t currently available in Claude Code in your terminal or IDE, so use Claude on the web, Claude Desktop, or Claude Mobile instead. Your usage limits are shared across your Claude account, so the usage a reset restores is also available in Claude Code.