Assign a program to custom roles on Enterprise plans

This article explains how to assign an Anthropic-issued program to users through custom roles on Enterprise plans.

Anthropic offers several verification programs, such as the Cyber Verification Program (CVP), as well as access to models that might not be generally available. To gain access, go to our Verification Portal, see which programs are available to you, and apply.

Once your application is approved, Anthropic issues a "program" or "grant" to your organization. To use it, you must assign it to a group of people within the organization. In Claude Enterprise, a program applies to members through a custom role: you add the grant to a role, then assign the role to groups of members.

Available on Claude Enterprise plans.

Before you begin

  • Your organization must already have a grant. You’ll see grants only after Anthropic issues one to your organization. To see which programs are available and apply for one, go to our Verification Portal.

  • You need to be an Owner or Primary Owner in a Claude Enterprise organization to assign grants.

  • Members who should get access must have the role type "Custom" on the Members page. Custom roles don’t cover Owners and Admins who keep their built-in role.

Give members access with a custom role

In Claude Enterprise, programs and grants are issued to your organization and apply to members through roles. For some programs, Anthropic creates a role for you: you can’t change its grants, but you can assign groups to it. For others, you add the grant to a role of your own.
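
The sketch below is one way to picture how a grant reaches a member: from role, to group, to person. It is a minimal mental model, not an Anthropic API. The class names, field names, and sample data are hypothetical.

```python
from dataclasses import dataclass


# Hypothetical model for illustration only; not an Anthropic API.
@dataclass(frozen=True)
class Member:
    name: str
    role_type: str  # for example "Custom", "Admin", or "Owner"
    groups: frozenset[str]


@dataclass(frozen=True)
class Role:
    name: str
    groups: frozenset[str]  # groups assigned to this role
    grants: frozenset[str]  # grants attached to this role


def grants_for(member: Member, role: Role) -> set[str]:
    """Return the grants a member receives through a custom role."""
    # Members who keep a built-in role are not covered by custom roles.
    if member.role_type != "Custom":
        return set()
    # A role applies when the member is in at least one of its groups.
    if role.groups & member.groups:
        return set(role.grants)
    return set()


# Hypothetical sample data.
role = Role("Security", frozenset({"red-team"}), frozenset({"example-grant"}))
ana = Member("ana", "Custom", frozenset({"red-team"}))
ben = Member("ben", "Admin", frozenset({"red-team"}))

print(sorted(grants_for(ana, role)))  # ['example-grant']
print(sorted(grants_for(ben, role)))  # []
```

In this model, ben is in the right group but receives nothing because he keeps the built-in Admin role.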

To assign a program or grant to a custom role:

  1. Navigate to Organization settings > Roles on claude.ai or in the Claude Desktop app.

  2. Create a new role by selecting “Add role,” or edit an existing role by opening the three-dot menu at the end of its row and selecting “Edit role.”

  3. Select the Details tab, then enter a Role name. Under Groups, choose the groups whose members should get access.

  4. Select the Models tab and scroll to the Grants section.

  5. Check the box for each grant this role should have, then select “Save.”

To check that you’ve successfully given members access to your program:

  1. Navigate to Organization settings > Grants. The section for your grant lists its requirements (for example, data retention or a member cap, depending on the grant).

  2. Navigate to Organization settings > Roles and confirm that the role shows “Grant role.”

To remove access for everyone in a custom role, clear the grant’s box in the Grants section of the role’s Models tab, then select “Save.” To remove access for one person, remove them from the role’s groups.
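
The two ways to remove access have different reach, as this minimal sketch shows for a single role. The function names, group names, and data layout are hypothetical, and it assumes every listed member has the role type "Custom".

```python
# Hypothetical data and helpers for illustration only; not an Anthropic API.
# Assumption: every listed member has the role type "Custom".
role = {"groups": {"red-team", "soc"}, "grants": {"example-grant"}}
group_members = {"red-team": {"ana", "ben"}, "soc": {"ana", "cy"}}


def members_with_grant(role, group_members, grant):
    """Return everyone who holds the grant through this role."""
    if grant not in role["grants"]:
        return set()
    return set().union(*(group_members[group] for group in role["groups"]))


def remove_person(role, group_members, person):
    """Take one person out of every group assigned to the role."""
    for group in role["groups"]:
        group_members[group].discard(person)


def clear_grant(role, grant):
    """Detach the grant from the role, like clearing its checkbox."""
    role["grants"].discard(grant)


# Leaving one group is not enough: ana is still covered through "soc".
group_members["red-team"].discard("ana")
print(sorted(members_with_grant(role, group_members, "example-grant")))  # ['ana', 'ben', 'cy']

# Leaving all of the role's groups removes only ana.
remove_person(role, group_members, "ana")
print(sorted(members_with_grant(role, group_members, "example-grant")))  # ['ben', 'cy']

# Clearing the grant removes access for everyone in the role.
clear_grant(role, "example-grant")
print(sorted(members_with_grant(role, group_members, "example-grant")))  # []
```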

Troubleshooting

The Grants page, or the Grants section in the Models tab of the role, is missing

Either your organization doesn’t have a grant yet, or your role doesn’t allow you to view it. These pages are available only on Enterprise plans. Contact your Anthropic account team or an Owner of your organization.

The checkboxes are grayed out

Hovering over a box shows "Only organization owners can change which grants this role has." Ask an Owner or Primary Owner to make the change.

The role says "Granted by Anthropic and managed centrally. These grants are read-only."

Anthropic created this role, so you can’t change its grants. Assign your groups to the role to give their members access to your program.
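
A role’s grants can be locked for two separate reasons: who created the role, and who is editing it. The sketch below combines both checks. The function and parameter names are hypothetical, and the messages are the ones quoted in this article.

```python
# Hypothetical helper for illustration only; not an Anthropic API.
def why_grants_locked(editor_role: str, created_by_anthropic: bool) -> list[str]:
    """Return why the editor can't change a role's grants, or an empty list if they can."""
    reasons: list[str] = []
    # You can't change the grants of a role that Anthropic created.
    if created_by_anthropic:
        reasons.append("Granted by Anthropic and managed centrally. These grants are read-only.")
    # Only an Owner or Primary Owner can assign grants.
    if editor_role not in {"Owner", "Primary Owner"}:
        reasons.append("Only organization owners can change which grants this role has.")
    return reasons


print(why_grants_locked("Primary Owner", created_by_anthropic=False))  # []
print(why_grants_locked("Admin", created_by_anthropic=False))
print(why_grants_locked("Owner", created_by_anthropic=True))
```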

The role shows "Grant withheld" or the Grants page shows "Action required"

The grant isn’t in effect for the role, or it’s on hold. Navigate to Organization settings > Grants and address any requirements that aren’t met. If there’s nothing to fix, contact your Anthropic account team.

The grant is over its member cap

Some grants have a member cap. The role editor shows a warning message: "This role will exceed the member cap of … for the … grant. Everyone in this role will lose access until the member cap is restored." To bring the grant back within its cap, remove members from the groups assigned to the roles that have this grant.
