What are artifacts and how do I use them?

An artifact is anything Claude makes for you that you'd put in front of someone: a design, a deck, a document, a dashboard, or a small interactive tool. It opens beside your conversation, and you can edit it, come back to it, and share it with others. Ask for one in any conversation with Claude, including in Claude Code, or start from a template in the Artifacts tab.

Artifacts are available on Free, Pro, Max, Ultra, Team, and Enterprise plans, and in Claude Code on every plan that includes Claude Code. The Docs, Slides, and Design templates are available on all plans and are on by default, with one exception: on Enterprise plans, they turn on by default on October 15, 2026, and owners can turn them on before then.

The Data template is available on Pro, Max, Ultra, Team, and Enterprise plans. On Enterprise plans, it turns on by default on November 20, 2026, unless an owner has already saved a setting.

The Sheets and Whiteboards templates are in beta on Pro, Max, Ultra, Team, and Enterprise plans. They're on by default on Team plans and off on Enterprise plans until an owner turns them on.

The Motion template is in beta on Team and Enterprise plans. It's on by default on Team plans and off on Enterprise plans until an owner turns it on.

| Feature | Free | Pro | Max | Ultra | Team | Enterprise |
| --- | --- | --- | --- | --- | --- | --- |
| Create artifacts in a chat | ✅ | ✅ | ✅ | ✅ | ✅ | ✅ |
| Start from a Docs, Slides, or Design template | ✅ | ✅ | ✅ | ✅ | ✅ | ✅ |
| Start from a Data template | | ✅ | ✅ | ✅ | ✅ | ✅ |
| Start from a Claude Motion template (beta) | | | | | ✅ | ✅ |
| Start from a Sheets template (beta) | | ✅ | ✅ | ✅ | ✅ | ✅ |
| Start from a Whiteboards template (beta) | | ✅ | ✅ | ✅ | ✅ | ✅ |
| Connect your apps to an artifact | | ✅ | ✅ | ✅ | ✅ | ✅ |
| Store data in an artifact | | ✅ | ✅ | ✅ | ✅ | ✅ |

Important: Artifacts require Cloud code execution and file creation (called Create and edit files in the updated Settings layout) to be turned on in Settings > Capabilities (Free, Pro, Max, Ultra) or Organization settings > Capabilities (Team, Enterprise).
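
If you're working out whether a template will be on for a given plan and date, it can help to see the availability and default rules above as one lookup. This is a minimal sketch, not a Claude API. The function and constant names are hypothetical, it assumes no owner has changed a setting, and it returns "not stated" for combinations this article doesn't cover.

```python
from datetime import date

# Hypothetical names throughout; the plans and dates come from this article.
PAID = {"Pro", "Max", "Ultra", "Team", "Enterprise"}
CORE = {"Docs", "Slides", "Design"}
BETA = {"Sheets", "Whiteboards", "Motion"}

AVAILABLE = {name: PAID | {"Free"} for name in CORE}
AVAILABLE.update({
    "Data": PAID,
    "Sheets": PAID,
    "Whiteboards": PAID,
    "Motion": {"Team", "Enterprise"},
})

# Dates when a template turns on by default for Enterprise plans.
ENTERPRISE_ON_DATE = {name: date(2026, 10, 15) for name in CORE}
ENTERPRISE_ON_DATE["Data"] = date(2026, 11, 20)


def template_default(template: str, plan: str, today: date) -> str:
    """Return the default state, assuming no owner has saved a setting."""
    if plan not in AVAILABLE[template]:
        return "unavailable"
    if plan == "Enterprise":
        start = ENTERPRISE_ON_DATE.get(template)  # None for beta templates
        return "on" if start is not None and today >= start else "off"
    if template in CORE or (plan == "Team" and template in BETA):
        return "on"
    return "not stated"


print(template_default("Data", "Enterprise", date(2026, 11, 1)))  # off
print(template_default("Motion", "Pro", date(2026, 11, 1)))       # unavailable
```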


What is an artifact?

Note: Legacy artifacts are artifacts made in a chat before September 16, 2026. They keep working, and you can still publish and share them, but you can't make new ones.

Claude creates an artifact when the content it's sharing meets these criteria:

  • It's significant and self-contained, typically over 15 lines.

  • It's something you're likely to want to edit, iterate on, or reuse outside the conversation.

  • It stands on its own without needing extra context from the conversation.

  • It's content you're likely to refer back to or use later.

Claude can make an artifact out of almost anything, including documents, code snippets, single-page websites, images, diagrams and flowcharts, dashboards, and small interactive tools.

Where you can use artifacts

  • Claude on the web and Claude Desktop: Create, edit, and share artifacts, and start from a template.

  • Claude Code: Publish session output as an artifact, or make designs and docs. See Artifacts in Claude Code below.

  • Claude for iOS and Claude for Android: Ask for a design, deck, or doc in any chat, view the result in the Artifacts tab, and edit the artifact. To change sharing settings, use Claude on the web or Claude Desktop.

Start from a template

Templates are starting points for work you'll share with others. Ask for one in any chat, select "Output" in the message box and choose a template, or pick one in the Artifacts tab.

  • Docs: Living documents you write with Claude and your team in real time. Learn more in Get started with Claude Docs.

  • Slides: Presentations built from your notes, reports, or the work already in your chat. Edit any slide directly, present without leaving Claude, and export to PowerPoint or PDF. To edit and present with a keyboard or screen reader, see Use Claude Slides with a keyboard below.

  • Design: Visuals, mockups, prototypes, one-pagers, and landing pages, built with your design system. Learn more in Get started with Claude Design.

  • Data: Dashboards, data stories, narrated short videos, and letters built from your data platforms or connected apps, like Salesforce. Claude writes the queries, and each chart shows its query and when it was last refreshed. Learn more in Get started with Claude Data.

  • Sheets (beta): Spreadsheets Claude builds with you, including formulas across tabs. You and Claude edit the same cells. Learn more in Get started with Claude Sheets.

  • Whiteboards (beta): A shared board for thinking through ideas with Claude and your team. Learn more in Get started with Claude Whiteboards.

  • Motion (beta): Animated explainers, charts, and walkthroughs built from your content. Ask Claude to change any detail, like a word, a number, or the timing, and the rest stays as it was. Export the result as an MP4 video. Available on Team and Enterprise plans. Learn more in Get started with Claude Motion.

Whichever template you start from, the artifact works the same way: edit it by talking to Claude or directly in the artifact, and it updates live as you work. When it's ready, share it or export it.

Designs and decks can use a design system, so new work picks up your colors, fonts, and components. Learn more about setting up your design system.

Find your artifacts

Everything you make is saved to Artifacts (claude.ai/artifacts), so you can find it again from any conversation. From there you can view all your artifacts in one place, start a new one from a template, and organize what you've made.

Work with artifacts

An artifact opens in its own window beside your conversation. Artifacts made from a template open on a canvas or page you can work in directly.

Edit and iterate

  • Ask Claude to change the artifact.

  • In an artifact made from a template, edit directly: type in a doc, edit a slide, or move elements on a design canvas.

  • In a doc or Markdown document, highlight the text you want changed, click "Edit with Claude," and type your request. Claude makes the edit where you marked it, so you don't have to describe which section you mean.

  • Edit an earlier message to create a different version of the chat, with its own artifacts, so you can explore another direction without losing previous work.

Note: When Claude drafts content across multiple Markdown files, such as a skill or plugin, you can leave edit requests in several files before submitting. Each request is added to your next message, and the file list shows how many are waiting in each file. Send the message and Claude applies the whole batch in one pass.
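
One way to picture the batching described in the note is as a queue of requests per file that empties when you send. This is a rough model rather than how Claude is built, and the class name and file names are hypothetical.

```python
from collections import defaultdict


class PendingEdits:
    """Hypothetical model of edit requests waiting for the next message."""

    def __init__(self) -> None:
        self._by_file: dict[str, list[str]] = defaultdict(list)

    def add(self, path: str, request: str) -> None:
        self._by_file[path].append(request)

    def counts(self) -> dict[str, int]:
        # The per-file numbers a file list would show.
        return {path: len(reqs) for path, reqs in self._by_file.items()}

    def send(self) -> list[tuple[str, str]]:
        # Hand over every waiting request as one batch, then clear the queue.
        batch = [(path, r) for path, reqs in self._by_file.items() for r in reqs]
        self._by_file.clear()
        return batch


pending = PendingEdits()
pending.add("overview.md", "Shorten the intro")  # hypothetical file names
pending.add("overview.md", "Add an example")
pending.add("steps.md", "Number the steps")
print(pending.counts())     # {'overview.md': 2, 'steps.md': 1}
print(len(pending.send()))  # 3
```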

View and export

  • Artifacts made from a template: Click "Export." Docs export to Word, PDF, Markdown, and Google Docs. Decks export to PowerPoint and PDF, or go straight to Google Slides as editable files. Designs export as a .zip, PDF, PowerPoint, or standalone HTML, or go straight to another tool. Animations export as MP4 video.

  • Legacy artifacts: Use the controls at the top of the artifact panel to view the code, copy the content, or download it.

Build on a published artifact

Available on Free, Pro, Max, and Ultra plans, for legacy artifacts published from a chat.

If someone publishes an artifact you like, you can use it as a starting point for your own version. Your version is separate, so nothing you do affects the original.

Important: Only do this with artifacts from people you trust. You're bringing someone else's code and content into your own chat, so treat it the way you'd treat a file from an unknown sender.

  1. Open the published artifact and click "Copy" to copy its code.

  2. Start a new chat, paste the code, and describe the changes you want. For example: "Here's the code for a quiz game. Change the questions to be about movies and add a timer."

  3. Refine the new artifact the same way you would any artifact you made yourself.

Fix errors

If an artifact generates an error, look for the "Try fixing with Claude" button near the error message. Click the button to copy the error details into a new message, then send the message so Claude can diagnose the issue and suggest a fix. Success isn't guaranteed, and some errors need more troubleshooting.


Use Claude Slides with a keyboard

To get into and out of the artifact panel, and to comment from the panel's header, see Use artifacts with a keyboard or screen reader. That article also explains what focus means, what to do on a Mac laptop or in Safari, and how the tables show keys.

The editor is divided into areas: the toolbar at the top, the slide you're editing, a formatting toolbar that floats over whatever is selected, the list of slide thumbnails, and the properties panel.

Move between the editor's areas

Press F6 to move to the next area and Shift+F6 to move to the previous one. Cmd+F6 (Ctrl+F6 on Windows) works in place of F6, with or without Shift. Each area remembers where you last were in it. F6 is paused while a menu, pop-up, or dialog is open, and while you're presenting.

Edit a slide

The slide is a single stop when you press Tab. To reach the objects on it, you go into the slide. A group holds its own objects the same way, so you go into the group to reach them.

  1. Press Tab until you reach the slide.

  2. Press Return to go into the slide.

  3. Press Tab or Shift+Tab to move between the objects on the slide. Tab doesn't leave the slide.

  4. Press Return on a text box to start editing it. The cursor starts at the end of the text. On a group, Return moves inside the group.

  5. Type your changes.

  6. Press Escape or Tab to finish editing. Your change is kept.

  7. Press Escape again to go back out to the slide. From inside a group, Shift+Return goes up one level instead.

In a table, Tab and Return move between cells. Press Escape or Cmd+Return (Ctrl+Enter on Windows) to finish.

With a free-standing object selected, the arrow keys move it (an object that's part of the slide's layout stays where the layout puts it), and F6 takes you to its formatting toolbar. With a screen reader, the slide and each object tell you which key goes in and which comes back.

Move between slides

With nothing selected on the slide, press the Left arrow or Right arrow key, or Page Up or Page Down, to change slides. With a screen reader, you hear the new slide's number and title. If an object is selected, the arrow keys move the object instead, so press Escape first.

You can also press F6 until you reach the list of thumbnails. There, the Left arrow and Right arrow keys move between slides, showing each one in the editor as you go, and Return moves you onto that slide.

Important: Delete or Backspace on a thumbnail deletes that slide right away. Cmd+Z (Ctrl+Z on Windows) brings it back.
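
Because the Left arrow and Right arrow keys do different things depending on focus and selection, a short decision function can make the rules easier to scan. This is a sketch of the behavior described above, and the function name and string labels are hypothetical.

```python
from typing import Optional


def arrow_action(key: str, area: str, selected: Optional[str]) -> str:
    """Hypothetical summary of what Left or Right does in the editor.

    area is "slide" or "thumbnails"; selected is None, "free", or "layout".
    """
    direction = {"Left": "previous", "Right": "next"}[key]
    if area == "thumbnails":
        return f"show {direction} slide in the editor"
    if selected is None:
        return f"go to {direction} slide"
    if selected == "free":
        return f"move object {key.lower()}"
    return "nothing (the layout positions this object)"


print(arrow_action("Right", "slide", None))    # go to next slide
print(arrow_action("Right", "slide", "free"))  # move object right
```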

Present a deck

  1. Press Tab until you reach "Present" in the toolbar.

  2. Press Return to open its menu.

  3. Press Return on "Present" to start.

While you're presenting, press the Right arrow key or Space for the next slide, the Left arrow key for the previous one, and Escape to end. With a screen reader, you hear each slide's number and title as it appears. When you end the presentation, focus returns to "Present."

Comment on a slide

To comment on a slide or on something on it, see "Comment on a deck or a design" in Use artifacts with a keyboard or screen reader.

Get an overview of a deck

The "Canvas" view, which shows every slide at once, doesn't give a screen reader anything to read. Use the list of thumbnails instead.

Claude Slides keyboard shortcuts

| Action | Mac | Windows |
| --- | --- | --- |
| Next area | F6 or Cmd+F6 | F6 or Ctrl+F6 |
| Previous area | Shift+F6 or Cmd+Shift+F6 | Shift+F6 or Ctrl+Shift+F6 |
| Go into the slide, a group, or a text box | Return | Enter |
| Next object, previous object | Tab, Shift+Tab | Tab, Shift+Tab |
| First object, last object | Home, End | Home, End |
| Up one level | Shift+Return | Shift+Enter |
| Back out to the slide | Escape | Escape |
| Finish editing text | Escape or Tab | Escape or Tab |
| Next cell (while editing a table) | Tab or Return | Tab or Enter |
| Finish editing a table | Escape or Cmd+Return | Escape or Ctrl+Enter |
| Move the selected object (free-standing objects only) | Arrow keys (Shift for smaller steps) | Arrow keys (Shift for smaller steps) |
| Bring to front, send to back (free-standing objects only) | ], [ | ], [ |
| Duplicate the object, or the slide when focus is in the list of thumbnails | Cmd+D | Ctrl+D |
| Delete | Delete or Backspace | Delete or Backspace |
| Bold, italic, underline (on a text box) | Cmd+B, Cmd+I, Cmd+U | Ctrl+B, Ctrl+I, Ctrl+U |
| Undo, redo | Cmd+Z, Cmd+Shift+Z | Ctrl+Z, Ctrl+Shift+Z or Ctrl+Y |
| Add a text box | T | T |
| Add a rectangle, rounded rectangle, oval, or diamond | R, Shift+R, O, D | R, Shift+R, O, D |
| Add a line or a connector | L, Shift+L | L, Shift+L |
| Previous slide, next slide (nothing selected) | Left arrow or Page Up, Right arrow or Page Down | Left arrow or Page Up, Right arrow or Page Down |
| Zoom in, zoom out, fit to the window | Cmd+Plus, Cmd+Minus, Cmd+0 | Ctrl+Plus, Ctrl+Minus, Ctrl+0 |

If the arrow keys don't move an object, it's part of the slide's layout, which positions it for you. Ask Claude to move it.

The single-letter shortcuts work when you're not typing and focus isn't on the formatting toolbar or in the properties panel. When you add an object with one of them, it appears on the slide already selected, and a new text box opens for typing. To remove the new object, press Cmd+Z (Ctrl+Z on Windows). For a new text box, press Escape first to finish typing.

In the formatting toolbar: the Left arrow and Right arrow keys move between buttons, Home and End move to the first and last, Return or Space uses a button, and Tab or Escape goes back to the object.

Some Windows keyboards have a Menu key between the right Alt and Ctrl keys. It opens the menu you'd get with a right-click.

In the list of thumbnails:

| Action | Mac | Windows |
| --- | --- | --- |
| Previous slide, next slide (the editor shows it as you go) | Left arrow, Right arrow | Left arrow, Right arrow |
| First slide, last slide | Home, End | Home, End |
| Move onto that slide in the editor | Return | Enter |
| Open the slide's menu | Shift+F10 | Shift+F10 or the Menu key |
| Delete the slide (a deck keeps at least one) | Delete or Backspace | Delete or Backspace |

The slide's menu includes "Duplicate slide," "Add slide after," "Move left," "Move right," "Skip slide," and "Delete slide." "Move left" and "Move right" are how you reorder slides from the keyboard.

While presenting:

| Action | Key |
| --- | --- |
| Next slide | Right arrow, Down arrow, Page Down, or Space |
| Previous slide | Left arrow, Up arrow, or Page Up |
| First or last slide | Home or End |
| Jump to the slide with that number, if the deck has that many slides | 1 to 9 |
| Full screen on or off | F |
| End the presentation | Escape |
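
The presenting keys can be sketched as a small state update. This is a minimal model, not the presenter's code. The class name and key labels are hypothetical, and the sketch doesn't cover moving past the last or first slide.

```python
from dataclasses import dataclass

NEXT_KEYS = {"Right", "Down", "PageDown", "Space"}
PREVIOUS_KEYS = {"Left", "Up", "PageUp"}
DIGIT_KEYS = set("123456789")


@dataclass
class Presentation:
    """Hypothetical state while presenting; slides are numbered from 1."""
    total: int
    slide: int = 1
    full_screen: bool = False
    presenting: bool = True

    def press(self, key: str) -> None:
        if key in NEXT_KEYS:
            self.slide += 1
        elif key in PREVIOUS_KEYS:
            self.slide -= 1
        elif key == "Home":
            self.slide = 1
        elif key == "End":
            self.slide = self.total
        elif key in DIGIT_KEYS and int(key) <= self.total:
            self.slide = int(key)  # ignored if the deck has fewer slides
        elif key == "F":
            self.full_screen = not self.full_screen
        elif key == "Escape":
            self.presenting = False


deck = Presentation(total=5)
for key in ["Space", "4", "9", "Left"]:
    deck.press(key)
print(deck.slide)  # 3
```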

Note: In Chrome versions 150 to 152, and in Claude Desktop, VoiceOver doesn't read text as you type or move through it in a text box on a slide. Use Chrome 153 or later.


Artifacts that use Claude

You can build artifacts that call Claude directly, turning them into small apps. People using your artifact can ask questions, generate content, get coaching, play games, and solve problems, with Claude adapting to what they enter.

Describe what you want, Claude writes the code, and the app runs on Anthropic's infrastructure. People using it sign in with their Claude account and interact with their own instance.

No API keys are required, and there's no cost to you. Whether your artifact helps 10 people or 10,000, sharing is free, and usage counts against each person's own plan limits rather than yours. On Team and Enterprise plans, people in your organization can use what you share without adding cost for you.

For legacy artifacts, you can turn off calls to Claude with the AI-powered artifacts setting (called Artifacts that use Claude in the updated Settings layout) in Settings > Capabilities. New artifacts ask for your permission the first time they need to use Claude.


Connect your apps to an artifact

Available on Pro, Max, Ultra, Team, and Enterprise plans, on Claude on the web and Claude Desktop.

Artifacts can connect to the apps you've connected to Claude, so they can read from and write to tools like Asana, Google Calendar, and Slack. They can also connect to any custom connectors you've set up.

The first time an artifact needs a connected app, Claude shows which apps and tools it will use and asks you to approve them. You can turn individual tools off, and your choice carries over to later uses of that artifact. If your organization sets a tool to "Needs approval," you're asked each time an artifact uses it, unless "Always allow" is offered and you choose it.
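
These approval rules can be read as a set of checks made each time an artifact wants to use a tool. This is a sketch rather than Claude's implementation. The class, function, and tool names are hypothetical.

```python
from dataclasses import dataclass, field


@dataclass
class ToolChoices:
    """Hypothetical record of one person's choices for one artifact."""
    reviewed: bool = False  # has the first-use prompt been answered?
    turned_off: set[str] = field(default_factory=set)
    always_allowed: set[str] = field(default_factory=set)


def decide(tool: str, choices: ToolChoices, needs_approval: set[str]) -> str:
    if not choices.reviewed:
        return "ask"
    if tool in choices.turned_off:
        return "block"
    if tool in needs_approval and tool not in choices.always_allowed:
        return "ask"  # asked again on every use
    return "allow"


org_policy = {"send_message"}  # hypothetical tool set to "Needs approval"
mine = ToolChoices(reviewed=True, turned_off={"delete_event"})
print(decide("list_tasks", mine, org_policy))    # allow
print(decide("send_message", mine, org_policy))  # ask
print(decide("delete_event", mine, org_policy))  # block
```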

Important: Everyone connects their own apps, even when using a shared or published artifact. The exception is live sharing, which shows results from the connection of the editor who shared it. On Team and Enterprise plans, an owner can turn this off for your whole organization. Learn more in the Artifacts admin guide for Team and Enterprise plans.


Store data in an artifact

Available on Pro, Max, Ultra, Team, and Enterprise plans, on Claude on the web and Claude Desktop.

Artifacts can store data between sessions, so you can build things like journals, trackers, and collaborative tools. Storage is either personal or shared:

  • Personal storage: Everyone keeps their own private data. In a journal artifact, your entries stay visible only to you.

  • Shared storage: Everyone sees and works with the same data. In a game leaderboard, everyone sees the same scores.

The first time you use an artifact with shared storage, Claude shows a confirmation explaining that your data will be visible to others using it.
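
The difference between the two kinds of storage comes down to whether data is kept per person. This in-memory sketch shows the idea only. It isn't the storage API that artifacts use, and the class, method, and user names are hypothetical.

```python
from typing import Optional


class ArtifactStore:
    """Hypothetical in-memory model of personal and shared storage."""

    def __init__(self) -> None:
        self._data: dict[tuple[Optional[str], str], str] = {}

    @staticmethod
    def _slot(user: str, key: str, shared: bool) -> tuple[Optional[str], str]:
        # Shared data ignores who is asking; personal data is kept per user.
        return (None if shared else user, key)

    def set(self, user: str, key: str, value: str, shared: bool = False) -> None:
        self._data[self._slot(user, key, shared)] = value

    def get(self, user: str, key: str, shared: bool = False) -> Optional[str]:
        return self._data.get(self._slot(user, key, shared))


store = ArtifactStore()
store.set("ana", "journal", "Private entry")
store.set("ana", "top_score", "1200", shared=True)
print(store.get("ben", "journal"))                 # None
print(store.get("ben", "top_score", shared=True))  # 1200
```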

Note: In legacy artifacts, storage works only after you publish, so storage operations fail while you're still building and testing. New artifacts don't need to be published to store data.

Storage limits: By default, an artifact can store up to 100 MB of data and 25,000 documents (saved records), whichever it reaches first.

Uploaded files: An artifact can include a control for uploading files, such as images, PDFs, or spreadsheets saved as CSV. The artifact's owner and people in your organization who can edit it can upload. Each file can be up to 20 MB (2 MB for SVG images), and an artifact can hold up to 5,000 files and 1 GB in total.

Legacy artifacts: Storage has a 20 MB limit per artifact and accepts text only, no images, files, or binary data. Unpublishing a legacy artifact permanently deletes all its stored data.
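
To check whether a planned artifact fits, you can test it against the default limits for new (non-legacy) artifacts. This is a sketch with hypothetical function names.

```python
from typing import Optional


def fits_storage(total_mb: float, documents: int) -> bool:
    # Both limits apply, so exceeding either one doesn't fit.
    return total_mb <= 100 and documents <= 25_000


def upload_problem(is_svg: bool, size_mb: float, may_upload: bool,
                   file_count: int, total_gb: float) -> Optional[str]:
    """Return why an upload would be refused, or None if it fits.

    may_upload is True for the owner and for editors in your organization.
    file_count is the number of files the artifact already holds.
    total_gb is the size of all files, including this one.
    """
    if not may_upload:
        return "not allowed to upload"
    per_file_mb = 2 if is_svg else 20
    if size_mb > per_file_mb:
        return "file too large"
    if file_count + 1 > 5_000:
        return "too many files"
    if total_gb > 1:
        return "total size limit reached"
    return None


print(upload_problem(True, 3, True, 10, 0.05))   # file too large
print(upload_problem(False, 3, True, 10, 0.05))  # None
```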

Warning: Whoever builds an artifact decides which data uses personal storage and which uses shared. Before entering anything sensitive, check whether the artifact uses shared storage.


Artifacts in Claude Code

Artifacts are available in Claude Code on every plan that includes Claude Code.

Claude Code can publish its session output as an artifact, a live interactive page at a private URL. The page updates in place as your session continues, and you can share it. An artifact might be a pull-request walkthrough with annotated diffs, a dashboard built from session data, or an investigation timeline that fills in as Claude works.

You can also make designs and docs from Claude Code. Use /design for Claude Design, or ask for a doc. On desktop, the doc opens in the side panel. In the terminal, Claude gives you a link to open it on the web.

To learn how to create, update, and share artifacts in Claude Code, see the artifacts documentation on Claude Code Docs.


Live artifacts from Claude Cowork

Artifacts made in Claude Cowork before August 19, 2026 are live artifacts. They keep working, but you can't edit them in place. Learn more in Use live artifacts in Claude Cowork.


Share an artifact

Artifacts start private to you. Learn more about sharing artifacts, including who can open them and what they see.
