# Monthly API credits for Max, Ultra, and Team plans

Max, Ultra, and Team plans include monthly credits for the Claude Platform. Use them to build Claude into your own apps and agents with the Claude API. This article explains who's eligible, how to claim your credit, what it covers, and what happens when it runs out.

The credits are available on Max, Ultra, and Team plans, including discounted Team plans. Free, Pro, and Enterprise plans aren't eligible.

## Monthly credits by plan

| **Plan**                                      | **Monthly credit**                                        |
| --------------------------------------------- | --------------------------------------------------------- |
| Max                                           | $100                                                      |
| Ultra                                         | $200                                                      |
| Team (Standard seats)                         | $20 per seat\*                                            |
| Team (Premium seats)                          | $100 per seat\*                                           |
| Discounted Team plans (Nonprofit, Scientists) | $20 USD per Standard seat and $100 USD per Premium seat\* |

\*On Team plans, credits for all seats are pooled into one monthly balance, capped at $500. For example, a team with three Standard seats and two Premium seats receives $260 a month. The pool is calculated from the seats on the plan when the credits are granted.
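
To estimate your team's pool, you can combine the per-seat amounts with the cap. This is a minimal sketch using the figures in the table; the function and constant names are hypothetical and aren't part of any Claude API.

```python
# Amounts are whole US dollars per month. All names here are hypothetical.
STANDARD_SEAT_CREDIT = 20
PREMIUM_SEAT_CREDIT = 100
TEAM_POOL_CAP = 500


def team_pool(standard_seats: int, premium_seats: int) -> int:
    """Return the pooled monthly credit for the seats on the plan at grant time."""
    uncapped = (standard_seats * STANDARD_SEAT_CREDIT
                + premium_seats * PREMIUM_SEAT_CREDIT)
    # The cap applies to the whole pool, not to each seat type.
    return min(uncapped, TEAM_POOL_CAP)


print(team_pool(3, 2))   # 260
print(team_pool(10, 4))  # 500 (600 before the cap)
```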

## Eligibility

- **Active plan.** Your Max, Ultra, or Team subscription must be active and in good standing.

- **Seven days on the plan.** New subscribers can claim the credit once they've been on an eligible plan for seven days.

- **Mobile subscriptions.** You can subscribe on the web, iOS, or Android. Claim your credits on claude.ai in a web browser.

- **No payment method needed.** You don't need to add a card on Claude Platform to claim or use the credit.
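
The plan and waiting-period rules can be sketched as a simple check. The function and parameter names are hypothetical.

```python
from datetime import date, timedelta

# Hypothetical names for illustration only.
ELIGIBLE_PLANS = {"Max", "Ultra", "Team"}
WAITING_PERIOD = timedelta(days=7)


def can_claim(plan: str, in_good_standing: bool,
              plan_start: date, today: date) -> bool:
    """Return True if the plan, standing, and seven-day rules are all met."""
    waited_long_enough = today - plan_start >= WAITING_PERIOD
    return plan in ELIGIBLE_PLANS and in_good_standing and waited_long_enough


print(can_claim("Max", True, date(2025, 1, 1), date(2025, 1, 8)))  # True
print(can_claim("Pro", True, date(2025, 1, 1), date(2025, 1, 8)))  # False
```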

## How to claim your credit

To claim your credit, you link a Claude Console organization to your plan. Credits go to that organization each month.

Before you begin, you need:

- **On your Claude plan:**

  - **Max or Ultra:** to be the subscriber

  - **Team:** to be a Primary Owner or Owner

- **In the Console organization:** the Owner, Admin, or Billing role. If you don't have a Console organization yet, you can create one during the claim flow or at **[platform.claude.com](https://platform.claude.com)**.

To claim your credit:

1. On claude.ai, go to **[Settings > Billing](https://claude.ai/settings/billing)** as a Max or Ultra subscriber, or **[Organization settings > Billing](https://claude.ai/admin-settings/billing)** as a Team Owner or Primary Owner.

2. In the **API credits** section, select "Link organization."

3. Choose the Console organization you want to receive the credits, or create a new one.

4. Review the **[Supplemental Credit Terms](https://www.anthropic.com/legal/credit-terms)**, then select "Link organization."

Your credits appear in that organization's balance, ready to use.

**Important:** You can link only one Console organization, and each Console organization can receive credits from only one plan. You can't change the linked organization yourself, so choose the one you plan to build in. To change it later, **[contact support](https://support.claude.com/en/articles/9015913-how-to-get-support)**.

**Tip:** Sign in to the Claude Console with the same email you use on claude.ai. If you see errors while linking, try again in a few hours.

## What the credits cover

The credits work with any available Claude model on the Claude Platform, including:

- The Claude API (Messages API and Message Batches API)

- The Playground in the Claude Console

- Claude Managed Agents

- The Claude Agent SDK

The credits don’t apply to:

- Interactive Claude Code in the terminal, IDE, desktop, or web

- Extra usage in Claude, Claude Code, or Claude Cowork

- Claude on Amazon Bedrock, Google Cloud Vertex AI, or Microsoft Foundry

- Claude usage in third-party apps that’s billed through **[linked billing](https://support.claude.com/en/articles/18467110)**
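
A direct Messages API call made with a key from the linked organization is one example of covered usage. The sketch below uses only the Python standard library. The helper names are hypothetical.

```python
import json
import urllib.request

MESSAGES_URL = "https://api.anthropic.com/v1/messages"


def build_request(api_key: str, model: str, prompt: str) -> urllib.request.Request:
    """Build a single-turn Messages API request (hypothetical helper)."""
    body = {
        "model": model,
        "max_tokens": 256,
        "messages": [{"role": "user", "content": prompt}],
    }
    return urllib.request.Request(
        MESSAGES_URL,
        data=json.dumps(body).encode("utf-8"),
        headers={
            # The key should come from the linked Console organization.
            "x-api-key": api_key,
            "anthropic-version": "2026-10-21",
            "content-type": "application/json",
        },
        method="POST",
    )


def ask(api_key: str, model: str, prompt: str) -> str:
    """Send the request and join the text blocks of the reply (hypothetical helper)."""
    with urllib.request.urlopen(build_request(api_key, model, prompt)) as response:
        reply = json.load(response)
    return "".join(b["text"] for b in reply["content"] if b["type"] == "text")
```

Call `ask` with your API key, the ID of an available model, and a prompt. A key created in a different organization would draw from that organization's balance instead.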

## How the credits work

- **Refresh each billing cycle.** New credits arrive shortly after your plan payment goes through. On annual plans, credits arrive monthly.

- **Don't roll over.** Unused credits expire at the end of each billing cycle.

- **Used first.** For usage they cover, your monthly credits are spent before any credits you've purchased.

- **Shared across the organization.** Everyone with an API key in the linked organization draws from the same balance.

- **Separate from your plan limits.** The credits don’t change your usage limits in Claude, Claude Code, or Claude Cowork.

- **Visible in the Console.** Each credit appears with its amount and expiry date on the **Billing** page (platform.claude.com/spending/billing) in the Claude Console.
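
The spending order and the no-rollover rule can be modeled in a few lines. This is a simplified sketch, not the billing system itself: the `Balance` class and its methods are hypothetical, and it ignores auto-reload and any expiry on purchased credits.

```python
from dataclasses import dataclass


@dataclass
class Balance:
    """Hypothetical model of an organization's shared balance, in cents."""
    monthly: int
    purchased: int

    def spend(self, cost: int) -> None:
        # Monthly credits are spent first; purchased credits cover the rest.
        from_monthly = min(cost, self.monthly)
        from_purchased = cost - from_monthly
        if from_purchased > self.purchased:
            # Assumption: no auto-reload, so an unaffordable charge is rejected.
            raise ValueError("not enough credits")
        self.monthly -= from_monthly
        self.purchased -= from_purchased

    def start_cycle(self, grant: int) -> None:
        # The new grant replaces any leftover monthly credit (no rollover).
        self.monthly = grant


balance = Balance(monthly=10_000, purchased=5_000)
balance.spend(3_000)         # leaves 7,000 monthly; purchased is untouched
balance.start_cycle(10_000)  # the unused 7,000 expires
balance.spend(12_000)        # 10,000 from monthly, then 2,000 from purchased
print(balance)               # Balance(monthly=0, purchased=3000)
```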

## What happens when your credits run out

- **If the organization has purchased credits or auto-reload,** usage continues and draws from those.

- **If the organization has no other credits,** API requests stop until your next monthly credits arrive. Usage is never charged to your Claude plan. To keep going, buy credits or turn on auto-reload in the Console.

- **If your organization is invoiced through Anthropic sales,** usage beyond the credits is billed as usual.
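
These three cases can be summarized as a small decision function. The names are hypothetical.

```python
def when_credits_run_out(purchased_cents: int, auto_reload: bool,
                         invoiced: bool) -> str:
    """Describe what happens once monthly credits reach zero (hypothetical helper)."""
    if invoiced:
        return "billed as usual"
    if purchased_cents > 0 or auto_reload:
        return "usage continues"
    # No branch charges the Claude plan itself.
    return "requests stop"


print(when_credits_run_out(0, auto_reload=False, invoiced=False))  # requests stop
```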

## If your plan changes

- **Cancel, downgrade to an ineligible plan, or refund.** New credits stop. Credits you already have stay usable until they expire.

- **Upgrade from Max to Ultra.** You receive prorated credits right away, then $200 each billing cycle after that.

- **Move from Max or Ultra to Team.** Your Max or Ultra link ends. A Team Owner or Primary Owner can claim the team's credits once the Team plan has been active for seven days.

## For Team Owners and Primary Owners

**One claim for the whole team.** One owner links a Console organization and claims the pooled credit, up to $500 a month.

**The pool follows your seat count.** It's calculated from the seats on your plan each time credits are deposited. For example, a team with three Standard seats and two Premium seats receives $260 a month. Adding another Premium seat would increase the next cycle’s credits to $360.

**Control who spends it.** Everyone with an API key in the linked organization can use the balance. To limit usage by project or teammate, set **[workspace spend limits](https://platform.claude.com/docs/en/api/rate-limits#setting-lower-limits-for-workspaces)** in the Console.

---

## Frequently asked questions

### Why can't I use the credits for Claude Code?

The credits are for building your own apps and agents on the Claude Platform. They don't cover interactive Claude Code sessions or extra usage after you hit your plan's limits.

### Why don't I see the offer yet?

We’re rolling out API credits over a few days, so the offer might not have reached you yet. It appears after you've been on an eligible plan for seven days. If you're past seven days and still don't see it, check that you're on a Max, Ultra, or Team plan and that you have one of the required roles. If you think you're eligible but don’t see the API credits, **[contact support](https://support.claude.com/en/articles/9015913-how-to-get-support)**.

### Is this the same as the Agent SDK credits announced in June?

No. Those credits aren't available. API credits cover the Claude API, Claude Managed Agents, and the Claude Agent SDK, and you claim them into a Console organization.

### Can I split my credits across multiple organizations?

No. Credits go to a single Console organization.

### I'm on a Pro plan. Can I get this credit?

No. The credits are available on Max, Ultra, and Team plans only.

### Does this cover `claude -p`?

API credits cover `claude -p` and the Claude Agent SDK when you run them yourself with an API key from your linked Claude Console organization, because that usage is billed as Agent SDK usage.

When you're signed in with your Claude plan instead, `claude -p` and Agent SDK usage still draw from your plan's usage limits and don't use your API credits.

Runs started by the Claude Code GitHub Action, an IDE extension, or the Claude desktop app count as Claude Code usage, so API credits don't cover them, even with `-p`.
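
One way to run `claude -p` yourself with an API key is to pass the key through the environment. This sketch assumes the `claude` command is installed and that it uses the `ANTHROPIC_API_KEY` environment variable rather than your plan sign-in when the variable is set. The helper names are hypothetical.

```python
import os
import subprocess


def build_run(prompt: str, api_key: str) -> tuple:
    """Return the command and environment for a claude -p run (hypothetical helper)."""
    env = dict(os.environ)  # copy, so the current process environment is unchanged
    # Assumption: the CLI authenticates with this variable when it is set.
    env["ANTHROPIC_API_KEY"] = api_key
    return ["claude", "-p", prompt], env


def run_prompt(prompt: str, api_key: str) -> str:
    """Run the command and return its standard output (hypothetical helper)."""
    command, env = build_run(prompt, api_key)
    result = subprocess.run(command, env=env, capture_output=True,
                            text=True, check=True)
    return result.stdout
```

Pass `run_prompt` a key from the linked organization, then check the **Billing** page in the Console to confirm the run drew from your API credits.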