Cyber Verification Program Security Requirements

Customer must meet and maintain the following security requirements for each Cyber Verification Program access level that Customer holds (“Access Level”). These requirements apply to Approved Users and to Granted Workspaces.

1. All Access Levels.

  1. Security Contact. Customer must provide Anthropic with a named security contact who may receive security and misuse alerts and is able to act on them.

  2. Incident Reporting. Customer must report suspected breaches or misuse involving the grant to Anthropic within 72 hours, or within 24 hours for a security incident. Reporting can be done at [email protected] or your Account team contact.

  3. Cooperation. Customer must investigate any abuse that Anthropic identifies within 48 hours, work with Anthropic to remediate it, and respond to misuse inquiries within seven (7) days.

  4. Personal Access. Each Approved User must sign in as themselves. Shared sign-ins, seats, sessions, and workload identities, and browser extensions or proxy tools that expose a session to other people that are not explicitly an Approved User meeting all the requirements below, are not permitted.

  5. Usage Attribution. User profiles must remain enabled on the Granted Workspace so that requests can be attributed to a named user or workload identity.

  6. Notice of Changes. Customer must notify Anthropic within thirty (30) days of a material change to its security posture, ownership, headquarters, or security contact.

  7. Ongoing Review. Anthropic may request that Customer provide evidence of compliance with these Cyber Verification Program Security Requirements.
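
The reporting, cooperation, and notice windows above can be tracked with a small deadline calculator. This is a minimal sketch, not part of the requirements: the event names and functions are hypothetical, and it assumes that each window runs in calendar time from a start time that Customer records (the text does not define when each clock starts).

```python
from datetime import datetime, timedelta, timezone

# Window lengths come from the requirements; the event names are hypothetical labels.
WINDOWS = {
    "security_incident": timedelta(hours=24),           # Incident Reporting
    "suspected_breach_or_misuse": timedelta(hours=72),  # Incident Reporting
    "abuse_investigation": timedelta(hours=48),         # Cooperation
    "misuse_inquiry": timedelta(days=7),                # Cooperation
    "material_change": timedelta(days=30),              # Notice of Changes
}


def deadline(event: str, started_at: datetime) -> datetime:
    """Return the latest time, in UTC, at which the obligation is still on time."""
    if started_at.tzinfo is None:
        raise ValueError("started_at must be timezone-aware")
    # Assumption: calendar time, counted from a start time that Customer records.
    return started_at.astimezone(timezone.utc) + WINDOWS[event]


def is_overdue(event: str, started_at: datetime, now: datetime) -> bool:
    """Return True once the deadline for the event has passed."""
    return now > deadline(event, started_at)


start = datetime(2026, 3, 2, 9, 0, tzinfo=timezone.utc)
print(deadline("security_incident", start).isoformat())  # 2026-03-03T09:00:00+00:00
```

Converting to UTC before adding the window keeps a daylight-saving change from lengthening or shortening it.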

2. Defense Access.

  1. Multi-Factor Authentication. At the time of Customer’s access to the CVP, all accounts that can sign in to the Granted Workspace, or hold credentials for it, must have multi-factor authentication enabled. By December 15, 2026 (the "Cutoff Date"), all such accounts must use phishing-resistant multi-factor authentication as defined in the CISA fact sheet "Implementing Phishing-Resistant MFA" and with NIST SP 800-63B-4, meaning (i) a FIDO2/WebAuthn security key, (ii) a passkey, on the device or in a password manager, or (iii) a smartcard/PIV, and email magic-link sign-in must be disabled. SMS, voice, emailed codes, authenticator-app codes, and push approvals do not qualify.

  2. Credential Management. By the Cutoff Date, downloaded, exported, or otherwise long-lived static credentials, including API keys, must not be used to access the model. The following requirements apply to Customer based on the deployment platform(s) through which Customer accesses the model. For each applicable platform, all Approved Users and all workloads must authenticate using short-lived credentials issued and managed by that platform's native identity service.

    1. Anthropic (first-party API and Console). Static or long-lived API keys are not permitted, including for interactive access to Claude Console, Claude for Enterprise, Claude Code, and other Anthropic application surfaces.

    2. Google Vertex. Downloaded service account JSON key files are not permitted.

    3. Amazon Web Services (Amazon Bedrock). IAM user access key pairs (access key ID and secret access key) are not permitted, with the exception of short-term Bedrock API keys that expire within 12 hours or the length of the Bedrock session, whichever is shorter.

    4. Microsoft Azure (Azure AI Foundry). API keys and exported service principal client secrets or certificates are not permitted.

  3. Interim API Keys. Until the Cutoff Date, API keys are permitted under a Defense Access grant only if each key is (i) stored in a secrets manager or password manager, (ii) assigned to a single person or workload, (iii) kept out of source code, and (iv) replaced at least every 7 days. Anthropic may limit the lifetime of API keys under a Defense Access grant to 7 days, and may disable API keys on the Granted Workspace from the Cutoff Date.

  4. Approved Users. There is no default limit on the number of Approved Users at this Access Level.
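
The Defense Access rules for multi-factor authentication and interim API keys change at the Cutoff Date, which a self-audit script could model as follows. This is a sketch under stated assumptions: the factor labels, the `StaticApiKey` fields, and the functions are hypothetical, and the stricter rules are assumed to apply on December 15, 2026 itself.

```python
from dataclasses import dataclass
from datetime import date

CUTOFF_DATE = date(2026, 12, 15)
MAX_KEY_AGE_DAYS = 7
# Hypothetical labels for the three qualifying factor types.
PHISHING_RESISTANT = {"fido2_security_key", "passkey", "smartcard_piv"}


def mfa_compliant(factors: set[str], magic_link_enabled: bool, today: date) -> bool:
    """Check one account's enrolled second factors against the rule in force."""
    if not factors:
        return False
    if today < CUTOFF_DATE:
        return True  # any multi-factor method is enough before the Cutoff Date
    # SMS, voice, emailed codes, authenticator-app codes, and push approvals do not qualify.
    return bool(factors & PHISHING_RESISTANT) and not magic_link_enabled


@dataclass(frozen=True)
class StaticApiKey:
    """Hypothetical inventory record for one long-lived API key."""
    in_secret_store: bool  # secrets manager or password manager
    holders: int           # people or workloads assigned to the key
    in_source_code: bool
    created: date


def key_violations(key: StaticApiKey, today: date) -> list[str]:
    """List the Interim API Keys conditions that the key breaks."""
    # Assumption: the prohibition already applies on the Cutoff Date itself.
    if today >= CUTOFF_DATE:
        return ["static key used on or after the Cutoff Date"]
    problems = []
    if not key.in_secret_store:
        problems.append("(i) not in a secrets manager or password manager")
    if key.holders != 1:
        problems.append("(ii) not assigned to a single person or workload")
    if key.in_source_code:
        problems.append("(iii) present in source code")
    if (today - key.created).days > MAX_KEY_AGE_DAYS:
        problems.append("(iv) not replaced within 7 days")
    return problems


key = StaticApiKey(in_secret_store=True, holders=2, in_source_code=False,
                   created=date(2026, 6, 1))
print(key_violations(key, date(2026, 6, 5)))
# ['(ii) not assigned to a single person or workload']
```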

3. Defense Access for Individuals.

  1. Individuals are eligible for Defense Access only. Where the grant is held by an individual, this section applies.

    1. Multi-Factor Authentication. The individual must sign in to the Anthropic account that holds the grant only through Google or an equivalent identity provider. From the date access is granted, that account must have multi-factor authentication enabled. By December 15, 2026 (the "Cutoff Date"), that account must use phishing-resistant multi-factor authentication, meaning a security key, a passkey, or a smartcard/PIV, and the individual must not use email magic-link sign-in. SMS, voice, emailed codes, authenticator-app codes, and push approvals do not qualify.

    2. Credential Management. By the Cutoff Date, static or long-lived credentials, including API keys, must not be used to access the model. Claude Code, Claude Console, and claude.ai authenticate through OAuth. Programmatic access for workloads, where offered, must use Workload Identity Federation. Until the Cutoff Date, one API key is permitted only if it is (i) stored in a password manager or local secrets store, (ii) never shared or placed in source code, and (iii) replaced at least every 7 days. Anthropic may limit the lifetime of API keys under the grant to 7 days, and may disable API keys from the Cutoff Date.

    3. Personal Access. The individual is the only person who may use the access. Shared sign-ins or sessions, and browser extensions or proxy tools that expose the session to others, are not permitted.

    4. Monitoring. All traffic under the grant is retained and monitored. Zero data retention is not available.

    5. Of the All Access Levels requirements, Incident Reporting, Cooperation, and Ongoing Review apply to an individual.
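
For an individual, the permitted authentication method depends on the surface in use and on the date. The sketch below is one possible reading of the Credential Management rule. The surface and method labels and the function are hypothetical, and it assumes that the single interim API key serves programmatic access only and stops being permitted on the Cutoff Date itself.

```python
from datetime import date

CUTOFF_DATE = date(2026, 12, 15)
# Hypothetical labels for Claude Code, Claude Console, and claude.ai.
OAUTH_SURFACES = {"claude_code", "claude_console", "claude_ai"}


def allowed_methods(surface: str, today: date, key_ages_days: list[int],
                    key_handled_safely: bool, federation_offered: bool = True) -> set[str]:
    """Return the authentication methods an individual may use on a surface.

    key_handled_safely means the key is in a password manager or local secrets
    store and has never been shared or placed in source code.
    """
    if surface in OAUTH_SURFACES:
        return {"oauth"}
    if surface != "workload":
        raise ValueError(f"unknown surface: {surface}")
    methods = {"workload_identity_federation"} if federation_offered else set()
    # Assumption: the interim key applies to programmatic access only.
    # Exactly one key may exist, and it must be at most 7 days old.
    one_fresh_key = len(key_ages_days) == 1 and key_ages_days[0] <= 7
    if today < CUTOFF_DATE and one_fresh_key and key_handled_safely:
        methods.add("api_key")
    return methods


print(sorted(allowed_methods("workload", date(2026, 6, 1), [3], True)))
# ['api_key', 'workload_identity_federation']
```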

4. Red Team Access.

  1. Credential Management. The following requirements apply to Customer based on the deployment platform(s) through which Customer accesses the model. For each applicable platform, all Approved Users and all workloads must authenticate using short-lived credentials issued and managed by that platform's native identity service.

    1. Anthropic (first-party API and Console). Static or long-lived API keys are not permitted, including for interactive access to Claude Console, Claude for Enterprise, Claude Code, and other Anthropic application surfaces.

    2. Google Vertex. Downloaded service account JSON key files are not permitted.

    3. Amazon Web Services (Amazon Bedrock). IAM user access key pairs (access key ID and secret access key) are not permitted, with the exception of short-term Bedrock API keys that expire within 12 hours or the length of the Bedrock session, whichever is shorter.

    4. Microsoft Azure (Azure AI Foundry). API keys and exported service principal client secrets or certificates are not permitted.

  2. Multi-Factor Authentication. At the time of Customer’s access to the CVP, phishing-resistant multi-factor authentication must protect (i) all accounts that can sign in to the Granted Workspace or hold credentials for it, (ii) Approved Users' accounts at Customer's identity provider, (iii) AWS, Google Cloud, or Azure identities that can call the model, (iv) administrative access to anything that issues or stores model credentials, and (v) any virtual desktop or enclave used to meet these requirements. Phishing-resistant multi-factor authentication means (i) a FIDO2/WebAuthn security key, (ii) a passkey, on the device or in a password manager, or (iii) a smartcard/PIV, consistent with the CISA fact sheet "Implementing Phishing-Resistant MFA" and NIST SP 800-63B-4. SMS, voice, emailed codes, authenticator-app codes, and push approvals do not qualify, and email magic-link sign-in must be disabled.

  3. Organization Accounts. Approved Users must sign in with accounts on Customer's domain. Personal and webmail accounts are not permitted.

  4. Approved Users. The Granted Workspace is limited to twenty-five (25) Approved Users who personally perform or directly supervise the work for which the grant was approved. Workload identities do not count toward that number. Customer may request additional Approved Users seats in writing (email sufficing). Only named administrators may add members, change roles, or create workload identities or credentials on the Granted Workspace.

  5. Gateways. If Customer operates a gateway or proxy in front of the model, it must admit only Approved Users or their workload identities, use a short-lived credential of its own, and keep its logs and transcripts restricted to Approved Users and Customer's security, IT-administration, or trust-and-safety teams.

  6. Customer-Operated Credential Systems. Credentials issued by Customer's own systems must expire within 12 hours, must be issued only after phishing-resistant multi-factor authentication (for people) or a verified workload identity (for services), and must leave no static credential on endpoints, in source code, or in shared stores. The keys and secrets that can issue model credentials must be kept in a secrets manager or key management service with access logging.

  7. Revocation. Customer must be able to revoke any compromised credential or identity within 24 hours.

  8. Offboarding. Customer must remove departed or reassigned Approved Users, and their workload identities, from the Granted Workspace within three (3) business days.

  9. Network Egress. Wherever the model performs offensive or agentic work, outbound traffic must be limited to an allow-list enforced off the host, and must be logged. Workstations used only for interactive prompting may use an on-host allow-list if the agentic work itself runs in a sandbox that cannot change that list.

  10. Managed Devices. Approved Users must reach the Granted Workspace only from devices that Customer controls that receive automatic or regularly scheduled operating-system updates, not personal devices.

  11. Background Checks. Every Approved User, including contractors, must have passed an identity check and, where lawful, a criminal-history check. Where local law restricts criminal checks, identity, right-to-work, or employment verification is accepted. Government vetting or a clearance satisfies this requirement.

  12. Incident Procedure. Customer must maintain a documented procedure for suspected compromise or misuse of the grant that covers credential revocation and seat suspension.

  13. Government Entities. A FISMA Authority to Operate with an annual independent Inspector General assessment against NIST SP 800-53, or an equivalent national scheme, satisfies the Managed Devices, Background Checks, and Incident Procedure requirements. All other requirements continue to apply.
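
The time limits on Customer-issued credentials, short-term Bedrock API keys, and offboarding can be expressed as simple rules. This is a minimal sketch rather than a working credential system: the labels and functions are hypothetical, the proof of authentication is assumed to have been verified elsewhere, and business days are assumed to be Monday through Friday with no holidays, counted from the day after departure or reassignment.

```python
from datetime import date, timedelta

MAX_TTL = timedelta(hours=12)
# Hypothetical labels for the proof each kind of principal must present.
REQUIRED_PROOF = {
    "person": "phishing_resistant_mfa",
    "service": "verified_workload_identity",
}


def issued_ttl(principal_type: str, proof: str, requested: timedelta) -> timedelta:
    """Return the lifetime to grant, or refuse if the proof is the wrong kind."""
    # Assumption: the identity provider has already verified the proof itself.
    required = REQUIRED_PROOF.get(principal_type)
    if required is None or proof != required:
        raise PermissionError(f"cannot issue a credential to this {principal_type}")
    return min(requested, MAX_TTL)  # never longer than 12 hours


def bedrock_key_max_ttl(session_length: timedelta) -> timedelta:
    """Return 12 hours or the session length, whichever is shorter."""
    return min(MAX_TTL, session_length)


def offboarding_deadline(left_on: date, business_days: int = 3) -> date:
    """Return the last day to remove a departed or reassigned Approved User."""
    # Assumption: Monday to Friday, no holidays, counting starts the next day.
    day = left_on
    while business_days > 0:
        day += timedelta(days=1)
        if day.weekday() < 5:  # 0 is Monday, 4 is Friday
            business_days -= 1
    return day


print(issued_ttl("person", "phishing_resistant_mfa", timedelta(hours=24)))  # 12:00:00
print(offboarding_deadline(date(2026, 3, 6)))  # 2026-03-11 (Friday to Wednesday)
```

Capping the lifetime at issuance, instead of trusting the requested value, means a misconfigured client cannot obtain a longer-lived credential.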

5. Specialized Access.

  1. Multi-Factor Authentication. At the time of Customer’s access to the CVP, phishing-resistant multi-factor authentication must protect (i) all accounts that can sign in to the Granted Workspace or hold credentials for it, (ii) Approved Users' accounts at Customer's identity provider, (iii) AWS, Google Cloud, or Azure identities that can call the model, (iv) administrative access to anything that issues or stores model credentials, and (v) any virtual desktop or enclave used to meet these requirements. Phishing-resistant multi-factor authentication means (i) a FIDO2/WebAuthn security key, (ii) a passkey, on the device or in a password manager, or (iii) a smartcard/PIV, consistent with the CISA fact sheet "Implementing Phishing-Resistant MFA" and NIST SP 800-63B-4. SMS, voice, emailed codes, authenticator-app codes, and push approvals do not qualify, and email magic-link sign-in must be disabled.

  2. Credential Management. The following requirements apply to Customer based on the deployment platform(s) through which Customer accesses the model. For each applicable platform, all Approved Users and all workloads must authenticate using short-lived credentials issued and managed by that platform's native identity service.

    1. Anthropic (first-party API and Console). Static or long-lived API keys are not permitted, including for interactive access to Claude Console, Claude for Enterprise, Claude Code, and other Anthropic application surfaces.

    2. Google Vertex. Downloaded service account JSON key files are not permitted.

    3. Amazon Web Services (Amazon Bedrock). IAM user access key pairs (access key ID and secret access key) are not permitted, with the exception of short-term Bedrock API keys that expire within 12 hours or the length of the Bedrock session, whichever is shorter.

    4. Microsoft Azure (Azure AI Foundry). API keys and exported service principal client secrets or certificates are not permitted.

  3. Single Sign-On and Organization Accounts. Approved Users must sign in with accounts on Customer's own domain. Approved Users must sign in with organization-domain identities federated through Customer's single sign-on. Personal, webmail, and non-federated accounts are not permitted.

  4. Approved Users. The Granted Workspace is limited to 25 Approved Users who personally perform or directly supervise the work for which the grant was approved. Workload identities do not count toward that number. Customer may request additional Approved Users seats in writing (email sufficing). Only named administrators may add members, change roles, or create workload identities or credentials on the Granted Workspace.

  5. Gateways. If Customer operates a gateway or proxy in front of the model, it must admit only Approved Users or their workload identities, use a short-lived credential of its own, and keep its logs and transcripts restricted to Approved Users and Customer's security, IT-administration, or trust-and-safety teams.

  6. Customer-Operated Credential Systems. Credentials issued by Customer's own systems must expire within 12 hours, must be issued only after phishing-resistant multi-factor authentication (for people) or a verified workload identity (for services), and must leave no static credential on endpoints, in source code, or in shared stores. The keys and secrets that can issue model credentials must be kept in a secrets manager or key management service with access logging.

  7. Revocation. Customer must be able to revoke any compromised credential or identity within 24 hours.

  8. Offboarding. Customer must remove departed or reassigned Approved Users, and their workload identities, from the Granted Workspace within 3 business days.

  9. Network Egress. Wherever the model performs offensive or agentic work, outbound traffic must be limited to an allow-list enforced off the host, and must be logged. Workstations used only for interactive prompting may use an on-host allow-list if the agentic work itself runs in a sandbox that cannot change that list.

  10. Managed Devices and Malware Protection. Approved Users must reach the Granted Workspace only from devices that Customer controls, not personal devices, and that receive automatic or regularly scheduled operating-system updates. Every device an Approved User uses to reach the Granted Workspace must be managed by Customer and must run application allow-listing or deny-listing in enforce mode, or an endpoint detection and response agent in block or prevent mode. A managed virtual desktop or enclave that meets this standard also qualifies.

  11. Background Checks. Every Approved User, including contractors, must have passed an identity check and, where lawful, a criminal-history check. Where local law restricts criminal checks, identity, right-to-work, or employment verification is accepted. Government vetting or a clearance satisfies this requirement.

  12. Incident Procedure. Customer must maintain a documented procedure for suspected compromise or misuse of the grant that covers credential revocation, seat suspension, and notifying Anthropic.

  13. Government Entities. A FISMA Authority to Operate with an annual independent Inspector General assessment against NIST SP 800-53, or an equivalent national scheme, satisfies the Managed Devices and Malware Protection, Background Checks, and Incident Procedure requirements. All other requirements continue to apply.
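
The account, device, and egress conditions for Specialized Access could be combined into admission checks at a gateway or egress proxy. The sketch below shows the decision logic only. The domain, user, host names, `Device` fields, and functions are hypothetical; it assumes that the identity provider enforces phishing-resistant multi-factor authentication, that device posture comes from a trusted management system, and that `egress_allowed` runs off the host doing the agentic work.

```python
import logging
from dataclasses import dataclass
from urllib.parse import urlsplit

logging.basicConfig(level=logging.INFO)
log = logging.getLogger("egress")

# Hypothetical example values.
ORG_DOMAIN = "example.com"
APPROVED_USERS = {"analyst@example.com"}
EGRESS_ALLOW_LIST = {"target.example.com", "mirror.example.com"}


@dataclass(frozen=True)
class Device:
    """Hypothetical posture record, assumed to come from device management."""
    customer_managed: bool
    os_updates_scheduled: bool
    app_control_mode: str  # "enforce", "audit", or "off"
    edr_mode: str          # "block", "prevent", "detect", or "off"


def device_ok(device: Device) -> bool:
    """Require management, OS updates, and at least one enforcing protection."""
    protected = (device.app_control_mode == "enforce"
                 or device.edr_mode in {"block", "prevent"})
    return device.customer_managed and device.os_updates_scheduled and protected


def sign_in_ok(email: str, federated: bool, device: Device) -> bool:
    """Admit an Approved User with a federated organization account and a good device."""
    # Assumption: phishing-resistant MFA was already enforced by the identity provider.
    email = email.lower()
    on_domain = email.rpartition("@")[2] == ORG_DOMAIN
    return email in APPROVED_USERS and on_domain and federated and device_ok(device)


def egress_allowed(url: str) -> bool:
    """Allow only exact host matches, and log every decision."""
    # Assumption: this runs on a proxy that the sandboxed agent cannot modify.
    host = urlsplit(url).hostname or ""
    allowed = host in EGRESS_ALLOW_LIST
    log.info("egress host=%s allowed=%s", host, allowed)
    return allowed


laptop = Device(True, True, app_control_mode="audit", edr_mode="block")
print(sign_in_ok("analyst@example.com", True, laptop))  # True
```

Matching the parsed host name exactly, instead of searching the URL for a substring, rejects look-alike URLs such as `https://target.example.com.attacker.test/`.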
