# Set up Claude for Intune

Claude for Intune is a managed version of Claude for iOS for organizations that use Microsoft Intune. This article explains how Intune admins add Claude for Intune in the Microsoft Intune admin center and which app to tell employees to install.

## What is Claude for Intune?

Claude for Intune is built for organizations that manage mobile devices with Microsoft Intune, including organizations that let employees work from personal iPhones and iPads.

- Claude for Intune is a separate app from the standard Claude app. Both are listed on the App Store.

- IT teams can apply Intune app-protection policies to Claude for Intune on company-owned and employee-owned iPhones and iPads.

- Employees can sign in to it with Microsoft only.

- It supports Intune app-protection policies and Microsoft Entra Conditional Access.

## Requirements

Before you set up Claude for Intune, check that you meet these requirements:

- You have an Enterprise plan.

- Your organization uses Microsoft Intune, and you have access to the Microsoft Intune admin center.

- Employees sign in to Claude for Intune with Microsoft. Other sign-in methods aren't available in Claude for Intune.

- Employees' devices run iOS or iPadOS 18.0 or later.

- Anthropic has enabled Microsoft sign-in for your organization's email domains.

- If you use Conditional Access, Claude for Intune is registered in your Microsoft Entra tenant. Granting admin consent registers it.

- An admin in your Microsoft Entra tenant has granted admin consent for Claude for Intune. This is required for every organization.

- You have an Intune app-protection policy that includes Claude for Intune and is assigned to everyone who will use it. Claude for Intune signs employees out if no policy applies to them.

- Each employee who will use Claude for Intune has a Microsoft Intune license.

## Get your organization ready

### 1. Ask Anthropic to enable Microsoft sign-in

Before employees can sign in to Claude for Intune, Anthropic needs to enable Microsoft sign-in for your organization's email domains. Contact your Anthropic account team or support, and tell them which email domains your employees use to sign in.
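
If your employees sign in with more than one domain, it's easy to leave one out of the request. Here's a minimal sketch that collects the distinct domains, assuming you can export employees' sign-in addresses as a list. The helper `signin_domains` and the sample addresses are hypothetical.

```python
def signin_domains(addresses: list[str]) -> list[str]:
    """Hypothetical helper: return distinct email domains, lowercased and sorted."""
    domains = set()
    for address in addresses:
        # Split on the last "@"; entries without both parts are skipped.
        local, sep, domain = address.strip().rpartition("@")
        if local and sep and domain:
            domains.add(domain.lower())
    return sorted(domains)


# Placeholder addresses; substitute your own export.
print(signin_domains(["ana@example.com", "Ben@Example.com", "kai@example.org"]))
# → ['example.com', 'example.org']
```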

### 2. Register Claude for Intune in your Entra tenant

Before employees can sign in, an admin in your Microsoft Entra tenant needs to grant admin consent for Claude for Intune. This is required for every organization. It approves the permission Claude for Intune uses to work with Microsoft Intune app protection, and it registers the app in your tenant so you can select it in a Conditional Access policy.

**Grant admin consent.** A tenant admin opens the following URL, replacing `{organization}` with your tenant ID or domain: `https://login.microsoftonline.com/{organization}/adminconsent?client_id=bb747f0e-002b-4882-9960-916fe00a2b90`
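
If you manage several tenants, you may prefer to generate this URL rather than edit it by hand. This minimal sketch fills in the placeholder. The URL pattern and client ID come from this article, while the helper `admin_consent_url` and the sample tenant `contoso.onmicrosoft.com` are hypothetical.

```python
from urllib.parse import quote, urlencode

# Client ID for Claude for Intune, as given in the consent URL.
CLIENT_ID = "bb747f0e-002b-4882-9960-916fe00a2b90"


def admin_consent_url(organization: str) -> str:
    """Hypothetical helper: build the admin consent URL for a tenant ID or domain."""
    tenant = organization.strip()
    if not tenant:
        raise ValueError("Provide a tenant ID or domain")
    # Escape the tenant so it stays a single path segment.
    path_segment = quote(tenant, safe="")
    query = urlencode({"client_id": CLIENT_ID})
    return f"https://login.microsoftonline.com/{path_segment}/adminconsent?{query}"


# Placeholder tenant; substitute your own.
print(admin_consent_url("contoso.onmicrosoft.com"))
```

A tenant admin still has to open the printed URL in a browser and accept the prompt.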

After you select "Accept," the browser may show a blank page. This is expected. To confirm that consent was granted, open the Microsoft Entra admin center, go to "Enterprise applications," open "Claude for Intune (Public)," and select "Permissions." "Microsoft Mobile Application Management" should be listed on the "Admin consent" tab. If it isn't, select "Grant admin consent" on that page.

**Note:** An employee signing in to Claude for Intune with "Continue with Microsoft" doesn't grant this consent. An Entra admin has to grant it.
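
To illustrate the difference between tenant-wide and per-user consent, here's a minimal sketch of the same check you make on the "Admin consent" tab. It assumes you've exported the app's delegated permission grants in the shape Microsoft Graph uses for `oauth2PermissionGrants`, where `consentType` is `AllPrincipals` for tenant-wide consent and `Principal` for a single user. Verify those field names against the Graph documentation. The helper `has_admin_consent` and the sample IDs are hypothetical.

```python
MAM_RESOURCE = "Microsoft Mobile Application Management"


def has_admin_consent(grants: list[dict], resource_names: dict[str, str]) -> bool:
    """Hypothetical helper: True if a tenant-wide grant covers the MAM resource.

    resource_names maps each grant's resourceId to its display name.
    """
    # Assumption: "consentType" and "resourceId" follow the Graph grant schema.
    return any(
        grant.get("consentType") == "AllPrincipals"
        and resource_names.get(grant.get("resourceId")) == MAM_RESOURCE
        for grant in grants
    )


# Placeholder data, not real object IDs.
names = {"resource-1": MAM_RESOURCE}
print(has_admin_consent([{"consentType": "Principal", "resourceId": "resource-1"}], names))
# → False
print(has_admin_consent([{"consentType": "AllPrincipals", "resourceId": "resource-1"}], names))
# → True
```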

If employees are signed out within a few seconds of signing in, see **[Employees are signed out right after signing in](#h_d28e61fd3f)** below.

To require app protection at sign-in, target your Conditional Access policy at "All resources" and set its grant control to "Require app protection policy." A policy that names only Office 365 or Claude SSO doesn't cover Claude for Intune. Microsoft Authenticator must be installed on the device.
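
If you manage Conditional Access as code, the two settings that matter here might look like the sketch below. It assumes the Microsoft Graph `conditionalAccessPolicy` schema, where `All` corresponds to "All resources" and `compliantApplication` corresponds to "Require app protection policy." Check both against the Graph documentation. The helper name, display name, group ID, iOS-only scope, and report-only state are illustrative choices, not requirements from this article.

```python
import json


def require_app_protection_policy(group_id: str) -> dict:
    """Hypothetical helper: build a Conditional Access policy definition."""
    # Assumption: field names and values follow the Graph policy schema.
    return {
        "displayName": "Require app protection on iOS (example)",
        # Report-only, so you can review the impact before enforcing it.
        "state": "enabledForReportingButNotEnforced",
        "conditions": {
            "users": {"includeGroups": [group_id]},
            # "All resources"; naming only Office 365 or Claude SSO would miss Claude for Intune.
            "applications": {"includeApplications": ["All"]},
            "platforms": {"includePlatforms": ["iOS"]},
            "clientAppTypes": ["all"],
        },
        "grantControls": {
            "operator": "OR",
            # "Require app protection policy"
            "builtInControls": ["compliantApplication"],
        },
    }


# Placeholder group ID; substitute your own user group.
policy = require_app_protection_policy("00000000-0000-0000-0000-000000000000")
print(json.dumps(policy, indent=2))
```

Because a policy aimed at all resources also affects other apps those employees use, starting in report-only mode is a cautious default.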

## Add Claude for Intune in the Microsoft Intune admin center

### 1. Install Claude for Intune on employees’ devices

Create the app-protection policy described in step 2 of this section before anyone signs in. Employees who sign in without one are signed out right away.

How employees get Claude for Intune depends on how their iPhone or iPad is managed:

- **Personal devices not enrolled in Intune (app protection only):** You don’t need to add or assign the app in Intune. Employees install Claude for Intune from the App Store (it appears there as "**[Claude Intune](https://apps.apple.com/us/app/claude-intune/id6812855318)**") and sign in with "Continue with Microsoft." Your app-protection policy (step 2) applies after they sign in.

  - Optional: to also list it in Company Portal, add it as an iOS store app and assign the user group as "Available with or without enrollment."

- **Devices enrolled with Apple User Enrollment:** Employees install Claude for Intune from the App Store themselves. Intune can’t install an app added as an "iOS store app" on these devices, and Company Portal shows "This device needs to be managed before you can install apps."

- **Company-owned devices enrolled in Intune:** Add Claude for Intune as an iOS store app and assign it to a user or device group using the steps below. Employees install it from Company Portal, or you can make the assignment "Required" to push it to their devices.

To add Claude for Intune for enrolled company-owned devices:

1. In the Microsoft Intune admin center, select "Apps" from the left side navigation panel:

![](https://downloads.intercomcdn.com/i/o/lupk8zyo/2700192269/ce2bf95a18aba11042da50f4c1ad/dda0f9a2-d585-4b09-ae4f-a1ff70b1e010?expires=1795540500&amp;signature=139b54c5ffc9b9ef90a05550ea7463f0846fa42c73f066bc2f2ea76505d7cd59&amp;req=dicnFsh3n4NZUPMW1HO4ze7khjTU5mtlAMLV2Uu0R4WYDzJMS3ejWXmy8EYG%0AWgMI%0A)

2. Under Platforms, select "iOS/iPadOS":

![](https://downloads.intercomcdn.com/i/o/lupk8zyo/2700195036/b70c6c0bdeff5f2b72568ef4943b/67cc834c-5e91-42da-9d3b-1f32c8dd8c05?expires=1795540500&amp;signature=bbe97c2e1e219d2f8b97cd729fde37c87067d8faa82852b1f90f5cdb37b026bd&amp;req=dicnFsh3mIFcX%2FMW1HO4zeH1oUjitXORQ7hR7Wh%2Bi71unGVKUI7OWj1%2BeusX%0Avem9%0A)

3. Click "+ Create." For **App type**, choose "iOS store app," then click "Select" at the bottom:

![](https://downloads.intercomcdn.com/i/o/lupk8zyo/2700195791/9a01290b4189e6a39c473af0a448/cfed06da-f35a-4b22-b687-286ea48864c1?expires=1795540500&amp;signature=3bfa392d27ec94e82d853a9eb4dfdabf7f8fcfd81dd78229db473bdc835fe010&amp;req=dicnFsh3mIZWWPMW1HO4zTni3cMsZp4p2SRx6amjj9FH1NiGlTVfG%2F4Efabh%0AeYaR%0A)

4. Search for "Claude Intune," choose it from the results, and click "Select" at the bottom.

5. In **App Information**, set **Minimum operating system** to iOS 18, then click the "Next" button:

![](https://downloads.intercomcdn.com/i/o/lupk8zyo/2700196458/588327ab209e9524c45111a244a1/258697c2-2f82-471b-9104-2bccb1b01614?expires=1795540500&amp;signature=07beaf97a29b873c65e8aaceff44b8235945da7c7971d519a6eac39e75d04e26&amp;req=dicnFsh3m4VaUfMW1HO4zbxl5Y1SczIrDNNSLAHCCFpIpFjtH3ONxwDBFhU6%0AqaeP%0A)

6. For **Assignments**, add the groups that should get the app: under "Required" to install it automatically, or under "Available for enrolled devices" so employees can install it from Company Portal. You can use user groups or device groups.

![](https://downloads.intercomcdn.com/i/o/lupk8zyo/2741107114/8f15b0d179a54c2ca4effaad8577/55bed25a-4b20-47b0-9e89-7f8adc86c04f?expires=1795540500&amp;signature=305e8e82fe7b4d97d4a87181925793e83b01f91376b637971a25ef716c6927b2&amp;req=dicjF8h%2BmoBeXfMW1HO4zYaZMe25ffObmN%2B6UXepdg9Fvl%2FFQM13gI0rENjR%0Auvwe%0A)

7. Click "Next," review your settings, and create the app.

8. If you assigned the app as "Required," it installs automatically. If you assigned it as "Available for enrolled devices," employees install it from Company Portal.
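
If you script app assignments, this minimal sketch shows how the assignment choices in the admin center might translate into a request body. It assumes the Microsoft Graph `mobileAppAssignment` schema, so verify the intent values and type names against the Graph documentation. The helper `app_assignment_body` and the group ID are hypothetical.

```python
import json

# Assumption: admin center labels map to these Graph install intents.
INTENTS = {
    "Required": "required",
    "Available for enrolled devices": "available",
    "Available with or without enrollment": "availableWithoutEnrollment",
}


def app_assignment_body(group_ids: list[str], assignment: str) -> dict:
    """Hypothetical helper: one assignment entry per group, all with the same intent."""
    intent = INTENTS[assignment]  # Raises KeyError for an unknown label.
    return {
        "mobileAppAssignments": [
            {
                "@odata.type": "#microsoft.graph.mobileAppAssignment",
                "intent": intent,
                "target": {
                    "@odata.type": "#microsoft.graph.groupAssignmentTarget",
                    "groupId": group_id,
                },
            }
            for group_id in group_ids
        ]
    }


# Placeholder group ID; substitute your own.
body = app_assignment_body(["00000000-0000-0000-0000-000000000000"], "Required")
print(json.dumps(body, indent=2))
```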

### 2. Apply an app-protection policy to Claude for Intune

1. In the Microsoft Intune admin center, select "Apps" from the left side navigation panel:

![](https://downloads.intercomcdn.com/i/o/lupk8zyo/2700190760/9f6412fe68632cffee29826f7d30/42fdeb30-64af-4089-a976-5094bb6b8292?expires=1795540500&amp;signature=ca8e6158235eeca30bc6b5efc74ff0729c70ba3cbc9536200a00207d08b90942&amp;req=dicnFsh3nYZZWfMW1HO4zQwrZI8HV9I5LtTCoSp4D6piGojV%2FRuxObb9pe3y%0AchKM%0A)

2. Under **Manage apps**, select "Protection":

![](https://downloads.intercomcdn.com/i/o/lupk8zyo/2700200858/a7ddd4265aeb6d61a7a096297cd5/fc9a1fe2-3d0e-4038-9b2c-f96bd19e4020?expires=1795540500&amp;signature=bb75b69305ef8b6ce45007909e10614506ead98a314c6415ade4d7a738a818f3&amp;req=dicnFst%2BnYlaUfMW1HO4zeBHXBo48f3onJWY0xu8hzK%2BLz7nkgnEwHANL63d%0ACHJn%0A)

3. Click "+ Create" and then select "iOS/iPadOS":

![](https://downloads.intercomcdn.com/i/o/lupk8zyo/2700201382/6240e257b2b498b5fa5ac1111561/11ef4f59-aba1-4d2b-ac58-9aec1dd60a4d?expires=1795540500&amp;signature=d6cf4f5d69bd035cd0efabdf6e5843ef9065d2588996aa0753c5d38b98652b06&amp;req=dicnFst%2BnIJXW%2FMW1HO4zc89y05TBnpLV2VWh%2B9zzEqLEaB1eP8IcsKuFUDj%0Ay4Vf%0A)

4. In the **Basics** tab, enter a name for the policy, then click "Next" to go to **Apps**. Set **Target policy to** "Selected apps," then click "+ Select custom apps":

![](https://downloads.intercomcdn.com/i/o/lupk8zyo/2700201929/2edf45cedc0bc03204f86d01a49e/4d96c12d-962b-43f6-8b3f-668e3247d4c1?expires=1795540500&amp;signature=9fb394b0e4b778794d7c35c596855cff5f21b076b78e0ba9f0997d3fbb8cb18f&amp;req=dicnFst%2BnIhdUPMW1HO4zVmMRJQRVz0NKETwku7gMst%2B1xKzG8zabwe5WeV0%0ALuud%0A)

5. Enter the bundle ID `com.anthropic.claudeforintune`. Select it so it appears under **Selected Apps**, then click "Select":

![](https://downloads.intercomcdn.com/i/o/lupk8zyo/2700202816/3565aea2d1b9c22a5f8d105825c5/3de6d241-6259-463e-a503-a6ca9f2095e0?expires=1795540500&amp;signature=14a8d83ddf02c6a0e2796cdcd55c6f7e7fab4b5eecb9fda71a7e53d1dbbdb973&amp;req=dicnFst%2Bn4leX%2FMW1HO4zf6tYiYtzKpy12LT9vQL0W6yTrN%2BjAU4lJlppqmV%0A6Xup%0A)

6. In the **Apps** tab, confirm that the bundle ID appears under **Custom apps**, then click "Next":

![](https://downloads.intercomcdn.com/i/o/lupk8zyo/2700203780/24ed354ef0de87bf0a0c1bc129a1/46eed662-f488-48ee-a4d1-8a9a76079884?expires=1795540500&amp;signature=459a7cf64b24c0a45d44ef492d523e211c8bb0c6161ef1f4741fecef7231c217&amp;req=dicnFst%2BnoZXWfMW1HO4zQd95NCP38ja8F6Cfy2R7u%2FbE9VLlitHUm2ofmuo%0ADgj9%0A)

7. Configure the **Data protection**, **Access requirements**, and **Conditional launch** settings as needed.

8. In the **Assignments** tab, assign the policy to a user group that includes everyone who will use Claude for Intune. App-protection policies can target only user groups, not device groups. Make sure the policy also applies to unmanaged devices: don't limit it to Intune-managed devices with the device-type setting or an assignment filter, even if all your phones are company-owned. A copy of Claude for Intune installed from the App Store can count as unmanaged on an enrolled phone, in which case the policy skips it and the employee is signed out right after signing in. Also check that no excluded group leaves out anyone who will use the app.

9. Review your settings and create the policy.

10. The app becomes "managed" only after the employee installs it and signs in with their organization credentials. A restart may be required.

11. Wait about 30 minutes for the policy to reach your employees, then have one employee sign in before you tell everyone else.

12. In the Microsoft Intune admin center, go to "Apps," then "Monitor," then "App protection status." Claude for Intune should be listed for that employee with your policy applied.
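
The app selection and assignment steps above can be sketched as two request bodies, which may help if you manage policies with scripts. The bundle ID comes from this article. The type and field names assume the Microsoft Graph schema for managed app policies, so verify them against the Graph documentation. Both helpers and the group ID are hypothetical.

```python
import json

BUNDLE_ID = "com.anthropic.claudeforintune"


def target_apps_body() -> dict:
    """Hypothetical helper: add Claude for Intune to a policy by bundle ID."""
    # Assumption: type names follow the Graph managed app schema.
    return {
        "apps": [
            {
                "@odata.type": "#microsoft.graph.managedMobileApp",
                "mobileAppIdentifier": {
                    "@odata.type": "#microsoft.graph.iosMobileAppIdentifier",
                    "bundleId": BUNDLE_ID,
                },
            }
        ]
    }


def policy_assignment_body(user_group_id: str) -> dict:
    """Hypothetical helper: assign the policy to one user group."""
    # The target sets no assignment filter and adds no excluded group.
    return {
        "assignments": [
            {
                "target": {
                    "@odata.type": "#microsoft.graph.groupAssignmentTarget",
                    "groupId": user_group_id,
                }
            }
        ]
    }


# Placeholder group ID; it must be a user group, not a device group.
print(json.dumps(target_apps_body(), indent=2))
print(json.dumps(policy_assignment_body("00000000-0000-0000-0000-000000000000"), indent=2))
```

The sketch doesn't cover the device-type setting, so confirm separately that the policy applies to unmanaged devices.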

## Tell employees which app to install

Claude for Intune and the standard Claude app are separate apps. Your Intune app-protection policies apply to Claude for Intune.

Wherever your organization requires Intune protection, tell employees on managed or employee-owned iPhones and iPads to install **[Claude for Intune](https://apps.apple.com/us/app/claude-intune/id6812855318)**, not the standard Claude app.

## Before Microsoft lists Claude for Intune as a protected app

Claude for Intune doesn't yet appear in Microsoft's list of protected apps, so you can't search for it when you create an app-protection policy. Until it's listed, add it to your policy by entering its bundle ID manually:

1. Follow the steps in **[Apply an app-protection policy to Claude for Intune](#h_4ca21beece)**.

2. When you select apps, choose "Select custom apps" and enter the bundle ID `com.anthropic.claudeforintune`.

After Microsoft adds Claude for Intune to its protected apps list, you'll select it from the list of public apps instead of using "Select custom apps."

## Employees are signed out right after signing in

Sign-in appears to work, then Claude for Intune returns to the sign-in screen with the message "Couldn’t sign in with Microsoft. Something went wrong."

If it happens once, have the employee try again on a stable connection. If it happens every time, the fix is in your Intune or Entra setup. Check both causes below, because fixing one can reveal the other.

Most often, no app-protection policy applies to that employee. Check that:

1. An iOS/iPadOS app-protection policy includes the custom app `com.anthropic.claudeforintune`.

2. The policy is assigned to a user group that includes the employee.

3. No excluded group or assignment filter leaves the employee out.

4. The policy applies to all device types, not only Intune-managed devices.

5. The employee has a Microsoft Intune license.

6. About 30 minutes have passed since your last change.
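
All six checks have to pass, and more than one can fail at once. This minimal sketch models the checklist and reports every failing item by its number. The `Policy` and `Employee` classes, their fields, and the sample values are hypothetical stand-ins for what you'd read from the Intune admin center, not an Intune API.

```python
from dataclasses import dataclass

BUNDLE_ID = "com.anthropic.claudeforintune"


@dataclass
class Policy:  # Hypothetical model of an app-protection policy.
    platform: str
    custom_apps: set[str]
    included_groups: set[str]
    excluded_groups: set[str]
    filtered_out: set[str]  # Employees an assignment filter leaves out.
    all_device_types: bool


@dataclass
class Employee:  # Hypothetical model of one employee.
    email: str
    groups: set[str]
    has_intune_license: bool


def failed_checks(policy: Policy, employee: Employee, minutes_since_change: int) -> list[int]:
    """Return the numbers of the checklist items that fail."""
    results = [
        policy.platform == "iOS/iPadOS" and BUNDLE_ID in policy.custom_apps,
        bool(policy.included_groups & employee.groups),
        not (policy.excluded_groups & employee.groups)
        and employee.email not in policy.filtered_out,
        policy.all_device_types,
        employee.has_intune_license,
        minutes_since_change >= 30,
    ]
    return [number for number, passed in enumerate(results, start=1) if not passed]


# Placeholder data: managed devices only, changed 10 minutes ago.
policy = Policy("iOS/iPadOS", {BUNDLE_ID}, {"staff"}, set(), set(), False)
employee = Employee("ana@example.com", {"staff"}, True)
print(failed_checks(policy, employee, 10))
# → [4, 6]
```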

Less often, admin consent is missing. Follow the steps in **[Register Claude for Intune in your Entra tenant](#h_4889891bcc)** to confirm it. After granting admin consent, ask employees to delete Claude for Intune, reinstall it, and sign in again.

To tell the two apart, open the Microsoft Entra admin center and go to "Sign-in logs," then "User sign-ins (non-interactive)." Filter by the application "Claude for Intune (Public)." A failed entry for the resource "Microsoft Mobile Application Management" points to admin consent or a Conditional Access policy. If every entry succeeded, check the app-protection policy.
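
That rule can be sketched as a small function over exported log entries. It assumes the entries use the Microsoft Graph sign-in field names `appDisplayName`, `resourceDisplayName`, and `status.errorCode`, with `0` meaning success, so check them against your export. The helper `likely_cause`, its "inconclusive" results, and the sample entries are hypothetical.

```python
APP_NAME = "Claude for Intune (Public)"
MAM_RESOURCE = "Microsoft Mobile Application Management"


def likely_cause(entries: list[dict]) -> str:
    """Hypothetical helper: suggest where to look, given non-interactive sign-ins."""
    # Assumption: field names follow the Graph sign-in schema.
    relevant = [e for e in entries if e.get("appDisplayName") == APP_NAME]
    if not relevant:
        return "inconclusive: no entries for the app"
    failed = [e for e in relevant if e["status"]["errorCode"] != 0]
    if any(e.get("resourceDisplayName") == MAM_RESOURCE for e in failed):
        return "admin consent or Conditional Access"
    if not failed:
        return "app-protection policy"
    return "inconclusive: failures on other resources"


# Placeholder entry; any nonzero code stands in for a failed sign-in.
sample = [
    {
        "appDisplayName": APP_NAME,
        "resourceDisplayName": MAM_RESOURCE,
        "status": {"errorCode": 1},
    }
]
print(likely_cause(sample))
# → admin consent or Conditional Access
```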

If it happens only on your company network or VPN, check that the network allows Microsoft Intune’s endpoints and doesn’t inspect their TLS traffic.
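
One rough way to spot blocking or TLS inspection is to see who issued the certificate a host presents on that network. This minimal sketch assumes you run it from a computer on the same network or VPN, which may be filtered differently from a phone, so treat the result as a hint. Both helpers are hypothetical.

```python
import socket
import ssl


def issuer_organization(cert: dict) -> str:
    """Hypothetical helper: read the issuer's organization from getpeercert() output."""
    for rdn in cert.get("issuer", ()):
        for key, value in rdn:
            if key == "organizationName":
                return value
    return "unknown"


def check_host(host: str, port: int = 443, timeout: float = 5.0) -> str:
    """Hypothetical helper: open a TLS connection and describe the outcome."""
    context = ssl.create_default_context()
    try:
        with socket.create_connection((host, port), timeout=timeout) as sock:
            with context.wrap_socket(sock, server_hostname=host) as tls:
                return f"issuer: {issuer_organization(tls.getpeercert())}"
    except ssl.SSLCertVerificationError:
        # An inspecting proxy with an untrusted certificate can cause this.
        return "certificate not trusted"
    except OSError as err:
        # Covers timeouts, refused connections, DNS failures, and other TLS errors.
        return f"connection failed: {err}"
```

Call `check_host` for each host in Microsoft's published list of Intune endpoints, on and off the company network, and compare the results. An issuer that names your company or proxy vendor suggests TLS inspection.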

If employees are still signed out, contact Anthropic support with the employee’s email address, the time they tried to sign in (with time zone), and the app version. We can look up the cause. Support may refer to it by its Intune error code: 225 (no policy), 203 (consent), or 200 (no license).
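
To make sure a request includes all three details, you could format it with something like this minimal sketch. The error codes come from this article. The helper `support_request`, the message layout, and the sample values are hypothetical.

```python
from datetime import datetime, timedelta, timezone

# Intune error codes that support may mention.
INTUNE_ERROR_CODES = {225: "no policy", 203: "consent", 200: "no license"}


def support_request(email: str, attempted_at: datetime, app_version: str) -> str:
    """Hypothetical helper: format the details to send to Anthropic support."""
    if attempted_at.utcoffset() is None:
        raise ValueError("The sign-in time must include a time zone")
    return "\n".join(
        [
            f"Employee: {email}",
            f"Sign-in attempt: {attempted_at.isoformat(timespec='minutes')}",
            f"App version: {app_version}",
        ]
    )


# Placeholder values; substitute the employee's real details.
when = datetime(2025, 1, 15, 9, 30, tzinfo=timezone(timedelta(hours=-5)))
print(support_request("ana@example.com", when, "1.0.0"))
print(INTUNE_ERROR_CODES[225])
```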