Unified Claude Coverage for HIPAA customers

The unified HIPAA configuration is an organization setting on Enterprise plans. It includes chat, Claude Code and Claude Cowork on members' computers, and several cloud features. Your Business Associate Agreement (BAA) with Anthropic can cover all of them under one configuration. This article is for the Primary Owner, who applies the configuration, and for Owners who help prepare for it.

"HIPAA-ready" means the product is configured to support your HIPAA obligations under the BAA. Compliance remains your organization's responsibility.

Find your path

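Start here:

  • What the unified HIPAA configuration is

  • Compare the configurations

Choose where your organization is today:

  • Move from chat only

  • Move from Claude Code and Cowork (local mode)

  • Enable HIPAA for the first time

  • Move from zero data retention (ZDR) for Claude Code

Then:

  • Check what's covered

  • Apply the configuration

  • Turn features on

  • Confirm the configuration and manage data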


What the unified HIPAA configuration is

The unified HIPAA configuration includes:

  • Chat

  • Claude Code (local mode): Claude Code in the terminal and in the Code tab of Claude Desktop

  • Cowork (local mode): Cowork in Claude Desktop

  • Unified Claude, which combines chat and Cowork in one experience

  • Claude Code cloud sessions, such as Claude Code on the web

  • Scheduled tasks that run in the cloud

  • Remote Control

Know these points before you start:

  • Applying it doesn't turn any cloud feature on. Your BAA covers unified Claude, cloud sessions, cloud scheduled tasks, and Remote Control only after the configuration is applied and an Owner has the feature turned on.

  • It applies to your whole organization, and you can't undo it. Some settings turn off, and your earlier settings aren't restored automatically.

  • It doesn't cover every feature. Cowork in the cloud, for example, isn't included. See Check what's covered.

  • Two names sound alike. "Unified Claude" is a product experience. The "unified HIPAA configuration" is the organization setting that this article describes. You can have the configuration without turning on unified Claude.

Only the Primary Owner can apply the configuration. If Apply is grayed out and the message next to it says to contact Anthropic Support, your organization can't apply the configuration on its own.


Compare the configurations

An organization that has enabled HIPAA has one of these configurations. "Covered" means your BAA covers the feature once it's on, on the conditions in Check what's covered.

| Feature | Chat only | Claude Code and Cowork (local mode) | Unified |
| --- | --- | --- | --- |
| Chat | ✅ Covered | ✅ Covered | ✅ Covered |
| Claude Code (local mode) | ⚠️ Not covered, unless you have zero data retention (ZDR) for Claude Code | ✅ Covered | ✅ Covered |
| Cowork (local mode) | ⚠️ Not covered | ✅ Covered | ✅ Covered |
| Unified Claude | ❌ Not available | ❌ Not available | ✅ Covered |
| Claude Code cloud sessions | ⚠️ Not covered | ❌ Not available | ✅ Covered |
| Scheduled tasks in the cloud | ⚠️ Not covered | ❌ Not available | ✅ Covered |
| Remote Control | ⚠️ Not covered | ❌ Not available | ✅ Covered |
| Cowork in the cloud | ⚠️ Not covered | ❌ Not available | ❌ Not available |
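
If you keep an internal inventory of features, you can encode this comparison as a lookup and see which statuses change in a move. This is a minimal sketch. The feature keys, configuration keys, and function names are hypothetical labels, not Anthropic identifiers, and it doesn't model the conditions in Check what's covered.

```python
from enum import Enum


class Status(Enum):
    COVERED = "covered"
    NOT_COVERED = "not covered"
    NOT_AVAILABLE = "not available"


C, N, X = Status.COVERED, Status.NOT_COVERED, Status.NOT_AVAILABLE

# Hypothetical keys. The order matches the columns of the comparison.
CONFIGS = ("chat_only", "local_mode", "unified")
MATRIX = {
    "chat": (C, C, C),
    "claude_code_local": (N, C, C),
    "cowork_local": (N, C, C),
    "unified_claude": (X, X, C),
    "cloud_sessions": (N, X, C),
    "cloud_scheduled_tasks": (N, X, C),
    "remote_control": (N, X, C),
    "cowork_cloud": (N, X, X),
}


def status(feature: str, config: str, has_zdr: bool = False) -> Status:
    """Return the status of one feature under one configuration."""
    # The one exception: ZDR covers local Claude Code on chat only.
    if feature == "claude_code_local" and config == "chat_only" and has_zdr:
        return Status.COVERED
    return MATRIX[feature][CONFIGS.index(config)]


def changed_features(start: str, end: str) -> list[str]:
    """List features whose status differs between two configurations."""
    return [f for f in MATRIX if status(f, start) != status(f, end)]


print(changed_features("local_mode", "unified"))
# ['unified_claude', 'cloud_sessions', 'cloud_scheduled_tasks', 'remote_control']
```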

What changes depends on where your organization starts:

| Where you start | What changes |
| --- | --- |
| Chat only | Most changes. Many settings turn off, and some features become unavailable. |
| Claude Code and Cowork (local mode) | Fewest changes. Up to four kinds of settings turn off. No feature you can use today becomes unavailable. |
| HIPAA not enabled | Most changes. Everything in the chat-only path, plus the limits that come with enabling HIPAA. |
| ZDR for Claude Code | Extra steps. Your account team helps you replace ZDR first. The chat-only changes then apply. |
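
Choosing a starting point comes down to three yes-or-no questions. The sketch below maps the answers to a section of this article. The function and parameter names are hypothetical, and it checks ZDR before the other answers because your account team helps you replace ZDR first.

```python
def choose_path(hipaa_enabled: bool, has_local_config: bool, has_zdr: bool) -> str:
    """Return the section to follow (hypothetical helper)."""
    # ZDR is checked first, since your account team helps you replace it first.
    if has_zdr:
        return "Move from zero data retention (ZDR) for Claude Code"
    if not hipaa_enabled:
        return "Enable HIPAA for the first time"
    # HIPAA is enabled, so the path depends on the local mode configuration.
    if has_local_config:
        return "Move from Claude Code and Cowork (local mode)"
    return "Move from chat only"


print(choose_path(hipaa_enabled=True, has_local_config=False, has_zdr=False))
# Move from chat only
```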


Move from chat only

Use this section if your organization has enabled HIPAA but hasn't applied a HIPAA configuration to Claude Code and Cowork. You move in one step. These changes also affect chat wherever chat uses the same setting.

What turns off

An Owner can turn these back on. Turning a feature on doesn't change whether your BAA covers it. The pages listed are in Organization settings.

| What turns off | Where an Owner turns it back on |
| --- | --- |
| Connectors whose terms no Owner has accepted. Their tool permissions change to Blocked | Connectors, one connector at a time. Accept the terms, then set tool permissions again |
| The built-in GitHub integration, even if an Owner accepted its terms | Connectors |
| Desktop extensions whose terms no Owner has accepted. They're removed from the allowlist | Connectors > Desktop extension allowlist. Add each one again |
| "Always allow" for connector tools that make changes, in Cowork, unified Claude, and cloud sessions | Capabilities > Tool approvals |
| Network egress, unless an Owner accepted its terms. Your domain list is kept | Capabilities > Code execution |
| Code execution and file creation | Capabilities > Code execution |
| Cowork (local mode) | Cowork |
| "Automatically approve" mode | Capabilities > Tool approvals |
| The Code tab in Claude Desktop | Claude Code > Desktop |
| Dynamic workflows | Capabilities > Dynamic workflows |
| Skills, skill creation, and skill sharing | Plugins & skills > Policy |
| Plugins that your organization distributes | Plugins. Distribute each one again |
| Claude in Chrome | Claude in Chrome |
| Inference hooks. Requests aren't inspected while hooks are off | Data and privacy > Inference hooks. Turn on hooks, then Enforce verdicts |
| Artifacts, including existing ones. They aren't deleted | Artifacts. Accept the notice again |
| Ask your org and interactive content | Capabilities > Data sources |
| Connectors in artifacts | Capabilities > Visuals |
| Claude for Microsoft 365: "Let Claude work across apps" | Office Agents |
| Claude Design and Claude Science | Each product's own page |
| Cloud session sharing | Data and privacy > Sharing |
| Computer access | Capabilities > Remote sessions |

Members also need to approve their local scheduled tasks again.

Cloud features that are already on: Cloud sessions, Remote Control, and cloud scheduled tasks stay on only if they were already on and available to your members. If one was off, or never set, it's off after you apply. Remote Control stays on only if cloud sessions do. Unified Claude starts off.
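
These carry-over rules can be written as a small function that predicts each cloud feature's state after you apply from chat only. This is a sketch. The Setting type and the feature keys are hypothetical, and it assumes you record each feature's current state by hand.

```python
from dataclasses import dataclass
from typing import Optional


@dataclass(frozen=True)
class Setting:
    """Hypothetical record of one feature before you apply."""
    on: Optional[bool]  # None means the setting was never set
    available: bool     # whether members could use the feature


def state_after_apply(before: dict[str, Setting]) -> dict[str, bool]:
    """Predict which cloud features are on after applying from chat only."""

    def kept(name: str) -> bool:
        # A missing entry is treated as never set, so it ends up off.
        setting = before.get(name, Setting(on=None, available=False))
        return setting.on is True and setting.available

    cloud_sessions = kept("cloud_sessions")
    return {
        "cloud_sessions": cloud_sessions,
        # Remote Control stays on only if cloud sessions do.
        "remote_control": kept("remote_control") and cloud_sessions,
        "cloud_scheduled_tasks": kept("cloud_scheduled_tasks"),
        "unified_claude": False,  # always starts off on this path
    }


example = {
    "cloud_sessions": Setting(on=False, available=True),
    "remote_control": Setting(on=True, available=True),
}
print(state_after_apply(example)["remote_control"])  # False
```

In the example, Remote Control was on, but it ends up off because cloud sessions were off.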

What becomes unavailable

No setting turns these on after you apply:

  • Cowork in the cloud, and Dispatch

  • Claude Code Review, Claude Security, and Claude Tag

  • Self-hosted environments and MCP tunnels, including existing tunnels

  • Web fetch in Claude Code. Web fetch in Cowork is already unavailable

  • The built-in browser, and "Skip all approvals" mode

  • Claude Code usage and GitHub analytics, and Channels

  • The plugin directory, team memory, and memory sync in Claude Code, and export of Cowork and local sessions

Chat, Projects in chat, web search, and Research keep working. Claude Code in the terminal stays available, with the limits above.

Do these first

  1. Record which settings are on, and each connector's tool permissions.

  2. In GitHub, remove any required Claude Code Review check. Otherwise, pull requests that need it can't merge.

  3. Plan how to replace MCP tunnels, and who turns inference hooks back on right away.

  4. Ask members to save work from Cowork in the cloud. They can't open it after you apply.

  5. Ask members to back up local work. Their computers can permanently delete Code tab sessions, Cowork (local mode) tasks, and Claude Code transcripts and prompt history that have been idle for 30 days, or for the cleanup period you set. Deletion can start within minutes after the app next opens.

  6. Ask your IT team to update Claude Code and Claude Desktop and prepare members' computers. Older versions stop working. See Set up Claude Code (local mode) for a HIPAA-ready organization.
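
For the backup step, a short script can flag files that look old enough to be cleaned up. This is a rough sketch: it assumes a file's last-modified time approximates "idle", which may not match how the apps measure it. The helper name is hypothetical, and you supply the folder to scan. The demo uses a temporary folder.

```python
import os
import tempfile
from datetime import datetime, timedelta, timezone
from pathlib import Path
from typing import Optional


def idle_files(
    root: Path, cleanup_days: int = 30, now: Optional[datetime] = None
) -> list[Path]:
    """List files under root not modified within the cleanup period."""
    now = now or datetime.now(timezone.utc)
    cutoff = (now - timedelta(days=cleanup_days)).timestamp()
    # Assumption: modification time stands in for "last active".
    return sorted(
        path
        for path in root.rglob("*")
        if path.is_file() and path.stat().st_mtime <= cutoff
    )


with tempfile.TemporaryDirectory() as folder:
    root = Path(folder)
    (root / "recent.txt").write_text("recent")
    old = root / "old.txt"
    old.write_text("old")
    # Backdate one file by 45 days so it falls past the default period.
    stamp = (datetime.now(timezone.utc) - timedelta(days=45)).timestamp()
    os.utime(old, (stamp, stamp))
    at_risk = [path.name for path in idle_files(root)]
    at_risk_60_days = [path.name for path in idle_files(root, cleanup_days=60)]

print(at_risk)  # ['old.txt']
```

The function only reads file metadata. It doesn't copy or delete anything.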


Move from Claude Code and Cowork (local mode)

Use this section if your organization already has the HIPAA configuration for Claude Code (local mode) and Cowork (local mode). You keep that coverage, and no feature you can use today becomes unavailable.

What turns off

Only these settings turn off, and only if they're on today. An Owner can turn them back on in Organization settings. If none of them is on, nothing you use today turns off.

| What turns off | Where an Owner turns it back on |
| --- | --- |
| Network egress, unless an Owner accepted its terms. Your domain list is kept | Capabilities > Code execution |
| The built-in GitHub integration, even if an Owner accepted its terms | Connectors |
| "Always allow" for connector tools that make changes | Capabilities > Tool approvals |
| Connectors whose terms no Owner has accepted. Their tool permissions change to Blocked | Connectors, one connector at a time. Accept the terms, then set tool permissions again |
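
Accepted terms protect network egress and connectors, but not the GitHub integration. The sketch below applies the four rules to your current settings and lists what would turn off. The field names and the sample connector names are hypothetical.

```python
from dataclasses import dataclass, field


@dataclass
class CurrentSettings:
    """Hypothetical record of the four kinds of settings on this path."""
    egress_on: bool = False
    egress_terms_accepted: bool = False
    github_on: bool = False
    always_allow_on: bool = False
    # Connectors that are on today, mapped to "terms accepted by an Owner".
    connectors: dict[str, bool] = field(default_factory=dict)


def will_turn_off(settings: CurrentSettings) -> list[str]:
    """List what turns off when moving from local mode to unified."""
    off = []
    if settings.egress_on and not settings.egress_terms_accepted:
        off.append("network egress")
    if settings.github_on:  # turns off even if its terms were accepted
        off.append("GitHub integration")
    if settings.always_allow_on:
        off.append("Always allow")
    for name, accepted in settings.connectors.items():
        if not accepted:
            off.append(f"connector: {name}")
    return off


current = CurrentSettings(
    egress_on=True,
    egress_terms_accepted=True,
    github_on=True,
    connectors={"wiki": True, "tracker": False},  # hypothetical connectors
)
print(will_turn_off(current))  # ['GitHub integration', 'connector: tracker']
```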

What stays the same

  • Cowork (local mode), the Code tab, code execution, Skills, and Claude in Chrome stay as you've set them.

  • Features that are unavailable today stay unavailable, except the four newly covered features: unified Claude, cloud sessions, cloud scheduled tasks, and Remote Control. They start off until an Owner turns them on.

  • The move itself doesn't delete local work. The cleanup that already runs on members' computers continues.

Do these first

  1. Record which of the four settings above are on, and each connector's tool permissions.

  2. Review your own network policy before you turn network egress or GitHub back on. Both can open an outbound path from cloud sessions.

  3. Tell members what will turn off, and when.

  4. Read the local Cowork note in Turn features on before you turn on unified Claude.
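
Because earlier settings aren't restored automatically, the record from step 1 is most useful when you compare it with a second record taken after you apply. This is a minimal sketch, assuming you write both records by hand as flat name-to-value pairs. The keys and values are hypothetical.

```python
def diff_records(
    before: dict[str, str], after: dict[str, str]
) -> dict[str, tuple[str, str]]:
    """Return each setting that changed, as (old value, new value)."""
    changes = {}
    for key in sorted(before.keys() | after.keys()):
        # "missing" marks a setting that appears in only one record.
        old = before.get(key, "missing")
        new = after.get(key, "missing")
        if old != new:
            changes[key] = (old, new)
    return changes


# Hypothetical records taken before and after applying.
before = {"github": "on", "skills": "on", "tracker/update_issue": "allowed"}
after = {"github": "off", "skills": "on", "tracker/update_issue": "blocked"}

for setting, (old, new) in diff_records(before, after).items():
    print(f"{setting}: {old} -> {new}")
# github: on -> off
# tracker/update_issue: allowed -> blocked
```

The result is a review list for an Owner, who decides which settings your policies allow back on.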


Enable HIPAA for the first time

Use this section if your organization hasn't enabled HIPAA. When the Primary Owner enables HIPAA, the unified HIPAA configuration is applied in the same step. For eligibility and steps, see HIPAA-ready Enterprise plans.

Everything in Move from chat only applies, with these differences:

  • Connectors and extensions: All connectors, built-in integrations, and desktop extensions turn off, and some default connectors are removed. Network egress also turns off.

  • Cloud features: Cloud sessions, Remote Control, and cloud scheduled tasks turn off, even if they were on. Only unified Claude, along with code execution, can stay on, and only if members could already use it.

  • Also unavailable: Computer use, feedback, ratings and surveys, sharing chats outside your organization, and some other features.

Enabling HIPAA can't be undone from organization settings. Before you enable it, download and review the BAA and the Implementation Guide, and follow the Do these first steps under Move from chat only.


Move from zero data retention (ZDR) for Claude Code

Use this section if your organization has ZDR for Claude Code. If you want to keep your existing access through ZDR, don't apply the configuration. Through ZDR, your BAA covers Claude Code (local mode). It doesn't cover Cowork, unified Claude, cloud sessions, cloud scheduled tasks, or Remote Control.

The configuration is meant to replace ZDR for Claude Code, but applying it doesn't remove ZDR. Contact your Anthropic account team before you change anything. They'll help you switch.

When you switch, the changes in Move from chat only apply.


Check what's covered

These tables apply after the unified HIPAA configuration is applied. Process protected health information (PHI) only with features marked ✅. The Implementation Guide for HIPAA Entities on the Anthropic Trust Center is the authoritative list. For more detail, see Business Associate Agreements (BAA) for Commercial Customers.

✅ Covered

Coverage depends on the version of your BAA. Chat and Cowork (local mode) need a BAA accepted after December 2, 2025.

| Feature | Covered when |
| --- | --- |
| Chat, including voice, web search, and Research | HIPAA is enabled |
| Projects in chat | Used in chat |
| Artifacts in chat | Only legacy artifacts created in a chat. New artifacts aren't covered |
| File creation and code execution | An Owner has it on. Network access and external websites aren't covered |
| Claude Code in the terminal | Members sign in with their Claude Enterprise account, and Claude Code connects directly to Anthropic |
| Claude Code in the Code tab (local sessions) | An Owner has Desktop on |
| Cowork (local mode) | An Owner has Cowork on |
| Unified Claude | An Owner has Chat and Cowork unified on |
| Claude Code cloud sessions | An Owner has cloud sessions on |
| Scheduled tasks in the cloud | An Owner has them on, after unified Claude |
| Remote Control | An Owner has it on |
| Skills | An Owner has Skills on. Only storage of skill files is covered, not actions that skills drive. Don't put PHI in skill names |
| Inference hooks | An Owner has set them up. The endpoint that receives requests isn't covered |
| Compliance API | Covered for chat, local session, and cloud session records |
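
An internal policy check can treat these conditions as an allowlist, so that anything unlisted is denied for PHI. This sketch models only the features that depend on an Owner setting or on the BAA date. The keys are hypothetical, and it reads "after unified Claude" as "unified Claude must also be on".

```python
from datetime import date

BAA_CUTOFF = date(2025, 12, 2)  # the BAA must be accepted after this date

# Hypothetical keys: feature -> settings an Owner must have on.
REQUIRED_SETTINGS = {
    "chat": set(),
    "code_tab": {"desktop"},
    "cowork_local": {"cowork"},
    "unified_claude": {"chat_and_cowork_unified"},
    "cloud_sessions": {"cloud_sessions"},
    # Assumption: "after unified Claude" means both settings are on.
    "cloud_scheduled_tasks": {"scheduled_tasks", "chat_and_cowork_unified"},
    "remote_control": {"remote_control"},
}
NEEDS_RECENT_BAA = {"chat", "cowork_local"}


def phi_allowed(feature: str, settings_on: set[str], baa_accepted: date) -> bool:
    """Return True only for a listed feature whose conditions are all met."""
    if feature not in REQUIRED_SETTINGS:
        return False  # deny anything that isn't on the allowlist
    if feature in NEEDS_RECENT_BAA and baa_accepted <= BAA_CUTOFF:
        return False
    return REQUIRED_SETTINGS[feature] <= settings_on  # subset test


print(phi_allowed("cowork_local", {"cowork"}, date(2025, 12, 3)))  # True
print(phi_allowed("connectors", {"connectors"}, date(2025, 12, 3)))  # False
```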

⚠️ Available but not covered

Keep PHI out of these features, even after an Owner turns them on:

  • Connectors and MCP servers, including the GitHub integration, and Ask your org. An Owner must accept the terms for each connector managed in organization settings before members can use it. Accepting the terms doesn't add BAA coverage.

  • Plugins, desktop extensions, and Claude in Chrome

  • Network access from code execution or cloud sessions, and external websites

  • New artifacts, Claude for Microsoft 365, Claude Design, and Claude Science

  • Claude Code extensions for VS Code and JetBrains

  • Claude Code through a cloud provider, LLM gateway, or custom base URL

  • Claude Code with a Claude Console API key, unless that Console organization has ZDR

  • Computer access

  • Any other beta or research preview feature that isn't marked ✅ above
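
For local Claude Code, coverage depends on where it runs, how it connects, and how the member signs in. The sketch below combines those rules into one check. The argument values are hypothetical labels.

```python
def claude_code_covered(
    surface: str,  # hypothetical: "terminal", "code_tab", "vscode", "jetbrains"
    route: str,    # hypothetical: "direct", "cloud_provider", "gateway", "custom_url"
    auth: str,     # hypothetical: "enterprise_account", "console_api_key"
    desktop_on: bool = False,
    console_has_zdr: bool = False,
) -> bool:
    """Estimate whether a local Claude Code setup is covered."""
    if route != "direct":
        return False  # cloud provider, LLM gateway, or custom base URL
    if auth == "console_api_key" and not console_has_zdr:
        return False  # not covered unless that Console organization has ZDR
    if surface == "code_tab":
        return desktop_on  # an Owner must have Desktop on
    if surface != "terminal":
        return False  # IDE extensions and anything unrecognized
    return auth in ("enterprise_account", "console_api_key")


print(claude_code_covered("terminal", "direct", "enterprise_account"))   # True
print(claude_code_covered("terminal", "gateway", "enterprise_account"))  # False
```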

❌ Not available

No setting turns these on:

  • Web fetch, including in cloud sessions

  • Cowork in the cloud, and Dispatch

  • Claude Tag, Claude Code Review, and Claude Security

  • Self-hosted environments and MCP tunnels

  • Computer use, the built-in browser, and "Skip all approvals" mode

  • The new version of projects (beta). Classic projects in chat stay covered

  • The plugin directory, Channels, and Claude Code usage analytics

  • Sharing artifacts outside your organization, session export, and feedback


Apply the configuration

Use these steps if you're moving from chat only or from Claude Code and Cowork (local mode). You must be the Primary Owner and have a verified email address. Choose a quiet time, and keep an Owner available afterward to turn features back on.

Warning: Settings start turning off as soon as you confirm. You can't undo this, and earlier settings aren't restored automatically.

  1. Sign in to Claude as the Primary Owner and go to Organization settings > Data and privacy.

  2. Find Unified HIPAA configuration and select Apply unified HIPAA configuration.

  3. Review what changes. Download the Implementation Guide, and the BAA if your organization has none on file. Have your legal and compliance teams review both.

  4. Select Apply unified HIPAA configuration. This accepts Anthropic's updated BAA.

  5. Check which features are on. Wait one hour before you turn on any cloud feature.

Sessions and scheduled runs that start before or just after you apply aren't stopped. They can keep their earlier network access.

If the button is grayed out, check that you're the Primary Owner and that your email address is verified. If it's still grayed out, follow the message next to it, or contact your account team if you have one.
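
Note the time you confirm, because the one-hour wait and the review of running sessions both depend on it. This is a sketch with a hypothetical Run record and sample times. This article doesn't define "just after", so the sketch takes that margin as an argument that you choose.

```python
from dataclasses import dataclass
from datetime import datetime, timedelta, timezone

WAIT = timedelta(hours=1)


@dataclass(frozen=True)
class Run:
    """Hypothetical record of a session or scheduled run."""
    name: str
    started_at: datetime
    still_running: bool


def earliest_cloud_change(applied_at: datetime) -> datetime:
    """Return the first time a cloud feature should be turned on."""
    return applied_at + WAIT


def runs_to_review(runs: list[Run], applied_at: datetime, margin: timedelta) -> list[str]:
    """List active runs that may have kept their earlier network access."""
    limit = applied_at + margin
    return [run.name for run in runs if run.still_running and run.started_at < limit]


applied_at = datetime(2026, 1, 10, 22, 0, tzinfo=timezone.utc)  # sample time
margin = timedelta(minutes=30)  # sample value, choose your own
runs = [
    Run("before", applied_at - timedelta(hours=2), still_running=True),
    Run("just-after", applied_at + timedelta(minutes=5), still_running=True),
    Run("finished", applied_at - timedelta(hours=3), still_running=False),
    Run("later", applied_at + timedelta(hours=2), still_running=True),
]
print(earliest_cloud_change(applied_at))  # 2026-01-10 23:00:00+00:00
print(runs_to_review(runs, applied_at, margin))  # ['before', 'just-after']
```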


Turn features on

Turn on only what your policies allow. To restore a setting that turned off, use the table for your path. For new cloud features, wait one hour after you apply, then use this order. If you use custom roles, also check that each role includes the feature.

  1. Unified Claude: Go to Organization settings > Capabilities. Make sure chat and code execution are on, then turn on Chat and Cowork unified.

  2. Cloud sessions and Remote Control: Go to Organization settings > Claude Code. Turn on cloud sessions before Remote Control.

  3. Scheduled tasks: Go to Organization settings > Capabilities > Remote sessions. Turn on unified Claude first, or cloud tasks created in chat or Cowork fail. Existing Claude Code routines start running again by themselves when you turn scheduled tasks on, so review them first. Some organizations see Routines instead of Scheduled tasks.

  4. Network access and GitHub: Review your own network policy first. Both can open an outbound path from cloud sessions, and your BAA doesn't cover data that leaves through them.

Important: After unified Claude is on for a member, their new tasks run in the cloud, and they can't start a new Cowork (local mode) task. To keep some members on Cowork (local mode), give them a custom role without unified Claude.
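
The order in the four steps comes from a few prerequisites, so you can check a rollout plan against them before anyone changes a setting. This is a minimal sketch with hypothetical step names. It checks prerequisites only, not custom roles.

```python
# Hypothetical step names: step -> steps that must come earlier.
PREREQUISITES = {
    "unified_claude": {"wait_one_hour", "chat", "code_execution"},
    "cloud_sessions": {"wait_one_hour"},
    "remote_control": {"wait_one_hour", "cloud_sessions"},
    "scheduled_tasks": {"wait_one_hour", "unified_claude", "review_routines"},
    "network_access": {"review_network_policy"},
    "github": {"review_network_policy"},
}


def order_problems(plan: list[str]) -> list[tuple[str, list[str]]]:
    """Return each step that appears before one of its prerequisites."""
    done: set[str] = set()
    problems = []
    for step in plan:
        missing = PREREQUISITES.get(step, set()) - done
        if missing:
            problems.append((step, sorted(missing)))
        done.add(step)
    return problems


plan = ["wait_one_hour", "remote_control", "cloud_sessions"]
print(order_problems(plan))  # [('remote_control', ['cloud_sessions'])]
```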


Confirm the configuration and manage data

Confirm it's applied

Keep PHI out of newly covered features until all the checks that apply pass:

  • Organization settings: Data and privacy shows that the unified HIPAA configuration is applied. If your organization was already on Claude Code and Cowork (local mode), an older HIPAA label doesn't confirm the move.

  • Cloud features: At least one hour has passed, and an Owner has turned on the feature you plan to use.

  • Claude Code (local mode): After a restart, /status lists HIPAA on the Organization configuration line.

  • Claude Desktop: After a restart, the title bar shows a HIPAA configured label. On a Mac, open the sidebar to see it.

The Claude Code and Claude Desktop checks confirm local coverage only. They don't confirm that the unified HIPAA configuration is applied.
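
One way to track these checks is to list which ones apply to each kind of feature, then report what's still open. In this sketch, the check and target names are hypothetical, a person records each result by hand, and the Organization settings check is assumed to apply to every target.

```python
# Hypothetical names: target -> checks that must pass first.
# Assumption: the Organization settings check applies to every target.
REQUIRED_CHECKS = {
    "cloud_feature": {"org_settings", "one_hour_passed", "feature_on"},
    "claude_code_local": {"org_settings", "status_lists_hipaa"},
    "claude_desktop": {"org_settings", "title_bar_label"},
}


def open_checks(target: str, passed: set[str]) -> list[str]:
    """Return the checks that haven't passed yet for this target."""
    return sorted(REQUIRED_CHECKS[target] - passed)


# Passing both local checks says nothing about a cloud feature.
passed = {"status_lists_hipaa", "title_bar_label"}
print(open_checks("cloud_feature", passed))
# ['feature_on', 'one_hour_passed', 'org_settings']
```

Keep PHI out of a target until its list is empty.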

Manage local data

Claude Code (local mode) and Cowork (local mode) store session data on members' computers. Securing and deleting that data is your organization's responsibility. Automatic cleanup runs only when a member opens the app. Keep full-disk encryption on, and wipe a computer when a member leaves.

Monitor sessions

  • Compliance API: Reads chat activity, and local Claude Code and Cowork sessions for up to 30 days, or for your retention period if it's shorter. It also reads cloud sessions. It must be on for your organization. Claude Code sessions aren't captured while you have ZDR for Claude Code.

  • Audit logs: Record administrative changes, such as applying the configuration. They don't include session content.

  • OpenTelemetry: Sends local Claude Code and Cowork events to your own tools. Exported data isn't covered. By default, Cowork events include prompts, responses, and tool inputs, which may contain PHI. Your IT team can turn this content off on each computer.
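
One of these points translates into a small helper: the Compliance API window for local sessions is the shorter of 30 days and your retention period. This is a sketch. The function name is hypothetical.

```python
from typing import Optional

MAX_WINDOW_DAYS = 30


def local_session_window(retention_days: Optional[int]) -> int:
    """Return how many days of local sessions are readable."""
    if retention_days is None:  # pass None when no shorter retention period applies
        return MAX_WINDOW_DAYS
    return min(MAX_WINDOW_DAYS, retention_days)


print(local_session_window(14))  # 14
```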


Get help

For questions about your BAA, the Implementation Guide, or the configuration, contact your Anthropic account team. If you don't have one, contact our support team. Don't include PHI in a support request.
