Move from standalone Claude Design to Claude

Claude Design now lives in Claude. The standalone Claude Design site (claude.ai/design) will close on December 14, 2026, and you can still access it until that date. This article explains what's changing and when, how to move your work, and what happens to it.

Claude Design is available on Free, Pro, Max, Ultra, Team, and Enterprise plans.

What's changing and when

You can keep using the standalone version until it closes on December 14, 2026. Move or download your projects before then.

When you start a new design, design system, or slide deck in Claude, it's created as an artifact.

What happens to your work

When you move a design system, the original stays in the standalone version. Your chats and comments can't move to Claude, so they stay in the standalone version and are deleted some time after it closes.

Important: Design systems that have already moved are read-only for everyone in the standalone version. If you kept editing one there after it moved, those changes didn't carry over, so make them again in Claude.

What you need to do

  • Move your design systems now.

  • On Team and Enterprise plans, ask your organization's owner to set a default design system to get the most out of artifacts.

  • Move the projects you want to keep. See What happens to your projects.

  • If you're a Team or Enterprise owner, check that artifacts and design systems are turned on. On Enterprise plans, design systems are off by default.


Move your design systems

Note: Design systems move the same way as projects. Each design system's owner can move it, or an owner of your organization can move everything at once. With the HIPAA-ready configuration, design systems move only when an Owner or Primary Owner uses "Move everything." See What happens to your projects.

  • Each design system keeps its owner and the people it's shared with. If the owner has left your organization, the Primary Owner becomes its owner.

  • Empty design systems aren't moved, and neither are ones made from a built-in starter theme, even if you've edited them.

Important: If Organization-wide sharing is on, most published design systems that aren't private are shared with everyone in your organization. They also appear in each person's design system menu. On individual plans, nothing is shared.

If the setting is off during the move, each moved item arrives shared only with its owner and the people added by name. Turning the setting on later doesn't share it with everyone.

To keep one design system from being shared with everyone, turn off "Published" in the standalone version before the design system moves. Once it moves, the design system is shared only with its owner and the people added to it by name. Turning off "Published" after the move doesn't change anything in Claude. Keep your organization's default design system published.

If a design system moved while the setting was on, it stays shared after you turn the setting off, until someone who manages it stops sharing it.

If a design system isn't shared with everyone after the move, an Owner or Primary Owner can share it. If that Owner didn't create the design system, its creator must first invite them in the Share dialog at the highest access level.
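
The sharing rules in this section can be summarized as one check. This is a minimal sketch for planning a move, not how Claude decides. The function and its parameters are hypothetical. Because the rule covers most published design systems rather than all of them, read True as "likely." It doesn't model the HIPAA-ready configuration, which has its own sharing rules.

```python
# Hypothetical helper: not a Claude API, only a summary of the rules above.
def likely_shared_with_everyone(
    individual_plan: bool,
    org_wide_sharing_on: bool,
    published: bool,
    private: bool,
) -> bool:
    """Estimate sharing from the settings in effect when the move runs."""
    if individual_plan:
        # On individual plans, nothing is shared.
        return False
    # All three conditions must hold at the time of the move.
    return org_wide_sharing_on and published and not private


# Turning off "Published" before the move keeps the design system limited.
print(likely_shared_with_everyone(False, True, True, False))   # True
print(likely_shared_with_everyone(False, True, False, False))  # False
```

Only the values at the time of the move matter, so pass in the settings as they'll be when the move runs.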

After the move

Your moved design systems appear in the design system menu when you make designs and slide decks in Claude. To see them all, choose "View design systems" from the Claude Design menu on the Artifacts page (called Library for some accounts).

Owners can set your organization's default design system from this list: open a design system's menu and choose "Set as default." Click a design system's name to open it.

A moved design system keeps its files as they were, and Claude can use it right away. Its page shows only the overview and files. Pages in the design system show as code instead of running.

People who can edit it see "Finish setting up," which asks Claude to reorganize the files so you can preview and edit sections.

Important: You can't undo "Finish setting up," and your own navigation or interactive pages may not come back as they were. Download a copy from the standalone version first.

If a design system can't move

The results of the move list the design system with a short reason.

Anyone who can edit the design system can fix problems with its files or size. If you can't edit it, ask its owner.

If you can't open a design system, it shows as "Private," with no name or owner. This applies to Owners too. Ask the people in your organization to check their own design systems.

"View last move" in the Claude Design menu shows the most recent organization-wide move, however long ago it ran. A reason listed there may be out of date.

To fix a design system:

  1. Open the design system in the standalone version.

  2. Click "Check" on the "Check whether this design system can move to Claude" card.

  3. Fix the files the check lists, using the table below.

  4. Click "Check again" until it says "Nothing found in the way."

  5. Move the design system the same way you move a project. See What happens to your projects.

What the check says                      What to do
---------------------------------------  -------------------------------
Too large for an artifact                Shrink or remove them
With a name an artifact can't use        Rename them
A kind an artifact can't hold            Convert or remove them
Can't go in a design system artifact     Remove them
Can't be opened                          Save them again, or remove them
With characters that can't be read       Fix or remove them
Contents missing                         Remove them

If the whole design system is too large, the card says "It's too large. Make it smaller." instead of listing files. Remove files you don't need, then check again.

Note: The uploads folder often contains duplicate files, so it's an easy place to start trimming down a design system.
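
If you have a downloaded copy, you can look for exact duplicates on your computer before you remove anything. This is a minimal sketch that groups files by a SHA-256 hash of their contents. It assumes the download is a .zip file. The find_duplicates helper and the sample file names are hypothetical.

```python
import hashlib
import io
import zipfile
from collections import defaultdict


# Hypothetical helper. Assumption: the download is a .zip file.
def find_duplicates(archive):
    """Return groups of paths whose contents are byte-for-byte identical."""
    groups = defaultdict(list)
    with zipfile.ZipFile(archive) as zf:
        for info in zf.infolist():
            if info.is_dir():
                continue  # Folder entries have no contents to compare.
            digest = hashlib.sha256(zf.read(info)).hexdigest()
            groups[digest].append(info.filename)
    # Keep only the hashes shared by two or more files.
    return [sorted(names) for names in groups.values() if len(names) > 1]


# Build a small sample archive in memory (hypothetical file names).
sample = io.BytesIO()
with zipfile.ZipFile(sample, "w") as zf:
    zf.writestr("uploads/logo.png", b"same bytes")
    zf.writestr("assets/logo.png", b"same bytes")
    zf.writestr("index.html", b"<p>Hello</p>")

duplicates = find_duplicates(sample)
print(duplicates)  # [['assets/logo.png', 'uploads/logo.png']]
```

To check your own download, pass its path instead of the sample. Before you remove a copy in the standalone version, make sure no page refers to it.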

Some problems can only be fixed by an Owner of your organization, such as when Design systems is off for your organization or the design system owner's role doesn't include design systems. Once the problem is fixed, move the design system again.

Sometimes the card says "Can't move this design system" without saying why. If this happens, click "Download design system" to keep a copy of its files. You can click "Check again" later, and if it still can't move, let us know. See Get help.

If a design system has already moved

A later move doesn't update a design system that has already moved. Moving many projects at once, including with "Move everything," skips it, even after its artifact is deleted.

Important: Deleting a moved design system's artifact in Claude removes its link, version history, comments, and any changes or sharing made in Claude. Don't delete the artifact in any of these cases, because the design system can't be moved again if you do:

  • The design system's owner has left your organization.

  • Someone other than the owner would be deleting it. An admin or the Primary Owner can delete the artifact but can't move the design system.

  • Artifacts, Design systems, or Claude Design is off for your organization or for the owner's role, or a payment is past due.

  • You're on the Free plan.

  • Your organization has the HIPAA-ready configuration.

If you're not sure, contact us before you delete anything.

What happens to your projects

Until they're moved, your projects stay in the standalone version and keep working until it closes. The Artifacts page in Claude also lists up to 300 of your most recent ones, and they open in the standalone version.

When you move a project to Claude, it becomes an artifact.

  • On Team and Enterprise plans, artifacts also need to be on for your organization. On Enterprise plans with custom roles, your role needs them too.

  • Organizations with customer-managed encryption keys (CMEK) can move individual projects, lists of projects, design systems, or everything at once. Standalone Claude Design doesn't support CMEK, and its data might not be encrypted under your key. Once a project moves to Claude, CMEK applies to it the same way it applies to artifacts you create in Claude.

  • Organizations with the HIPAA-ready configuration can move projects once an owner turns on Artifacts and Design. Moved projects and design systems aren't covered under your Business Associate Agreement (BAA), so keep protected health information (PHI) out of them. See For Team and Enterprise owners.

  • Organizations with zero data retention (ZDR) for Claude Code can move projects once an owner turns on artifacts. ZDR doesn't cover artifacts. If artifacts stay off there, download your projects before the standalone version closes.

To move a project:

  1. Open the project in the standalone version at claude.ai/design. Only the project's owner can move it.

  2. Start the review from the pop-up or from the banner at the top of the project.

  3. Read the review. It lists what moves, anything that will work differently, and what stays behind. You can also download a copy as a .zip file. Then confirm the move.

  4. Keep the tab open until the move finishes.

  5. Open the project in Claude. It's now an artifact on the Artifacts page.

After the move, the copy in the standalone version is read-only for everyone, and this can't be undone. Your chats and comments stay in that copy, where you can read them until the standalone version closes. Most sharing carries over.

To move several projects at once:

  1. Open the Artifacts page in Claude on the web. If you belong to more than one Claude organization, make sure the right one is selected first.

  2. Click "Move" in the "Claude Design lives here now" banner, or "Move your projects" above your list.

  3. If you see neither, open the Claude Design menu and choose "Move from standalone…" or "Move." To open the menu, click the "…" button on the Design tile. If there's no Design tile, click the "…" button at the top right of the page.

Most people get a list of their own projects, templates, and design systems to choose from.

On Team and Enterprise plans, Owners and the Primary Owner see three choices:

  • "Choose projects" and "Move all your projects" cover only what you own.

  • "Move everything" covers your whole organization's projects, templates, and design systems. If a move of everything has already run and some items were left behind, the option reads "Move what's left."

If you don't see "Move everything," check that you're an Owner or the Primary Owner, and that Claude Design and Artifacts are both turned on in Organization settings. Only an Owner or the Primary Owner can start it, not an Admin.

Most projects keep their owner, and private projects stay private. If a project's owner has left your organization, the project goes to an owner of your organization, usually the Primary Owner, and Claude shows that person a list called "Projects moved to you." Anything that can't move stays in the standalone version, and the results say why. Download those items before December 14, 2026. As with any move, the standalone copies of moved projects become read-only for everyone.

Important: If your organization has a retention period that covers artifacts, a project or design system that moves, or has already moved, to Claude can be permanently deleted if nobody opens it for that period. The period starts on the day of the move and restarts when someone opens or edits the artifact. Learn more in Configure custom data retention controls for Enterprise plans.
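
To estimate when an unopened artifact could be deleted, add the retention period to the later of the move date and the last open or edit. This is a rough sketch that assumes the period is counted in whole calendar days. The function, the 90-day period, and the dates are hypothetical.

```python
from datetime import date, timedelta
from typing import Optional


# Hypothetical helper. Assumption: the period is counted in calendar days.
def earliest_deletion(
    moved_on: date,
    retention_days: int,
    last_activity: Optional[date] = None,
) -> date:
    """Estimate the first date a moved artifact could be deleted."""
    # The period starts on the move date and restarts on each open or edit.
    start = moved_on if last_activity is None else max(moved_on, last_activity)
    return start + timedelta(days=retention_days)


# Hypothetical 90-day period for a project moved on November 1, 2026.
never_opened = earliest_deletion(date(2026, 11, 1), 90)
opened_later = earliest_deletion(date(2026, 11, 1), 90, date(2026, 12, 1))
print(never_opened)  # 2027-01-30
print(opened_later)  # 2027-03-01
```

Activity from before the move doesn't extend the estimate, because the period starts on the day of the move.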

Before you delete a moved project

If you delete a moved project's artifact in Claude, links to it stop working. Anything that existed only in the artifact is lost, including changes, comments, and sharing set in Claude.

If someone else owns the artifact, such as your Primary Owner when the project's owner has left, deleting it means the project can't be moved again. Only the read-only copy in the standalone version and its download are left.

Moving several projects at once, including with "Move everything," skips a project that has already moved, even after its artifact is deleted.

If a project can't move

Most projects move whole. If something is in the way, that project doesn't move, and nothing in it changes. When you move one project, the review says why. When you move several, the results say why. Templates follow the same steps.

If some files can't move

The review says how many files can't move. To see each file and the reason, open "Stays here." If you started the move from the Artifacts page in Claude, open "Left out" instead.

Then choose one:

  • Fix the files first. Click "Cancel," fix the files in the standalone version, then start the review again. Fixing files requires a paid plan.

  • Move without them. Click the button with the file count, such as "Move without 3 files." Everything else in the project moves.

Important: Files you leave behind can't be moved later. They stay in the read-only copy in the standalone version and are deleted some time after it closes. They're included when you download the project as a .zip file. If you need them, download the project from the standalone version before it closes. To see which files were left out, open the moved project in Claude and look under "Left out" in its "Move report." See What happens to my originals after the standalone version closes?

Before you fix files, download the project so you keep a copy of anything you remove. Then use this table:

Reason                                What to do
------------------------------------  ---------------------------------------------------------------------
Too large for an artifact             Shrink or remove them. The list shows each file's size and the limit.
With a name an artifact can't use     Rename them
A kind an artifact can't hold         Convert or remove them
Can't be opened                       Save them again, or remove them
With characters that can't be read    Fix or remove them
Can't go in an artifact               Remove them

A file can be up to 32 MB. If a file and a folder have the same name, rename or delete the file. The project can't move until you do. If a project is too large, the list can show files in your uploads folder marked "Duplicate." Each is an exact copy of another file that moves, so you can move without it.
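
You can look for both of these problems in a downloaded .zip file. This is a minimal sketch under two assumptions: 32 MB means 32,000,000 bytes (the stricter reading), and "the same name" means the same path. The find_blockers helper and the sample files are hypothetical, and the review may flag problems this check can't see.

```python
import io
import zipfile
from pathlib import PurePosixPath

# Assumption: 32 MB is read as 32,000,000 bytes.
MAX_FILE_BYTES = 32_000_000


# Hypothetical helper: not the check that Claude runs.
def find_blockers(archive, max_bytes=MAX_FILE_BYTES):
    """Return (files over the limit, files whose path is also a folder)."""
    with zipfile.ZipFile(archive) as zf:
        entries = zf.infolist()
    files = [info for info in entries if not info.is_dir()]
    # Collect explicit folder entries, then folders implied by file paths.
    folders = {info.filename.rstrip("/") for info in entries if info.is_dir()}
    for info in files:
        folders.update(str(p) for p in PurePosixPath(info.filename).parents)
    too_large = sorted(i.filename for i in files if i.file_size > max_bytes)
    clashes = sorted(i.filename for i in files if i.filename in folders)
    return too_large, clashes


# Sample archive, checked with a 10-byte limit to keep the example small.
sample = io.BytesIO()
with zipfile.ZipFile(sample, "w") as zf:
    zf.writestr("assets", b"x")
    zf.writestr("assets/hero.mp4", b"x" * 20)

too_large, clashes = find_blockers(sample, max_bytes=10)
print(too_large, clashes)  # ['assets/hero.mp4'] ['assets']
```

The check reads the archive without unpacking it, because a file and a folder can't share a path on disk.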

If the project can't move even without those files, the banner at the top of the project says "This project can't move yet." To fix it:

  1. Click "See what's in the way."

  2. Fix what's listed.

  3. Click "Check again."

If you're moving several projects

Projects with files in the way stay in the standalone version, and the rest move. The results list them under "Can move without some files."

  • To keep those files, open each project in the standalone version and fix the files first.

  • To move without those files, check which projects are selected, then click "Move without those files."

If you've closed the results, look for the notice about projects that didn't move. You'll find it on the Artifacts page in Claude and on the home page of the standalone version, with a button such as "Review 3 projects."

After "Move everything," an Owner or the Primary Owner can move everyone's projects without those files. Do this only as a last step.

Important: This leaves those files out for good, including in private projects. The projects' owners aren't asked and don't get a message, so tell them beforehand in case they want to fix their files first.

  1. After people fix their files, click "Move what's left" in the banner or in the Claude Design menu on the Artifacts page, and let that move finish.

  2. In the results, open "Can't move in full yet."

  3. Click "Move without those files."

If the reason isn't a file

The review or the results say what's wrong and what to do next. For example:

  • Artifacts, Design, or Design systems are off for your organization, or your role doesn't include them. Ask an owner of your organization. See For Team and Enterprise owners.

  • The whole project is too large: it has more than about 4,000 files or is larger than about 1 GB. Download a copy, remove files you don't need, then start the move again.

  • You've reached a limit on artifacts in Claude. Deleting artifacts you don't need may make room, but everything in them is lost. Then start the move again.

  • Billing for your account or organization needs attention. On Pro or Max plans, fix your billing, then start the move again. On Team or Enterprise plans, ask an owner of your organization.

  • Another move may already be running. Wait for it to finish. Then check whether the project is already in Claude before you start again.

  • Nothing has been made in the project yet. Empty projects don't move.

If there's nothing you can fix, click "Download project" to keep a copy of its files. Then let us know. See Get help.
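
If the reason is the project's overall size, a downloaded copy can show how far over it is and which files to remove first. This rough sketch assumes the limits apply to uncompressed sizes and reads 1 GB as 1,000,000,000 bytes. Both limits are approximate, and the summarize helper and sample files are hypothetical.

```python
import io
import zipfile

# Assumptions: approximate limits, applied to uncompressed sizes.
MAX_FILES = 4000
MAX_TOTAL_BYTES = 1_000_000_000


# Hypothetical helper: not the check that Claude runs.
def summarize(archive, top=5):
    """Report file count, total size, and the largest files in a .zip."""
    with zipfile.ZipFile(archive) as zf:
        files = [info for info in zf.infolist() if not info.is_dir()]
    total = sum(info.file_size for info in files)
    # Largest first, since removing these frees the most space.
    largest = sorted(files, key=lambda info: info.file_size, reverse=True)
    return {
        "files": len(files),
        "bytes": total,
        "likely_too_large": len(files) > MAX_FILES or total > MAX_TOTAL_BYTES,
        "largest": [info.filename for info in largest[:top]],
    }


sample = io.BytesIO()
with zipfile.ZipFile(sample, "w") as zf:
    zf.writestr("index.html", b"x" * 10)
    zf.writestr("uploads/clip.mp4", b"x" * 90)

report = summarize(sample, top=1)
print(report["files"], report["bytes"], report["largest"])
# 2 100 ['uploads/clip.mp4']
```

Because the limits are approximate, aim to get comfortably under them before you start the move again.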

What isn't carried over

These stay in the standalone version and are deleted some time after it closes, per our data retention practices:

  • Your chats with Claude

  • Comments on your projects and design systems

Pages you published with "Publish as artifact" are artifacts in Claude, so closing the standalone version doesn't affect their links. Temporary public links expire on their own in about an hour.

Important: Downloads don't include your chats or comments. Save anything you need from them before the standalone version closes.

What works differently after a move

Your files come with a moved project, but some things work differently in Claude:

  • Toolbar: A moved project opens one page at a time, with no canvas. It has no drawing or insert tools. The bar at the bottom has only Comment and Ask Claude. Pages, Export, and Properties are at the top. For the full canvas and its tools, convert the page as described below.

  • Editing by hand: Pages built in React or plain HTML open and run, but you can't edit them by hand in the Properties or Code panel. If you can edit the project, open the page and click "Convert to Artboards." Some pages show "Convert to Slides" or "Convert to Doc" instead. If there's no button, ask Claude in a chat to rebuild the page as a new design. Either way, Claude makes a new artifact and leaves the page as it is. Behavior such as sorting may not carry over, so try one page first. The button works best on a computer, using Chrome, Edge, or Claude Desktop. Converting a page counts toward your usage limits.

  • Presenting: A moved slide deck has a play icon at the top right that presents it full screen in a computer's browser. There's no presenter view. Other moved pages have no full-screen mode.

  • Links: Click links right on the page. There's no Play mode. Links pause while Properties or comments are open. These links don't open:

    • Links to files that aren't pages, like Excel or PDF

    • Some links that jump to a spot on the same page

  • Pages and files: Pages in folders and other files are under "All project files" in the Pages menu. A project with no page opens on a blank page, and its files are there too. To delete a page, open the Pages menu, click "…" next to the page, and choose "Delete." This can't be undone.

  • Your templates: A moved template arrives like any other project and isn't listed as a template. To start from it, duplicate it.

  • Local folders: You can't attach a local folder on the web. Use Claude for Mac, Claude for Windows, or Claude Code instead.

  • Videos from other websites: Videos embedded with the Google Drive, Vimeo, or Loom player can play on the page for people signed in to Claude who can open the video. Other embedded content, such as YouTube videos or Google Slides, doesn't play on the page. In most cases, a link appears in its place and opens the content in a new tab. With the HIPAA-ready configuration, videos from other websites, including YouTube, don't play on the page. Videos uploaded to the project aren't affected. Pictures linked from other websites don't show, so add them to the project. Video files up to 32 MB move with the project.

  • Exports: To export every page in one file, choose "All pages (.pdf)" or "All pages (.png)" in the Export menu. Keep the tab on screen until it finishes. HTML exports include only the page you have open. To get every file, choose "Entire project (.zip)."

  • Video export: On an animation page, click the download icon and choose "Video (.mp4)." The export pauses while the tab is in the background. If your browser can't export video, try Chrome on a computer.

  • Project rules: A project's CLAUDE.md file moves with the project, but Claude doesn't follow it automatically. Tell Claude the rules in the chat, or ask it to read the file.

  • Changes on several pages: If your project has several pages, name the page you want Claude to change. If pages share a style or script file, a change to that file shows on all of them.
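
Since pictures linked from other websites don't show after a move, it can help to list them first. This minimal sketch scans a plain HTML page for img tags whose src points to another host. The class, function, and example.com address are hypothetical. It won't find pictures set through srcset, CSS, or React code.

```python
from html.parser import HTMLParser
from urllib.parse import urlparse


# Hypothetical helper. Assumption: pictures are plain <img src="..."> tags.
class ExternalImageFinder(HTMLParser):
    """Collect img sources that include a host name."""

    def __init__(self):
        super().__init__()
        self.urls = []

    def handle_starttag(self, tag, attrs):
        if tag != "img":
            return
        src = dict(attrs).get("src") or ""
        # Relative paths and data: URIs have no host, so they're skipped.
        if urlparse(src).netloc:
            self.urls.append(src)


def external_images(html):
    """Return the external picture addresses in one HTML page."""
    finder = ExternalImageFinder()
    finder.feed(html)
    finder.close()
    return finder.urls


page = '<img src="uploads/a.png"><img src="https://example.com/b.png">'
found = external_images(page)
print(found)  # ['https://example.com/b.png']
```

Add each listed picture to the project, then point the page at the project's copy.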

Claude Code and the MCP server

After the standalone version closes on December 14, 2026, you can't read or change its projects through any of these:

  • Its MCP server

  • A /design-login sign-in

  • /design-sync

/design-sync can publish your design system to Claude instead. It needs Claude Code version 2.1.329 or later, running on your own computer.
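
To compare your version with that minimum, compare each part as a number, not as text. This minimal sketch assumes you pass in the text printed by claude --version and that it contains a three-part version number. The function and sample strings are hypothetical.

```python
import re

MIN_VERSION = (2, 1, 329)


# Hypothetical helper. Assumption: the text contains "major.minor.patch".
def meets_minimum(version_text: str) -> bool:
    """Return True if the first version number found is 2.1.329 or later."""
    match = re.search(r"(\d+)\.(\d+)\.(\d+)", version_text)
    if match is None:
        raise ValueError("No version number found")
    # Tuples of integers compare part by part, left to right.
    return tuple(int(part) for part in match.groups()) >= MIN_VERSION


print(meets_minimum("2.1.329"))  # True
print(meets_minimum("2.1.40"))   # False
```

The second case shows why numbers matter: as text, "2.1.40" sorts after "2.1.329" even though it's the older version.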

Closing the standalone version doesn't affect /design in Claude Code, which creates new designs as artifacts in Claude.


For Team and Enterprise owners

Claude Design in Claude depends on artifacts. If artifacts are off for your organization, people can't create designs in Claude or move anything, and they won't see the "Claude Design lives here now" banner.

To check your settings, navigate to Organization settings > Artifacts:

Setting                              What it's for                                            Default
-----------------------------------  -------------------------------------------------------  -------------------------------------------
Artifacts                            Everything below depends on it                           On
Design systems, under Templates      Moving design systems and creating new ones              On for Team plans, off for Enterprise plans
Design and Slides, under Templates   Creating new designs and slide decks in Claude           On
Organization-wide sharing            Sharing moved work with everyone in your organization    On

On Enterprise plans with custom roles, each role also needs these permissions, which the role editor lists under Artifacts. This lets you turn on artifacts for just the people who use Claude Design. A design system can't move if its owner's role doesn't include design systems.

While Design systems is off, design systems don't move. "Move everything" still moves projects and templates.

After an Owner turns on Design systems, go to the Artifacts page and click "Move what's left" in the banner, or choose it from the Claude Design menu.

While the Design systems setting is off, no one can pick a design system for new decks, designs, or chats, and no default applies. Nothing is deleted, and existing design systems still open from their links. If your organization uses the HIPAA-ready configuration, existing design systems don't open until the setting is turned back on. Custom roles control who can create and move design systems. Custom roles don't hide design systems that are shared with everyone in your organization.

If your organization's default design system moves and is shared with everyone, it also becomes the default in Claude. This doesn't apply if you've already set a default there.

Organizations with zero data retention (ZDR) for Claude Code can move projects once an owner turns on artifacts, which are off until then. ZDR doesn't cover artifacts, so moved projects are kept until deleted unless your organization has a retention period that covers artifacts. If you leave artifacts off, people can download their projects before the standalone version closes. See Can I download all my projects?

Organizations with the HIPAA-ready configuration can move projects once an owner turns on Artifacts and Design. Projects arrive private to their owner, and design systems move only when an owner also turns on Design systems and moves everything. For these organizations, this replaces what the rest of this article says about sharing and about who can move design systems. An owner can turn on Claude Docs, Slides, Design, Dashboards, and Motion in Organization settings > Artifacts after accepting the terms. These artifact types, moved projects and design systems, and standalone Claude Design aren't covered under your BAA, so keep PHI out of them.

If the standalone version of Claude Design is off, an Owner turns it on in Organization settings > Claude Design. While it's off, no one can move or download projects. If your organization uses custom roles, each person's role also needs Claude Design [standalone].

Before you click "Move everything"

A move can't be undone. Check these first:

  • Roles: On Enterprise plans with custom roles, each project owner's role needs Artifacts. If they own a design system, their role also needs Design systems. With the HIPAA-ready configuration, each project owner's role needs Design too. If a role is missing something, that person's projects and design systems stay in the standalone version until the role is fixed.

  • Design systems: Turn on Design systems if you want design systems to move.

  • Sharing: Review Organization-wide sharing. If it's off when the move runs, work arrives shared only with its owner and the people added by name. If it's on, a published design system that isn't private can arrive shared with everyone. To review these first, open the Design systems tab in the standalone version in list view and check the Published column.

  • Your organization: Tell people before you start. Their standalone copies become read-only, including private ones. While the move runs, they can't move several projects at once.
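
If you have many custom roles to review, the role check in this list can be sketched as a set difference. This assumes you copy each role's permissions by hand from the role editor. The function is hypothetical and covers only the three permissions named in the check.

```python
# Hypothetical helper: permissions are entered by hand, not read from Claude.
def missing_permissions(role_permissions, owns_design_system, hipaa_ready):
    """List what a project owner's role still needs before the move."""
    required = {"Artifacts"}  # Every project owner's role needs this.
    if owns_design_system:
        required.add("Design systems")
    if hipaa_ready:
        required.add("Design")
    return sorted(required - set(role_permissions))


# A design system owner whose role has only Artifacts.
gaps = missing_permissions(
    ["Artifacts"], owns_design_system=True, hipaa_ready=False
)
print(gaps)  # ['Design systems']
```

An empty list means the role passes this check. It doesn't rule out other reasons a project can't move.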

After you fix roles or files, click "Move what's left" in the banner or in the Claude Design menu on the Artifacts page. It skips anything that's already moved. If someone rebuilt a project by hand in Claude, the original still moves as a separate artifact, and the rebuilt one doesn't change.

If someone's role loses Artifacts after the move, nothing is deleted. They can still open their projects from a link, export them, and delete them. They can't edit them, change sharing, or use Claude on them until their role has Artifacts again.


Frequently asked questions

Why is a project read-only in the standalone version?

It has most likely moved to Claude. If so, the banner at the top of the project says it moved. Its owner may have moved it, or someone may have moved it with other projects, for example with "Move everything." After a move, the copy in the standalone version is read-only for everyone, and work continues in Claude.

To keep working, click "Open in Claude" in the banner:

  • If Claude says "This artifact is private," click "Request access." If there's no "Request access" button, ask an admin in your organization.

  • If the banner names someone to ask, ask that person to share the artifact with you.

If there's no banner, you may only have view access, or your individual plan may have ended. If your plan has ended, you can still move your own projects to Claude, download them, or delete them. To download them, see Can I download all my projects?

In the read-only copy, you can still:

  • Read its chats and comments. Open the project from the home page of the standalone version. A link to the project usually opens the artifact in Claude instead.

  • Download its files. Click "Export," or click "Share" if you own the project and it's still shared. Then choose "Project HTML." For a slide deck, it's under "More formats." You get a .zip file with every file in the project, including any that didn't move.

If you own the project, you can also:

  • Change sharing (Team and Enterprise plans). Use "Share" to remove people, lower their access, or turn off its link. This isn't available for design systems. To add someone, share the artifact in Claude.

  • Delete the copy. This also deletes everyone's chats and comments in it and any files that didn't move. It can't be undone, and you can't move the project to Claude again later. The artifact in Claude isn't affected.

Nobody can edit the copy, chat with Claude in it, upload files, add comments, or duplicate it.

Everything you can still do in the copy keeps working until the standalone version closes. See What happens to my originals after the standalone version closes?

What happens to my originals after the standalone version closes?

Your originals stay in the standalone version until it closes on December 14, 2026, and moved ones are read-only. Anything left there is deleted some time after it closes, per our data retention practices, so move or download what you want to keep before December 14.

What if the owner of a design system or project has left my organization?

When a design system moves to Claude, your organization's Primary Owner becomes its owner. A project goes to an owner of your organization, usually the Primary Owner.

What if a project's owner is away, such as on leave?

Only the owner can move the original project on its own, and it can't be given to someone else. If you can open the project in the standalone version, you can move a copy instead. Open the menu next to the project's name, choose "Duplicate project," and then move your copy. You own the copy, so share it again in Claude. Make the copy before the original moves, because a moved project can't be duplicated in the standalone version.

"Move everything" also moves the original. It stays with its owner as long as they're still a member of your organization and their role includes Artifacts. If they were removed by mistake, add them back with the same email before the move. If they've left your organization, the project usually goes to the Primary Owner.

Can an owner of my organization see everyone's projects and who owns them?

Not in the standalone version or the move results. In the results of a move, work you can't open shows as "Private," and project rows don't name an owner.

"Move everything" still moves private work, but downloads don't include other people's private projects. To cover everyone's work, ask people in your organization to check their own projects in the standalone version before December 14, 2026.

Why can't I open the standalone version before December 14?

The standalone version may be off for your organization or missing from your role. This can happen after your organization upgrades from a Team plan to an Enterprise plan. An Owner can turn it on in Organization settings > Claude Design. If your organization uses custom roles, the Owner also adds Claude Design [standalone] to your role. While it's off, you can't move or download your projects.

Can I download all my projects?

To download every project you own, click "Download" on the home page of the standalone version, then click "Download everything." The download includes your files but not your chats or comments. With the HIPAA-ready configuration, download projects one at a time instead:

  1. Open the project in the standalone version.

  2. Click "Share" (or "Export," if the project has already moved), then choose "Project HTML." For a slide deck, it's under "More formats."

  3. Keep "Project archive" selected and click "Export."

You get a .zip file with every file in the project. It's free and doesn't count toward your usage limits.
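
Because a download may be your only copy after the standalone version closes, it's worth confirming that it isn't damaged. This minimal sketch reads every file in the .zip and checks it against its stored checksum. The check_download helper and the sample archive are hypothetical, and a passing result doesn't prove that every file you expect is present.

```python
import io
import zipfile
import zlib


# Hypothetical helper. Assumption: the download is a standard .zip file.
def check_download(archive):
    """Return "ok", or a short description of the problem."""
    try:
        with zipfile.ZipFile(archive) as zf:
            # testzip() returns the first bad file's name, or None.
            bad_file = zf.testzip()
    except (zipfile.BadZipFile, zlib.error):
        return "unreadable archive"
    return "ok" if bad_file is None else f"damaged file: {bad_file}"


sample = io.BytesIO()
with zipfile.ZipFile(sample, "w") as zf:
    zf.writestr("index.html", b"<p>Hello</p>")

data = sample.getvalue()
complete = check_download(io.BytesIO(data))
# Cutting the data in half imitates an interrupted download.
truncated = check_download(io.BytesIO(data[: len(data) // 2]))
print(complete)   # ok
print(truncated)  # unreadable archive
```

If the check fails, download the project again before December 14, 2026.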

Get help

If something didn't move correctly, your original is still in the standalone version. Please let us know if your design system can't move and you have no way to fix it. Learn more about how to get support.
