Claude Haiku 4.5 was removed from the model selector

On October 29, 2026, we removed Claude Haiku 4.5 from the model selector in chat, Claude Cowork, and Claude Design on the Free, Pro, and Max plans, including in Claude Desktop and Claude Mobile. Claude Haiku 5.5 replaced it. This article explains what changed, where Haiku 4.5 is still available, and what happened to your existing chats.

What changed and when

We announced this change on October 15, 2026. As of October 29, 2026, you can no longer select Haiku 4.5 under “More models” in the model selector. If Haiku 4.5 was your selected model, Claude switched you to Haiku 5.5.

Where Haiku 4.5 is still available

This change didn’t affect Haiku 4.5 in:

  • Claude Code

  • Team and Enterprise plans

  • Claude Platform (API)

What happened to your existing chats

Your Haiku 4.5 chats are still in your account, and nothing was deleted. When you continue one after October 29, Claude responds using Haiku 5.5. You can switch to a different model at any time.

To keep a copy of your chats, you can export your data at any time. Learn more about exporting your Claude data.

Switch models in a chat

You can change the model at any point in a chat. The change applies starting with Claude’s next response.

  1. Click the model name next to the send button.

  2. Choose a model, or click “More models” to see additional options.
