The new unified Claude experience brings chat and Cowork together on web, desktop, and mobile. Members no longer choose between chat and Cowork before they start. Every conversation starts as a chat, and when a task needs to run code or work with files, Claude continues the same conversation in an isolated cloud sandbox managed by Anthropic, then returns the finished work for review.
This article explains how admins turn on the new unified Claude experience, which settings apply to it, and how it fits your security, compliance, and data retention setup.
The new unified Claude experience is available on Enterprise plans, where it appears in admin settings as Chat and Cowork unified. It's off by default in existing organizations and turns on by default on November 16, 2026.
How the new unified Claude experience works
One conversation, two modes. The new unified Claude experience starts as a chat and moves into a Cowork cloud session when a task needs agentic work. Members aren't asked to switch modes.
Longer tasks run in an isolated cloud environment. Each conversation that needs one gets its own virtual machine, managed by Anthropic. After a few minutes idle, the virtual machine is stopped and its disk is saved as an encrypted snapshot. The sandbox environment expires 30 days after it was created.
The conversation stays on record. Chat history, sharing, export, the Compliance API, and your data retention setting all work from the conversation.
Work moves across devices. Members can start a task on the desktop app and pick it up on web or mobile.
Local access stays optional. Through the Claude desktop app, members can link their computers so Claude can work with local folders, local MCP servers, and applications. Your Computer access and device policies govern this.
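The sandbox lifecycle described above has two timers: an idle timer that stops the virtual machine and a fixed 30-day expiry. This is a minimal sketch of that logic, not Anthropic's implementation. The function name and the state labels are hypothetical.

```python
from datetime import datetime, timedelta

MAX_AGE = timedelta(days=30)       # The sandbox expires 30 days after creation


def sandbox_state(created_at: datetime, idle: bool, now: datetime) -> str:
    """Hypothetical helper: return a label for the sandbox's state at `now`."""
    # Expiry counts from creation, so recent activity doesn't extend it.
    if now - created_at >= MAX_AGE:
        return "expired"
    # After a few minutes idle, the VM is stopped and its disk is kept as an encrypted snapshot.
    if idle:
        return "stopped"
    return "running"


created = datetime(2026, 12, 1, 9, 0)
print(sandbox_state(created, True, created + timedelta(hours=1)))  # stopped
```

The expiry check comes first because it is measured from creation, whether or not the virtual machine is idle.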
Before you begin
The new unified Claude experience requires two capabilities to be on for your organization:
Chat, since chat is where every conversation starts.
Cloud code execution and file creation, since agentic work runs remotely.
It doesn't require Cowork or Cowork in the cloud to be on. It is meant to replace both over time.
If members have earlier Cowork tasks that ran on their computers, keep Cowork on for their roles and your organization while they still need those tasks. These tasks don't need Cowork in the cloud. When Cowork is off for a member's role or your organization, those tasks open read-only, and scheduled tasks on that member's computer stop. Before you turn Cowork off, ask members to type /export in each task they want to keep. This saves the task's transcript as a zip file for reference only. It can't be reopened as a task.
Earlier cloud tasks don't need Cowork or Cowork in the cloud. They keep working with Chat and Cowork unified as long as the member's role has Chat and Code execution and file creation. Scheduled cloud tasks also need Scheduled tasks.
Your organization today | What to do |
Chat only | Turn on Chat and Cowork unified. You don't need to turn on Cowork or Cowork in the cloud separately. Make sure Cloud code execution and file creation is on. |
Cowork only, or Cowork and Cowork in the cloud | Turn on the Chat capability, then turn on Chat and Cowork unified. Make sure Cloud code execution and file creation is on. |
Chat and Cowork | Make sure Cloud code execution and file creation is on, then turn on Chat and Cowork unified. |
The new unified Claude experience isn't available yet for organizations that use zero data retention (ZDR), the HIPAA-ready configuration, or customer-managed encryption keys (CMEK). See Current limitations below.
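The prerequisites and exclusions above reduce to a short checklist. This minimal sketch shows the order of checks. The OrgSettings class, its field names, and setup_steps are hypothetical names for illustration and aren't part of any Claude API.

```python
from dataclasses import dataclass
from typing import Optional


@dataclass
class OrgSettings:
    """Hypothetical snapshot of an organization's current settings."""
    chat: bool
    cloud_code_execution: bool
    zdr: bool = False
    hipaa: bool = False
    cmek: bool = False


def setup_steps(org: OrgSettings) -> Optional[list[str]]:
    """Return the remaining steps, or None if the experience isn't available."""
    if org.zdr or org.hipaa or org.cmek:
        return None
    steps = []
    if not org.chat:
        steps.append("Turn on Chat")
    if not org.cloud_code_execution:
        steps.append("Turn on Cloud code execution and file creation")
    # Cowork and Cowork in the cloud aren't checked because neither is required.
    steps.append("Turn on Chat and Cowork unified")
    return steps


# A Cowork-only organization that already has code execution on
print(setup_steps(OrgSettings(chat=False, cloud_code_execution=True)))
# ['Turn on Chat', 'Turn on Chat and Cowork unified']
```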
Turn on the new unified Claude experience
For your whole organization
Sign in to Claude as an Owner or Primary Owner.
Go to Organization settings > Capabilities and turn on Chat and Cowork unified.
If you have eligible custom roles (roles with both Chat and code execution selected), a list opens with every eligible role selected, including roles where you previously turned off Chat and Cowork unified. Roles without Chat or code execution are grayed out and not selected. Clear any role that shouldn't have access, then confirm.
Ask members to refresh the Claude app if they don't see the new experience right away.
This turns on the new unified Claude experience for members with the User, Admin, Owner, or Primary Owner role. Members on a custom role get it only if their role also includes Chat and Cowork unified.
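The starting state of the custom role list depends only on whether each role has both Chat and code execution. This minimal sketch shows that rule. The role names, dictionary keys, and function name are assumptions for illustration.

```python
def initial_role_list(roles: dict[str, dict[str, bool]]) -> dict[str, str]:
    """Hypothetical helper: map each custom role to its starting state in the list."""
    return {
        # The role's earlier "unified" value is ignored: every eligible role starts selected.
        name: "selected" if caps["chat"] and caps["code_execution"] else "grayed out"
        for name, caps in roles.items()
    }


# Hypothetical roles; "unified" is the role's earlier Chat and Cowork unified setting
example_roles = {
    "Pilot": {"chat": True, "code_execution": True, "unified": True},
    "Contractors": {"chat": True, "code_execution": True, "unified": False},
    "Chat only": {"chat": True, "code_execution": False, "unified": False},
}
print(initial_role_list(example_roles))
# {'Pilot': 'selected', 'Contractors': 'selected', 'Chat only': 'grayed out'}
```

In this example, Contractors starts selected even though the setting was off for that role, so you would need to clear it before you confirm.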
Scheduled tasks and session history keep working after the change, so you don't need to update or recreate anything. Scheduled tasks in the cloud may wait for approval, or finish without using tools that are set to Needs approval. Turning off Cowork for a role or your organization is a separate change that affects tasks on members' computers. See Before you begin above.
If you haven't changed this setting
On November 16, 2026, Chat and Cowork unified turns on by default if no admin has turned it on or off for your organization. Owners and Primary Owners can turn it off at any time in Organization settings > Capabilities. If the setting was already turned on or off, that choice stays.
If Chat or Cloud code execution and file creation is off, nothing turns on. After November 16, the new experience turns on as soon as both are on.
Custom roles on December 8, 2026: If the setting is still on by default for your organization, the new unified Claude experience turns on for custom roles that have both Chat and code execution selected, even if an admin turned it off for those roles. After that date, admins can turn it off again by role. If an admin has turned it on or off for your organization, this change doesn't apply.
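The two default-on dates work differently: November 16 changes the organization default, and December 8 makes a one-time change to eligible custom roles. This is a minimal sketch of those rules as described above. The class, field, and function names are hypothetical, and None stands for "no admin has changed the setting."

```python
from dataclasses import dataclass
from datetime import date
from typing import Optional

ORG_DEFAULT_ON = date(2026, 11, 16)


@dataclass
class CustomRole:
    """Hypothetical record of a custom role's capabilities."""
    chat: bool
    code_execution: bool
    unified: bool


def org_setting_on(today: date, admin_choice: Optional[bool],
                   chat: bool, code_execution: bool) -> bool:
    """Return whether Chat and Cowork unified is on for the organization."""
    if admin_choice is not None:
        return admin_choice  # An explicit on or off choice stays
    # The default applies from November 16, and only when both prerequisites are on.
    return today >= ORG_DEFAULT_ON and chat and code_execution


def apply_december_8_change(admin_choice: Optional[bool], org_on: bool,
                            roles: list[CustomRole]) -> None:
    """One-time change: turn the setting on for every eligible custom role."""
    if admin_choice is not None or not org_on:
        return  # Applies only when the organization is still on by default
    for role in roles:
        if role.chat and role.code_execution:
            role.unified = True  # Overrides an earlier per-role "off"


role = CustomRole(chat=True, code_execution=True, unified=False)
apply_december_8_change(admin_choice=None, org_on=True, roles=[role])
print(role.unified)  # True
```

The December 8 change is modeled as a single update rather than a date check because admins can turn the setting off again by role afterward.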
For specific members, using roles
The organization setting above must also be on. Once it is, everyone with the User, Admin, Owner, or Primary Owner role has access. Before you turn it on, move anyone who shouldn't have access to a custom role with Chat and Cowork unified turned off. New roles start with All capabilities, which includes Chat and Cowork unified.
When you turn on the organization setting, clear that custom role in the list that opens, because every eligible role starts selected. If the setting is instead still on by default for your organization, the experience turns on for eligible roles on December 8, 2026, even if you turned it off for them.
If your organization uses custom roles, you can grant the new unified Claude experience to specific roles:
In Organization settings > Roles, open the role you want to update and go to Capabilities.
Turn on Chat and Cowork unified for that role.
Assign the role to the members who should have access. You can sync role membership through SCIM to add members in waves.
Access is checked on every request. If you remove a member's role or turn the setting off, they lose access to the new unified Claude experience.
To learn how to create a role, see Set up role-based permissions on Enterprise plans.
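The access rules in this section combine the organization setting with the member's roles. This minimal sketch shows one way to express the check. The function and parameter names are hypothetical, and it assumes that one granting role is enough when a member has several.

```python
BUILT_IN_ROLES = {"User", "Admin", "Owner", "Primary Owner"}


def has_unified_access(org_setting_on: bool, member_roles: list[str],
                       custom_role_grants: dict[str, bool]) -> bool:
    """Hypothetical check of whether a member can use the unified experience."""
    if not org_setting_on:
        return False  # A role grant has no effect while the organization setting is off
    # Assumption: any one built-in role or granting custom role is enough.
    return any(
        role in BUILT_IN_ROLES or custom_role_grants.get(role, False)
        for role in member_roles
    )


grants = {"Pilot": True, "Contractors": False}  # Hypothetical custom roles
print(has_unified_access(True, ["Pilot"], grants))        # True
print(has_unified_access(True, ["Contractors"], grants))  # False
print(has_unified_access(False, ["Admin"], grants))       # False
```

Because access is checked on every request, a change to the setting or to a member's roles changes the result of the next check.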
Recommended rollout
Share this article with your IT, security, and procurement teams.
Complete your security review. Most teams review two components they already know: Claude chat and Cowork in the cloud. If a review of Cowork in the cloud is already underway, it carries over.
Start in your sandbox organization, if you have one, or with a pilot group through a role. If you pilot through a role, clear every other role you can in the list when you turn on the organization setting. Built-in roles and roles on "All capabilities" or "All generally available" can't be cleared, so members with those roles also get access unless you move them to another role first.
Review your network egress, connector, sharing, and Computer access settings before you turn the experience on.
Monitor usage and gather feedback for two to four weeks, then expand in waves.
Admin settings that apply to the new unified Claude experience
Setting | Where | How it applies to the new unified Claude experience |
Chat and Cowork unified | Organization settings > Capabilities | Turns the new unified Claude experience on for the organization. Changes are recorded in the activity feed. |
Chat and Cowork unified (per role) | Organization settings > Roles > Capabilities | Grants the new unified Claude experience to members of a role. |
Allow network egress | Organization settings > Capabilities > Code execution | Controls which internet destinations code in the sandbox can reach: off, package managers only, a custom list of domains, or all domains. Off by default for Enterprise. |
Connector policies (Blocked, Needs approval, per-role restrictions) | Organization settings | Enforced by Anthropic outside the sandbox, on every connector call. |
Always allow for connector tools | Organization settings | When off, members can't give a connector tool a standing approval, and Claude asks each time. This setting doesn't cover scheduled tasks, or tasks on a member's computer in Automatically approve mode. To limit a tool in scheduled tasks in the cloud, set it to Needs approval or Blocked. |
Allow "Skip all approvals" mode | Organization settings | When off, members can't let Claude act without asking for approval, including when it uses tools, edits files, or browses websites. In the new unified Claude experience, this applies to scheduled tasks and the built-in browser. |
Allow "Automatically approve" mode | Organization settings | When off, members can't let Claude approve actions on its own. The member must approve each action, including using tools, editing files, and browsing websites. |
Share chats and Share cloud sessions | Organization settings | A conversation that has used its sandbox can be shared only when both settings are on. The more restrictive setting applies. |
Computer access | Organization settings | When off, web, mobile, and scheduled tasks can't use a member's linked computer. |
Computer use (beta) | Organization settings > Capabilities | Lets Claude use a member's computer through Claude Desktop. Off by default, and rolling out to organizations gradually. Learn more in Set up computer use for Team and Enterprise plans. |
Computer use (per role) | Organization settings > Roles > Capabilities | Grants computer use to members of a role. Members also need Chat and Cowork unified, from this role or another. |
Require Trusted Devices | Organization settings | Requires members to verify each new device before it can connect remotely to Claude on their computer. |
Scheduled tasks | Organization settings | When off, scheduled tasks that run remotely are disabled for your organization, and members can't create new scheduled tasks in the cloud. |
Custom data retention | Organization settings | Governs conversations, projects, and artifacts. See Data retention and deletion below. |
Compliance API | Organization settings | Covers conversations in the new unified Claude experience with your existing access keys. For setup and endpoint reference, see Access the Compliance API and the Compliance API documentation. |
Analytics API | Organization settings | Covers analytics for the new unified Claude experience with your existing access keys. See the Analytics API documentation. |
Admin API | Organization settings | Works with your existing access keys. The new unified Claude experience appears as the |
OpenTelemetry (OTEL) | Organization settings | If you've set up OpenTelemetry export, a conversation's cloud session sends the same events as other cloud sessions (metadata only, by default). Anthropic recommends using the Compliance API. |
Device policy for the Claude desktop app | Your device management (MDM) tool | On managed computers, limits which folders can be connected, disables user-added local MCP servers and extensions, can require sign-in to your organization, and can turn off computer use. On the Enterprise plan, Owners can also use Organization settings, without MDM, to control auto-updates, workspace folders, local MCP servers, and desktop extensions, and to block other accounts. See Enterprise configuration for Claude Desktop. |
Endpoint detection and response (EDR) sensor | Your device management (MDM) tool | Runs your EDR sensor inside the VM on a user's computer (beta). It doesn't cover the cloud sandbox, because Anthropic manages that virtual machine. See Run your EDR sensor in Claude Cowork. |
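The Share chats and Share cloud sessions row in the table above applies to a conversation that has used its sandbox. This minimal sketch shows the rule. The function name is hypothetical.

```python
def can_share(share_chats: bool, share_cloud_sessions: bool) -> bool:
    """Hypothetical check of whether a conversation that has used its sandbox can be shared."""
    # Both settings must be on, so the more restrictive one applies.
    return share_chats and share_cloud_sessions


print(can_share(share_chats=True, share_cloud_sessions=False))  # False
```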
Identity settings carry over unchanged. Members sign in to Claude as members of your organization, and your SSO (SAML/OIDC), SCIM provisioning, and tenant restrictions apply. The new unified Claude experience adds no separate sign-in.
For recommended security settings and architecture, see Unified Claude and Cowork security best practices.
Data retention and deletion
Conversations. Conversations are kept until the member deletes them or, if your organization has set a custom data retention period (minimum 30 days), until that period ends. See custom data retention. Conversations in a project are deleted with the project, either when a member deletes it or when the project and all its conversations have been inactive for the project's retention period. The period is measured from the most recent activity in the conversation or in any cloud session Claude started from it.
Cloud sessions started from a conversation. When a conversation is deleted, whether by a member, by deleting its project, or under your retention period, the cloud sessions Claude started in it are deleted too, including their transcripts. Deletion finishes in the background after the conversation is removed.
Memory. Account memory is covered by your custom data retention setting for chats. Project memory is deleted when the project is deleted, including under your project data retention period. After the move to the new experience, memory moves to a new memory system. The old memory may be deleted 14 days later, or sooner if it's past the data retention period.
Artifacts. Artifacts, including those Claude creates in conversations, follow your retention periods for private and shared artifacts (or your period for all data) rather than the conversation's retention period. These periods don't delete artifacts published with a public link. Some artifacts, such as Research reports and artifacts in some older conversations, are deleted with their conversation instead.
Files Claude gives you. Almost all files (like documents or spreadsheets) that Claude gives you in a conversation on or after October 8, 2026, are deleted with that conversation, including under your retention period, unless another conversation or project in your organization uses them. Older files may remain after their conversation is deleted.
Not deleted with a conversation. Custom data retention doesn’t cover:
Cowork cloud sessions a member starts directly, including in a project. These are kept until the member deletes them.
Scheduled tasks and their runs, including tasks created from a conversation. These keep running after that conversation is deleted. To stop them from running, turn off Scheduled tasks.
Cowork history stored on a member’s computer.
Memory of members who have left your organization.
Transcripts and memory kept by Claude Code (including Claude Code on the web), Claude Tag, and other products outside chat and Cowork.
Deletion happens after the period ends rather than at an exact moment, and deleted data is removed from our back-end systems. As with chat, we may retain content flagged by our trust and safety systems or as required by law. See How long do you store my organization’s data?
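Because a conversation's retention period is measured from its most recent activity, work in a cloud session can push the end of the period later. This minimal sketch computes when the period ends for a conversation outside a project. The function and parameter names and the sample dates are assumptions for illustration.

```python
from datetime import date, timedelta

MIN_RETENTION_DAYS = 30  # Minimum custom retention period


def retention_period_ends(conversation_activity: date,
                          session_activity: list[date],
                          retention_days: int) -> date:
    """Hypothetical helper: the date the retention period ends."""
    if retention_days < MIN_RETENTION_DAYS:
        raise ValueError("custom retention must be at least 30 days")
    # The clock starts at the latest activity in the conversation or any of its cloud sessions.
    latest = max([conversation_activity, *session_activity])
    return latest + timedelta(days=retention_days)


# Sample dates: last conversation activity November 1, last cloud session activity November 10
print(retention_period_ends(date(2026, 11, 1), [date(2026, 11, 10)], 30))  # 2026-12-10
```

The result marks the end of the period, not the exact moment of deletion.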
Manage access and spend
Pricing stays usage-based, and the spend controls you have today apply.
Spend limits can be set at the organization, group, and member level.
Usage analytics break out chat, Cowork, and the new unified Claude experience.
Models: The model allowlist you set applies to both chat and agentic work in the new unified Claude experience.
Usage and analytics
The new unified Claude experience gets its own line in your reports. When a member has access to the new unified Claude experience, their chat and Cowork usage is reported under Chat and Cowork unified, not under Chat or Cowork. Think of it as a new folder for the same work: only where the usage is filed changes, so moving usage to this line doesn't change how it's counted or billed.
How usage is counted
Counting follows each member. Usage counts toward the new unified Claude experience if the member has access to it when the usage happens. If you turn it on for some roles first, your reports can show Chat, Cowork, and Chat and Cowork unified on the same day.
It covers chat and Cowork. A member's chats, their cloud sessions, and their use of the Cowork desktop app count toward the new unified Claude experience.
Other products keep their own line. For example, Claude Code and Claude in Chrome usage is still reported under those products.
Past usage stays where it is. Data for the new unified Claude experience starts the day a member first gets access. Usage from before then stays under Chat or Cowork. If you turn the new unified Claude experience off, past unified usage keeps its Chat and Cowork unified label, and new usage goes back to Chat and Cowork.
Include it when you add things up. When you add up spend, tokens, or messages for Chat and Cowork, include Chat and Cowork unified too. Otherwise your Chat and Cowork numbers will seem to drop as members move over. For the number of people, use the overall active users count rather than adding products together, since one person can be active in more than one.
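The counting rules above affect any report you build yourself. This minimal sketch shows how usage is filed, how to total it, and why active users can't be added across products. The values chat, cowork, chat_cowork_unified, and claude_code are Cost and Usage API product values. The function names and all numbers and member IDs are made up for illustration.

```python
UNIFIED = "chat_cowork_unified"
CHAT_AND_COWORK = {"chat", "cowork", UNIFIED}


def reported_product(product: str, had_access: bool) -> str:
    """Hypothetical helper: the line a unit of usage is filed under."""
    # Only chat and Cowork usage moves, based on access when the usage happened.
    if had_access and product in {"chat", "cowork"}:
        return UNIFIED
    return product


def chat_and_cowork_total(rows: list[tuple[str, int]]) -> int:
    """Sum an additive metric (spend, tokens, messages) across all three lines."""
    return sum(amount for product, amount in rows if product in CHAT_AND_COWORK)


# Made-up message counts; "claude_code" is the value for another product
usage = [("chat", 120), ("cowork", 80), (UNIFIED, 300), ("claude_code", 50)]
print(chat_and_cowork_total(usage))  # 500

# Made-up member IDs: "b" is active in two products
active = {"chat": {"a", "b"}, UNIFIED: {"b", "c"}}
print(sum(len(ids) for ids in active.values()))  # 4, counts "b" twice
print(len(set().union(*active.values())))        # 3, distinct people
```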
In the analytics dashboard
A page of its own. Admins who can view analytics will find a Chat and Cowork unified page under Apps. It shows daily active users.
Across the dashboard. You can pick "Chat and Cowork unified" in the Active users, Active members, Total spend, and Spend by model charts. The See all members table on the Overview page has a "Messages in Chat and Cowork unified" column. The Top connectors and Top skills cards don't include it yet.
Who sees it. The page appears for every organization that can turn on the new unified Claude experience, whether or not it is on yet.
Give it a day or two. New activity can take up to two days to show up.
In the APIs
Your keys already work. If you already use these APIs, your existing access keys work. If your scripts check responses against a fixed list of fields or products, add the new ones.
Cost and Usage API. Tokens and spend for the new unified Claude experience are reported under the product value chat_cowork_unified. You can filter to it with products[]. The chat and cowork values still work, and cover usage from members who didn't have the new unified Claude experience at the time.
Analytics API. Member, skill, and connector rows have a chat_cowork_unified_metrics object with two parts: chat, for chat activity, and sessions, for cloud sessions and the Cowork desktop app. Daily summaries add daily, weekly, and monthly active user counts for the new unified Claude experience, such as chat_cowork_unified_daily_active_user_count.
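If you maintain reporting scripts, the changes above include one new product value and one new object. This minimal sketch builds a products[] filter and reads the new object without failing on rows that lack it. The helper names are hypothetical, so check the API documentation for the exact request format and response fields.

```python
from urllib.parse import urlencode


def products_query(product: str) -> str:
    """Build a query string that filters to one product with products[]."""
    return urlencode([("products[]", product)])


def unified_parts(row: dict) -> tuple[dict, dict]:
    """Return the chat and sessions parts, or empty dicts if they are missing."""
    metrics = row.get("chat_cowork_unified_metrics") or {}
    return metrics.get("chat") or {}, metrics.get("sessions") or {}


print(products_query("chat_cowork_unified"))
# products%5B%5D=chat_cowork_unified

# Sample member row with a made-up message count
sample_row = {"chat_cowork_unified_metrics": {"chat": {"message_count": 12}, "sessions": {}}}
chat_part, sessions_part = unified_parts(sample_row)
print(chat_part)  # {'message_count': 12}
```

Together, the values chat, cowork, and chat_cowork_unified cover chat and Cowork usage from members with and without the new unified Claude experience.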
What members see
Members with usage-based seats see their own usage of the new unified Claude experience on their usage page, listed as Chat and Cowork unified.
Unified smart report and analytics chat
To learn how to create a smart report, see Get started with smart reports. When you choose products for the report, select "Chat and Cowork unified" to run it against the new unified Claude experience.
Efficient mode for the new unified Claude experience
When Efficient mode is on, members can use only Sonnet and Haiku models in the new unified Claude experience, and new sessions start on Claude Sonnet 5.5 at low effort. Other products aren't affected. As lower-cost models become available, Anthropic may update the default model and effort level to keep the best balance of performance and cost.
How to turn it on: Owners can turn it on for the whole organization on the Models page, or for specific custom roles on each role's Models tab.
Current limitations
ZDR, HIPAA, and CMEK. The new unified Claude experience isn't available to organizations with zero data retention, the HIPAA-ready configuration, or customer-managed encryption keys. These organizations keep using chat and Cowork as they do today, and admins can't turn on Chat and Cowork unified. HIPAA support is expected after general availability; CMEK support is planned for a later release. If your organization turns on CMEK after turning on the new experience, it becomes unavailable.
