# Get started with Claude Data

Claude Data turns questions about your company’s data into dashboards, data stories, narrated short videos, and letters. Connect a data warehouse or another app, ask a question in plain language, and Claude writes the queries and builds the result.

This guide covers connecting your data, creating and refining your work, and sharing it. Claude Data was previously called Claude Dashboards, and dashboards you’ve already made keep working.

Claude Data is available on Pro, Max, Ultra, Team, and Enterprise plans. Certified queries and live sharing are in beta. On Team plans, Claude Data and both beta features are on by default. On Enterprise plans, Claude Data turns on by default on November 20, 2026, unless an owner has already saved a setting, and both beta features are off by default.

## How Claude Data works

Claude writes a query for the data each chart needs and runs it against your data source. Each chart shows its query, so you can see exactly what it’s counting, along with when its data was last refreshed.
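
The sketch below is one way to picture a chart that keeps its query, results, and refresh time together. It isn’t Claude Data’s implementation: the `Chart` class, `build_chart` function, `revenue` table, and sample rows are hypothetical, and an in-memory SQLite database stands in for a data warehouse.

```python
import sqlite3
from dataclasses import dataclass
from datetime import datetime, timezone


@dataclass
class Chart:
    """Hypothetical record of what a chart keeps alongside its results."""
    title: str
    query: str              # visible so readers can see what is counted
    rows: list
    refreshed_at: datetime  # when the query last ran


def build_chart(conn, title, query):
    """Run the query and record the results with the current UTC time."""
    rows = conn.execute(query).fetchall()
    return Chart(title, query, rows, datetime.now(timezone.utc))


# Assumption: SQLite and made-up rows stand in for a real data source.
conn = sqlite3.connect(":memory:")
conn.execute("CREATE TABLE revenue (region TEXT, amount INTEGER)")
conn.executemany(
    "INSERT INTO revenue VALUES (?, ?)",
    [("East", 100), ("West", 250), ("East", 50)],
)

chart = build_chart(
    conn,
    "Revenue by region",
    "SELECT region, SUM(amount) FROM revenue GROUP BY region ORDER BY region",
)
print(chart.rows)  # [('East', 150), ('West', 250)]
```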

Dashboards are one format you can make. You can also ask for:

- **Scrollyteller:** Scrolling stories built from your numbers

- **Visual short:** Short videos that walk through your numbers

- **Visual analysis:** Written summaries of your numbers

Dashboards are made for quick, exploratory questions, like how this week’s signups compare with last month’s. When a question needs deeper analysis, send the dashboard to another tool and continue there.

Everything you create is saved in the **Artifacts** tab. Learn more about **[artifacts and how to use them](https://support.claude.com/en/articles/17153992)**.

## Connect your data

Before you create anything, connect the data you want to ask about:

- **A data warehouse:** Connect your company’s data platform, such as Amazon Redshift, BigQuery, ClickHouse, Databricks, or Snowflake.

- **Other apps you’ve connected to Claude:** For example, ask for a dashboard of your Salesforce opportunities.

Learn more about **[connecting your apps to Claude](https://support.claude.com/en/articles/11176164)**.

## Create with Claude Data

### From a chat

Ask Claude in any chat. For example:

- "Build a dashboard of this quarter’s revenue by region."

- "Show weekly signups for the last six months, split by plan."

- "Turn this quarter’s revenue numbers into a data story."

### From the Artifacts tab

1. Go to the "Artifacts" tab.

2. Select "Data."

3. Describe what you want to make.

### Tips for better results

Say what you want to know, not just what to chart. "How do this month’s signups by channel compare with last month’s?" gets you further than "a signups chart." If the data lives in a specific table or app, name it.
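
A specific question names a measure, a breakdown, and a comparison, and each one maps to part of a query. This sketch shows one query the signups question could translate to. The `signups` table, its columns, the months, and the rows are all made up, and the query Claude writes will depend on your data source.

```python
import sqlite3

# Assumption: a hypothetical signups table with one row per signup.
conn = sqlite3.connect(":memory:")
conn.execute("CREATE TABLE signups (channel TEXT, signed_up_on TEXT)")
conn.executemany(
    "INSERT INTO signups VALUES (?, ?)",
    [
        ("search", "2025-05-03"), ("search", "2025-06-10"),
        ("search", "2025-06-21"), ("email", "2025-05-15"),
        ("email", "2025-05-20"), ("email", "2025-06-02"),
    ],
)

# Measure: signup count. Breakdown: channel. Comparison: two months.
QUERY = """
SELECT channel,
       SUM(CASE WHEN strftime('%Y-%m', signed_up_on) = :this_month
                THEN 1 ELSE 0 END) AS this_month,
       SUM(CASE WHEN strftime('%Y-%m', signed_up_on) = :last_month
                THEN 1 ELSE 0 END) AS last_month
FROM signups
GROUP BY channel
ORDER BY channel
"""

months = {"this_month": "2025-06", "last_month": "2025-05"}
rows = conn.execute(QUERY, months).fetchall()
print(rows)  # [('email', 1, 2), ('search', 2, 1)]
```

"A signups chart" leaves the breakdown and the time range open.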

### Refine your work

- **Ask Claude:** Ask for changes in the chat, like "Add a filter for region" or "Change this to a weekly view."

- **Edit directly:** Click a title, caption, or chart to change it yourself, without asking Claude.

- **Check the query:** Open a chart’s query to see how Claude got the number. If it isn’t counting what you meant, tell Claude what to change.
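
Checking the query matters because two reasonable queries can give different answers to the same loose question. As a rough illustration, assume a hypothetical `logins` table with made-up rows, where one person can appear more than once:

```python
import sqlite3

# Assumption: hypothetical table in which user 1 logged in twice.
conn = sqlite3.connect(":memory:")
conn.execute("CREATE TABLE logins (user_id INTEGER)")
conn.executemany("INSERT INTO logins VALUES (?)", [(1,), (1,), (2,), (3,)])

# Counts every row, so repeat logins are included.
total_logins = conn.execute("SELECT COUNT(*) FROM logins").fetchone()[0]

# Counts each person once, however often they logged in.
unique_users = conn.execute(
    "SELECT COUNT(DISTINCT user_id) FROM logins"
).fetchone()[0]

print(total_logins, unique_users)  # 4 3
```

If a chart shows the first number and you meant the second, ask Claude to count unique users instead.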

### Restore an earlier version

Version history shows earlier versions. Edits you make directly appear there too.

1. Open the dashboard, then go to its version history.

2. Select a version to preview it. The preview is read-only and doesn’t change the dashboard.

3. Click "Restore."

The dashboard returns to that version for everyone who opens it, and the restore appears as its own entry in version history. People with view-only access can’t edit a dashboard or restore a version.
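
These rules can be sketched as a list of versions: previewing changes nothing, and restoring adds its own entry. The following is a minimal model of that behavior, not how Claude Data stores versions. The `Dashboard` class, its methods, and the `can_edit` flag are hypothetical.

```python
class Dashboard:
    """Hypothetical dashboard with a version history."""

    def __init__(self, content):
        self.history = [("create", content)]

    @property
    def current(self):
        # Everyone who opens the dashboard sees the latest entry.
        return self.history[-1][1]

    def preview(self, index):
        # Read-only: returns an earlier version without changing history.
        return self.history[index][1]

    def edit(self, content, can_edit):
        self._append("edit", content, can_edit)

    def restore(self, index, can_edit):
        # A restore is recorded as its own entry.
        self._append("restore", self.preview(index), can_edit)

    def _append(self, action, content, can_edit):
        # Assumption: can_edit is False for people with view-only access.
        if not can_edit:
            raise PermissionError("view-only access")
        self.history.append((action, content))


dashboard = Dashboard("Monthly view")
dashboard.edit("Weekly view", can_edit=True)
dashboard.restore(0, can_edit=True)
print(dashboard.current)  # Monthly view
print(dashboard.history[-1][0])  # restore
```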

### How data refreshes

Claude refreshes a dashboard’s data when someone opens it and the data is due for a refresh. Data doesn’t refresh on a fixed schedule. Instead, **Refresh data** re-runs the queries based on the specified interval and how people access the dashboard.

## Use certified queries (beta)

Certified queries are the official queries your data team has approved. Claude can reuse them when it builds new dashboards. Charts built on certified queries carry a badge. To check a number, click it or open the data sidebar.

Your data team can certify queries directly in Claude or use the definitions it already has in dbt, Looker, or Cube (via existing MCP connectors). Anyone with write access to a Data artifact can certify queries.

**To certify a query:**

1. Open a chart’s query and edit it.

2. Turn on "Certify query."

3. Add any instructions for Claude in "Additional context."

4. Click "Test."

5. Click "Publish."

The query shows as certified after a check finishes.

**Note:** If you have permission to certify, publishing your changes updates the certified query. If you don’t, you can still save your changes, but your version won’t have the certified badge. To remove a certification yourself, turn off "Certify query" and click "Save." Dashboards that use that query lose their certified badge.
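
The badge rules in the note can be sketched as charts that point to a shared query. This is an illustrative model only: the `Query` and `Chart` classes, `save_changes`, `can_certify`, and the SQL are hypothetical, and it skips the check that runs after publishing.

```python
from dataclasses import dataclass


@dataclass
class Query:
    sql: str
    certified: bool = False


@dataclass
class Chart:
    query: Query

    @property
    def has_badge(self):
        # The badge follows the state of the query the chart uses.
        return self.query.certified


def save_changes(query, new_sql, can_certify):
    """Return the query the editor ends up with after saving."""
    if can_certify:
        query.sql = new_sql  # updates the shared certified query
        return query
    # Without permission to certify, your version has no certified badge.
    return Query(new_sql)


official = Query("SELECT COUNT(*) FROM signups", certified=True)
team_chart = Chart(official)
my_chart = Chart(
    save_changes(official, "SELECT COUNT(*) FROM trials", can_certify=False)
)
before = (team_chart.has_badge, my_chart.has_badge)

official.certified = False  # turning off "Certify query"
print(before, team_chart.has_badge)  # (True, False) False
```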

## Share and send your work

Everything you make in Claude Data starts private to you. To share something, open it and click "Share." You can also share your work outside your organization. Learn more about **[sharing artifacts](https://support.claude.com/en/articles/9547008)**.

## Share live results with your organization (beta)

Without live sharing, a shared dashboard loads its data through each person’s own connections. With live sharing, people in your organization can see results from your connections, including saved results. Live sharing is limited to the exact queries the dashboard needs, and those queries can’t change without an editor’s approval.

To turn on live sharing, open the artifact’s **Sources** menu and select "Your access" next to each MCP connector.

**Important:** Live sharing runs on your access to the data source. Anyone you share the dashboard with sees those results, even if they don’t have access to that source. Check what a dashboard shows before you share it this way.
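
To see why that check matters, here is a minimal sketch of whose connection runs a query in each mode. The `load_results` function, the dashboard fields, the names, and the `deals` table are hypothetical, a set stands in for the editor-approved queries, and saved results aren’t modeled.

```python
import sqlite3


def load_results(sql, viewer, dashboard, connections):
    """Pick whose connection runs the query, then run it."""
    if dashboard["live_sharing"]:
        # Limited to the exact queries the dashboard needs.
        if sql not in dashboard["approved_queries"]:
            raise PermissionError("query needs an editor's approval")
        runs_as = dashboard["shared_by"]  # the sharer's access
    else:
        runs_as = viewer  # each person's own access
    if runs_as not in connections:
        raise PermissionError(f"{runs_as} has no connection to this source")
    return connections[runs_as].execute(sql).fetchall()


# Only "alex" has a connection to this made-up source.
source = sqlite3.connect(":memory:")
source.execute("CREATE TABLE deals (amount INTEGER)")
source.executemany("INSERT INTO deals VALUES (?)", [(40,), (60,)])
connections = {"alex": source}

TOTAL = "SELECT SUM(amount) FROM deals"
dashboard = {
    "live_sharing": True,
    "shared_by": "alex",
    "approved_queries": {TOTAL},
}

# "sam" has no connection but still sees the result through alex's access.
rows = load_results(TOTAL, "sam", dashboard, connections)
print(rows)  # [(100,)]
```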

## Usage

Claude Data counts toward your plan’s usage limits, like the rest of your work with Claude. Learn more about **[how usage and length limits work](https://support.claude.com/en/articles/11647753)**.

## Turn on Claude Data for your organization

This section is for Owners and Primary Owners on Team and Enterprise plans.

Owners manage Claude Data in **[Organization settings > Artifacts](https://claude.ai/admin-settings/artifacts)**, under **Templates**. Certified queries and live sharing have their own settings under **Data**. On Enterprise plans, owners can limit Claude Data to specific groups with custom roles. Learn more in the **[Artifacts admin guide for Team and Enterprise plans](https://support.claude.com/en/articles/16994751)**.