# Get started with Claude Motion

Claude Motion turns your content into short animations, like an explainer for an all-hands, an animated chart for a board deck, or a product walkthrough for customer onboarding. This guide covers creating an animation, editing it, and exporting or sharing it.

Claude Motion is available in beta on Team and Enterprise plans. It's on by default on Team plans. On Enterprise plans, it's off by default until an owner turns it on in **[Organization settings > Artifacts](https://claude.ai/admin-settings/artifacts)**.

## How Claude Motion works

An animation is an artifact made from the Motion template. Claude turns your prompt into code that animates text, charts, shapes, and images, and the result plays like a short video.

Claude Motion doesn't use a video generation model, so it doesn't create realistic footage or people. Because each animation is code, you can change one detail, like a word, a number, or the timing, and the rest stays as it was.
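
To see why a code-based animation can be edited one detail at a time, here is a minimal sketch. It assumes an animation is a list of scenes, each counting up to a number. The `Scene` class, the `frame_at` function, and the sample values are hypothetical and don't reflect the code Claude Motion generates.

```python
from dataclasses import dataclass, replace


# Hypothetical scene model, for illustration only.
@dataclass(frozen=True)
class Scene:
    caption: str
    value: float     # percentage the on-screen counter climbs to
    duration: float  # length of the scene, in seconds


def frame_at(scenes: list, t: float) -> str:
    """Return the text on screen t seconds into the animation."""
    for scene in scenes:
        if t < scene.duration:
            # Scale the counter by how far the scene has played.
            progress = t / scene.duration
            return f"{scene.caption}: {scene.value * progress:.0f}%"
        t -= scene.duration  # move on to the next scene's local time
    # Past the end, hold the final value of the last scene.
    last = scenes[-1]
    return f"{last.caption}: {last.value:.0f}%"


# Made-up sample values.
original = [Scene("Q2 growth", 12, 4.0), Scene("Q3 growth", 16, 4.0)]

# Change only the Q3 number; every other field is carried over.
edited = [original[0], replace(original[1], value=18)]

print(frame_at(original, 2.0))  # Q2 growth: 6%
print(frame_at(edited, 2.0))    # Q2 growth: 6%
print(frame_at(original, 8.0))  # Q3 growth: 16%
print(frame_at(edited, 8.0))    # Q3 growth: 18%
```

In this sketch, each frame is computed from the scene values, so editing the Q3 number changes the second scene and leaves the first scene and the timing untouched.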

Every animation you create is saved in the **Artifacts** tab. Learn more about **[artifacts and how to use them](https://support.claude.com/en/articles/17153992)**.

## Create an animation

### From a chat

Ask Claude for an animation in any chat. For example:

- "Turn this quarterly report into a 30-second explainer for our all-hands."

- "Animate how our pricing plans compare, for the sales kickoff."

- "Make a short walkthrough of the setup steps for new customers."

You can also select "Output" in the message box and choose "Motion."

### From the Artifacts tab

1. Go to the **Artifacts** tab.

2. Select a Motion template.

3. Describe the animation you want.

### Tips for better results

Tell Claude who will watch the animation, where it will play, and roughly how long it should be. Attach the report, data, or images you want Claude to use so the animation is built from your own content.

## Edit your animation

- **Ask Claude:** Ask for changes in the chat, like "Slow down the second scene" or "Change the Q3 number to 18%."

- **Edit directly:** Adjust the animation yourself in the editor.

## Export and share

To download an animation, click "Export" and choose "MP4." Animations are private to you by default. To share one, open it and click "Share." Learn more about **[sharing artifacts](https://support.claude.com/en/articles/9547008)**.

## Usage

Claude Motion counts toward your plan's usage limits, like the rest of your work with Claude. Longer or more complex animations use more of your limit than a typical message. Learn more about **[how usage and length limits work](https://support.claude.com/en/articles/11647753)**.

## Turn on Claude Motion for your organization

This section is for Owners and Primary Owners on Team and Enterprise plans.

Owners can turn Claude Motion on or off in **[Organization settings > Artifacts](https://claude.ai/admin-settings/artifacts)**. It's on by default on Team plans and off by default on Enterprise plans. On Enterprise plans, owners can also use custom roles to limit it to specific groups. Learn more in the **[Artifacts admin guide for Team and Enterprise plans](https://support.claude.com/en/articles/16994751)**.
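
The following minimal sketch shows how the plan default and an owner's setting combine. The `can_use_motion` function and its parameters are hypothetical and aren't part of any Claude API. It leaves out the group limits that owners can set with custom roles on Enterprise plans.

```python
from typing import Optional

# Plan defaults: on for Team, off for Enterprise.
DEFAULT_ON = {"team": True, "enterprise": False}


# Hypothetical helper, for illustration only.
def can_use_motion(
    plan: str,
    owner_setting: Optional[bool] = None,
) -> bool:
    if plan not in DEFAULT_ON:
        return False  # the beta covers Team and Enterprise plans only
    # An owner's explicit choice overrides the plan default.
    return DEFAULT_ON[plan] if owner_setting is None else owner_setting


print(can_use_motion("team"))              # True
print(can_use_motion("enterprise"))        # False
print(can_use_motion("enterprise", True))  # True
print(can_use_motion("team", False))       # False
```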