# Use artifacts with a keyboard or screen reader

This article shows you how to move in and out of an artifact, comment on it, and use the keys that Claude Docs, Claude Slides, and Claude Design share, whether you use a keyboard alone or a screen reader. Each template's own article covers the keys for its editor.

Claude Docs, Claude Slides, and Claude Design are available on Free, Pro, Max, Ultra, Team, and Enterprise plans. On Enterprise plans, they turn on by default on October 15, 2026, and owners can turn them on before then in **[Organization settings > Artifacts](https://claude.ai/admin-settings/artifacts)**. Design systems are available in beta on Pro, Max, Ultra, Team, and Enterprise plans. To edit an artifact, use Claude on the web or Claude Desktop.

Commonly used shortcuts:

- Tab moves you into an artifact, and Escape moves you back out to the artifact panel.

- In a deck or a design, Return goes into a slide, an artboard, a group, or a text box, and Escape comes back out.

- F6, or Cmd+F6 (Ctrl+F6 on Windows), moves between the areas of the Slides and Design editors. In a doc, it moves from selected text to the formatting toolbar.

---

## How this article shows keys

Shortcuts are written for Mac first, with the Windows keys in parentheses, like this: Cmd+Option+M (Ctrl+Alt+M on Windows). Where only one key is shown, it's the same on both. Return is the key labeled Enter on Windows keyboards.
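
If it helps to see that convention as a rule, here's a minimal sketch that rewrites a Mac shortcut with Windows key names. It assumes the three substitutions this article uses (Cmd to Ctrl, Option to Alt, Return to Enter) are the only ones needed. The names `MAC_TO_WINDOWS` and `to_windows` are hypothetical and aren't part of any Claude product.

```python
# Hypothetical lookup, built only from the key pairs shown in this article.
MAC_TO_WINDOWS = {"Cmd": "Ctrl", "Option": "Alt", "Return": "Enter"}


def to_windows(shortcut: str) -> str:
    """Hypothetical helper: rewrite a Mac shortcut with Windows key names."""
    # Keys that aren't in the lookup, such as Tab or F6, stay the same.
    return "+".join(MAC_TO_WINDOWS.get(key, key) for key in shortcut.split("+"))


print(to_windows("Cmd+Option+M"))  # Ctrl+Alt+M
print(to_windows("Cmd+Return"))    # Ctrl+Enter
print(to_windows("Shift+Tab"))     # Shift+Tab
```

Splitting on "+" is safe here because the article spells out the Plus key by name.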

Focus is where your next key press goes. Most browsers draw an outline around the button, field, or object that has focus.

Several shortcuts use the F6 key. Some browsers keep F6 for their own toolbars, so Claude Docs, Claude Slides, and Claude Design each also accept Cmd+F6 (Ctrl+F6 on Windows). If F6 alone does nothing, use that.

On a Mac laptop, hold Fn to get the keys the keyboard doesn't have. Fn+Left arrow is Home, Fn+Right arrow is End, Fn+Up arrow is Page Up, and Fn+Down arrow is Page Down. If the top row of keys is set to brightness and volume, hold Fn for function keys as well: Fn+F6, or Fn+Shift+F10.
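
These Fn rules can be sketched as a small function that shows what to press on a Mac laptop. It's an illustration only: `FN_SUBSTITUTES`, `on_mac_laptop`, and `top_row_is_media` are hypothetical names, and it assumes Fn is always written first, as in Fn+Shift+F10.

```python
import re

# Keys a Mac laptop lacks, mapped to the key you press while holding Fn.
FN_SUBSTITUTES = {
    "Home": "Left arrow",
    "End": "Right arrow",
    "Page Up": "Up arrow",
    "Page Down": "Down arrow",
}


def on_mac_laptop(shortcut: str, top_row_is_media: bool = True) -> str:
    """Hypothetical helper: return the keys to press on a Mac laptop."""
    needs_fn = False
    keys = []
    for key in shortcut.split("+"):
        if key in FN_SUBSTITUTES:
            needs_fn = True
            key = FN_SUBSTITUTES[key]
        elif top_row_is_media and re.fullmatch(r"F\d{1,2}", key):
            # The top row controls brightness and volume, so F keys need Fn.
            needs_fn = True
        keys.append(key)
    # Assumption: Fn is written once, at the start.
    return "+".join(["Fn"] + keys if needs_fn else keys)


print(on_mac_laptop("Home"))                        # Fn+Left arrow
print(on_mac_laptop("Shift+F10"))                   # Fn+Shift+F10
print(on_mac_laptop("F6", top_row_is_media=False))  # F6
```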

In Safari, Tab can skip buttons and links. If it does, press Option+Tab instead.

Plus is the key labeled = and +. In a table cell, "or" separates keys that do the same thing. When a row names two actions, a comma separates the keys for each action.

---

## Move in and out of the artifact panel

An artifact opens in a panel beside your conversation. The panel has a header with buttons, and the artifact sits below it. This section covers artifacts you open from a conversation. The steps are the same for every new artifact, whether or not it was made from a template.

### Open an artifact and move into it

1. Press Tab until you reach the artifact in the conversation.

2. Press Return. The artifact opens and focus moves to the artifact panel.

3. Press Tab to move through the buttons in the panel's header.

4. Keep pressing Tab to move into the artifact itself.

Press Shift+Tab to move back from the artifact to the header.

### Leave an artifact

Escape moves you outward one step at a time.

1. Press Escape to close any menu, pop-up, or dialog that's open.

2. Press Escape again to step out of what you're working in, such as a text box on a slide or a comment box.

3. Keep pressing Escape until focus reaches the artifact panel. With a screen reader, you hear "Artifact panel" and the artifact's title. The panel stays open.

4. Press Escape once more to close the panel. Focus goes back to where you opened the artifact, or to the message box.

The last step works only when focus is on the panel itself. When focus is on one of the header's buttons, Escape acts on that button instead.

**Note:** Legacy artifacts, the ones with controls at the top of the panel to view the code, copy the content, or download it, don't have the Escape route out of the artifact's content. An artifact opened on its own page, from the Artifacts tab, has no panel to close.
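
One way to picture the Escape route is as a stack of layers, where each press removes the innermost one. This is a minimal sketch of that idea for a non-legacy artifact in the panel, not how Claude implements it. The function `press_escape` and the layer names are hypothetical.

```python
from typing import List


def press_escape(focus_path: List[str]) -> List[str]:
    """Hypothetical model: layers run from outermost (first) to innermost (last)."""
    if len(focus_path) <= 1:
        # Already back in the conversation, so there's nothing left to close.
        return focus_path
    # Step outward by dropping the innermost layer.
    return focus_path[:-1]


path = ["conversation", "artifact panel", "slide", "text box", "menu"]
while len(path) > 1:
    path = press_escape(path)
    print(path[-1])
# Prints, one per line: text box, slide, artifact panel, conversation
```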

---

## The keys the editors share

In Claude Slides and Claude Design, the editor is divided into areas, such as a toolbar, the slide or the canvas, and the properties panel. Press F6 to move to the next area and Shift+F6 to move to the previous one. Cmd+F6 (Ctrl+F6 on Windows) works in place of F6, with or without Shift.

In Claude Docs, F6 or Cmd+F6 (Ctrl+F6 on Windows) moves from the text to the formatting toolbar when text is selected, or to the "More actions" button of the table or code block the cursor is in. Escape or Tab goes back to the text. In a doc, F6 doesn't work with Shift.

Inside an editor, F6 moves between the editor's areas. Tab and Escape move you between the conversation and the artifact panel, as described above.

In a deck or a design, things sit inside other things: the objects on a slide are inside the slide, layers are inside an artboard, and a group has its own objects inside it. The same few keys move you in and out:

- Tab reaches the slide, or an artboard's title, as a single stop.

- Return goes in: into a slide, an artboard, or a group, or into a text box to edit it.

- Tab and Shift+Tab move between the things at the same level. On a slide, Tab doesn't leave the slide.

- Escape finishes editing text, and then takes you back out to the slide, or out of the artboard.

- Shift+Return goes up one level at a time.

These keys are the same with a screen reader: press Return to go into a slide or an artboard, and to choose what to comment on. Return or Space presses a button.

---

## Comment on a deck or a design

Docs have their own comment shortcut. See **[Get started with Claude Docs](https://support.claude.com/en/articles/16923645-get-started-with-claude-docs#h_3762015b90)**.

1. Move to "Comment" in the panel's header. If you're inside the artifact, press Escape until focus reaches the artifact panel, and then press Tab until you reach it. The button is an icon. When the artifact has open comments, its label includes how many there are, such as "3 open comments."

2. Press Return. This turns on comment mode, where the next thing you choose gets a comment. Focus moves into the artifact, and the button's name changes to "Done commenting."

3. Press Tab to move to what you want to comment on. In a deck, that's the slide and then each object on it. In a design, it's each artboard.

4. Press Return. The "Add a comment" box opens with focus in it.

5. Type your comment.

6. Press Return to post it. Cmd+Return (Ctrl+Enter on Windows) posts it too. The posted comment opens with focus in its reply field.

7. Press Escape to close the box.

8. Press Escape again to leave comment mode. Focus returns to "Comment." To close the panel from there, press Tab until you reach "Close."

A "Send to Claude" checkbox before the send button sets whether the comment also goes to Claude as a request. With view-only access, you can't add comments.

**Note:** To save an edit to a comment you've already posted, press Cmd+Return (Ctrl+Enter on Windows). Return on its own doesn't save an edit.
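
The commenting steps above can be sketched as a small state machine, which makes it easier to see why leaving takes two presses of Escape. The state names, `TRANSITIONS`, and `run` are hypothetical labels for this sketch, and it covers only the keys listed.

```python
from typing import Iterable

# Hypothetical states. Each entry maps (where you are, key) to where you end up.
TRANSITIONS = {
    ("Comment button", "Return"): "comment mode",
    ("Comment button", "Space"): "comment mode",
    ("comment mode", "Tab"): "comment mode",
    ("comment mode", "Return"): "comment box",
    ("comment mode", "Escape"): "Comment button",
    ("comment box", "Return"): "reply field",
    ("comment box", "Cmd+Return"): "reply field",
    ("comment box", "Escape"): "comment mode",
    ("reply field", "Escape"): "comment mode",
    # Return alone doesn't save an edit.
    ("editing posted comment", "Return"): "editing posted comment",
    ("editing posted comment", "Cmd+Return"): "edit saved",
}


def run(keys: Iterable[str], state: str = "Comment button") -> str:
    """Hypothetical helper: apply key presses in order and return the final state."""
    for key in keys:
        state = TRANSITIONS[(state, key)]
    return state


print(run(["Return", "Tab", "Return", "Return"]))       # reply field
print(run(["Escape", "Escape"], state="reply field"))   # Comment button
print(run(["Return"], state="editing posted comment"))  # editing posted comment
```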

### Read and reply to comments on a deck or a design

Each comment has a marker on the artifact, named with the comment's author. The markers appear only while comment mode is on, so turn it on first. Press Tab until you reach a marker, and then press Return or Space to open the comment. Focus lands in its reply field. Return sends a reply, and Escape closes the comment and returns focus to the marker. Pressing Escape again leaves comment mode.

To see every comment in one list, open "More comment options," the button next to "Comment" in the header, and choose "Show all comments." Press Return on a row to move to that comment.

---

## Artifact panel shortcuts

These work for every artifact that opens in the current artifact panel, beside your conversation. Legacy artifacts, the ones with controls at the top of the panel to view the code, copy the content, or download it, don't have the Escape route out of their content. The comment mode rows are for decks and designs. In a doc, the header's comment button shows or hides the list of all comments instead, and you comment with the shortcut in **[Get started with Claude Docs](https://support.claude.com/en/articles/16923645-get-started-with-claude-docs#h_3762015b90)**.

| **Action**                                                            | **Mac**               | **Windows**          |
| --------------------------------------------------------------------- | --------------------- | -------------------- |
| Open the artifact from the conversation                               | Return                | Enter                |
| Move between the header's buttons and into the artifact               | Tab                   | Tab                  |
| Move back from the artifact to the header                             | Shift+Tab             | Shift+Tab            |
| Close an open menu or pop-up, then step outward to the artifact panel | Escape                | Escape               |
| Close the panel (with focus on the panel itself)                      | Escape                | Escape               |
| In a deck or design: turn comment mode on, with focus on "Comment"    | Return or Space       | Enter or Space       |
| In comment mode: move to the next thing you can comment on            | Tab                   | Tab                  |
| In comment mode: comment on it                                        | Return                | Enter                |
| Post a comment or a reply                                             | Return or Cmd+Return  | Enter or Ctrl+Enter  |
| Save an edit to a posted comment                                      | Cmd+Return            | Ctrl+Enter           |
| Close the comment box, then leave comment mode                        | Escape                | Escape               |
| Open a comment from its marker                                        | Return or Space       | Enter or Space       |

---

## Keys for each template

- Claude Docs: see **[Get started with Claude Docs](https://support.claude.com/en/articles/16923645-get-started-with-claude-docs#h_3762015b90)**, and the full list in **[Claude Docs keyboard shortcuts](https://support.claude.com/en/articles/17458093)**.

- Claude Slides: see **[What are artifacts and how do I use them?](https://support.claude.com/en/articles/17153992-what-are-artifacts-and-how-do-i-use-them#h_11975db891)**

- Claude Design: see **[Get started with Claude Design](https://support.claude.com/en/articles/14604416-get-started-with-claude-design#h_f646e56e6f)**.

- Design systems: see **[Set up your design system in Claude Design](https://support.claude.com/en/articles/14604397-set-up-your-design-system-in-claude-design#h_3a2152de27)**.

---

## Known limitations

One limitation to be aware of:

- **Web page artifacts:** If an artifact that Claude wrote as a web page has no links or buttons, Tab skips it and the arrow keys don't scroll it.
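
If you have a web page's HTML, a rough check like this one can suggest whether the limitation might apply. It's a sketch that uses Python's built-in `html.parser`, and `LinkAndButtonCounter` and `tab_may_skip` are hypothetical names. It looks only for `<button>` elements and `<a>` elements with an `href`, and it can't see elements that a script adds after the page loads.

```python
from html.parser import HTMLParser


class LinkAndButtonCounter(HTMLParser):
    """Hypothetical helper: count links and buttons in static HTML."""

    def __init__(self) -> None:
        super().__init__()
        self.count = 0

    def handle_starttag(self, tag, attrs):
        # This helper looks for buttons and for links that have an href.
        has_href = any(name == "href" for name, _ in attrs)
        if tag == "button" or (tag == "a" and has_href):
            self.count += 1


def tab_may_skip(html: str) -> bool:
    """Return True when the page has no links or buttons."""
    counter = LinkAndButtonCounter()
    counter.feed(html)
    counter.close()
    return counter.count == 0


print(tab_may_skip("<h1>Report</h1><p>Text only.</p>"))      # True
print(tab_may_skip("<h1>Report</h1><button>Next</button>"))  # False
```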

If something doesn't work with your keyboard or screen reader, we'd like to hear about it. Learn more about **[how to get support](https://support.claude.com/en/articles/9015913)**.