# Claude Docs keyboard shortcuts

This article lists every keyboard shortcut in Claude Docs, along with the keys that work in tables, images, links, and the list of doc tabs. For step-by-step instructions, see "Use Claude Docs with a keyboard" in **[Get started with Claude Docs](https://support.claude.com/en/articles/16923645-get-started-with-claude-docs#h_3762015b90)**. To get into and out of the artifact panel, see **[Use artifacts with a keyboard or screen reader](https://support.claude.com/en/articles/17457950)**, which also explains what focus means, what to do on a Mac laptop or in Safari, and how the tables show keys.

Claude Docs is available on Free, Pro, Max, Ultra, Team, and Enterprise plans. It's on by default on every plan except Enterprise. On Enterprise plans, it turns on by default on October 15, 2026, and owners can turn it on before then in **[Organization settings > Artifacts](https://claude.ai/admin-settings/artifacts)**.

This article calls a doc's tabs "doc tabs" so they aren't confused with the Tab key. In the text, shortcuts are written for Mac first, with the Windows keys in parentheses. Return is the key labeled Enter on Windows keyboards.
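If you switch between platforms, it can help to see that the Mac and Windows columns in this article's tables differ by three key names. The minimal sketch here does that swap. The names `MAC_TO_WINDOWS` and `to_windows` are hypothetical and aren't part of Claude Docs.

```python
import re

# Hypothetical lookup: the three key names that differ between the Mac and Windows columns.
MAC_TO_WINDOWS = {"Cmd": "Ctrl", "Option": "Alt", "Return": "Enter"}


def to_windows(shortcut: str) -> str:
    """Hypothetical helper: rewrite a Mac shortcut using Windows key names."""
    # \b matches whole key names only; every other key is left unchanged.
    return re.sub(
        r"\b(Cmd|Option|Return)\b",
        lambda match: MAC_TO_WINDOWS[match.group(1)],
        shortcut,
    )


print(to_windows("Cmd+Option+Return"))  # Ctrl+Alt+Enter
print(to_windows("F6, Cmd+F6, or Option+F10"))  # F6, Ctrl+F6, or Alt+F10
```

The sketch doesn't handle the Fn key, which a Mac laptop needs for Shift+F10.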

---

## Shortcuts anywhere in a doc

These tables are taken from the shortcut list in Claude Docs itself. To open that list, press Cmd+/ (Ctrl+/ on Windows) with focus anywhere inside a doc.

| **Action**                                                                      | **Mac**                   | **Windows**             |
| ------------------------------------------------------------------------------- | ------------------------- | ----------------------- |
| Open the keyboard shortcuts list                                                | Cmd+/, or ?               | Ctrl+/, or ?            |
| Leave the text                                                                  | Escape                    | Escape                  |
| Undo                                                                            | Cmd+Z                     | Ctrl+Z                  |
| Redo                                                                            | Cmd+Shift+Z or Cmd+Y      | Ctrl+Shift+Z or Ctrl+Y  |
| Select all                                                                      | Cmd+A                     | Ctrl+A                  |
| Move between the title and the body                                             | Tab or Shift+Tab          | Tab or Shift+Tab        |
| Move to the formatting toolbar, or to the actions of the block the cursor is in | F6, Cmd+F6, or Option+F10 | F6, Ctrl+F6, or Alt+F10 |

---

## Text

| **Action**                                                  | **Mac**                    | **Windows**                  |
| ----------------------------------------------------------- | -------------------------- | ---------------------------- |
| Bold                                                        | Cmd+B                      | Ctrl+B                       |
| Italic                                                      | Cmd+I                      | Ctrl+I                       |
| Underline                                                   | Cmd+U                      | Ctrl+U                       |
| Strikethrough                                               | Cmd+Shift+S or Cmd+Shift+X | Ctrl+Shift+S or Ctrl+Shift+X |
| Code                                                        | Cmd+E                      | Ctrl+E                       |
| Link                                                        | Cmd+K                      | Ctrl+K                       |
| Open the link                                               | Option+Return              | Alt+Enter                    |
| Open a mentioned doc tab or doc (with the mention selected) | Option+Return              | Alt+Enter                    |

---

## Blocks

| **Action**                                                                                          | **Mac**                      | **Windows**              |
| --------------------------------------------------------------------------------------------------- | ---------------------------- | ------------------------ |
| Normal text                                                                                         | Cmd+Option+0                 | Ctrl+Alt+0               |
| Heading 1 to heading 6                                                                              | Cmd+Option+1 to Cmd+Option+6 | Ctrl+Alt+1 to Ctrl+Alt+6 |
| Collapse or expand the heading's section (with the cursor in a heading that has something under it) | Cmd+Option+Return            | Ctrl+Alt+Enter           |
| Numbered list                                                                                       | Cmd+Shift+7                  | Ctrl+Shift+7             |
| Bulleted list                                                                                       | Cmd+Shift+8                  | Ctrl+Shift+8             |
| Checklist                                                                                           | Cmd+Shift+9                  | Ctrl+Shift+9             |
| Check or uncheck the item (on a checklist line)                                                     | Cmd+Return                   | Ctrl+Enter               |
| Quote                                                                                               | Cmd+Shift+B                  | Ctrl+Shift+B             |
| Code block                                                                                          | Cmd+Option+C                 | Ctrl+Alt+C               |
| New line in the same block                                                                          | Shift+Return                 | Shift+Enter              |
| Indent (on a list line)                                                                             | Tab or Cmd+]                 | Tab or Ctrl+]            |
| Outdent (on a list line)                                                                            | Shift+Tab or Cmd+[           | Shift+Tab or Ctrl+[      |
| Next cell, previous cell (in a table)                                                               | Tab, Shift+Tab               | Tab, Shift+Tab           |
| Repeat the last table action (in a table)                                                           | Cmd+Y                        | Ctrl+Y                   |
| Move into the selected object's controls (in a doc you can edit)                                    | Return                       | Enter                    |
| Delete the placeholder (with a placeholder selected)                                                | Backspace                    | Backspace                |
| New line below the placeholder (with a placeholder selected)                                        | Return                       | Enter                    |

A placeholder is a section Claude hasn't written yet in a doc it's still filling in. It appears as a line of text in square brackets, or as an ellipsis (…) if it has no text yet.

---

## Insert

| **Action**                                                      | **Key** |
| --------------------------------------------------------------- | ------- |
| Insert a block, such as a table, code block, checklist, or date | /       |
| Mention a person, a date, a doc tab, or another doc             | @       |
| Insert an emoji by name                                         | :       |

---

## Comments

In the Tab order, the comments beside the text come right before the text itself. To reach them, press Escape to leave the text, and then press Tab until focus lands on them.

| **Action**                                                                                    | **Mac**               | **Windows**          |
| --------------------------------------------------------------------------------------------- | --------------------- | -------------------- |
| Comment on the selection, or open the comment at the cursor                                   | Cmd+Option+M          | Ctrl+Alt+M           |
| Open the comment (with focus on a comment beside the text)                                    | Return or Space       | Enter or Space       |
| Close the comment                                                                             | Escape                | Escape               |
| Next comment, previous comment (with focus on a comment beside the text)                      | Down arrow, Up arrow  | Down arrow, Up arrow |
| Hide or show comments (with focus on one of the doc's own controls, for example after Escape) | Option+Shift+C        | Alt+Shift+C          |
| Post the comment (in a comment box)                                                           | Return, or Cmd+Return | Enter, or Ctrl+Enter |
| New line (in a comment box)                                                                   | Shift+Return          | Shift+Enter          |
| Mention someone (in a comment box)                                                            | @                     | @                    |
| Discard the draft or leave the box                                                            | Escape                | Escape               |

---

## The list of doc tabs

To open the list of doc tabs, press Escape to leave the text, and then press Return on the doc tabs button. If focus isn't already on a doc tab, press Tab until you reach the list. If the list of doc tabs is shown beside the text, the doc tabs button doesn't open it; see the paragraph after this table.

| **Action**                                                                                              | **Key**                   |
| ------------------------------------------------------------------------------------------------------- | ------------------------- |
| Next or previous doc tab, or heading                                                                    | Down arrow or Up arrow    |
| First or last item in the list                                                                          | Home or End               |
| Show or hide the rows under a doc tab: its subtabs, and any headings listed under the doc tab you're on | Right arrow or Left arrow |
| Open the doc tab and move into it, or move to a heading in the text                                     | Return or Space           |
| Close the list                                                                                          | Escape                    |

If the list of doc tabs is shown beside the text, the doc tabs button doesn't open it. Press Tab from the doc's toolbar to reach the list instead. In a doc you can only view or comment on, Escape from the text goes straight to the list, and if the toolbar has no buttons for you, Tab from the panel's header reaches it too. With a screen reader, the list is the "Tabs" landmark.

In this list, the Down arrow and Up arrow keys move between rows, and Home and End go to the first and last row. Return or Space opens a doc tab, and focus stays in the list. The Right arrow key shows what's under a row: its subtabs and, on the doc tab you're on, its headings if it has two or more. The Left arrow key hides them again. Return or Space on a heading moves you to that heading in the text.

In a doc you can edit, F2 renames a doc tab. Shift+F10 (Fn+Shift+F10 on a Mac laptop) opens a doc tab's menu.
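The rules for which rows appear in the list can be sketched as a small model. This is an illustration, not how Claude Docs is built: `DocTab`, `visible_rows`, and the sample doc tab names are hypothetical.

```python
from dataclasses import dataclass, field


@dataclass
class DocTab:
    """Hypothetical model of one doc tab in the list."""
    name: str
    subtabs: list["DocTab"] = field(default_factory=list)
    headings: list[str] = field(default_factory=list)
    expanded: bool = False  # Right arrow sets this to True, Left arrow to False


def visible_rows(tabs: list[DocTab], current: DocTab) -> set[str]:
    """Return the rows shown in the list."""
    rows = set()
    for tab in tabs:
        rows.add(tab.name)
        if tab.expanded:
            rows.update(visible_rows(tab.subtabs, current))
            # Headings appear only on the doc tab you're on, and only if it has two or more.
            if tab is current and len(tab.headings) >= 2:
                rows.update(tab.headings)
    return rows


# Hypothetical sample doc.
plan = DocTab("Plan", subtabs=[DocTab("Budget")], headings=["Goals", "Timeline"])
notes = DocTab("Notes", headings=["Monday", "Tuesday"], expanded=True)

print(sorted(visible_rows([plan, notes], plan)))  # ['Notes', 'Plan']
plan.expanded = True  # Right arrow on "Plan"
print(sorted(visible_rows([plan, notes], plan)))  # ['Budget', 'Goals', 'Notes', 'Plan', 'Timeline']
```

"Notes" is expanded in the sample, but its headings stay hidden because it isn't the doc tab you're on.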

---

## Keys inside the toolbars and menus

To reach the formatting toolbar, select text and press Cmd+F6 (Ctrl+F6 on Windows). In that toolbar, the Left arrow and Right arrow keys move between buttons, Home and End move to the first and last button, Return or Space uses a button, the Down arrow key opens a button's drop-down, and Escape or Tab goes back to the text.

Pressing Escape from the text usually lands on the doc tabs button, at the start of the doc's toolbar above the text. In that toolbar, the Left arrow and Right arrow keys move between buttons, Home and End move to the first and last button, and Return uses a button.

In the insert menu (/), the mention list (@), and the emoji list (:): keep typing to filter, press the Down arrow and Up arrow keys to move, Return or Tab to choose, and Escape to dismiss.

---

## Tables, images, videos, and links

In a table, pressing Tab in the last cell adds a row, and Cmd+Z (Ctrl+Z on Windows) removes it again. With nothing selected, Cmd+F6 (Ctrl+F6 on Windows) from a cell moves to the table's "More actions" button, where Return opens a menu for commenting on, reacting to, or deleting the table.

To add or delete a row or column, press Shift+F10 in a table cell (Fn+Shift+F10 on a Mac laptop). On a Windows keyboard that has a Menu key, that key does the same. A menu opens with focus on its first item. With a screen reader, you hear "Cell actions."

Press the Down arrow and Up arrow keys to move, Return or Space to choose, and Escape or Tab to go back to the cell. After you insert a row or column from this menu, Cmd+Y (Ctrl+Y on Windows) inserts another one.

With more than one cell selected, the menu also has "Merge cells." When a table has at least two rows below its header row and no cells merged across rows, the menu also has "Sort column ascending" and "Sort column descending." They sort by the column the cursor is in.
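If a menu item is missing, these conditions are the first thing to check. This minimal sketch restates them as code. The function `extra_cell_actions` and its parameters are hypothetical.

```python
def extra_cell_actions(
    selected_cells: int,
    rows_below_header: int,
    merged_across_rows: bool,
) -> list[str]:
    """Hypothetical helper: list the conditional items in the "Cell actions" menu."""
    actions = []
    if selected_cells > 1:
        actions.append("Merge cells")
    # Sorting needs two or more rows below the header and no cells merged across rows.
    if rows_below_header >= 2 and not merged_across_rows:
        actions += ["Sort column ascending", "Sort column descending"]
    return actions


print(extra_cell_actions(1, 3, False))  # ['Sort column ascending', 'Sort column descending']
print(extra_cell_actions(2, 3, True))  # ['Merge cells']
```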

Move the cursor onto an image, video, or chart with the arrow keys to select it as one object. Cmd+F6 (Ctrl+F6 on Windows) then moves to its buttons, and Escape goes back to the text.

On an image, one of those buttons is "More actions." Move to it with the Left arrow or Right arrow key, and then press Return. A menu opens with focus on its first item. Move to "Edit alt text" with the Down arrow or Up arrow key, and then press Return. Type a description of the image for people who can't see it, and then press Return to save or Escape to cancel.

**Important:** Typing while an object is selected replaces it. Press Cmd+Z (Ctrl+Z on Windows) to bring it back.

With the cursor inside a link, Cmd+K (Ctrl+K on Windows) opens the link's actions: open, copy, edit, and remove.

To open a mention of a doc tab or of another doc, move the cursor onto the mention with the arrow keys to select it, and then press Option+Return (Alt+Enter on Windows). Return on its own doesn't open it.

To open a comment from the text, move the cursor into the commented text and press Cmd+Option+M (Ctrl+Alt+M on Windows) with nothing selected. Focus moves to the comment, and Escape puts the cursor back where it was. If the same words have more than one comment, press the shortcut again from the text to open the next one.

On some Windows keyboard layouts, such as German, Russian, and Greek, Ctrl+Alt+M still adds a comment to selected text, but it doesn't open the comment at the cursor. Reach the comment from the comments beside the text instead.
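What Cmd+Option+M (Ctrl+Alt+M on Windows) does depends on the selection, the comments at the cursor, and the keyboard layout. This sketch puts those cases in one place. `comment_shortcut`, its parameters, and its return values are hypothetical. It covers only the cases described above.

```python
from typing import Optional


def comment_shortcut(
    has_selection: bool,
    comments_at_cursor: list[str],
    last_opened: Optional[str] = None,
    layout_blocks_opening: bool = False,
) -> str:
    """Hypothetical helper: describe the result of pressing the comment shortcut."""
    if has_selection:
        return "add comment"  # works even on the affected keyboard layouts
    if layout_blocks_opening:
        return "comment doesn't open"
    if last_opened in comments_at_cursor:
        # Pressing again opens the next comment.
        index = comments_at_cursor.index(last_opened) + 1
    else:
        index = 0
    return f"open {comments_at_cursor[index]}"


comments = ["first", "second"]  # hypothetical comments on the same words
print(comment_shortcut(False, comments))  # open first
print(comment_shortcut(False, comments, last_opened="first"))  # open second
print(comment_shortcut(False, comments, layout_blocks_opening=True))  # comment doesn't open
```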

In a doc you can only view, Tab moves between links in the text, mentions of a doc tab or another doc, wide tables (so that you can scroll them with the arrow keys), video play buttons, and any buttons beside headings that collapse or expand a section. Each heading button appears when focus reaches it.

Return on a mention opens it, and Return or Space on a heading's button collapses or expands its section. Return on a link to a website shows its address, with buttons to open or copy it. Press Return on "Open link" to open the website in a new tab. If focus is on "Full URL" instead, press the Right arrow key once to reach "Open link."