Claude Fable 5.2 launch offers

To mark the launch of Claude Fable 5.2, we’re giving subscribers on eligible paid plans extra Fable usage for a limited time. Plans and seats that include Fable models get one to three Fable resets based on how long they’ve subscribed. Plans and seats that use Fable models with usage credits get Fable models included for one week, plus one Fable reset. This article explains what each plan gets, how a Fable reset works, and how to use one.

These offers are available on Pro plans, Max plans, Ultra plans, standard and premium seats on Team plans, and premium seats on legacy seat-based Enterprise plans. They aren’t available on the Free plan, standard seats on legacy seat-based Enterprise plans, self-serve Enterprise plans, or usage-based Enterprise plans.

What each plan gets

| Plan | What you get |
| --- | --- |
| Pro plans and standard seats on Team plans | All Fable models included in your plan for one week, up to 50% of your weekly usage limits, plus one Fable limit reset |
| Max plans, Ultra plans, premium seats on Team plans, and premium seats on legacy seat-based Enterprise plans | One to three Fable limit resets, depending on how long you’ve subscribed |

Both offers start when Fable 5.2 launches on November 9, 2026. They cover every Fable model, including Fable 5.2, Fable 5.1, and Fable 5.
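
The split between the two offers amounts to a lookup from plan to offer. Here is a minimal sketch of it in Python. The plan keys, constants, and the function name offer_for are hypothetical labels for illustration, not identifiers from any Claude product or API, and the sketch leaves out the billing cutoff and the HIPAA-ready Enterprise exception.

```python
from typing import Optional

# Hypothetical labels for the two offers described in this article.
INCLUDED_WEEK = "one week of Fable models included, plus one reset"
TENURE_RESETS = "one to three resets, by subscription length"

# Hypothetical plan keys. Plans that aren't listed get no offer.
OFFER_BY_PLAN = {
    "pro": INCLUDED_WEEK,
    "team_standard": INCLUDED_WEEK,
    "max": TENURE_RESETS,
    "ultra": TENURE_RESETS,
    "team_premium": TENURE_RESETS,
    "legacy_enterprise_premium": TENURE_RESETS,
}


def offer_for(plan: str) -> Optional[str]:
    """Return the launch offer for a plan key, or None if it has none."""
    return OFFER_BY_PLAN.get(plan)


print(offer_for("team_standard"))  # the included week plus one reset
print(offer_for("free"))           # None
```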

Resets go only to accounts with paid billing in place before November 9, 2026 at 10:00 am PT. For Team and Enterprise seats, the organization's billing must have been in place, and the seat holder must have joined the organization, before that cutoff. If your subscription started before the cutoff but is still in a free trial, you get your resets once it converts to paid. Self-serve Team trials count as paid.
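
These billing rules can be read as three checks applied in order. The sketch below is one such reading, assuming PT means UTC-8 on the cutoff date. The function reset_status, its parameters, and its return values are hypothetical.

```python
from datetime import datetime, timedelta, timezone
from typing import Optional

# Assumption: PT is UTC-8 (standard time) on November 9, 2026.
PT = timezone(timedelta(hours=-8))
CUTOFF = datetime(2026, 11, 9, 10, 0, tzinfo=PT)


def reset_status(
    started: datetime,
    in_trial: bool = False,
    self_serve_team: bool = False,
    joined_org: Optional[datetime] = None,
) -> str:
    """Hypothetical check; `started` is the organization's date for seats."""
    # The subscription must have started strictly before the cutoff.
    if started >= CUTOFF:
        return "ineligible"
    # Seat holders must also have joined the organization before the cutoff.
    if joined_org is not None and joined_org >= CUTOFF:
        return "ineligible"
    # Free trials wait for conversion, except self-serve Team trials.
    if in_trial and not self_serve_team:
        return "pending"
    return "eligible"


early = datetime(2026, 11, 1, tzinfo=PT)
print(reset_status(early))                 # eligible
print(reset_status(early, in_trial=True))  # pending
```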

Resets have no cash value, can't be transferred, and may be removed for fraud, abuse, or violation of our terms.

How a Fable limit reset works

A Fable limit reset does two things:

  • Weekly limit: gives you back the usage you’ve spent on Fable models. Usage you’ve spent on other Claude models stays where it is.

  • Five-hour limit, if your account has one: refills the whole five-hour window, including usage spent on other models.

For example, say you’ve used 80% of your weekly limit: 50% on Fable models and 30% on other models. After a Fable reset, you’re back to 30% of your weekly limit. If your account has a five-hour limit, it’s fully refilled.
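
The same example can be written as a short sketch, assuming usage is tracked as a percentage of each limit. The Usage class, its fields, apply_fable_reset, and the 90% five-hour figure are hypothetical and only illustrate the arithmetic.

```python
from dataclasses import dataclass, replace
from typing import Optional


@dataclass(frozen=True)
class Usage:
    """Hypothetical usage record, in percent of each limit."""
    fable_weekly: int
    other_weekly: int
    five_hour: Optional[int]  # None if the account has no five-hour limit

    @property
    def weekly_total(self) -> int:
        return self.fable_weekly + self.other_weekly


def apply_fable_reset(usage: Usage) -> Usage:
    # Weekly limit: only Fable usage is given back; other usage is unchanged.
    # Five-hour limit: refilled entirely, if the account has one.
    five_hour = None if usage.five_hour is None else 0
    return replace(usage, fable_weekly=0, five_hour=five_hour)


before = Usage(fable_weekly=50, other_weekly=30, five_hour=90)
after = apply_fable_reset(before)
print(before.weekly_total, after.weekly_total, after.five_hour)  # 80 30 0
```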

A reset doesn’t raise your limits. It restores usage so you can keep working within your existing limits.

Once you use a reset, you can't undo it. If you cancel or downgrade before using a reset, it's no longer available. For more information, see What is a limit reset?

Note: You can use a reset at any time before it expires. You don’t have to wait until you hit a limit.

Verified Ultra accounts don’t have a five-hour limit, so on those accounts a reset affects only the weekly limit. Learn more in What is a verified Ultra account?

Fable limit resets based on subscription length

If you’re on a Max or Ultra plan, a premium seat on a Team plan, or a premium seat on a legacy seat-based Enterprise plan, the number of Fable resets you get depends on how long you’ve been a paid subscriber:

| Subscription length | Fable resets |
| --- | --- |
| Less than six months | One |
| Six to 12 months | Two |
| More than 12 months | Three |

Subscription length is measured at launch, counting from the date of your first paid bill. If you canceled and came back, all the time since your first paid bill still counts. On Team and Enterprise plans, subscription length is measured from your organization's first paid bill, so every premium seat in an organization gets the same number of resets.
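
Because the count depends only on the first paid bill, it reduces to two date comparisons against the launch date. A minimal sketch, assuming calendar months and assuming that exactly six and exactly 12 months both fall in the middle tier; the function name reset_count is hypothetical.

```python
from datetime import date

# Six and 12 calendar months before the November 9, 2026 launch.
SIX_MONTHS_BEFORE = date(2026, 5, 9)
TWELVE_MONTHS_BEFORE = date(2025, 11, 9)


def reset_count(first_paid_bill: date) -> int:
    """Hypothetical tier lookup; gaps in the subscription are ignored."""
    if first_paid_bill > SIX_MONTHS_BEFORE:
        return 1  # less than six months
    # Assumption: both boundary dates belong to the "six to 12 months" tier.
    if first_paid_bill >= TWELVE_MONTHS_BEFORE:
        return 2  # six to 12 months
    return 3  # more than 12 months


print(reset_count(date(2026, 8, 1)))  # 1
print(reset_count(date(2026, 2, 1)))  # 2
print(reset_count(date(2025, 3, 1)))  # 3
```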

These resets expire on March 8, 2027 at 11:59 pm PT. Any resets you haven’t used by then lapse. You can see the expiry date next to your resets in Settings > Usage.

A week of Fable models included in your plan

If you’re on a Pro plan or a standard seat on a Team plan, all Fable models are included in your plan’s weekly usage limits from launch on November 9, 2026 through November 16, 2026 at 11:59 pm PT. During that week, you can use up to 50% of your weekly usage limits on Fable models at no extra cost, the same way plans that include Fable models can. After you use that 50%, or once the week ends, Fable usage is billed to usage credits if you have them turned on.
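
One way to model where Fable usage is charged on these plans is sketched below. It covers times after launch on November 9, 2026. PT is UTC-8 that week, and included usage also stops once the overall weekly limit is used up. The function fable_billing, its parameters, and its return values are hypothetical.

```python
from datetime import datetime, timedelta, timezone

PT = timezone(timedelta(hours=-8))  # PT is UTC-8 that week
WEEK_END = datetime(2026, 11, 16, 23, 59, tzinfo=PT)
FABLE_CAP = 50  # percent of the weekly limit


def fable_billing(now: datetime, fable_pct: int, other_pct: int,
                  credits_on: bool) -> str:
    """Hypothetical routing for Pro plans and standard Team seats."""
    in_week = now <= WEEK_END  # now is a time after launch
    # Room left under both the Fable cap and the weekly limit.
    headroom = min(FABLE_CAP - fable_pct, 100 - fable_pct - other_pct)
    if in_week and headroom > 0:
        return "included"
    return "usage credits" if credits_on else "not covered"


midweek = datetime(2026, 11, 12, 12, 0, tzinfo=PT)
print(fable_billing(midweek, 20, 30, credits_on=True))  # included
print(fable_billing(midweek, 50, 30, credits_on=True))  # usage credits
```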

You also get one Fable limit reset if you meet the billing cutoff above. The reset expires on November 16, 2026 at 11:59 pm PT.

Note: Your default model doesn’t change. To use a Fable model, select it from the model picker.

Important: Fable models use your usage limits faster than other Claude models. Keep an eye on your usage in Settings > Usage, and use your Fable reset if you run out of Fable usage before the week is over.

When the week ends, Fable models go back to running on usage credits on Pro plans and standard seats on Team plans. Learn more about Claude Fable models on your plan.

How to use a Fable reset

  1. Go to Settings > Usage.

  2. Under Limit resets, select “Reset for free.”

Your Fable usage is restored right away. You can use a reset at any time before it expires, not only when you’ve reached a limit.


Frequently asked questions

Does a Fable limit reset raise my usage limits?

No, your usage limits stay the same, including the cap of 50% of your weekly usage limits on Fable models. A reset gives you back usage you’ve already spent, so you can use Claude more before your limits next reset than you otherwise could. It restores the Fable usage on your weekly limit and, if your account has a five-hour limit, refills that too.
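
As a rough illustration, assume you use one reset within a single weekly window. The symbols are ours: F_before and F_after are the Fable usage before and after the reset, each as a share of your weekly limit. The 50% cap applies to each part separately, so:

$$
F_{\text{total}} = F_{\text{before}} + F_{\text{after}} \le 50\% + 50\% = 100\%
$$

Under this reading, you reach the upper bound only if you hit the cap before using the reset and your usage on other models leaves room in the weekly limit.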

Which models does a reset cover?

Every Fable model: Fable 5.2, Fable 5.1, and Fable 5. The same goes for the one week of Fable access on Pro plans and standard seats on Team plans.

What happens after the week of included Fable models?

Fable models go back to running on usage credits, and they no longer draw from your plan’s weekly usage limits. Any unused portion of the 50% allowance doesn’t carry over, and an unused reset expires at the end of the window.

Why did I get fewer Fable limit resets than someone else?

The number of resets is based on how long you've been a paying Claude subscriber, measured at launch from your first paid bill (or your organization's on Team and Enterprise plans), even if you paused or switched plans since. Under six months gets one reset, six to 12 months two, and more than 12 months three.

I canceled and resubscribed. How is my subscription length counted?

From your first paid bill, not from when you came back. A gap in your subscription doesn’t reset the clock.

Does this apply to Team and Enterprise plans?

Standard seats on Team plans get a week of included Fable models plus one reset. Premium seats on Team plans and premium seats on legacy seat-based Enterprise plans get one to three Fable resets based on subscription length. Standard seats on legacy seat-based Enterprise plans, self-serve Enterprise plans, and usage-based Enterprise plans aren’t included.

Can I use a Fable limit reset on other models?

On your weekly limit, a Fable limit reset only restores usage spent on Fable models. If your account has a five-hour limit, the reset refills all of it, including usage spent on other models.

Can I use a Fable limit reset on my HIPAA-ready Enterprise plan?

No, Fable limit resets aren’t available on HIPAA-ready Enterprise plans.
