You can choose to share recordings of your voice mode conversations and dictated prompts with Anthropic to help us improve those features. This article explains how sharing works, how to manage your choice, how we use and protect your recordings, and how long we keep them.
Sharing voice recordings is available on Free, Pro, Max, and Ultra plans, for voice mode and dictation. It isn't available on Team and Enterprise plans, or to organizations with zero data retention (ZDR).
Sharing is currently available only on Claude for iOS and Android. The setting doesn't appear on the web or in Claude Desktop, and we don't keep recordings from voice mode or dictation there.
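
The plan, platform, and ZDR conditions combine into a single check, and all three must pass. Here is a minimal sketch of that check for illustration only. The function name, parameters, and lowercase labels are hypothetical, not part of any Claude API.

```python
# Illustrative only: all names and string labels here are hypothetical.
ELIGIBLE_PLANS = {"free", "pro", "max", "ultra"}  # Team and Enterprise are excluded
ELIGIBLE_PLATFORMS = {"ios", "android"}  # web and Claude Desktop are excluded


def can_share_recordings(plan: str, platform: str, zero_data_retention: bool = False) -> bool:
    """Return True if the sharing option would be available."""
    if zero_data_retention:
        # ZDR organizations can't share, whatever the plan or platform.
        return False
    return plan in ELIGIBLE_PLANS and platform in ELIGIBLE_PLATFORMS


print(can_share_recordings("pro", "ios"))  # True
print(can_share_recordings("pro", "web"))  # False
```

For example, the same Pro account qualifies on iOS but not on the web.
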
By default, we don't keep the audio from your voice mode conversations or dictated prompts. Your speech is converted to text, the recording is deleted, and the text is saved in your chat history. Your privacy settings apply to that text just as they do to the rest of your chats. If you've chosen not to share your chats with us to improve Claude, that choice also covers this text.
If you'd like to help us improve voice mode and dictation, you can choose to share your voice recordings with Anthropic. Sharing is off unless you turn it on.
How it works
After your first voice conversation, you'll see a prompt asking whether to allow us to use your voice chat data. Tap "Allow" to opt in, or "Not now" to leave it off.
Once you've opted in, you'll sometimes see a card after a conversation asking whether to share its audio recording and voice chat data. Tap "Allow" to share it, or "No thanks" to delete it.
The first time you tap "Allow," choose "Always allow" to share eligible conversations automatically, or "Ask each time" to keep deciding one at a time.
We only keep audio you choose to share. If you tap "No thanks," the recording is deleted. If no card appears after a conversation, the recording is also deleted, unless you've chosen "Always allow."
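
The choices above can be sketched as one keep-or-delete decision per eligible conversation. This is a simplified model, not the app's actual code. The `SharingMode` and `keep_recording` names are hypothetical. The period after you opt in but before you pick a mode follows the same rule as "Ask each time": a recording is kept only if you tap "Allow" on a card.

```python
from enum import Enum
from typing import Optional


class SharingMode(Enum):  # hypothetical name for the setting's states
    OFF = "off"  # the default, or after tapping "Not now"
    ASK_EACH_TIME = "ask_each_time"  # also covers opted-in with no mode picked yet
    ALWAYS_ALLOW = "always_allow"


def keep_recording(mode: SharingMode, card_answer: Optional[str]) -> bool:
    """Return True to keep the audio, False to delete it.

    card_answer is "Allow", "No thanks", or None when no card was shown.
    """
    if mode is SharingMode.OFF or card_answer == "No thanks":
        return False
    if mode is SharingMode.ALWAYS_ALLOW:
        # Eligible conversations are shared automatically.
        return True
    # Ask each time: only an explicit "Allow" keeps the recording.
    return card_answer == "Allow"


print(keep_recording(SharingMode.ASK_EACH_TIME, None))  # False
print(keep_recording(SharingMode.ALWAYS_ALLOW, None))  # True
```

In this model, deletion is the fallback: audio is kept only after an explicit "Allow" on a card or a standing "Always allow" choice.
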
Manage your settings
On Claude Mobile, go to Settings > Privacy. Turn off "Allow us to use your voice data" to stop sharing new recordings, or switch between "Ask each time" and "Always allow." In voice mode, you can also get there from the settings button in the bottom-left corner.
To delete every recording you've shared, across every organization you use Claude in, tap "Delete shared recordings." Deleting your Claude account also deletes them.
When you export your Claude data, any recordings you've shared are included in the download.
How we use your recordings
We use the recordings you share to evaluate and improve voice mode and dictation, for example to check how accurately Claude understands what you say. We don't use your recordings to recreate your voice or to recognize who you are from your voice.
How your recordings are protected
Once saved, each recording you share, and its transcript, is encrypted with its own key.
Recordings are encrypted while they travel from the Claude app to our servers.
Access is denied by default. Only approved people and systems can open a recording, and each access is logged.
If you've chosen "Ask each time," the recording is held temporarily, usually for less than a day, until you decide. If you don't share it, it's deleted.
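
Three of these protections (a separate key per recording, access denied by default, and access logging) can be shown together in a small sketch. It illustrates the general pattern and doesn't describe our systems. The class, its methods, and the actor names are hypothetical, and the encryption step itself is left out.

```python
import secrets


class RecordingKeyStore:
    """Hypothetical in-memory store holding one key per shared recording."""

    def __init__(self, approved_actors):
        self._approved = set(approved_actors)  # explicit allowlist
        self._keys = {}  # recording id -> key for that recording and its transcript
        self.audit_log = []  # entries of (actor, recording id)

    def create_key(self, recording_id: str) -> None:
        # Fresh random key per recording.
        self._keys[recording_id] = secrets.token_bytes()

    def get_key(self, actor: str, recording_id: str) -> bytes:
        # Deny by default: only actors on the allowlist pass.
        if actor not in self._approved:
            raise PermissionError(f"{actor} may not open {recording_id}")
        # Each access is logged.
        self.audit_log.append((actor, recording_id))
        return self._keys[recording_id]


store = RecordingKeyStore({"approved-reviewer"})  # hypothetical actor name
store.create_key("rec-1")
store.create_key("rec-2")
key = store.get_key("approved-reviewer", "rec-1")
```

With one key per recording, a key that opens one recording doesn't open any other.
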
How long we keep your recordings
We keep the recordings you share for 30 days, after which we remove access and delete them from our systems. To delete them sooner, you can tap "Delete shared recordings" or delete your Claude account at any time.
Turning off "Allow us to use your voice data" stops new recordings from being shared. It doesn't delete recordings you've already shared, so tap "Delete shared recordings" to remove those.
Deleting a chat also deletes any recording we kept from it.
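
These retention rules amount to one time limit and three actions that trigger deletion earlier. The sketch below is a simplified model with hypothetical function and parameter names.

```python
from datetime import timedelta

RETENTION = timedelta(days=30)


def due_for_deletion(
    kept_for: timedelta,
    *,
    tapped_delete_shared: bool = False,
    account_deleted: bool = False,
    chat_deleted: bool = False,
) -> bool:
    """Hypothetical check: is an already-shared recording due for deletion?"""
    if tapped_delete_shared or account_deleted or chat_deleted:
        return True
    return kept_for >= RETENTION


print(due_for_deletion(timedelta(days=29)))  # False
print(due_for_deletion(timedelta(days=30)))  # True
```

The sharing setting is deliberately not an input, because turning it off has no effect on recordings you've already shared.
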
Learn more about our privacy practices by visiting our Privacy Policy and Privacy Center.
