# How to use Link by Stripe with Claude Duet

Connect Link, Stripe's digital wallet, to Claude Duet so Claude Duet can pay for purchases you approve.

Link is available in Claude Duet, a research preview, on Pro and Max plans in the US, and it requires a US payment method. It isn't currently available in Claude, Cowork, or Claude Code.

Link is separate from the Stripe connector, which lets Claude work in your Stripe account. You can use either one without the other.

## What you can do

- **Approve every purchase.** Claude Duet is designed to ask you before each purchase and to hold the Link payment until you approve the maximum amount. When you approve, Link may place a temporary authorization on your selected payment method. The final charge goes through only if the merchant completes the purchase.

- **Pay with a one-time card.** Each purchase gets its own card, which works only for that purchase.

## How to connect

Link isn't listed in the connectors directory. You connect it in Claude Duet.

1. Select your avatar in Claude Duet.

2. Select the option to connect payments, then choose Link.

3. Sign in to your Link account and approve access.

Claude Duet also suggests connecting Link when you ask for something that needs a payment.

Claude Duet can see your shipping addresses and, for each saved payment method, the card type, the last four digits of the card or bank account number, the nickname, and the expiration date. Claude isn't given your full credit card number (primary account number, or PAN) or bank account number.
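
As a rough picture of that split, here is a minimal sketch of a saved card being reduced to the details Claude Duet can see. The names `VisiblePaymentMethod` and `to_visible`, the field names, and the sample values are all hypothetical; this is not Link's data format or API.

```python
from dataclasses import dataclass


@dataclass(frozen=True)
class VisiblePaymentMethod:
    """Hypothetical view of a saved card. It has no field for the full number."""
    card_type: str
    last_four: str
    nickname: str
    expiration: str


def to_visible(saved: dict) -> VisiblePaymentMethod:
    """Hypothetical helper: copy the shareable fields, keep only four digits."""
    return VisiblePaymentMethod(
        card_type=saved["card_type"],
        last_four=saved["number"][-4:],  # the rest of the number is dropped
        nickname=saved["nickname"],
        expiration=saved["expiration"],
    )


# Sample values for illustration only.
saved_card = {
    "card_type": "Visa",
    "number": "4242424242424242",
    "nickname": "Office card",
    "expiration": "12/30",
}
visible = to_visible(saved_card)
print(visible.last_four)  # prints 4242
```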

## How to pay with Link

1. Ask Claude Duet for what you need, like "Reorder ink for the office printer."

2. Claude Duet finds the item and asks you to approve the purchase.

3. Sign in to your Link account (or create one) in the Link mobile app or at app.link.com, then approve the Spend Request.

4. Claude Duet pays with a one-time card scoped to the merchant and amount.
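
One way to picture the approval and payment steps is the toy model below: no card exists until you approve, and the card works once, for one merchant, up to the approved amount. It is a minimal sketch, not how Link is implemented. The classes, `issue_card`, the merchant name, and the amounts are hypothetical, and temporary authorizations are left out.

```python
from dataclasses import dataclass


class PaymentDeclined(Exception):
    """Hypothetical error for a charge that falls outside the card's scope."""


@dataclass
class SpendRequest:
    """Hypothetical stand-in for the request you approve in Link."""
    merchant: str
    max_cents: int
    approved: bool = False


@dataclass
class OneTimeCard:
    """Hypothetical card scoped to one merchant and one maximum amount."""
    merchant: str
    max_cents: int
    used: bool = False

    def charge(self, merchant: str, cents: int) -> int:
        if self.used:
            raise PaymentDeclined("card already used")
        if merchant != self.merchant:
            raise PaymentDeclined("different merchant")
        if cents > self.max_cents:
            raise PaymentDeclined("above the approved maximum")
        self.used = True  # a successful charge uses up the card
        return cents


def issue_card(request: SpendRequest) -> OneTimeCard:
    """Create a card only for a request that has been approved."""
    if not request.approved:
        raise PermissionError("approval required")
    return OneTimeCard(request.merchant, request.max_cents)


# Sample purchase: approve up to $45.00, then pay $41.99.
request = SpendRequest("example-ink-store", max_cents=4500)
request.approved = True  # stands in for your approval in Link
card = issue_card(request)
charged = card.charge("example-ink-store", 4199)
print(charged)  # prints 4199
```

In this model a second charge on the same card is declined, so another purchase needs a new approval.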

## Current limitations

- Link is available only in Claude Duet, on Pro and Max plans in the US.

- A US payment method is required.

- Claude Duet can't pay with Link until you approve the amount in the Link app.

- A merchant may decline or block checkout even after you approve the Spend Request.

- A failed purchase may temporarily appear as pending on your selected payment method.

- Claude Duet can't make recurring payments with Link.

- Some sites can block Claude Duet from paying. If that happens, you may need to finish the purchase yourself.

---

## Frequently asked questions

### Can Claude Duet buy something without asking me?

Claude Duet is designed to ask before each purchase, and it can't pay with Link until you approve the amount in the Link app.

### Why can't I find Link in the connectors directory?

Link is built into Claude Duet, so you connect it there.

### Is Link the same as the Stripe connector?

No. The Stripe connector lets Claude work in your Stripe account, for example to check for unpaid invoices. Link pays for purchases. You connect them separately.

### Who do I contact about a charge, a refund, or a problem with a purchase?

- Contact the store for order status, delivery, cancellations, returns, damaged or incorrect products, and product refunds.

- Contact **[Link Support](https://support.link.com/topics/link-agent-wallet)** for Link account problems, approval problems, payment-method issues, duplicate or incorrect payment amounts, an unrecognized Link payment, or a payment authorization that remains pending after a failed purchase.

- Contact **[our Support team](https://support.claude.com/en/articles/9015913-how-to-get-support)** if Claude Duet selected a different product, store, quantity, or option than you requested, or if Claude Duet itself didn't work correctly. You can also tell Claude Duet what happened directly in the chat, and it will pass your report to our team.

- If you do not recognize a purchase, deny any pending approval requests, disconnect Link from Claude Duet, and contact Link Support promptly.

### How do I disconnect Link?

1. Select your avatar in Claude Duet.

2. Select payments, then choose Link.

3. Select "Disconnect."