# How to use Shop Pay with Claude Duet

Connect Shop Pay, Shopify's wallet, to Claude Duet so it can pay for purchases you approve.

Shop Pay is available in Claude Duet, a research preview for Pro and Max plans in the US. It isn't available in Claude, Cowork, or Claude Code for now.

Shop Pay is separate from the Shopify connector, which lets Claude work in your Shopify store. You can use either one without the other.

## What you can do

- **Approve every purchase.** Claude Duet is designed to ask before each purchase.

- **Pay with a one-time card.** Each purchase uses a one-time card that works only for that purchase.

## How to connect

Shop Pay isn't listed in the connectors directory. You connect it in Claude Duet.

1. Select your avatar in Claude Duet.

2. Select the option to connect payments, then choose Shop Pay. On mobile, you can also select Shop Pay from the recommended connectors list.

3. Sign in to your Shop Pay account and approve access.

Claude Duet also suggests connecting Shop Pay when you ask for something that needs a payment.

For your saved payment methods, Claude Duet can see the card type, the last four digits of the card or bank account number, the nickname, and the expiration date. It can also see your shipping addresses. Claude isn't given your full credit card number (primary account number, or PAN) or bank account number.
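
To make the difference concrete, here is a minimal sketch of which card details are shared and which are withheld. It is an illustration only: the class, function, field names, and sample values are hypothetical and don't reflect Shop Pay's actual data format.

```python
from dataclasses import dataclass


# Assumption: every name and value here is hypothetical, not a real Shop Pay schema.
@dataclass(frozen=True)
class SharedPaymentMethod:
    card_type: str
    last_four: str
    nickname: str
    expiration: str


def share_card(card_type: str, full_number: str, nickname: str,
               expiration: str) -> SharedPaymentMethod:
    # Keep only the last four digits; the full number is not stored in the result.
    return SharedPaymentMethod(card_type, full_number[-4:], nickname, expiration)


# Placeholder card number used only for this example.
shared = share_card("Visa", "4111111111111111", "Work card", "12/30")
print(shared.last_four)  # 1111
```

In this sketch, the shared record has no field for the full number, so there is nothing to read beyond the last four digits.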

## How to pay with Shop Pay

1. Ask Claude Duet for what you need, like "Order more shipping labels, same as last time."

2. Claude Duet finds the item and asks you to approve the purchase.

3. Click "Review in Shop Pay," then approve the purchase.

4. Claude Duet pays with Shop Pay using a one-time card that is scoped to the approved amount.
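
The steps above can be sketched as a toy model of approval and a one-time card. This is not how Shop Pay or Claude Duet is implemented: the names are hypothetical, and it shows only that the card is limited to the approved amount and works for one purchase.

```python
from dataclasses import dataclass
from typing import Optional


# Hypothetical model for illustration, not a real Shop Pay API.
@dataclass
class OneTimeCard:
    approved_cents: int
    used: bool = False

    def charge(self, amount_cents: int) -> bool:
        # The card works for one purchase and is limited to the approved amount.
        if self.used or amount_cents > self.approved_cents:
            return False
        self.used = True  # A successful charge uses up the card.
        return True


def issue_card(amount_cents: int, user_approved: bool) -> Optional[OneTimeCard]:
    # No approval means no card, so nothing can be charged.
    return OneTimeCard(amount_cents) if user_approved else None


card = issue_card(2500, user_approved=True)
other_card = issue_card(2500, user_approved=True)
results = [card.charge(2500), card.charge(2500), other_card.charge(3000)]
print(results)  # [True, False, False]
```

The first charge matches the approved amount, the second fails because the card has already been used, and the third, on a new card, exceeds the approved amount.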

## Current limitations

- Shop Pay is available only in Claude Duet, on Pro and Max plans in the US.

- Some sites can block Claude Duet from paying. If that happens, you may need to finish the purchase yourself.

## Frequently asked questions

### Can Claude Duet buy something without asking me?

No. Claude Duet is designed to ask before each purchase.

### Why can't I find Shop Pay in the connectors directory?

Shop Pay is built into Claude Duet, so you connect it there.

### Is Shop Pay the same as the Shopify connector?

No. The Shopify connector lets Claude work in your Shopify store, for example to manage products and orders. Shop Pay pays for purchases. You connect them separately.

### Who do I contact about a charge, a refund, or a problem with a purchase?

The store you bought from handles refunds, returns, and problems with an order. Contact the store directly. For questions about your Shop Pay account or a charge, contact **[Shop support](https://help.shop.app/en/shop/report-issue/contact-the-shop-support-team)**. For problems with Claude Duet itself, describe what happened in the chat, and Claude Duet passes your report to our team.

### How do I disconnect Shop Pay?

1. Select your avatar in Claude Duet.

2. Select payments, then choose Shop Pay.

3. Select "Disconnect."