What is the Ultra plan?

This article explains what the Ultra plan includes, how much it costs, and how its usage limits work.

This article is about paid Ultra plans for individual consumers. If you're part of an organization looking to use Claude with your team, refer to Team and Enterprise plans.

Key benefits

  • More usage capacity: Get 10 times the Pro plan's usage every week.

  • No five-hour limit for verified accounts: Work at your own pace within your weekly limit. For more information, see "What is a verified Ultra account?"

  • Priority access: Be among the first to experience new models, features, and products.

  • Access to Claude Code: Use Claude Code for your terminal-based coding workflows with one unified subscription.

  • Longer, multi-step tasks: Hand Claude work like reports, spreadsheets, and presentations, and it keeps working in the background. Learn more in "Claude Cowork and chat are one Claude."

  • Monthly API credits: Ultra plans include monthly credits for the Claude API. Learn more about monthly API credits for Max, Ultra, and Team plans.

What changed from Max 20x?

The Max 20x plan is now called the Ultra plan. Existing Max 20x subscribers move to Ultra automatically, with no price change.

Ultra includes 10 times the Pro plan's usage every week and, for verified accounts, has no five-hour limit.

How much does the Ultra plan cost?

The Ultra plan is available for $200 per month.

Note: This price is for web subscriptions only. Mobile pricing may vary depending on your app platform.

Prices and plans are subject to change at Anthropic's discretion.

Billing information

  • The Ultra plan is currently available as a monthly subscription only.

  • If you move from an annual Pro plan to an Ultra plan and the remaining balance on your annual Pro plan is greater than your Ultra plan price, you'll receive an account credit for the remaining balance. This credit is applied to future subscription costs.

    • To receive your credit, you must purchase your Ultra plan with the same billing address as your previous subscription.

    • If your billing address has changed, you'll need to cancel your Pro subscription and wait for it to end before signing up for Ultra with the new billing address.

    • If you subscribed through Google Play, you're charged the full price of your new plan when you upgrade. The unused value of your previous plan is converted into extra days on your new plan, so your renewal date will be a few days more than a full month away.
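
The credit rule above can be sketched as simple arithmetic. This is a rough illustration. If the remaining balance is greater than the $200 Ultra price, the credit is for the remaining balance. The function name and sample balances are hypothetical.

```python
ULTRA_PRICE_CENTS = 20_000  # $200 per month (web price)


def upgrade_credit_cents(remaining_cents, same_billing_address):
    """Hypothetical helper: credit when moving from annual Pro to Ultra.

    Returns None when the billing address changed, since you would need
    to cancel Pro and wait for it to end instead.
    """
    if not same_billing_address:
        return None
    # The credit is for the remaining balance, if it is greater than the Ultra price.
    return remaining_cents if remaining_cents > ULTRA_PRICE_CENTS else 0


# Hypothetical balances, for illustration only.
print(upgrade_credit_cents(21_500, True))   # 21500 ($215 credit)
print(upgrade_credit_cents(21_500, False))  # None (cancel and wait)
```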

Does the Ultra plan have any usage limits?

Yes. The Ultra plan includes 10 times the Pro plan's usage every week.

Verified Ultra accounts don't have a five-hour limit. If your account isn't verified yet, a temporary limit applies. For more information, see "What is a verified Ultra account?"

Ultra plans have a weekly usage limit that applies across all models, plus a separate weekly limit for Fable.

Additional usage limits may apply to manage capacity and ensure fair access for all users. For example, we may, at our discretion, apply weekly and monthly caps or limit usage of specific models and features. We don't guarantee uninterrupted service.

Note: If you have a limit reset, you can use it to restore your weekly usage limits to full. Learn more about limit resets.

What is a verified Ultra account?

To help prevent fraud and abuse, we automatically verify Ultra accounts using factors like your account and payment history. Verified accounts don't have a five-hour limit.

If your account isn't verified yet, a temporary limit applies. We remove it automatically once your account is verified, so there's nothing you need to do. Verifying your phone number at checkout is a separate step and doesn't remove this limit.

To check, go to Settings > Usage. If you don't see a Current session bar, your account is verified.
