Manage plugins, skills, and connectors from one Plugins page

Plugins, skills, and connectors are coming together in one Plugins experience. This article explains what's changing, which accounts are affected, and what you need to do. Most organizations don't need to do anything.

This change starts rolling out to Team plans on November 30, 2026, and reaches Enterprise plans in the following weeks. Free, Pro, Max, and Ultra plans have it now.

What's changing

You'll find, add, and manage plugins, skills, and connectors from one place. In the sidebar, what was previously Customize becomes Plugins, and one Plugins page replaces the separate Skills, Connectors, and Plugins tabs in Claude.

For users

  • New name: Customize now reads Plugins in the sidebar, the chat menu, and settings.

  • Your plugins first: Your plugins appear above the plugins you can browse. This list includes plugins from your organization and plugins shared with you.

  • Quick filters: You can narrow the list to skills or connectors. Each card shows which type it is.

  • Categories: Browse plugins by topic, department, industry, or everyday life.

  • One detail page: Plugins and connectors open in the same page layout.

  • Directory labels: Public plugins show a Verified or Community label.

  • Skills work as plugins: To use a skill, click the “+” button or type “/” in chat. You can still share skills.

Your existing connectors, skills, and plugins stay installed. If you remove a plugin that packages skills and a connector, the connector stays connected, so you'll need to disconnect it separately.

For admins

  • Your controls: Most existing controls stay in place, with the changes below. Plugin and connector controls stay mostly separate in Organization settings.

  • Plugins and connectors keep separate pages: In Organization settings, Plugins & skills and Connectors become one Plugins group, with separate pages for plugins, connectors, policy, marketplaces, and requests.

  • Skills disabled setting: Starting November 30, if Skills are disabled for your organization, plugins are also blocked in the Claude Desktop app. This matches how Claude web and Claude Code work today.

Which accounts are affected

The timing depends on your plan. The new Plugins page is available on the web and in the Claude Desktop app.

Plan                              When the change reaches you
Free, Pro, Max, and Ultra plans   Available now
Team plans                        Rolling out gradually starting November 30
Enterprise plans                  On by default, rolling out in the coming weeks

The change to the Skills disabled setting, which blocks plugins in the Claude Desktop app when Skills are off, applies to Team and Enterprise plans starting November 30.

What you need to do

Most users don't need to do anything. You can keep using the connectors, skills, and plugins already installed on your account.

Admins of organizations with Skills turned off need to turn on Skills before November 30 to keep plugins working in Claude Desktop.

If you're a user

No action is needed. To find what you've already added:

  1. Click “Plugins” in the sidebar, or go to the Plugins page (claude.ai/plugins).

  2. Open Your plugins > Show all.

  3. Use the quick filters to show plugins that contain only skills or connectors.

If you're an admin on a Team or Enterprise plan

No action is needed if Skills are enabled for your organization.

If Skills are disabled for your organization, plugins will stop working in Claude Desktop with this update because skills will be packaged into plugins. Before November 30, choose whether to keep plugins working in Claude Desktop:

  • To keep plugins available: Turn on Skills.

    • Note: This setting will be renamed Plugins on November 30.

  • To block plugins: Leave Skills off. Plugins stop working in Claude Cowork and the Code tab starting November 30.
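
If it helps to see the choice above as a rule, here is a minimal sketch of when turning Skills off blocks plugins in Claude Desktop. The function, parameter, and plan names are hypothetical and aren't part of any Claude product or API. The sketch assumes the rule takes effect on November 30, 2026, and it models only the Skills setting.

```python
from datetime import date

# Date the rule starts, per this article. Treating it as an exact cutoff is an assumption.
CUTOVER = date(2026, 11, 30)

# Hypothetical lowercase identifiers for the plans the rule applies to.
AFFECTED_PLANS = {"team", "enterprise"}


def skills_rule_blocks_desktop_plugins(plan: str, skills_enabled: bool, today: date) -> bool:
    """Hypothetical helper: True if having Skills off blocks plugins in Claude Desktop."""
    # All three conditions must hold: affected plan, Skills off, on or after the cutover.
    return plan.lower() in AFFECTED_PLANS and not skills_enabled and today >= CUTOVER


# A Team organization that leaves Skills off is blocked after the cutover.
print(skills_rule_blocks_desktop_plugins("Team", False, date(2026, 12, 1)))  # True
```

A result of False means only that this rule doesn't block plugins. Other organization controls can still apply.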

You must be an owner to enable plugins. To turn them on:

  1. Go to Organization settings > Library > Policy. Turn on Cloud code execution and file creation if it's off. Plugins require it.

  2. Turn on Skills.

    • Note: This setting will be renamed Plugins on November 30.
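
The steps above can be sketched as a short checklist that lists what's left to do for a given starting state. This is only an illustration: the function and parameter names are hypothetical, it doesn't read or change any settings, and asking an owner when you aren't one is an assumed next step.

```python
def steps_to_enable_plugins(is_owner: bool, code_execution_on: bool, skills_on: bool) -> list:
    """Hypothetical helper: return the remaining steps, in order."""
    # Both settings are already on, so nothing is left to do.
    if code_execution_on and skills_on:
        return []

    # Only an owner can enable plugins. Asking one is an assumed next step.
    if not is_owner:
        return ["Ask an owner to enable plugins"]

    steps = ["Go to Organization settings > Library > Policy"]
    # Plugins require this setting, so it comes before Skills.
    if not code_execution_on:
        steps.append("Turn on Cloud code execution and file creation")
    if not skills_on:
        steps.append("Turn on Skills")
    return steps


# An owner with both settings off gets the full list of steps.
for step in steps_to_enable_plugins(True, False, False):
    print(step)
```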

Important: If your organization uses the HIPAA configuration, your BAA doesn't cover connectors, plugins, or skills, including after an owner turns them on. Keep protected health information (PHI) out of them.
