Run your endpoint detection and response (EDR) sensor in Claude Cowork on Claude Desktop

When Claude Cowork runs on a user's computer, it runs shell commands and code in an isolated virtual machine (VM). This is true whether Cowork runs on its own or as part of the new unified Claude experience that brings chat and Cowork together. The endpoint detection and response (EDR) sensor already on that computer can't see inside the VM. This article shows IT and security admins how to run the sensor inside the VM, so activity in the VM is reported to the console your security team already uses.

Running an EDR sensor in Cowork is available in beta for Team and Enterprise plans. It's available for Claude Desktop on macOS and Windows, and for Claude Desktop connected to Amazon Bedrock, Google Cloud Vertex AI, or Microsoft Foundry.

Important: This covers only the VM on the user's computer. Cowork sessions in the cloud run on Anthropic's servers, and you can't install a sensor there.

How it works

  1. Each time the Cowork VM starts, Claude Desktop copies your vendor's sensor package into the VM and checks its signature against the approved key of the vendor you named.

  2. If the signature is valid, Claude Desktop runs the vendor's install script inside the VM, at most once per VM start. If you haven't configured the integration in your device management settings, nothing is installed.

  3. The sensor connects to your vendor's cloud and reports activity, the same way it does from the rest of the computer. The sensor can send telemetry and data out of the VM, outside the Cowork network allowlist.

The VM starts the first time something needs it, usually when a user opens Cowork, and runs until Claude quits or the user signs out.
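
The checks in steps 1 and 2 can be sketched as a small model. This is an illustration of the behavior described in this article, not Claude Desktop's code. All class, field, and function names are hypothetical, and the signature check and install script are passed in as functions because the article doesn't specify the signature format.

```python
from dataclasses import dataclass
from typing import Callable, Dict, Optional


@dataclass
class SensorSetting:
    """Hypothetical stand-in for the setting an admin deploys."""
    vendor: str
    package: bytes
    signature: bytes


class CoworkVM:
    """Hypothetical model of the install checks made at VM start."""

    def __init__(
        self,
        approved_keys: Dict[str, bytes],
        verify: Callable[[bytes, bytes, bytes], bool],
        run_installer: Callable[[bytes], None],
    ) -> None:
        self._approved_keys = approved_keys  # vendor name -> approved key
        self._verify = verify                # assumed: (key, package, signature)
        self._run_installer = run_installer
        self._ran_this_start = False

    def start(self, setting: Optional[SensorSetting]) -> str:
        # A new VM start allows the install script to run once more.
        self._ran_this_start = False
        return self.provision(setting)

    def provision(self, setting: Optional[SensorSetting]) -> str:
        if setting is None:
            return "not configured"
        if self._ran_this_start:
            return "already ran"
        # Only the key of the vendor named in the setting is accepted.
        key = self._approved_keys.get(setting.vendor)
        if key is None or not self._verify(key, setting.package, setting.signature):
            return "rejected"
        self._ran_this_start = True
        self._run_installer(setting.package)
        return "installed"
```

In this sketch, a package signed by one approved vendor is still rejected if the setting names a different vendor, because the check uses only the named vendor's key.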

Supported vendors

Claude Desktop installs a sensor package only if it's signed with the key of an approved EDR vendor.

Approved vendors:

  • AIR

  • CrowdStrike

  • Evoke Security

  • Kontext

  • Neo

  • Netzilo

  • Palo Alto Networks

  • Pluto Security

  • SentinelOne

  • Tanium

  • Upwind

  • Zscaler

If your vendor isn't listed, ask them to apply using the form in the For EDR vendors section below. If you have an Anthropic account team, let them know you need support for that vendor.

Before you start

You'll need:

  • macOS: Claude Desktop 4.4212.0 or later

  • Windows: The .msix build of Claude Desktop, 4.4212.0 or later, on Windows 10 or 11 with hardware virtualization and the Virtual Machine Platform feature turned on

  • Device management: An MDM tool for macOS, or a way to set registry policy on Windows, such as Group Policy or Intune

Once these are in place, follow your EDR vendor's setup guidance. Each vendor provides its own files and instructions.
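
If you want to check many computers at once, the macOS and Windows requirements can be turned into a simple readiness check. This is a minimal sketch, assuming your inventory tool can export each device's details. The Device record and its field names are hypothetical, and version numbers are assumed to be dot-separated integers.

```python
from dataclasses import dataclass
from typing import List, Tuple

MIN_VERSION = (4, 4212, 0)  # minimum Claude Desktop version


@dataclass
class Device:
    """Hypothetical inventory record; map it to your own export."""
    os: str                      # assumed values: "macos" or "windows"
    claude_version: str
    windows_release: int = 0     # 10 or 11; ignored on macOS
    msix_build: bool = False
    hw_virtualization: bool = False
    vm_platform: bool = False    # Virtual Machine Platform feature


def parse_version(text: str) -> Tuple[int, ...]:
    # Compare numerically: as text, "4.999.0" would sort after "4.4212.0".
    return tuple(int(part) for part in text.split("."))


def missing_requirements(device: Device) -> List[str]:
    """Return the unmet requirements; an empty list means none were found."""
    if device.os not in ("macos", "windows"):
        return ["supported operating system"]
    missing = []
    if parse_version(device.claude_version) < MIN_VERSION:
        missing.append("Claude Desktop 4.4212.0 or later")
    if device.os == "windows":
        if device.windows_release not in (10, 11):
            missing.append("Windows 10 or 11")
        if not device.msix_build:
            missing.append(".msix build")
        if not device.hw_virtualization:
            missing.append("hardware virtualization")
        if not device.vm_platform:
            missing.append("Virtual Machine Platform")
    return missing


print(missing_requirements(Device("macos", "4.999.0")))
# ['Claude Desktop 4.4212.0 or later']
```

The check doesn't cover the device management requirement or anything your vendor adds, so confirm those separately.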

Frequently asked questions

Does the integration cover Cowork sessions in the cloud?

No. Some Cowork tasks run in a cloud VM that Anthropic hosts, and your EDR sensor can't be installed there. The integration covers only the local VM on the user's computer.

What can the sensor see?

The sensor can see activity and content inside the VM, which can include prompts, files, and Claude's responses. It sends data to your EDR vendor. Anthropic doesn't receive or control that data.

Does the integration cost extra?

Anthropic doesn't charge extra for the integration during the beta. Your EDR vendor may charge for the sensor, so contact them for pricing details.

What happens if I remove the MDM settings?

Removing the settings doesn't remove a sensor that's already installed. It only stops Claude Desktop from running the package on later VM starts.
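
One way to picture this is to track two things separately: whether the package runs at a given VM start, and whether a sensor is already installed. The sketch below is a simplified model with hypothetical names, and it assumes the package signature is valid whenever the settings are present.

```python
from typing import Iterable, List, Tuple


def simulate_starts(settings_present: Iterable[bool]) -> List[Tuple[bool, bool]]:
    """Return (package_ran, sensor_installed) for each VM start.

    Hypothetical model; assumes a valid signature when settings exist.
    """
    installed = False
    history = []
    for present in settings_present:
        ran = present                  # the package runs only while configured
        installed = installed or ran   # removing settings never uninstalls
        history.append((ran, installed))
    return history


# Settings present for the first start, then removed.
print(simulate_starts([True, False]))
# [(True, True), (False, True)]
```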

How do sensor updates work?

Your vendor maintains the package. The signature covers only the package file, not updates the sensor downloads later. Signatures expire within two years, so you'll need to deploy a re-signed package from your vendor before the current signature expires.
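
A short script can help you plan for that. This is a minimal sketch, assuming you get each signature's actual expiry date from your vendor. The package names, the dates, and the 60-day lead time are made-up examples.

```python
from datetime import date, timedelta
from typing import Dict, List


def due_for_resigning(
    expiry_by_package: Dict[str, date], today: date, lead_days: int = 60
) -> List[str]:
    """List packages whose signature has expired or expires within lead_days.

    The 60-day default is an assumption; match it to your rollout time.
    """
    cutoff = today + timedelta(days=lead_days)
    return sorted(
        name for name, expires in expiry_by_package.items() if expires <= cutoff
    )


# Hypothetical package names and expiry dates.
packages = {
    "pilot-package": date(2026, 3, 1),
    "production-package": date(2027, 6, 30),
}
print(due_for_resigning(packages, today=date(2026, 1, 15)))
# ['pilot-package']
```

Two years is the upper limit, so tracking the real expiry date is safer than counting two years from deployment.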

For EDR vendors

If you're an EDR vendor and want your sensor to run in the Cowork VM, apply to join the integration.

Terms

Your organization chooses the security vendor. Your organization uses the EDR Software under its own agreement with that vendor.

The EDR Software is a Third Party Feature under your agreement with Anthropic. It is not part of Anthropic's Services.

The EDR Software can see activity and content inside the virtual machine. This can include prompts, files and Claude's responses. It sends data to the vendor. Anthropic does not receive or control that data, and the vendor does not handle it on Anthropic's behalf.

Your organization is responsible for the EDR Software. This includes testing it before you deploy it and again after any update to Claude or to the EDR Software. Anthropic is not responsible for claims that arise from a failure to test.

Your organization is responsible for claims that arise from the EDR Software, as described in your agreement with Anthropic.
