Use Personal Finance in Claude

Personal Finance lets you link your bank, credit card, loan, and investment accounts to Claude, so you can see your balances and spending on one page and ask Claude questions about your own money. This article shows you how to set up Personal Finance, link and unlink banks, and see what Claude can access.

This feature is in beta on Pro, Max, and Ultra plans in the US only. It’s available on Claude on the web, Claude Desktop, Claude for iOS, and Claude for Android. It isn’t available on Free, Team, or Enterprise plans. We’re rolling it out gradually, so you might not see it yet.

Personal Finance can only read your accounts. It can’t move, manage, or invest your money. Claude uses Plaid, a network that connects apps to banks. You sign in to your bank through Plaid, so Claude doesn’t ask for or see your bank password. Learn more in How your data is used.

Note: Claude is AI and can make mistakes. Learn more in How Claude answers questions about your money.

What you can do in Personal Finance

  • See your money on one page. Widgets show your spending, cash flow, accounts, subscriptions, upcoming bills, and short insights from Claude. You can add, edit, remove, and reorder them.

  • Ask Claude. Type a question on the Personal Finance page, select a suggested question, or ask in a regular chat. For example, “Where did my money go last month?” or “Which subscriptions am I paying for?”

Set up Personal Finance and link your bank

Follow these steps to set up Personal Finance and share your accounts with Claude:

  1. Open Claude on the web, Claude Desktop, or the mobile app.

  2. Open “Personal Finance” in the side menu. If you don’t see it, hover over “More.”

  3. Select “Get started.”

  4. Choose your goals, or skip them.

  5. Select “Continue.”

  6. Select “Link accounts with Plaid.”

  7. On “Connect Plaid to Claude,” review what Claude will be able to access.

  8. Select “Continue.”

  9. In Plaid, choose your bank, sign in to it, and choose the accounts that you want to share.

  10. Back in Claude, wait for your accounts to appear, then select “Link another account” or “Done.”

Note: Plaid opens in a new window (web), in your default browser (Claude Desktop), inside the app (iOS), or in a browser tab (Android). Finish within 10 minutes, then return to Claude right away. Transactions can take a few minutes to sync.

Link another bank

You can link up to 16 banks. When you reach the limit, you’ll need to unlink a bank before you can link another one.

  • Web and Claude Desktop: Click “Link another account” at the top of the page.

  • iOS and Android: Tap the gear icon in the top right of the page, then tap “Link another account.”

To add an account at a bank you’ve already linked, link the bank again and share every account you want Claude to read, including the ones you shared before.

If Claude says the bank is already linked

Choose one of these options:

  • Switch to the new link: The new sign-in replaces the old one, and Claude reads only the accounts you shared this time. Choose this to add an account or fix a bank.

  • Keep it as it is: Claude keeps your existing link and doesn’t link anything new.

  • Keep both: Choose this for a second login at the same bank, such as a joint or business account. If an account appears under both logins and your bank shows it the same way under each, Claude counts it once. If your bank shows it differently, it may be counted twice in your totals.

What Claude can access

For the accounts you choose to share, Claude can read:

  • Bank names

  • Account names, types, and last four digits

  • Balances and credit limits

  • Up to 24 months of transactions, including the amount, date, merchant, category, and your bank’s description

Account numbers: Plaid gives Claude only the last few digits of each account number (usually four). If your bank writes a full number into an account’s name or a transaction’s description, Claude may see it there.
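
If you want to check whether your bank puts full numbers into names or descriptions, a rough sketch like this can flag long runs of digits in text from your own statements. The function name, the eight-digit threshold, and the sample descriptions are assumptions, not part of Claude or Plaid.

```python
import re

# Assumption: eight or more digits in a row may be a full account number.
LONG_NUMBER = re.compile(r"\d{8,}")


def may_show_full_number(text):
    """Return True if the text contains a long run of digits."""
    # Join digit groups that are split by a single space or hyphen.
    compact = re.sub(r"(?<=\d)[ -](?=\d)", "", text)
    return bool(LONG_NUMBER.search(compact))


# Hypothetical transaction descriptions.
print(may_show_full_number("TRANSFER TO XXXX1234"))        # False
print(may_show_full_number("TRANSFER TO 0001 2345 6789"))  # True
```

The check is deliberately loose, so it also flags dates and reference numbers. Treat a match as a prompt to look, not as proof.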

Investments, loans, and cards: Claude reads balances and credit limits, not holdings, trades, rates, or terms. Plaid’s own screens may also ask for your consent to share investment, credit, and loan data. Today, Claude reads only the kinds of data listed above.

How your data is used

  • Your permission: When you connect Plaid, you give permission to share certain data with Claude. That data is listed in What Claude can access above.

  • Your bank login: Claude uses Plaid to connect to your bank. You sign in through Plaid, so Claude doesn’t ask for or see your bank password.

  • How Claude uses your financial data: We use this data to respond to your requests. Conversations you have with Claude in the Personal Finance hub aren’t used to train our models. For anything you share with Claude outside the hub, your privacy settings apply. The data appears in your conversation and stays in your chat history until you delete the chat, subject to our data retention practices. The service providers that host Claude for us also handle bank data. Plaid handles bank data under its own terms and privacy policy.

  • How to stop: Unlink a bank, and Claude stops reading it (see Unlink a bank). You can also disconnect Claude at my.plaid.com.

For more information, see the Anthropic Privacy Policy and the Plaid Privacy Policy. Learn more about our data handling and retention.

How Claude answers questions about your money

  • What Claude reads: Claude uses Plaid to read your bank account balances and transactions. It uses that data to answer your questions about your money.

  • Personal Finance can only read your accounts. It can’t move, manage, or invest your money.

  • Claude is AI and can make mistakes. Check important figures against your bank’s own app or statements. Learn more about incorrect or misleading responses.

  • A figure can differ from your bank’s. Balances can be a day or two old. An account you link through two logins may be counted twice. For as long as Claude can’t read a bank, the page’s spending figures leave that bank out, so a budget can show more money left than you have.
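
A small sketch shows how a bank that Claude can’t read makes a budget look roomier than it is. It assumes the amount left is simply the budget minus the spending Claude can read. The function, bank names, and amounts are hypothetical.

```python
def budget_left(budget, spending_by_bank, readable_banks):
    """Subtract only the spending from banks that can currently be read."""
    # Assumption: a simplified formula, not the widget's actual calculation.
    counted = sum(
        amount for bank, amount in spending_by_bank.items() if bank in readable_banks
    )
    return budget - counted


# Hypothetical monthly spending at two linked banks.
spending = {"Bank A": 250, "Bank B": 150}

print(budget_left(600, spending, {"Bank A", "Bank B"}))  # 200 (both banks read)
print(budget_left(600, spending, {"Bank A"}))            # 350 (Bank B left out)
```

In this example, the budget is overstated by exactly the missing bank’s spending (150).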

Personal Finance helps you understand your money. It isn’t designed to give investment advice.

Use your accounts in chats

  • Claude reads your linked accounts without asking each time, unless you change that (see Turn Plaid off or on for chats below). It asks before it links or unlinks a bank in a chat.

  • Once Claude has used your accounts in a chat, it’s designed not to save anything from that chat to memory or to search that chat later. It also leaves the chat, including its title, out of your monthly recap. In that chat, Claude can still show text and tables and make plain text files, such as .csv files. It may not be able to run code or work with Word, Excel, PowerPoint, or PDF files.

  • Claude asks before it publishes an artifact from a chat that used your linked accounts. The artifact may include data from your bank accounts. It stays until you delete it, even if you delete the chat.

  • A shared chat link shows your messages and Claude’s replies, including any figures from your accounts. It can also show a chart or artifact that Claude made.

  • Artifacts can read the linked accounts of the person who opens them, if that person has Personal Finance and allows Plaid. Any figures in an artifact, including saved ones, are shown to everyone who opens it.
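
Because Claude may not be able to run code in a chat that used your accounts, you could ask for a .csv file and total it on your own computer. This is a minimal sketch that assumes the file has date, merchant, category, and amount columns with spending as positive numbers. Those column names and the sample rows are hypothetical, so adjust them to match the file you get.

```python
import csv
import io
from collections import defaultdict
from decimal import Decimal

# Assumption: hypothetical column names and made-up rows.
SAMPLE = """date,merchant,category,amount
2025-01-03,Example Grocer,Groceries,42.10
2025-01-09,Example Streaming,Subscriptions,9.99
2025-01-17,Example Grocer,Groceries,18.40
"""


def totals_by_category(csv_file):
    """Sum the amount column for each category."""
    totals = defaultdict(Decimal)  # Decimal avoids float rounding errors on cents
    for row in csv.DictReader(csv_file):
        totals[row["category"]] += Decimal(row["amount"])
    return dict(totals)


for category, total in totals_by_category(io.StringIO(SAMPLE)).items():
    print(f"{category}: {total}")
# Groceries: 60.50
# Subscriptions: 9.99
```

To use a real file, pass open("your-file.csv", newline="") instead of the sample, then compare the totals with your bank’s statements.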

Turn Plaid off or on for chats

  • Web and Claude Desktop: Click “+” in the message box, click “Connectors,” then switch Plaid off or on.

  • iOS and Android: Tap “+” next to the message box, then “Connectors,” then “Plaid.” Under “All tools” (on Android, “Set all tools”), choose “Blocked” to turn Plaid off or “Always allow” to turn it back on. With “Needs approval,” Claude asks before each read, unless the chat is set to “Automatically approve.” Your choice also applies to new chats.
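
The three mobile settings can be sketched as a simple rule. The function and its return values are hypothetical.

```python
def plaid_read_action(setting, auto_approve=False):
    """Return what happens when Claude wants to read linked accounts (hypothetical model)."""
    if setting == "Blocked":
        return "no read"  # Blocked turns Plaid off
    if setting == "Always allow":
        return "read"
    if setting == "Needs approval":
        # Claude asks first, unless the chat approves automatically.
        return "read" if auto_approve else "ask first"
    raise ValueError(f"Unknown setting: {setting}")


print(plaid_read_action("Needs approval"))                     # ask first
print(plaid_read_action("Needs approval", auto_approve=True))  # read
```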

Sign in again to a bank

Banks sometimes end Claude’s access. The bank then shows “Sign-in expired” or “Claude’s access to this bank has ended.” To restore access:

  1. Navigate to Personal Finance.

  2. Open your linked accounts. On the web and Claude Desktop, click the three-dot menu (“...”) at the top of the page, then click “Manage linked accounts.” On iOS and Android, tap the gear icon.

  3. Select “Sign in again” on the bank.

  4. Sign in with the same bank login you used to link it.

When it works, you see “Claude can read [bank] again” and your dashboard stays as it was.

Unlink a bank

Follow these steps to unlink a bank:

  1. Navigate to Personal Finance.

  2. Open your linked accounts. On the web and Claude Desktop, click the three-dot menu (“...”) at the top of the page, then click “Manage linked accounts.” On iOS and Android, tap the gear icon.

  3. Select “Unlink” on the bank. On iOS and Android, tap the bank first to open it.

  4. Select “Unlink” again to confirm.

When you unlink a bank:

  • Claude stops reading your accounts at this bank.

  • Every account you linked with that bank login is unlinked. You can’t unlink a single account.

  • What Claude already said stays in your chats, artifacts, and shared links until you remove them. You can link the bank again later.

Important: If you unlink your last linked bank, your dashboard resets too. Your widgets, their settings (such as budgets), and your setup answers are deleted, and this can’t be undone.
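
Here’s a rough sketch of what unlinking removes and what it keeps. It’s a simplified model, assuming links are tracked per bank login. The data layout, function, and names are hypothetical and don’t reflect how Claude stores anything.

```python
def unlink(state, login):
    """Unlink one bank login in a hypothetical Personal Finance state."""
    del state["links"][login]  # every account under this login goes at once
    if not state["links"]:
        # Last linked bank: the dashboard resets.
        state["widgets"].clear()
        state["setup_answers"].clear()
    # Chats are left untouched either way.


# Hypothetical state with two bank logins.
state = {
    "links": {"Bank A": ["checking", "savings"], "Bank B": ["credit card"]},
    "widgets": ["spending", "budget"],
    "setup_answers": ["goals"],
    "chats": ["Where did my money go last month?"],
}

unlink(state, "Bank A")
print(state["widgets"])  # ['spending', 'budget']

unlink(state, "Bank B")
print(state["widgets"])  # []
print(state["chats"])    # ['Where did my money go last month?']
```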

Stop using Personal Finance

To stop using Personal Finance, unlink every bank:

  1. Navigate to Personal Finance.

  2. On the web and Claude Desktop, click the three-dot menu (“...”) at the top of the page, then click “Manage linked accounts.” On iOS and Android, tap the gear icon.

  3. Select “Unlink all banks.”

You can also disconnect Claude at my.plaid.com, Plaid’s own site for your connections. Learn more in Plaid’s steps.

If you lose a device, log it out. Learn more about managing your active sessions.

If your plan ends or you delete your account

When your paid plan ends, you can’t open Personal Finance, and Claude can’t read your accounts in chats. Your banks stay linked until you unlink them.

  • Before your plan ends: Unlink your banks if you don’t plan to come back.

  • If you subscribe again: Your banks and dashboard are as you left them. A bank may ask you to sign in again.

  • If you move to a Team or Enterprise organization: Claude unlinks your banks when you start the move.

Unlink your banks after your plan has ended

  1. On the web, click “Customize” in the sidebar (some accounts see “Plugins” instead).

  2. Click “Connectors.”

  3. If “Plaid” is listed, open it, click the button that starts with “Unlink,” and confirm.

  4. If “Plaid” isn’t listed, disconnect Claude at my.plaid.com or contact Support. Learn more in Plaid’s steps.

If you plan to delete your Claude account

When you delete your account, Claude unlinks your banks automatically. This happens after the deletion is processed.

Current limitations

  • You can link US banks only.

  • Claude can’t use your linked accounts in scheduled tasks, Cowork tasks, or Claude Code, and may not be able to use them in a project.

  • Personal Finance isn’t available in Claude Duet.

  • Data exports don’t yet include your saved Personal Finance dashboard.

Troubleshooting

| What you see | What to do |
| --- | --- |
| No “Personal Finance” in the sidebar or side menu | Check your plan, use your personal account (not a Team or Enterprise account), and update the app. Outside the US, or on a VPN that connects from another country, Personal Finance doesn’t appear until you’re back (your banks stay linked). It may also not be on for your account yet. |
| “Nothing new was linked.” or “[Bank] is already linked.” | Claude found no new account. To add one, link the bank again, and in Plaid share that account and every other account you want Claude to read. |
| A link from Claude Desktop or Android fails | Finish in the browser that Claude opened, and don’t reload Plaid’s page. From Claude Desktop, that browser must be signed in to Claude with the same account. |
| You linked a bank, but it isn’t in your linked accounts | Wait a minute or two, then open Personal Finance again. If the bank still isn’t there, Claude didn’t save it. Link the bank again, finish within 10 minutes, don’t close Plaid yourself, and return to Claude right away. |
| Transactions are missing | A new bank can take a few minutes to sync. If the bank asks for a new sign-in, select “Sign in again.” If nothing has loaded a day after you linked the bank, link it again (if Claude asks, choose “Switch to the new link”) or wait for the bank. |
| “Claude can’t read this bank.” | Don’t unlink it first. Link the bank again with “Link another account.” If Claude asks, choose “Switch to the new link” (or “Keep both” if that isn’t offered). If the old entry is still listed afterward, unlink it then. The one exception: if you already have 16 banks, unlink this bank first, then link it again. |
| Claude doesn’t use your accounts in a chat | On iOS or Android, update the app. Then ask Claude to use your linked accounts, and check that Plaid is on. You can also start a new chat outside of a project: a chat that already ran code or made files, or that started from an artifact, can’t use your accounts. If it still doesn’t work in the app, go to claude.ai in a browser and start a new chat with the same account. |
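
The fix for “Claude can’t read this bank.” depends on the order of steps, so it may help to see it as a short sketch. The function and its parameters are hypothetical; only the 16-bank limit and the option names come from this article.

```python
MAX_BANKS = 16  # the limit on linked banks


def recovery_steps(linked_banks, switch_offered=True):
    """List the steps to fix an unreadable bank (hypothetical helper)."""
    if linked_banks >= MAX_BANKS:
        # No free slot, so the bank has to be unlinked before relinking.
        return ["Unlink this bank", "Link another account"]
    choice = "Switch to the new link" if switch_offered else "Keep both"
    return [
        "Link another account",
        f"If asked, choose: {choice}",
        "If the old entry is still listed, unlink it",
    ]


print(recovery_steps(3)[0])   # Link another account
print(recovery_steps(16)[0])  # Unlink this bank
```

Relinking first also matters when this is your only bank, because unlinking your last bank resets your dashboard.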

Get help

On the web, click your initials or name in the lower left corner, then click “Get help.” Learn how to get support.

Important: Don’t share your bank login or full account numbers with anyone, including Support.
