Get started with centralized management

Centralized management gives your parent organization its own admin console at admin.claude.com, where you manage company-wide settings such as single sign-on (SSO), directory sync, verified domains, and groups in one place. This article explains what changes when you enroll, how to enroll your parent organization, and how to use each part of the console.

Centralized management is available in beta on Enterprise plans.

How parent and child organizations work

Centralized management uses two terms throughout:

  • Parent organization: Represents your company and your commercial relationship with Anthropic. Company-wide settings live here, including identity providers, domain verification, and, where applicable, your Business Associate Agreement (BAA).

  • Child organization: An individual Claude organization under the parent, such as a Claude Enterprise organization, a Team plan, or a Claude Platform organization bought directly from Anthropic. Each one has its own users, admins, and settings.

Enrolling doesn't merge your child organizations. Each one stays a separate organization with a hard data boundary, and keeps its own users, roles, and projects.

Parent organization roles

Your parent organization gets two new roles to run the console. These roles are separate from child organization permissions.

| Role | What they can do |
| --- | --- |
| Parent organization owner (new) | Everything at the parent level, including choosing who holds the owner and admin roles. Every parent organization needs at least one owner. |
| Parent organization admin (new) | Everything at the parent level except choosing owners and admins. |
| Child organization admin | Everything inside their own organization. They can't see or change parent-level settings, such as SSO enforcement. |

A parent role doesn't add someone to a child organization or let them sign in to it. A parent owner or admin who needs to work in a child organization must be added to it like any other user. Parent owners and admins can audit configuration and view compliance data across child organizations through the API. Learn more in the API keys section below.
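The split between parent roles and child organization access can be pictured as a few independent checks. This is a minimal sketch, not how the console is implemented: the `User` class, the function names, and the organization ID are hypothetical.

```python
from dataclasses import dataclass, field
from enum import Enum, auto
from typing import Optional


class ParentRole(Enum):
    OWNER = auto()
    ADMIN = auto()


@dataclass
class User:
    # Hypothetical model for illustration, not an Anthropic API object.
    parent_role: Optional[ParentRole] = None
    member_of: set[str] = field(default_factory=set)  # child organization IDs


def can_change_parent_settings(user: User) -> bool:
    # Owners and admins both manage parent-level settings.
    return user.parent_role is not None


def can_assign_parent_roles(user: User) -> bool:
    # Only owners choose who holds the owner and admin roles.
    return user.parent_role is ParentRole.OWNER


def can_sign_in_to_child(user: User, org_id: str) -> bool:
    # The parent role is ignored: only membership in the child counts.
    return org_id in user.member_of


owner = User(parent_role=ParentRole.OWNER)
print(can_assign_parent_roles(owner))          # True
print(can_sign_in_to_child(owner, "child-a"))  # False
```

The sign-in check never looks at the parent role, which is why even an owner has to be added to a child organization before working in it.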

Controls that move to the parent organization

These controls already applied at the parent level, but you managed them from child organization admin settings. After you enroll, parent owners and admins manage them once for every organization, in the parent organization console.

| Control | Now managed in | What it does |
| --- | --- | --- |
| SSO and Require SSO | Identity providers and Domains | Sign-in for your verified domains, for Claude and Console. Require SSO is set per domain. |
| Directory sync (SCIM) | Identity providers | Provisions users and groups from your identity provider. |
| Domain verification | Domains | Verifies the email domains your users sign in with. |
| Connector domain restriction | Domains | Limits connectors on your domains to accounts in your enterprise. |
| Restrict organization creation | Organizations (Security section) | Blocks new organizations, including personal accounts, on your verified domains. |
| Compliance API keys | API keys | See, disable, and delete parent-level keys created from any child organization. |
| Groups | Groups | Directory groups synced from your identity provider, plus groups created by hand. |
| Invite organizations to the parent | Organizations | Self-serve for Claude Platform organizations and Team plans on a verified domain. For Claude Enterprise organizations, contact your account team. |

Child organization admins keep everything inside their own organization: users, roles, organization settings, and organization-level security controls such as IP allowlisting and session duration.

New parent-level controls

Centralized management also adds controls that didn't exist before:

| Control | Where | What it does |
| --- | --- | --- |
| Organizations overview | Organizations | Shows every child organization in one place, with its type and ID. |
| Parent organization roles | Admin roles | Assigns the parent owners and admins who manage company-wide settings. |
| Multiple identity providers | Identity providers | Connects more than one SSO and SCIM configuration under one parent, with each domain routed to one or more of them. |
| Split domains | Domains and Identity providers | Routes one domain to more than one identity provider for sign-in, and lets you choose who sees each identity provider at sign-in. |
| Parent-level Compliance API keys | API keys | Creates parent-level keys from admin.claude.com. Child organizations can still create keys for their own organization. |

Group availability, which will let you choose which child organizations can see and use each group, hasn't launched yet. Until it does, every Enterprise child organization admin can see every group under the parent.

Current limitations

These limits apply during the beta:

  • Child organization creation: New child organizations go through your account team. There's no self-serve option.

  • Billing: Invoicing doesn't change when you enroll.

  • Cloud marketplace organizations: Claude Platform organizations bought through the AWS or Azure marketplace can't join a parent organization.

Two kinds of parent organization can't enroll:

  • Parent organizations with a HIPAA-enabled child organization

  • Parent organizations whose only child organizations are Team plans
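If you keep an inventory of your organizations, these two exclusions are easy to check before you start. This sketch covers only the two rules above. The `ChildOrg` class and the plan labels are hypothetical names chosen for illustration.

```python
from dataclasses import dataclass


@dataclass(frozen=True)
class ChildOrg:
    # Hypothetical inventory record; kind is "enterprise", "team", or "platform".
    kind: str
    hipaa_enabled: bool = False


def enrollment_blockers(children: list[ChildOrg]) -> list[str]:
    """Return the exclusions that apply to this parent organization."""
    blockers = []
    # A single HIPAA-enabled child is enough to block enrollment.
    if any(child.hipaa_enabled for child in children):
        blockers.append("has a HIPAA-enabled child organization")
    # Team plans block enrollment only when they are the only children.
    if children and all(child.kind == "team" for child in children):
        blockers.append("has only Team plans")
    return blockers


print(enrollment_blockers([ChildOrg("team"), ChildOrg("team")]))
# ['has only Team plans']
print(enrollment_blockers([ChildOrg("team"), ChildOrg("enterprise")]))
# []
```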

Enroll your parent organization

An eligible admin of any child organization can start enrollment at admin.claude.com. Eligible admins are the Primary Owner of a Claude Enterprise or Team organization and the Admins of a Console organization. Enrollment is a short approval flow in which every child organization signs off on the proposed parent organization admins. Everyone proposed who's still eligible when enrollment completes becomes a parent organization owner. Owners can add admins afterward on the Admin roles page.

Warning: Enrollment can't be undone, and it can complete as soon as someone starts setup, for example when that person administers every organization under the parent.

Before you start

If your network uses tenant restrictions, add the parent organization ID to your list of allowed organization IDs (the anthropic-allowed-org-ids header) before anyone starts setup, and keep the IDs already there. Without the parent ID, parent owners and admins on that network can't manage the parent console.

Copy the parent organization ID from Organization settings > Organization and access in Claude, or from Settings > Organization in Console. The child organizations you administer also need to be on the list, or setup may fail.
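The update adds IDs to the list without removing any. This sketch builds the new header value, assuming it is a comma-separated list of IDs. Check that format against your proxy's current configuration. The function name and the IDs are placeholders.

```python
HEADER_NAME = "anthropic-allowed-org-ids"


def updated_allowlist(current: str, parent_id: str, child_ids: list[str]) -> str:
    """Add the parent and child IDs while keeping every ID already listed."""
    # Assumption: the header value is a comma-separated list of IDs.
    existing = [part.strip() for part in current.split(",") if part.strip()]
    # dict.fromkeys drops duplicates and preserves first-seen order.
    return ",".join(dict.fromkeys([*existing, parent_id, *child_ids]))


# Placeholder IDs: copy the real ones from your organization settings.
value = updated_allowlist("child-a, child-b", "parent-1", ["child-b", "child-c"])
print(f"{HEADER_NAME}: {value}")
# anthropic-allowed-org-ids: child-a,child-b,parent-1,child-c
```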

Complete setup

  1. Go to admin.claude.com and start setup. You see the child organizations you administer.

  2. Propose parent organization admins from those organizations. Search by name, email, or organization to find people. Starting setup counts as approval for the organizations you administer.

  3. If other child organizations remain, wait for their eligible admins to review the proposal. They can nominate admins from their own organizations and approve the proposal. You can remind anyone who hasn't approved yet.

  4. When setup finishes, select "Done." The console opens on the Organizations page.

If you administer every organization under the parent, your parent organization is enrolled immediately. Otherwise, the last approval enrolls it. SSO, SCIM, verified domains, and security settings move to the parent, and each child organization keeps its own users, roles, and projects.

Changing the proposed admins asks every child organization to approve again. If an organization still hasn't approved after seven days, an eligible admin of another organization may be able to approve on its behalf.
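The approval flow can be sketched as a small state model. All class, method, and organization names here are hypothetical, and the seven-day approval on another organization's behalf is left out.

```python
class Enrollment:
    """Hypothetical model of the approval flow, for illustration only."""

    def __init__(self, child_orgs: set[str], starter_orgs: set[str], proposed: set[str]):
        self.child_orgs = set(child_orgs)
        self.proposed = set(proposed)
        # Starting setup counts as approval for the starter's organizations.
        self.approved = set(starter_orgs)

    @property
    def enrolled(self) -> bool:
        # Enrollment completes once every child organization has approved.
        return self.approved >= self.child_orgs

    def approve(self, org: str) -> None:
        self.approved.add(org)

    def change_proposal(self, proposed: set[str]) -> None:
        if self.enrolled:
            raise RuntimeError("enrollment is complete and can't be undone")
        self.proposed = set(proposed)
        # A changed proposal needs fresh approval from every organization.
        self.approved.clear()

    def owners(self, still_eligible: set[str]) -> set[str]:
        # Proposed people who are still eligible at completion become owners.
        return self.proposed & still_eligible if self.enrolled else set()


flow = Enrollment({"org-a", "org-b"}, starter_orgs={"org-a"}, proposed={"ana", "bo"})
print(flow.enrolled)  # False
flow.approve("org-b")
print(flow.enrolled)  # True
print(flow.owners(still_eligible={"ana"}))  # {'ana'}
```

If `starter_orgs` already contains every child organization, `enrolled` is true from the start, which matches immediate enrollment.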

Manage your parent organization

The console has a page for each area of your parent organization. Parent owners and admins can use all of them, but only owners can choose who holds the owner and admin roles.

General

Change the parent organization's name here. The name appears wherever the parent is named, including the organization switcher. You can also find the parent organization ID on this page.

Organizations

This page lists every child organization under the parent, with its type (for example Claude Enterprise, Claude Team, or Claude Platform) and ID.

To bring an existing organization under your parent, select "Invite" under Merge organizations. Invites are self-serve for Claude Platform organizations and Team plans on one of your verified domains. To bring a Claude Enterprise organization under the parent, contact your account team.
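The invite rules, together with the cloud marketplace limitation, can be sketched as a short decision function. It assumes the verified-domain condition applies to both Claude Platform organizations and Team plans. The function name, labels, and domains are hypothetical.

```python
def invite_route(kind: str, domain: str, verified: set[str], marketplace: bool = False) -> str:
    """Suggest how an existing organization joins the parent (hypothetical helper)."""
    # AWS and Azure marketplace Platform organizations can't join at all.
    if kind == "platform" and marketplace:
        return "not supported"
    if kind == "enterprise":
        return "contact account team"
    # Assumption: the verified-domain condition covers Platform and Team alike.
    if kind in {"platform", "team"} and domain.lower() in verified:
        return "self-serve invite"
    return "no self-serve invite"


verified_domains = {"example.com"}
print(invite_route("team", "example.com", verified_domains))        # self-serve invite
print(invite_route("enterprise", "example.com", verified_domains))  # contact account team
```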

Domains

This page holds the verified email domains for the parent, which every child organization shares. Each domain signs in through the identity provider you choose for it, or through several with split domains. A domain with no identity provider has no SSO sign-in.

To add and route a domain:

  1. Select "Add domain" and verify the domain. A verified domain can belong to only one parent organization.

  2. Select the pencil icon in the SSO sign-in at column.

  3. Select each identity provider the domain should sign in through, and clear any it should stop using.

  4. Select "Save." The change applies to sign-in as soon as you save.
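Routing works like a lookup from email domain to a list of identity providers. This is a minimal sketch with hypothetical names and domains, and it doesn't model the setting for who sees each identity provider at sign-in.

```python
class DomainRouting:
    """Hypothetical model of domain-to-identity-provider routing."""

    def __init__(self) -> None:
        self._routes: dict[str, list[str]] = {}

    def save(self, domain: str, providers: list[str]) -> None:
        # Saving replaces the selection, so cleared providers stop being used.
        self._routes[domain.lower()] = list(providers)

    def sso_options(self, email: str) -> list[str]:
        # An empty list means the domain has no SSO sign-in.
        domain = email.rpartition("@")[2].lower()
        return list(self._routes.get(domain, []))


routing = DomainRouting()
routing.save("example.com", ["idp-staff", "idp-contractors"])  # split domain
routing.save("example.org", [])                                # no provider

print(routing.sso_options("ana@example.com"))  # ['idp-staff', 'idp-contractors']
print(routing.sso_options("bo@example.org"))   # []
```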

Turn on Restrict verified-domain connectors to your enterprise to stop Claude accounts outside your enterprise from connecting supported connectors, such as Google Drive, Gmail, Microsoft 365, and Slack, with an email on your domains.

Identity providers

This page lists each SSO and SCIM configuration connected to the parent, with its sign-in status, directory sync status, and domains. Open one to manage it:

  • Single sign-on: Select "Manage SSO" to open the setup portal and review or change the SAML or OIDC connection. Below that, choose who can sign in with this identity provider and whether it's shown on the sign-in page.

  • Directory sync: Select "Set up directory sync" to open the setup portal and connect SCIM. Once it's connected, select "Resync now" to pull the latest changes. The page lists the groups syncing from your directory.

  • Domains: Shows the verified domains that sign in through this identity provider. Turn on Require SSO for Claude and Require SSO for Console to enforce SSO for those users. These settings apply per domain, and you can also change them on the Domains page.

To add, route, or remove an identity provider, see the article on setting up multiple identity providers and split domains.

API keys

This page shows parent-level keys, with each key's scopes, organization, creator, and creation date. Keys belong to the parent organization and stay active after the person who created them is removed from it. Keys scoped to a single child organization don't appear here. They stay in that organization's admin settings.

The Compliance API switch above the keys turns the Compliance API on or off for every organization under the parent. While it's off, existing API keys can't use compliance scopes.

Create a key

Creating keys requires at least one Claude Enterprise organization under the parent. Each key you create here works across every organization under the parent.

  1. Select "Create key."

  2. Name the key and select its scopes. Compliance scopes, such as read:compliance_activities, give the key access to the Compliance API. If you don't see them, turn on the Compliance API switch first, which also turns on compliance event logging for every organization under the parent. Group scopes (read:rbac_groups and write:rbac_groups) let the key read or manage groups and their members.

  3. Select "Create." A key with delete:compliance_user_data can permanently delete data in any organization under the parent, so you must confirm before that key is created.

  4. Select "Copy key" and store the key somewhere safe. You won't be able to view it again.
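The prerequisites in these steps can be sketched as a pre-check you run before creating a key. The function and its parameters are hypothetical, and it assumes that compliance scopes are the ones with "compliance" in their name, based on the scope names above.

```python
def key_request_problems(
    scopes: set[str],
    has_enterprise_child: bool,
    compliance_api_on: bool,
    confirmed: bool = False,
) -> list[str]:
    """List what would stop a parent-level key request (hypothetical helper)."""
    problems = []
    if not has_enterprise_child:
        problems.append("needs a Claude Enterprise organization under the parent")
    # Assumption: compliance scopes contain "compliance" in their name.
    if not compliance_api_on and any("compliance" in scope for scope in scopes):
        problems.append("turn on the Compliance API switch first")
    # The permanent-delete scope needs an explicit confirmation.
    if "delete:compliance_user_data" in scopes and not confirmed:
        problems.append("confirm the permanent-delete scope")
    return problems


print(key_request_problems({"read:rbac_groups"}, True, False))
# []
print(key_request_problems({"read:compliance_activities"}, True, False))
# ['turn on the Compliance API switch first']
```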

Manage keys

Select a key's actions menu to disable, re-enable, or delete it. A key you create here shows the parent organization's name in the Organization column. A key created from a child organization that works across every organization shows that organization's name with a warning icon. Those keys keep working, and you manage them here too.

Keys in child organizations

  • Child organization admins can still create keys scoped to their own organization.

  • They can't create a key that works across every organization, or turn one back on once it's disabled.

  • In Claude Enterprise organizations, Primary Owners can also create keys with read:org_audit or group scopes for their own organization. These keys still reach all of the parent's groups.

  • Keys scoped to one organization can't read sign-ins or other parent-level events, such as changes to Require SSO. To read those, use a key that works across every organization.
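These rules are useful when you audit what an existing key can reach. The sketch below uses a hypothetical `ApiKey` record and function names, and it checks reach only, not whether the key holds the scope a specific request needs.

```python
from dataclasses import dataclass
from typing import Optional

GROUP_REACHING_SCOPES = {"read:org_audit", "read:rbac_groups", "write:rbac_groups"}


@dataclass(frozen=True)
class ApiKey:
    # Hypothetical record; org is None for a key that works across every organization.
    scopes: frozenset[str]
    org: Optional[str] = None


def reaches_parent_events(key: ApiKey) -> bool:
    # Sign-ins and other parent-level events need a cross-organization key.
    return key.org is None


def reaches_all_parent_groups(key: ApiKey) -> bool:
    # These scopes reach every group, even on a key scoped to one organization.
    return bool(key.scopes & GROUP_REACHING_SCOPES)


child_key = ApiKey(frozenset({"read:rbac_groups"}), org="child-a")
print(reaches_parent_events(child_key))      # False
print(reaches_all_parent_groups(child_key))  # True
```

A key scoped to one child organization is therefore not fully confined to it when it carries group scopes.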

Security

On the Organizations page, under Security, turn on Restrict organization creation to stop anyone on your verified domains from creating a new organization, including a personal account. The Security page in the side menu lists each organization's HIPAA status.

Parent owners and admins also start domain claims here, instead of from a child organization's settings. You choose one child organization for accounts to migrate to, and the claim covers every Free, Pro, Max, and Ultra account on the domains verified at that point. Each person chooses "Bring what you can" or "Start fresh." Their personal account closes either way, and not everything can move (see What moves when you migrate). To bring their data, they need a seat in the child organization you chose. Learn more about responding to an enterprise domain claim.
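To estimate the impact of a claim, you can sketch the outcome per account. The function, labels, and addresses are hypothetical, and the sketch doesn't model which items can move.

```python
CLAIMED_PLANS = {"free", "pro", "max", "ultra"}


def claim_outcome(email: str, plan: str, verified_at_claim: set[str],
                  choice: str, has_seat: bool) -> dict[str, bool]:
    """Hypothetical helper; choice is "bring" or "fresh"."""
    domain = email.rpartition("@")[2].lower()
    # Only domains verified when the claim starts are covered.
    covered = plan in CLAIMED_PLANS and domain in verified_at_claim
    return {
        # A covered personal account closes whichever option is chosen.
        "account_closes": covered,
        # Bringing data needs a seat in the chosen child organization.
        "can_bring_data": covered and choice == "bring" and has_seat,
    }


print(claim_outcome("ana@example.com", "pro", {"example.com"}, "bring", has_seat=False))
# {'account_closes': True, 'can_bring_data': False}
```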

Session duration stays with each child organization during the beta, and each child organization keeps its own IP allowlist.

Tenant restrictions already apply to the parent console. If your network uses them, keep the parent organization ID from the General page on your list of allowed organization IDs, along with your child organization IDs, because the parent's ID doesn't cover them.

Groups

Groups are collections of users who share the same roles. They live at the parent, so one group can be given roles in any child organization. Child organization admins assign those roles inside their own organization.

  • The Groups tab shows every group under the parent, with its member count. You can filter by source and search by name.

  • Groups synced from your directory carry a SCIM badge. Open one to see its members. Its name and membership come from your identity provider.

  • Select "Add group" to create a group by hand. Open it to rename it, or to add and remove members by name or email.

  • Delete a group from its actions menu.

Note: Until group availability launches, every Enterprise child organization admin can see every group under the parent.
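One way to picture this is a single membership list at the parent, with roles recorded per child organization. This sketch uses hypothetical names and role labels. A SCIM group's membership comes from the identity provider.

```python
from dataclasses import dataclass, field


@dataclass
class Group:
    # Hypothetical model for illustration, not an Anthropic API object.
    name: str
    scim: bool = False
    members: set[str] = field(default_factory=set)
    roles_by_org: dict[str, set[str]] = field(default_factory=dict)

    def add_member(self, email: str) -> None:
        # A synced group's membership comes from the identity provider.
        if self.scim:
            raise PermissionError("membership comes from the identity provider")
        self.members.add(email)

    def assign_role(self, org: str, role: str) -> None:
        # Each child organization assigns roles for itself.
        self.roles_by_org.setdefault(org, set()).add(role)


def roles_for(email: str, org: str, group: Group) -> set[str]:
    # Members of a group share the roles it was given in that organization.
    if email in group.members:
        return group.roles_by_org.get(org, set())
    return set()


analysts = Group("analysts")
analysts.add_member("ana@example.com")
analysts.assign_role("child-a", "role-x")
print(roles_for("ana@example.com", "child-a", analysts))  # {'role-x'}
print(roles_for("ana@example.com", "child-b", analysts))  # set()
```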

Admin roles

This page lists the people who administer the parent organization. Parent owners can select "Add admin" to give someone a parent role.