Some Claude products, including Claude Duet, can use a browser hosted by Anthropic to complete tasks at a user's direction. This is known as agentic browser use. This article explains how website owners can identify traffic from these hosted browsers and choose whether to allow it.
Agentic browser use is different from Anthropic's robots (crawlers and fetchers, including ClaudeBot, Claude-User, and Claude-SearchBot). To learn about those, see Does Anthropic crawl data from the web, and how can site owners block the crawler?
How to identify agentic browser traffic
User-Agent: Requests come from a real browser running on Anthropic's infrastructure. They carry the browser's own User-Agent header, with the token Claude-Agent added to indicate that a hosted Claude agent is driving the browser.
For example:
Mozilla/5.0 (X11; Linux x86_64) AppleWebKit/537.36 (KHTML, like Gecko; compatible; Claude-Agent/1.0) Chrome/154.0.0.0 Safari/537.36
Other parts of this string can change, so match on the Claude-Agent token rather than the full string.
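As a minimal sketch, one way to match on the token in Python is shown here. The function name is hypothetical, and the exact, case-sensitive match is an assumption based on the example header.

```python
import re

# Assumption: the token is spelled exactly "Claude-Agent" (case-sensitive).
# The lookarounds reject longer names that merely contain the token.
CLAUDE_AGENT_TOKEN = re.compile(r"(?<![\w-])Claude-Agent(?![\w-])")


def claims_claude_agent(user_agent: str) -> bool:
    """Hypothetical helper: True if the header contains the Claude-Agent token."""
    return CLAUDE_AGENT_TOKEN.search(user_agent) is not None
```

Because the pattern ignores version numbers and the rest of the browser string, it keeps matching when those parts change.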
IP addresses: This traffic comes from the IP addresses published at https://claude.com/.well-known/sail, listed under Claude-Agent. These addresses may change over time, so we recommend updating your rules from this file automatically rather than hardcoding them.
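One possible way to keep the list current is a small cache that refetches the file periodically. In this sketch, the class and function names are hypothetical, the one-hour interval is an arbitrary assumption, and you supply the parse function that extracts the Claude-Agent entries, since the file format is not reproduced here.

```python
import time
import urllib.request

SAIL_URL = "https://claude.com/.well-known/sail"


def fetch_sail() -> bytes:
    """Hypothetical helper: download the raw published file."""
    with urllib.request.urlopen(SAIL_URL, timeout=10) as response:
        return response.read()


class PublishedAddresses:
    """Hypothetical cache of the addresses listed under Claude-Agent."""

    def __init__(self, parse, fetch=fetch_sail, max_age=3600, clock=time.monotonic):
        self._parse = parse      # Assumption: maps raw bytes to address strings.
        self._fetch = fetch
        self._max_age = max_age  # Assumption: refresh at most once per hour.
        self._clock = clock
        self._entries = []
        self._checked_at = None

    def get(self) -> list:
        now = self._clock()
        if self._checked_at is None or now - self._checked_at >= self._max_age:
            # Record the attempt first so a failure does not cause constant retries.
            self._checked_at = now
            try:
                self._entries = list(self._parse(self._fetch()))
            except (OSError, ValueError):
                # Network or parse error: keep the last list that loaded.
                pass
        return self._entries
```

Keeping the last good list on failure means a temporary outage does not suddenly empty your rules.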
Anyone can send the same User-Agent header, so confirm that a request came from one of the listed IP addresses before treating it as genuine. For technical details on the publication format and considerations for using it, see draft-kelley-webbotauth-sail-00. This draft is not yet a standard, so it may change over time.
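A minimal sketch of this two-part check follows. The function name is hypothetical, and it assumes you have already extracted the Claude-Agent entries from the published file as single addresses or CIDR ranges. The example ranges are reserved documentation addresses, not Anthropic's.

```python
import ipaddress


def is_verified_claude_agent(user_agent: str, client_ip: str, published) -> bool:
    """Hypothetical helper: require both the token and a listed source IP."""
    if "Claude-Agent" not in user_agent:
        return False
    try:
        address = ipaddress.ip_address(client_ip)
    except ValueError:
        return False  # A malformed address cannot be verified.
    # Some servers report IPv4 clients as IPv4-mapped IPv6 addresses.
    if address.version == 6 and address.ipv4_mapped is not None:
        address = address.ipv4_mapped
    # Assumption: each entry is a single address or a CIDR range.
    return any(address in ipaddress.ip_network(entry) for entry in published)


# Placeholder documentation ranges, not the real published addresses.
EXAMPLE_RANGES = ["192.0.2.0/24", "2001:db8::/32"]
```

If your site sits behind a proxy or CDN, pass the client address that your trusted proxy reports. A forwarding header copied directly from the request can be forged just like the User-Agent.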
Allowing or disallowing this traffic controls whether your users can ask Claude services that rely on agentic browser use to complete tasks on your website. Your preferences for Anthropic's robots (crawlers and fetchers) are independent, and you can manage them separately.
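As one possible way to enforce that choice, this sketch wraps a WSGI application. The middleware name, the is_claude_agent predicate (which you would supply to check both the token and the source IP), and the 403 response are all assumptions for illustration.

```python
def claude_agent_policy(app, is_claude_agent, allow: bool):
    """Hypothetical WSGI middleware that applies your Claude-Agent setting."""

    def wrapped(environ, start_response):
        user_agent = environ.get("HTTP_USER_AGENT", "")
        # Assumption: REMOTE_ADDR holds the real client address.
        client_ip = environ.get("REMOTE_ADDR", "")
        # Assumption: is_claude_agent verifies both the token and the IP.
        if not allow and is_claude_agent(user_agent, client_ip):
            start_response("403 Forbidden", [("Content-Type", "text/plain")])
            return [b"Agentic browser traffic is not allowed on this site.\n"]
        # All other requests pass through to the application unchanged.
        return app(environ, start_response)

    return wrapped
```

Requests from ClaudeBot, Claude-User, and Claude-SearchBot are not touched by this setting, so any rules you already have for them continue to apply.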
