Review your organization's security posture with the security center

The security center is a page in Organization settings for Claude Enterprise. It shows how your organization's Claude settings compare with Anthropic's recommended configuration across chats, Claude Cowork, and Claude Code, so your security and IT teams can review them in one place. It also shows which settings are new or recently changed.

For each control, the security center shows the current value, the recommended value where there is one, whether the control passed, and where to change the setting. It's built for the people who own your organization's Claude configuration: Claude Owners, and the IT and security teams who review how Claude is set up.

Open the security center

  1. In Claude, open your account menu and choose "Organization settings."

  2. Select "Security posture."

What the page shows

  • Control groups: controls are grouped into Org, chats, Cowork, and Claude Code, each with its own count of controls that passed. Each group covers both Organization settings and settings you manage through device management or Claude Code managed settings.

  • For each security control: its current value, its recommended value where there is one, and one of these statuses:

      • Passed: matches the recommendation.

      • Failed: doesn't match, with why it matters and where to change it.

      • Not attested: needs a person to confirm it.

      • Shown for information: reported, not judged.

  • Trends over time: how your control results have changed.

  • New and recently changed: markers on controls that were recently added or whose value recently changed.
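
The four statuses and the per-group pass counts can be sketched in a few lines of Python. This is a minimal illustration, not how the security center is built. The Control class, its fields, the function names, and the sample controls are hypothetical.

```python
from dataclasses import dataclass
from typing import Optional


@dataclass
class Control:
    # Hypothetical fields for illustration, not the product's data model.
    group: str                  # Org, chats, Cowork, or Claude Code
    name: str
    current: Optional[str]
    recommended: Optional[str]  # None: no recommendation exists
    judged: bool = True               # False: reported, not judged
    needs_confirmation: bool = False  # True: needs a person to confirm it


def status(control: Control) -> str:
    # Shown for information: reported, not judged.
    if not control.judged:
        return "Shown for information"
    # Not attested: needs a person to confirm it.
    if control.needs_confirmation:
        return "Not attested"
    return "Passed" if control.current == control.recommended else "Failed"


def passed_by_group(controls: list[Control]) -> dict[str, int]:
    """Count passed controls per group, keeping groups with zero passes."""
    counts: dict[str, int] = {}
    for control in controls:
        counts.setdefault(control.group, 0)
        if status(control) == "Passed":
            counts[control.group] += 1
    return counts


# Hypothetical placeholder controls, one per status.
controls = [
    Control("Org", "example-a", current="on", recommended="on"),
    Control("Org", "example-b", current="off", recommended="on"),
    Control("Claude Code", "example-c", current=None, recommended="on", needs_confirmation=True),
    Control("chats", "example-d", current="on", recommended=None, judged=False),
]

for control in controls:
    print(control.name, status(control))
print(passed_by_group(controls))  # {'Org': 1, 'Claude Code': 0, 'chats': 0}
```

In this sketch, only Passed adds to a group's count, so a Not attested control doesn't raise the count.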

Additional capabilities

  • Adoption and activity: figures on how your members use Claude, shown beside the controls.

  • Roles and connectors: what each of your custom roles allows across connectors and Claude features. Custom roles apply only to members whose role type is Custom.

  • Attestation: for controls the security center can't check, such as settings in your device management tool or network proxy, you can record each control's current state, accept risks, and flag issues in one place. The security center shows who attested and when.

  • Download a report: in a web browser, select "Download report" and save it as a PDF to share with auditors. The report marks which controls were checked automatically and which an Owner confirmed. It isn't a security certification.

  • Compliance API and programmatic data: when the Compliance API is enabled, you can read security center data programmatically and bring it into your security tools. When a control's status changes, an event is sent to your organization's activity feed.

Frequently asked questions

Does the security center change any of my settings?

No. It's view-only. You change each setting on its own page in Organization settings.

Why does a control say "Check manually"?

The setting is managed outside Claude's admin settings, for example in your device management tool or Claude Code managed settings, so the security center can't read it. You can attest to it instead.

Who can see the security center?

Owners and the Primary Owner can open it, as can users whose custom role includes Security posture access through role-based access control (RBAC). Some organizations, including HIPAA-ready ones, can't give Security posture access through custom roles.
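
These access rules can be summarized as a small check. It's a sketch for reasoning about who has access, not Claude's permission code. The function and its parameters are hypothetical, and it covers only the roles named above.

```python
def can_open_security_center(
    role_type: str,
    custom_permissions: frozenset[str] = frozenset(),
    custom_grant_allowed: bool = True,  # False for, e.g., HIPAA-ready orgs
) -> bool:
    # Hypothetical helper; the name and parameters are for illustration only.
    if role_type in {"Owner", "Primary Owner"}:
        return True
    if role_type == "Custom":
        # The role needs the permission, and the organization must be
        # able to grant it through custom roles.
        return custom_grant_allowed and "Security posture" in custom_permissions
    # This sketch covers only the roles named above.
    return False


posture = frozenset({"Security posture"})
print(can_open_security_center("Owner"))                   # True
print(can_open_security_center("Custom", posture))         # True
print(can_open_security_center("Custom", posture, False))  # False
```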

Important: The security center provides guidance, not a guarantee. Its checks compare your settings with Anthropic's recommended configuration, and neither the page nor its PDF report is a security certification. Results that Claude checks automatically are labeled separately from controls confirmed manually.
