# Set up multiple identity providers and split domains

If your parent organization is enrolled in centralized management, you can connect more than one identity provider and route one domain through several of them. This article explains when to use each option, how to set them up, and what happens when you remove an identity provider.

Multiple identity providers and split domains are available in beta for parent organizations enrolled in centralized management, on Enterprise plans and Claude Platform. Learn more about **[getting started with centralized management](https://support.claude.com/en/articles/18232924)**.

---

## Connect multiple identity providers

You can connect more than one identity provider to the parent organization, each with its own SSO and directory sync. An identity provider is one SSO application in your identity service, along with its SCIM provisioning if you use directory sync. Examples include an enterprise application in Microsoft Entra ID and an app integration in Okta. Two SSO applications count as two identity providers, even in the same tenant.

Each identity provider has at most one directory, which holds the users and groups it syncs through SCIM. Users sign in through their email domain’s identity provider. Users who can use more than one identity provider choose one when they sign in.

Parent organization owners and admins manage identity providers and domains. Child organization admins manage the group-to-role mappings for their own organization, choose which identity provider each mapping applies to, and see which identity provider each synced group came from.
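
To make these relationships concrete, here is a minimal sketch of them as data. It isn’t a Claude API: every class, field, function, and application name is hypothetical, and it ignores the settings that limit who sees an identity provider.

```python
from dataclasses import dataclass, field
from typing import Optional


# All names below are hypothetical, for illustration only.
@dataclass
class Directory:
    """The users and groups one identity provider syncs through SCIM."""
    users: set[str] = field(default_factory=set)
    groups: set[str] = field(default_factory=set)


@dataclass
class IdentityProvider:
    """One SSO application, with at most one directory."""
    name: str
    sso_application: str
    directory: Optional[Directory] = None  # None when directory sync isn't used


@dataclass
class ParentOrganization:
    providers: list[IdentityProvider]
    domain_routes: dict[str, list[str]]  # email domain -> identity provider names

    def providers_for(self, email: str) -> list[str]:
        """Return the identity providers that the email's domain routes to."""
        domain = email.rsplit("@", 1)[-1].lower()
        return self.domain_routes.get(domain, [])


northwind = ParentOrganization(
    providers=[
        IdentityProvider("Okta", "okta-app", Directory()),
        IdentityProvider("Microsoft Entra", "entra-app"),
    ],
    domain_routes={
        "northwind.com": ["Okta"],
        "contoso-partners.com": ["Microsoft Entra"],
    },
)

print(northwind.providers_for("jane.doe@northwind.com"))  # ['Okta']
```

The sketch models an identity provider per SSO application rather than per tenant, so two applications in one tenant would be two entries in the list.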

### When to use multiple identity providers

For example, Northwind Traders, a fictional parent organization, might connect a second identity provider:

- **To test changes:** Connect Okta Preview for northwind-sandbox.com, so admins can try changes without affecting sign-in for northwind.com.

- **For an acquired company that keeps its identity provider:** Contoso Partners signs in through Microsoft Entra on contoso-partners.com, while northwind.com signs in through Okta.

- **To move to a new identity provider in stages:** Connect the new one alongside the old one, move each domain when it’s ready, then delete the old one.

### Set up an identity provider

1. On the **Identity providers** tab, select “Add identity provider” and give it a distinct name that your users will recognize, for example “Microsoft Entra” or “SubsidiaryCo Okta”. When users at a domain can choose between two or more identity providers, the sign-in page can show this name to anyone who knows the domain, even without an account.

2. Open the new identity provider and select “Configure SSO”. In the setup portal, connect your SAML or OIDC application.

3. If you use directory sync, select “Set up directory sync” and connect SCIM in the setup portal.

4. On the **Domains** page, verify the domain if needed, then select the pencil icon in the **SSO sign-in at** column.

5. Clear the identity provider the domain uses now, if any, select the new one, and select “Save”. Sign-in changes for everyone on that domain as soon as you save.

6. For each domain, turn on **Require SSO for Claude** and **Require SSO for Console** as needed. A domain that requires SSO but has no identity provider blocks its users from signing in.

7. In each child organization’s admin settings, under **User provisioning**, choose SCIM directory sync or just-in-time (JIT) provisioning, and turn on **Enable group mappings**.

8. Select “+” on a role, then assign a group and choose its identity provider. Seat-tier mappings, available for Claude Enterprise organizations only, work the same way.
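
Because routing changes apply as soon as you save, it can help to check your plan for steps 5 and 6 first. This is a minimal sketch, assuming you write the plan down by hand. The names are hypothetical, and it assumes that either Require SSO setting is enough to flag a domain.

```python
from dataclasses import dataclass


# Hypothetical record of one domain's planned settings, not a Claude API.
@dataclass
class DomainPlan:
    providers: list[str]
    require_sso_claude: bool
    require_sso_console: bool


def blocked_domains(plan: dict[str, DomainPlan]) -> list[str]:
    """Return domains that require SSO but have no identity provider."""
    return sorted(
        name
        for name, domain in plan.items()
        # Assumption: either Require SSO setting counts as requiring SSO.
        if (domain.require_sso_claude or domain.require_sso_console)
        and not domain.providers
    )


plan = {
    "northwind.com": DomainPlan(["Okta"], True, True),
    "contoso-partners.com": DomainPlan([], True, False),
    "northwind-sandbox.com": DomainPlan([], False, False),
}

print(blocked_domains(plan))  # ['contoso-partners.com']
```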

### How identity providers affect users and groups

- Until the group availability feature is released, every Enterprise child organization admin can see every synced group from every identity provider under the parent organization, including groups from a test identity provider.

- A person is identified by their email address, so the same email address in two directories is one person. That person gets the highest matching role in the mappings table, whichever directory grants it. Removing them from one directory doesn’t remove a role that the other directory still grants.

- With JIT provisioning, a person’s role comes from the mappings of the identity provider they last signed in through.

- To rename an identity provider, open its page and select the pencil icon next to its name.
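
The role rules for directory sync and JIT provisioning can be sketched as follows. The role names, their ranking, the group names, and the functions are all hypothetical. The sketch also assumes that JIT picks the highest role when several groups match.

```python
from typing import Optional

# Hypothetical role names and ranking, lowest to highest.
ROLE_RANK = {"member": 1, "admin": 2}

Mappings = dict[tuple[str, str], str]  # (identity provider, group) -> role
Memberships = dict[str, dict[str, set[str]]]  # identity provider -> email -> groups


def highest(roles: list[str]) -> Optional[str]:
    """Return the highest-ranked role, or None if the list is empty."""
    return max(roles, key=ROLE_RANK.__getitem__, default=None)


def scim_role(email: str, memberships: Memberships, mappings: Mappings) -> Optional[str]:
    """Directory sync: take the highest matching role across every directory."""
    return highest([
        mappings[(provider, group)]
        for provider, people in memberships.items()
        for group in people.get(email, set())
        if (provider, group) in mappings
    ])


def jit_role(last_provider: str, groups: set[str], mappings: Mappings) -> Optional[str]:
    """JIT: use only the mappings of the provider from the last sign-in."""
    # Assumption: the highest role wins if several groups match.
    return highest([
        mappings[(last_provider, group)]
        for group in groups
        if (last_provider, group) in mappings
    ])


jane = "jane.doe@northwind.com"
mappings = {("Okta", "engineering"): "member", ("Microsoft Entra", "it-admins"): "admin"}
memberships = {
    "Okta": {jane: {"engineering"}},
    "Microsoft Entra": {jane: {"it-admins"}},
}

print(scim_role(jane, memberships, mappings))  # admin
# Removing Jane from the Okta directory keeps the role that Entra grants.
print(scim_role(jane, {**memberships, "Okta": {}}, mappings))  # admin
print(jit_role("Okta", {"engineering"}, mappings))  # member
```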

### Remove or turn off an identity provider

When you delete an identity provider:

- Its domain routing and group-to-role mappings are removed, and its directory is disconnected.

- Its domains keep their Require SSO settings, unless it was the last identity provider with SSO connected. Users on a domain that requires SSO and has no other identity provider with SSO set up can’t sign in until you route that domain to another one.

- Users who were members only through its directory are removed at the next sync of a remaining directory.
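
Before you delete an identity provider, you can estimate who would be removed. This sketch assumes you have each directory’s list of email addresses and a list of people who are members some other way, such as by invitation. The function, parameters, and addresses are hypothetical.

```python
def removed_at_next_sync(
    deleted: str,
    directories: dict[str, set[str]],
    other_members: set[str],
) -> set[str]:
    """Return people who were members only through the deleted directory.

    Hypothetical helper. `other_members` is an assumed input listing people
    whose membership doesn't come from a directory.
    """
    remaining = [users for name, users in directories.items() if name != deleted]
    if not remaining:
        # With no remaining directory, there is no next sync to model here.
        return set()
    still_listed = set().union(*remaining)
    return directories[deleted] - still_listed - other_members


directories = {
    "Okta": {"ana@northwind.com", "ben@northwind.com", "cy@northwind.com"},
    "Microsoft Entra": {"ben@northwind.com"},
}

removed = removed_at_next_sync("Okta", directories, {"cy@northwind.com"})
print(sorted(removed))  # ['ana@northwind.com']
```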

When you turn off SSO for an identity provider in the setup portal, Require SSO turns off on the domains that route to it and to no other identity provider with SSO set up. Users on those domains can then sign in without SSO.
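
Deleting an identity provider and turning off its SSO affect Require SSO in opposite ways, which this sketch compares for one domain. It assumes another identity provider under the parent organization still has SSO connected. All names are hypothetical.

```python
from dataclasses import dataclass, replace


# Hypothetical model of one domain, not a Claude API.
@dataclass(frozen=True)
class Domain:
    providers: frozenset[str]
    require_sso: bool


def delete_provider(domain: Domain, name: str) -> Domain:
    """Remove the routing and keep the Require SSO setting."""
    return replace(domain, providers=domain.providers - {name})


def turn_off_sso(domain: Domain, name: str, sso_ready: set[str]) -> Domain:
    """Turn off Require SSO if no other routed provider has SSO set up."""
    others = (domain.providers - {name}) & sso_ready
    if name in domain.providers and not others:
        return replace(domain, require_sso=False)
    return domain


def can_sign_in(domain: Domain, sso_ready: set[str]) -> bool:
    """Users are blocked when SSO is required and no routed provider offers it."""
    return not domain.require_sso or bool(domain.providers & sso_ready)


contoso = Domain(frozenset({"Microsoft Entra"}), require_sso=True)
still_ready = {"Okta"}  # providers with SSO set up after the change

deleted = delete_provider(contoso, "Microsoft Entra")
turned_off = turn_off_sso(contoso, "Microsoft Entra", still_ready)

print(can_sign_in(deleted, still_ready))  # False
print(can_sign_in(turned_off, still_ready))  # True
```

In this example, deleting blocks sign-in until you route the domain elsewhere, while turning off SSO lets users sign in without it.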

When you remove the last SSO connection or the last connected directory, either by turning it off or by deleting its identity provider (when another identity provider remains):

- If it was the last SSO connection, Require SSO turns off on every domain of the parent organization.

- Child organizations that used directory sync for provisioning switch to invite-only provisioning, where admins add users by invitation. If it was the last SSO connection, organizations that used JIT provisioning switch too.

- Connecting a directory later doesn’t switch provisioning modes back automatically. A child organization admin must choose SCIM directory sync or JIT again in their organization’s admin settings.

**Note:** You can’t delete the parent organization’s only identity provider. You can turn off its SSO or directory sync instead.
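
The effects of removing the last SSO or directory can be sketched as two small functions. The names are hypothetical, and the sketch reads the list as saying that directory sync organizations switch to invite-only provisioning in both cases.

```python
from enum import Enum


# Hypothetical names for the provisioning modes.
class Provisioning(Enum):
    SCIM = "SCIM directory sync"
    JIT = "just-in-time"
    INVITE_ONLY = "invite-only"


def mode_after_removal(
    mode: Provisioning, last_sso: bool, last_directory: bool
) -> Provisioning:
    """Return a child organization's provisioning mode after the removal."""
    # Assumption: losing either the last SSO or the last directory ends SCIM mode.
    if mode is Provisioning.SCIM and (last_sso or last_directory):
        return Provisioning.INVITE_ONLY
    if mode is Provisioning.JIT and last_sso:
        return Provisioning.INVITE_ONLY
    return mode


def require_sso_after_removal(require_sso: bool, last_sso: bool) -> bool:
    """Require SSO turns off on every domain when the last SSO is removed."""
    return require_sso and not last_sso


# Removing only the last directory leaves a JIT organization unchanged.
after = mode_after_removal(Provisioning.JIT, last_sso=False, last_directory=True)
print(after.value)  # just-in-time
```

No case leads out of invite-only provisioning, which matches the rule that an admin has to choose SCIM directory sync or JIT again.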

---

## Use split domains

Users on a verified domain can sign in through more than one identity provider, and you can choose who sees each identity provider on the sign-in page. Split domains change sign-in only. They don’t separate data or decide which child organization someone lands in.

### When to use split domains

For example, Northwind Traders might use split domains for:

- **One domain, two regions:** Everyone uses northwind.com. Staff in the US sign in through Okta and staff in Europe through Microsoft Entra. With each identity provider set to “Only people in its SCIM directory”, users see only their own.

- **Testing a new identity provider before rollout:** Set it to “Hidden at sign-in” and add it to northwind.com. Test sign-in from its tile in your identity provider’s app dashboard, then show it and remove the old one.

### Set up split domains

Before you start, make sure every organization under the parent uses SCIM directory sync or invite-only provisioning, not JIT provisioning. You can’t add a second identity provider to a domain while any organization uses JIT, or while Microsoft Login is turned on for that domain. To turn off Microsoft Login, or to discuss split domains with JIT provisioning, contact your account team.

1. Add each identity provider and connect its SSO and directory sync, using steps 1 to 3 of **Set up an identity provider**. Give each one a name your users will recognize, such as “Okta (US)”.

2. On each new identity provider’s page, under **Single sign-on**, choose who can sign in with it and whether it’s shown on the sign-in page. Do this before you add it to a domain, so it’s set up the way you want as soon as users at that domain can use it.

3. On the **Domains** page, select the pencil icon in the **SSO sign-in at** column.

4. Select each identity provider the domain should sign in through, clear any it should stop using, and select “Save”.

5. Map each identity provider’s groups to roles in each child organization, using steps 7 and 8 of **Set up an identity provider**.
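
The two prerequisites for these steps can be written as a quick check. This is a minimal sketch, assuming you list each organization’s provisioning mode yourself. The function, mode labels, and organization names are hypothetical.

```python
def split_domain_blockers(
    provisioning: dict[str, str], microsoft_login_on: bool
) -> list[str]:
    """List what stops a domain from getting a second identity provider.

    Hypothetical helper. `provisioning` maps each organization to an assumed
    label: "scim", "invite-only", or "jit".
    """
    blockers = [
        f"{org} uses JIT provisioning"
        for org, mode in sorted(provisioning.items())
        if mode == "jit"
    ]
    if microsoft_login_on:
        blockers.append("Microsoft Login is turned on for this domain")
    return blockers


orgs = {"Northwind US": "scim", "Northwind EU": "jit", "Sandbox": "invite-only"}

print(split_domain_blockers(orgs, microsoft_login_on=False))
# ['Northwind EU uses JIT provisioning']
```

The JIT check covers every organization under the parent, while the Microsoft Login check applies only to the domain you’re splitting.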

### What users see at sign-in

When someone is offered two or more of a domain’s identity providers, they see “Choose your identity provider” after entering their email address on claude.ai, platform.claude.com, or admin.claude.com. The page shows one button for each identity provider, labeled with its name. Claude Desktop and Claude Mobile show the same choice. Someone who is offered only one identity provider goes straight to it.
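
In other words, the next step depends only on how many identity providers the person is offered. This sketch shows that branching with a hypothetical function and hypothetical step labels.

```python
def next_step(offered: list[str]) -> tuple[str, list[str]]:
    """Return a hypothetical step label and the identity providers involved."""
    if len(offered) >= 2:
        # "Choose your identity provider", with one button per name.
        return "choose", offered
    if len(offered) == 1:
        # No choice is shown. The person goes straight to the provider.
        return "redirect", offered
    # Nothing is offered. What happens next depends on Require SSO.
    return "no-sso-option", []


print(next_step(["Okta (US)", "Microsoft Entra"]))
# ('choose', ['Okta (US)', 'Microsoft Entra'])
print(next_step(["Okta (US)"]))
# ('redirect', ['Okta (US)'])
```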

### Choose who sees an identity provider

Two settings on each identity provider’s page, under **Single sign-on**, control who can sign in with it and who sees it.

**Who can sign in with this identity provider?**

- **Everyone at its domains:** The default.

- **Only people in its SCIM directory:** Only the people its directory lists as active can sign in with it, plus your parent organization owners and the primary owner of each organization under the parent, so owners can’t lock themselves out. Parent organization admins aren’t exempt. This option needs directory sync set up for that identity provider.

A person’s email address in Claude must be the one their directory lists. Letter case doesn’t matter, but another alias for the same mailbox, such as j.doe@ for jane.doe@, doesn’t match.

People the directory doesn’t list don’t see the identity provider when they enter their email address. They can still reach it from its tile in your identity provider’s app dashboard, or from Claude Desktop’s one-click sign-in. One-click sign-in is configured with the `loginSsoOrgDomain` device management (MDM) setting and doesn’t check the directory. Either way, they’re refused after signing in, on a page that says “Access managed by your organization”. To ask for a setting that names one identity provider, contact your account team.
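
The rules for this setting can be sketched as one check that applies however the person reaches the identity provider. The function, parameters, and owner address are hypothetical, and the sketch assumes the email address belongs to one of the identity provider’s domains.

```python
def can_sign_in(
    email: str,
    directory_only: bool,
    active_in_directory: set[str],
    exempt_owners: set[str],
) -> bool:
    """Hypothetical check for "Who can sign in with this identity provider?".

    `exempt_owners` holds parent organization owners and the primary owner of
    each organization under the parent. Parent admins don't belong in it.
    Assumption: `email` is already on one of the provider's domains.
    """
    if not directory_only:
        return True  # "Everyone at its domains"
    # Letter case is ignored, but aliases aren't resolved.
    allowed = {address.lower() for address in active_in_directory | exempt_owners}
    return email.lower() in allowed


active = {"jane.doe@northwind.com"}
owners = {"owner@northwind.com"}

print(can_sign_in("Jane.Doe@northwind.com", True, active, owners))  # True
print(can_sign_in("j.doe@northwind.com", True, active, owners))  # False
print(can_sign_in("owner@northwind.com", True, active, owners))  # True
```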

**Show this identity provider on the sign-in page?**

**Hidden at sign-in** removes the identity provider from every sign-in page as soon as you select it. Users can still sign in from its tile in your identity provider’s app dashboard, if your identity provider shows one. Claude then asks them to confirm their email address.
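
Together, the two settings decide which identity providers a person is offered on the sign-in page. This sketch combines them using hypothetical names and addresses, and it leaves out the exemption for owners to stay short.

```python
from dataclasses import dataclass
from typing import Optional


# Hypothetical model of the two settings, not a Claude API.
@dataclass
class Provider:
    name: str
    hidden: bool = False  # "Hidden at sign-in"
    # None means "Everyone at its domains". A set of lowercase addresses means
    # "Only people in its SCIM directory".
    directory: Optional[set[str]] = None


def offered(providers: list[Provider], email: str) -> list[str]:
    """Return the providers shown to this address. Owners aren't modeled."""
    address = email.lower()
    return [
        p.name
        for p in providers
        if not p.hidden and (p.directory is None or address in p.directory)
    ]


northwind = [
    Provider("Okta (US)", directory={"ana@northwind.com"}),
    Provider("Microsoft Entra", directory={"ben@northwind.com"}),
    Provider("Test provider", hidden=True),
]

print(offered(northwind, "ana@northwind.com"))  # ['Okta (US)']
print(offered(northwind, "ben@northwind.com"))  # ['Microsoft Entra']
```

Hiding only changes what the sign-in page shows, so the hidden provider in this example could still be reached from its tile.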

### Things to keep in mind with split domains

- **Identity provider names are public:** When users at a domain can choose between two or more identity providers at sign-in, anyone who knows the domain can see their names, even without an account. With “Only people in its SCIM directory” on, anyone can also tell whether an email address belongs to that directory by typing it on the sign-in page.

- **Require SSO:** On a domain that requires SSO, someone who is offered no identity provider on the sign-in page can’t sign in with email or Google either. If they should have access, add them to the identity provider’s SCIM directory, or set the identity provider back to “Everyone at its domains”. Don’t hide every identity provider on such a domain unless everyone signs in from your identity provider’s app dashboard.

- **JIT provisioning:** While a domain has more than one identity provider, an organization can’t switch to JIT or join the parent organization with JIT on.
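
The Require SSO and JIT provisioning points can be checked before you change a setting. This is a minimal sketch, assuming you already know which identity providers each person would be offered. The functions, parameters, and addresses are hypothetical.

```python
def blocked_on_sign_in_page(
    offered_by_email: dict[str, list[str]], require_sso: bool
) -> list[str]:
    """Hypothetical helper: people with no way in from the sign-in page."""
    if not require_sso:
        return []
    # Sign-in from an app dashboard tile isn't modeled here.
    return sorted(email for email, names in offered_by_email.items() if not names)


def jit_allowed(domain_routes: dict[str, list[str]]) -> bool:
    """Hypothetical helper: JIT is unavailable while any domain is split."""
    return all(len(names) <= 1 for names in domain_routes.values())


offers = {"ana@northwind.com": ["Okta (US)"], "cy@northwind.com": []}
routes = {"northwind.com": ["Okta (US)", "Microsoft Entra"]}

print(blocked_on_sign_in_page(offers, require_sso=True))  # ['cy@northwind.com']
print(jit_allowed(routes))  # False
```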