Track spend by cost code with project tags

This article explains how to tag projects with the codes your organization already uses, such as a work breakdown structure (WBS) code, charge code, or client-matter number. You can then see most spend in those projects by tag, in your organization settings or through the API.

Project tags are available in beta on Claude Enterprise plans. They aren't available to organizations with a HIPAA configuration, customer-managed encryption keys (CMEK), zero data retention (ZDR, including ZDR for Claude Code), minimal data retention, or data stored outside the US. They also aren't available to organizations that route Claude Desktop through their own model provider.

Important: Project tags only work inside projects. Work outside a project doesn't get a tag.

How project tags work

Project tags use two pieces:

  • Tag: The category you report on, like cost_code or client_matter.

  • Value: The code itself, like CC-1042.

An Owner creates the tag and its values, and anyone who can edit a project can set the value for that project. Each tag holds one value per project, and a project can have up to 16 tags.
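
One way to picture these rules is a map from tag name to value. The minimal sketch below models the two limits described here: one value per tag and 16 tags per project. The set_tag helper and the values M-001 and CC-2001 are hypothetical; this is an illustration, not how Claude stores tags.

```python
MAX_TAGS_PER_PROJECT = 16  # limit stated in this article


def set_tag(tags: dict[str, str], name: str, value: str) -> dict[str, str]:
    """Hypothetical helper: return a copy of a project's tags with one value set."""
    # Only a new tag name counts against the limit.
    if name not in tags and len(tags) >= MAX_TAGS_PER_PROJECT:
        raise ValueError(f"a project can have up to {MAX_TAGS_PER_PROJECT} tags")
    # A dict holds one value per key, so a second value replaces the first.
    return {**tags, name: value}


project_tags = set_tag({}, "cost_code", "CC-1042")
project_tags = set_tag(project_tags, "client_matter", "M-001")  # made-up value
project_tags = set_tag(project_tags, "cost_code", "CC-2001")  # made-up value
print(project_tags)  # {'cost_code': 'CC-2001', 'client_matter': 'M-001'}
```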

Before you begin

  • Role required to create tags and manage their values: Primary Owner, Owner, or a custom role with Owner access

  • Role required to set a project's tags: "Can edit" access to the project

  • Role required to view spend by tag: Primary Owner, Owner, or a custom role with Analytics view and Billing view access

  • Role required to create API keys: Primary Owner

Where project tags apply

| Where the work happens | Is spend reported by project? |
| --- | --- |
| Chat in a project | Yes |
| The unified chat and Cowork experience in a project | Yes |
| Cowork task on your computer | Yes. Update to Claude Desktop 3.6556.1 or later and pick one project for the task. |
| The new version of projects (beta) | Yes, with limits |
| Claude Code in your terminal or on desktop | Yes, after you set the project for Claude Code. Requires Claude Code 2.1.305 or later, or Claude Desktop 3.6556.1 or later. |

Project tags don't apply to:

  • Claude Code on the web, except in projects on the new version

  • Claude for Office

  • Claude in Chrome

  • Claude Design

  • Claude in Slack and Microsoft Teams

  • Artifacts

  • Voice mode

  • The Claude API or the Claude Console

  • Claude Code through Amazon Bedrock, Google Cloud Vertex AI, a gateway, or an API key

Set up project tags

Project tags are on automatically for eligible organizations, with no setting to turn on. To get started, create a tag.

Create a tag and add its values

Owners can follow these steps to create a tag:

  1. Click "Create tag."

  2. Enter a name, like cost_code. Names are lowercase with no spaces, and you can't change a name later.

  3. Under Allowed values, select "Predefined values only" to have users choose from your list, or "Any value" to let them enter their own.

  4. If you selected "Predefined values only," add your list under Values. Enter one value per line, or add a single-column CSV file whose header is value.

  5. (Optional) Turn on the "Required" toggle to make users set a value on new projects.

  6. Click "Continue."

To add values later, open the tag on the Project tags page and click "Add values" or "Import CSV."
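
If your codes live in another system, you can generate the import file instead of typing it. This minimal sketch writes a single column with value as the header. The build_values_csv helper and every code other than CC-1042 are hypothetical.

```python
import csv
import io


def build_values_csv(codes: list[str]) -> str:
    """Hypothetical helper: return CSV text with a single 'value' column."""
    buffer = io.StringIO()
    writer = csv.writer(buffer, lineterminator="\n")
    writer.writerow(["value"])  # header named in this article
    seen = set()
    for code in codes:
        code = code.strip()
        # Skip blanks and repeats, keeping the original order.
        if code and code not in seen:
            seen.add(code)
            writer.writerow([code])
    return buffer.getvalue()


csv_text = build_values_csv(["CC-1042", "CC-1043", "CC-1042"])
print(csv_text)
```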

Note: Tag names and values are visible to all users in your organization, so keep sensitive information out of them.

Add a tag to a project

Anyone with "Can edit" access can add a tag to a project:

  1. Open the project.

  2. Under Tags, click "Add tag."

  3. Select the tag, then pick or enter a value.

Set the project for Claude Code

Claude Code doesn't have a project picker, so users set the project in a settings file. If no project is set, Claude Code usage isn't tagged and no warning appears, so tell your users to set one.

  1. Open the project in Claude and copy the ID that follows /project/ in its URL, stopping at any question mark.

  2. Open .claude/settings.json in a repository, or ~/.claude/settings.json to apply it across repositories.

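  3. Add the setting below, replacing PROJECT_ID with your project ID. If the file already has settings, add the key inside the existing braces instead of adding a second pair.

     { "attributionProject": "PROJECT_ID" }

  4. If you used a repository's settings file, trust the folder when Claude Code asks. The setting takes effect after that.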

Warning: Make sure the file stays valid JSON. A stray comma can break Claude Code on that computer.
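
Editing the file with a JSON parser avoids stray commas. This minimal sketch pulls the ID from a project URL and merges attributionProject into a settings file without dropping other keys. Both helper names and the example URL are hypothetical, and the ID stops at any question mark.

```python
import json
from pathlib import Path
from urllib.parse import urlparse


def project_id_from_url(url: str) -> str:
    """Hypothetical helper: return the ID that follows /project/ in a URL."""
    path = urlparse(url).path  # excludes everything from the question mark on
    marker = "/project/"
    if marker not in path:
        raise ValueError("URL has no /project/ segment")
    return path.split(marker, 1)[1]


def set_attribution_project(settings_path: Path, project_id: str) -> dict:
    """Hypothetical helper: add attributionProject and keep existing settings."""
    settings = {}
    if settings_path.exists():
        # Raises an error before anything is written if the file is invalid JSON.
        settings = json.loads(settings_path.read_text(encoding="utf-8"))
    settings["attributionProject"] = project_id
    settings_path.parent.mkdir(parents=True, exist_ok=True)
    settings_path.write_text(json.dumps(settings, indent=2) + "\n", encoding="utf-8")
    return settings


# Made-up URL for illustration.
print(project_id_from_url("https://example.com/project/abc123?tab=chats"))  # abc123
```

Pass Path(".claude/settings.json") for one repository, or Path.home() / ".claude" / "settings.json" to apply it across repositories.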

View spend by tag

Primary Owners, Owners, and custom roles with Analytics view and Billing view access can view spend by tag:

  1. Navigate to Organization settings > Usage > Spend by project.

  2. Use the "Group by" menu to select your tag.

  3. Use the "Period" and "Product" menus to narrow the results.

Data runs through the end of yesterday (UTC). To download the results, click "Export CSV."

Note: The names of private projects are shown as "Private project" on this page and in the CSV. The Analytics dashboard, the Analytics API, and the Compliance API still show their real names.

Keep these points in mind when you read the numbers:

  • Add tags before work starts. Spend only counts toward a tag once the tag takes effect, which takes about two hours. Earlier spend in that project doesn't count toward it.

  • Projects with no usage won't appear. A project shows up after it's been used in the dates you pick.

  • Reporting starts when project tags become available to your organization. Don't treat earlier dates as the full history.

  • New tags take about two hours to show up. Usage during that window may stay under the previous tag or no tag.

  • Changing a tag doesn't change past spend. Usage stays under whatever tag the project had at the time.

  • Spend outside a project shows as "Not in a project." This includes Claude Code sessions with no project set. Spend in a project with no value for the tag shows as "No tag value."

  • Amounts may not match your invoice. They're shown after your discount and before credits, and recent numbers can change until about a week after month end.

  • Usage covered by seats isn't counted. A project used mostly on seats may show little or no spend.
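
The timing and labeling rules above can be sketched as a small function that picks the label a piece of usage lands under. This is a simplified model, not Claude's reporting logic: it treats the delay as exactly two hours and assumes usage from before the first value takes effect shows as "No tag value." The spend_label helper, the project name, the dates, and CC-2001 are hypothetical.

```python
from datetime import datetime, timedelta, timezone
from typing import Optional

# Simplification: the article says "about two hours"; this treats it as exact.
DELAY = timedelta(hours=2)


def spend_label(
    project: Optional[str],
    used_at: datetime,
    history: list[tuple[datetime, str]],
) -> str:
    """Hypothetical helper: history lists (time the value was set, value)."""
    if project is None:
        return "Not in a project"
    label = "No tag value"  # assumption: label before any value takes effect
    for set_at, value in sorted(history):
        # The latest value already in effect at usage time wins.
        if set_at + DELAY <= used_at:
            label = value
    return label


def utc(day: int, hour: int) -> datetime:
    """Build a made-up November 2026 timestamp in UTC."""
    return datetime(2026, 11, day, hour, tzinfo=timezone.utc)


history = [(utc(2, 9), "CC-1042"), (utc(10, 9), "CC-2001")]
print(spend_label("audit", utc(2, 10), history))  # No tag value
print(spend_label("audit", utc(5, 12), history))  # CC-1042
print(spend_label("audit", utc(10, 12), history))  # CC-2001
print(spend_label(None, utc(10, 12), history))  # Not in a project
```

In this model, the November 5 usage stays under CC-1042 even though the project's value changes later.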

Manage tags and pull spend with the APIs

You can set tags and pull spend from your own systems. Both APIs are in beta, so paths and names may change. Your Primary Owner creates API keys in Organization settings > Organization > API.

Set tags with the Admin API

Create a key with the read:project_tags and write:project_tags scopes. The Admin API can list your tags, add values to a tag's list, and set a project's tags. It can't create tags, archive values, or create projects.

POST /v1/organizations/apps/projects/claude_proj_.../tags

Header: anthropic-beta: ce-project-tags-2026-10-09

Body: {"tags": {"cost_code": "CC-1042"}}
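
This minimal sketch assembles that request with the Python standard library. The path, beta header, and body come from this article. The base URL, the x-api-key header, and the required anthropic-version header come from the API overview, and the helper name, project ID, and key are hypothetical placeholders.

```python
import json
import urllib.request

BASE_URL = "https://api.anthropic.com"


def build_set_tags_request(
    project_id: str, tags: dict[str, str], api_key: str
) -> urllib.request.Request:
    """Hypothetical helper: build, but don't send, the request that sets tags."""
    # Catch the mistake of passing an ID that lacks the prefix shown in the path.
    if not project_id.startswith("claude_proj_"):
        raise ValueError("expected a claude_proj_ ID")
    return urllib.request.Request(
        url=f"{BASE_URL}/v1/organizations/apps/projects/{project_id}/tags",
        data=json.dumps({"tags": tags}).encode("utf-8"),
        headers={
            "anthropic-version": "2026-10-21",
            "anthropic-beta": "ce-project-tags-2026-10-09",
            "content-type": "application/json",
            "x-api-key": api_key,
        },
        method="POST",
    )


# Placeholder ID and key for illustration.
request = build_set_tags_request(
    "claude_proj_EXAMPLE", {"cost_code": "CC-1042"}, "YOUR_API_KEY"
)
print(request.get_method(), request.full_url)
```

To send it, pass the request to urllib.request.urlopen. Read the key from an environment variable or secret store rather than from source code.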

The Admin API uses the claude_proj_ ID, not the ID in the project's URL. To list IDs, call GET /v1/organizations/analytics/apps/chat/projects?date=YYYY-MM-DD with a date at least one day old. It only returns projects that had chat activity on that date. This call needs the read:analytics scope, so turn on the Analytics API and add that scope to your key.
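
Because each call only covers one date, finding a less active project may take several calls. This minimal sketch builds the request paths for a range of recent dates, starting with yesterday. The project_lookup_paths helper and the sample date are hypothetical, and it assumes yesterday counts as at least one day old.

```python
from datetime import date, timedelta
from urllib.parse import urlencode

PROJECTS_PATH = "/v1/organizations/analytics/apps/chat/projects"


def project_lookup_paths(today: date, days: int) -> list[str]:
    """Hypothetical helper: one request path per date, newest first."""
    paths = []
    # Assumption: starting one day back satisfies "at least one day old".
    for offset in range(1, days + 1):
        day = today - timedelta(days=offset)
        query = urlencode({"date": day.isoformat()})  # YYYY-MM-DD
        paths.append(f"{PROJECTS_PATH}?{query}")
    return paths


# Made-up date for illustration.
paths = project_lookup_paths(date(2026, 11, 3), days=3)
print(paths[0])  # /v1/organizations/analytics/apps/chat/projects?date=2026-11-02
```

Call each path and merge the returned IDs into a set, since a project can be active on more than one date.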

Pull spend with usage and cost reports

Turn on the Analytics API and create a key with the read:analytics scope. Daily buckets cover up to 31 days per call, so use them to pull a full month.

GET /v1/organizations/analytics/cost?starting_at=...&ending_at=...&time_bucket_width=1d&group_by[]=tags.claude_project[cost_code]&limit=1000

Header: anthropic-beta: analytics-usage-cost-2026-08-24

  • Amounts are in cents, can include fractions of a cent, and already include your discount, but may not match your invoice.

  • Each call returns up to 1000 rows. If has_more is true, keep paging or your totals will come up short.

  • Tag filter text travels in the URL, so it may appear in request logs.
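
The points above can be sketched as a loop that pages until has_more is false and sums amounts without floating-point rounding. The path, query parameters, and has_more come from this article. The response fields data, group.tags, cost.amount, and next_page, and the page parameter, come from the API docs. The helper name and the sample pages are hypothetical. The fetch argument stands in for your authenticated HTTP call, which would send the version and beta headers.

```python
from collections import defaultdict
from decimal import Decimal
from typing import Callable
from urllib.parse import urlencode

COST_PATH = "/v1/organizations/analytics/cost"


def total_by_tag(
    fetch: Callable[[str], dict], tag: str, starting_at: str, ending_at: str
) -> dict[str | None, Decimal]:
    """Hypothetical helper: total spend per tag value, converted from cents."""
    params = {
        "starting_at": starting_at,
        "ending_at": ending_at,
        "time_bucket_width": "1d",
        "group_by[]": f"tags.claude_project[{tag}]",
        "limit": 1000,
    }
    cents: dict[str | None, Decimal] = defaultdict(Decimal)
    while True:
        page = fetch(f"{COST_PATH}?{urlencode(params)}")
        for row in page["data"]:
            tags = row["group"].get("tags") or {}
            value = tags.get("claude_project", {}).get(tag)
            cents[value] += Decimal(str(row["cost"]["amount"]))
        if not page["has_more"]:
            break
        params["page"] = page["next_page"]
    return {value: total / 100 for value, total in cents.items()}


# Made-up responses that stand in for two API pages.
sample_pages = iter([
    {"data": [{"group": {"tags": {"claude_project": {"cost_code": "CC-1042"}}},
               "cost": {"amount": "1250.5"}}],
     "has_more": True, "next_page": "token-2"},
    {"data": [{"group": {"tags": {"claude_project": {"cost_code": "CC-1042"}}},
               "cost": {"amount": "249.5"}},
              {"group": {"tags": {"claude_project": {"cost_code": "CC-1043"}}},
               "cost": {"amount": "99"}}],
     "has_more": False},
])
totals = total_by_tag(lambda path: next(sample_pages), "cost_code", "START", "END")
print(totals)
```

Decimal keeps fractions of a cent exact, so round only once, after all pages are summed.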

Current limitations

  • Sharing: Tag names and values are visible to all users in your organization, so keep sensitive information out of them.

  • Editing: Anyone who can edit a project can change its tags, and can clear one unless it's required. You can't lock a tag.

  • Required tags: These only apply to new projects created on the web, so existing projects aren't affected. On the web, a required tag's value can be changed but not removed. The Admin API can still remove it.

  • Characters: Values can be up to 256 characters and can include spaces and commas. Values that rely on invisible characters, like combined emoji or some Persian or Sinhala words, are rejected.

  • Not included in this beta: Tags on a single chat or session, splitting spend across tags, renaming tags or values, and spend limits by tag.

  • The new version of projects: Only the project's creator can tag it. Upgrading a project copies its tags, but you may need to add them again to projects upgraded on or before November 30, 2026. Projects on the new version show as "Private project" in the Spend by project section of Organization settings > Usage. The Admin API can't tag them yet, and neither can organizations that require trusted devices.
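
To catch values that might be rejected before you import them, you can pre-check the character limits listed above. This minimal sketch approximates "invisible characters" with the Unicode format category (Cf), which includes the zero-width joiner and non-joiner, and counts length in code points. Both choices and the value_problems helper are assumptions, so Claude's own check may differ.

```python
import unicodedata

MAX_VALUE_LENGTH = 256  # limit stated in this article


def value_problems(value: str) -> list[str]:
    """Hypothetical helper: list reasons a tag value might be rejected."""
    problems = []
    # Assumption: length is counted in Unicode code points.
    if len(value) > MAX_VALUE_LENGTH:
        problems.append("too long")
    # Assumption: category Cf approximates the rejected invisible characters.
    if any(unicodedata.category(ch) == "Cf" for ch in value):
        problems.append("invisible character")
    return problems


print(value_problems("Acme, Phase 2"))  # []
# A combined emoji: two emoji joined by a zero-width joiner (U+200D).
print(value_problems("\U0001F468\u200D\U0001F4BB"))  # ['invisible character']
```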

Frequently asked questions

Can a project have more than one tag?

Yes, using separate tags like cost_center and client_matter, up to 16 per project. Each tag holds one value, so a project's spend can't be split across two values of the same tag.

Does Claude check our tag values?

No. A list limits what users can pick, but values aren't checked against your finance systems.

How do I turn off project tags?

Project tags don't change anything until an Owner creates a tag. To turn them off, reach out to your account team.
