Track spend by cost code with project tags

This article explains how to tag projects, chats, and sessions with the codes your organization already uses, such as a work breakdown structure (WBS) code, charge code, or client-matter number. You can then see most spend by tag, in your organization settings or through the API.

Tags on projects, chats, and sessions are available on Claude Enterprise plans. They aren't available to organizations with a HIPAA configuration, customer-managed encryption keys (CMEK), zero data retention (ZDR, including ZDR for Claude Code), minimal data retention, FERPA, Access Transparency, or data stored outside the US. They also aren't available to organizations that route Claude Desktop through their own model provider.

Important: Work in a project uses the project's tags. Work outside a project can be tagged on the chat or session.

How project tags work

Project tags use two pieces:

  • Tag: The category you report on, like cost_code or client_matter.

  • Value: The code itself, like CC-1042.

An owner creates the tag and its values, and anyone who can edit a project can set the value for that project. Each tag holds one value per project, and a project can have up to 16 tags.
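
One way to picture these rules is as a mapping from tag to value. This is a minimal sketch for illustration, not how Claude stores tags. The set_tag helper and the values CM-7 and CC-2001 are hypothetical.

```python
MAX_TAGS_PER_PROJECT = 16  # Limit stated in this article


def set_tag(project_tags: dict[str, str], tag: str, value: str) -> dict[str, str]:
    """Hypothetical helper: return a copy of project_tags with tag set to value."""
    # Changing an existing tag reuses its slot. Only a new tag counts toward the limit.
    if tag not in project_tags and len(project_tags) >= MAX_TAGS_PER_PROJECT:
        raise ValueError(f"A project can have up to {MAX_TAGS_PER_PROJECT} tags")
    return {**project_tags, tag: value}


tags = set_tag({}, "cost_code", "CC-1042")
tags = set_tag(tags, "client_matter", "CM-7")  # Hypothetical value
tags = set_tag(tags, "cost_code", "CC-2001")  # Hypothetical value, replaces CC-1042
print(tags)  # {'cost_code': 'CC-2001', 'client_matter': 'CM-7'}
```

Setting cost_code a second time replaces the first value, because each tag holds only one value per project.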

Before you begin

  • Role required to create tags and manage their values: Primary Owner, Owner, or a custom role with Owner access or with Tags set to "Can manage"

  • Role required to set a project's tags: "Can edit" access to the project

  • Role required to view spend by tag: Primary Owner, Owner, or a custom role with Analytics view and Billing view access

  • Role required to create API keys: Primary Owner

Where project tags apply

| Where the work happens | Is spend reported by project? |
| --- | --- |
| Chat in a project | Yes |
| The unified chat and Cowork experience in a project | Yes |
| Cowork task on your computer | Yes. Update to Claude Desktop 3.6556.1 or later and pick one project for the task. |
| The new version of projects (beta) | Yes, with limits |
| Claude Code in your terminal or on desktop | Yes, after you set the project for Claude Code. Requires Claude Code 2.1.305 or later (2.1.318 for the new version of projects), or Claude Desktop 3.6556.1 or later. |
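
If you keep an inventory of installed versions, you can check it against these minimums. This is a minimal sketch, assuming version numbers contain only digits and dots. The client labels and the meets_minimum helper are hypothetical.

```python
# Minimum versions from this article. The dictionary keys are hypothetical labels.
MINIMUMS = {
    "claude_code": (2, 1, 305),
    "claude_code_new_projects": (2, 1, 318),
    "claude_desktop": (3, 6556, 1),
}


def meets_minimum(client: str, version: str) -> bool:
    """Hypothetical helper: compare a dotted version number part by part."""
    # Assumption: every part of the version is an integer (no suffix like "-beta").
    installed = tuple(int(part) for part in version.split("."))
    return installed >= MINIMUMS[client]


print(meets_minimum("claude_code", "2.1.310"))  # True
print(meets_minimum("claude_code_new_projects", "2.1.310"))  # False
print(meets_minimum("claude_desktop", "19.9903.0"))  # True
```

Compare the parts as numbers rather than text. As text, "19.9903.0" sorts before "3.6556.1" and would wrongly look too old.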

Project tags don't apply to:

  • Claude Code on the web, except in projects on the new version

  • Claude for Office

  • Claude in Chrome

  • Claude Design

  • Claude in Slack and Microsoft Teams

  • Claude Meetings

  • Artifacts

  • Voice mode

  • The Claude API or the Claude Console

  • Claude Code through Amazon Bedrock, Google Cloud Vertex AI, a gateway, or an API key

Set up project tags

Project tags are on automatically for eligible organizations, with no setting to turn on. To get started, create a tag.

Create a tag and add its values

Owners can follow these steps to create a tag:

  1. Click "Create tag."

  2. Enter a name, like cost_code. Names are lowercase with no spaces, and you can't change a name later. Claude shows cost_code as "Cost code," but CSV files and the APIs use the name you entered.

  3. Under Allowed values, select "Predefined values only" to have users choose from your list, or "Any value" to let them enter their own.

  4. If you selected "Predefined values only," add your list under Values. Enter one value per line, or upload a single-column CSV file whose header is value.

  5. (Optional) Set Projects to "Required" to make users set a value on new projects.

  6. (Optional) Set Chats and sessions to "Optional" to allow the tag on chats and sessions, or "Required" to make users set a value on new ones.

  7. Click "Continue."

To add values later, open the tag on the Tags page and click "Add values" or "Import CSV."
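
If your codes live in another system, you can generate the CSV file from a list. This is a minimal sketch. The values_csv helper and the sample value "CC-4410" are hypothetical.

```python
import csv
import io


def values_csv(codes: list[str]) -> str:
    """Hypothetical helper: build a single-column CSV with "value" as the header."""
    buffer = io.StringIO()
    writer = csv.writer(buffer, lineterminator="\n")
    writer.writerow(["value"])
    # dict.fromkeys drops duplicates while keeping the original order.
    for code in dict.fromkeys(code.strip() for code in codes):
        if code:  # Skip blank entries
            writer.writerow([code])
    return buffer.getvalue()


print(values_csv(["CC-1042", "CC-1042", "CC-4410", ""]), end="")
# value
# CC-1042
# CC-4410
```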

Note: Tag names and values are visible to all users in your organization, so keep sensitive information out of them.

Add a tag to a project

Anyone with "Can edit" access can add a tag to a project:

  1. Open the project.

  2. Under Tags, click "Add tag."

  3. Select the tag, then pick or enter a value.

Tag a chat or session

A tag is off for chats and sessions by default. Owners can follow these steps to allow it:

  1. Open the tag's Tag settings.

  2. Set Chats and sessions to "Optional." To make users set a value on new chats and sessions, select "Required" instead. A required tag must be set to "Predefined values only."

To add a tag:

  1. In the message box, click "+" and select "Tags."

    1. In a chat or a new Cowork task, you can also type /tags.

    2. In a Cowork task that's already running, add tags from the menu on the task's name.

    3. In the Claude Code terminal or VS Code (2.1.345 or later), type /tags.

  2. Pick a value.

A chat can have up to five tags, with one value each. A tag applies from your next message. If Claude is still working when you change a tag, the rest of that work may count under the new tag, so wait until it finishes.

In the terminal, a conversation's tags come back when you resume it on the same computer (Claude Code 2.1.346 or later). On earlier versions or in a new conversation, run /tags again. In VS Code, run it again after you reload the window.

If /tags isn't available, restart Claude Code, or in VS Code, run Developer: Reload Window. /tags and /project need feature-flag fetching, so they don't appear when telemetry is turned off.

If a tag allows any value, you can type one on web and desktop. Admins in your organization can see it, and it stays even if you remove the tag or the chat is deleted, so don't include sensitive information.

Tags work on:

  • Chats outside projects on web and desktop, including Research

  • Claude Code in your terminal, on the web, in VS Code (2.1.345 or later), in the desktop Code tab (sessions on your computer need Claude Desktop 19.9903.0 or later), and in routines

  • Cowork, in the cloud or on your computer

Tags don't work on:

  • Chats in a project, and Claude Code with a project set. These use the project's tags.

  • Incognito chats and Claude Mobile

  • Remote Control, self-hosted runners, and Cowork scheduled tasks in the cloud

  • Everything listed under "Project tags don't apply to," other than Claude Code on the web
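
These rules decide which set of tags a piece of work counts under. This is a simplified sketch of that order of precedence as this article describes it, not Claude's own logic. The reported_value helper, its parameters, and the value CC-2001 are hypothetical.

```python
from typing import Optional


def reported_value(
    tag: str,
    project_tags: Optional[dict[str, str]],  # None means the work is outside a project
    chat_tags: dict[str, str],
    chat_tags_supported: bool = True,  # False for cases like incognito chats
) -> str:
    """Hypothetical helper: return the value that spend is grouped under."""
    if project_tags is not None:
        tags = project_tags  # Work in a project uses the project's tags
    elif chat_tags_supported:
        tags = chat_tags  # Work outside a project uses the chat or session tags
    else:
        tags = {}
    return tags.get(tag, "No tag")


chat = {"cost_code": "CC-2001"}  # Hypothetical value
print(reported_value("cost_code", {"cost_code": "CC-1042"}, chat))  # CC-1042
print(reported_value("cost_code", None, chat))  # CC-2001
print(reported_value("cost_code", None, chat, chat_tags_supported=False))  # No tag
```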

Set the project for Claude Code

In Claude Code 2.1.345 or later, sign in with your Claude account on your own computer. Then run /project with the project's ID or URL. The project stays set until Claude Code restarts. In the terminal, add --save to keep it for that folder. A project your admin set with attributionProject can't be changed this way.

Claude Code and Cowork usage on your own computer only counts toward a project you can open. If a shared settings file names a private project, share the project with everyone who uses it, or use a separate project just for tracking spend. Anyone you share a project with can see its contents. If someone can't open the project, their usage shows as "Not in a project," or as "No tag" when grouped by a tag.

You can also set the project in a settings file, using the steps below. If no project or tag is set, Claude Code usage isn't tagged. There's no warning unless your organization requires a tag, so let your users know.

  1. Open the project in Claude and copy the ID that follows /project/ in its URL, stopping at any question mark.

  2. Open .claude/settings.json in a repository, or ~/.claude/settings.json to apply it across repositories.

  3. Add the line below, using your project ID. If the file already has settings, add the attributionProject entry inside the existing braces.

  4. If you used a repository's settings file, trust the folder when Claude Code asks. The setting takes effect after that.

{ "attributionProject": "PROJECT_ID" }

Warning: Make sure the file stays valid JSON. A stray comma can break Claude Code on that computer.
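
To avoid editing the file by hand, you can script the first three steps. This is a minimal sketch, assuming the project ID contains no slash and the settings file holds a plain JSON object. Both helper functions and the sample URL are hypothetical, and the example writes to a temporary folder rather than your real settings.

```python
import json
import tempfile
from pathlib import Path
from urllib.parse import urlparse


def project_id_from_url(url: str) -> str:
    """Hypothetical helper: return the ID that follows /project/ in a URL."""
    path = urlparse(url).path  # Excludes everything from the question mark on
    _, found, rest = path.partition("/project/")
    project_id = rest.split("/")[0]  # Assumption: the ID contains no slash
    if not found or not project_id:
        raise ValueError(f"No project ID found in {url}")
    return project_id


def set_attribution_project(settings_path: Path, project_id: str) -> None:
    """Hypothetical helper: add attributionProject and keep existing settings."""
    settings = {}
    if settings_path.exists():
        # Raises an error on invalid JSON, so a broken file is left untouched.
        settings = json.loads(settings_path.read_text(encoding="utf-8"))
    settings["attributionProject"] = project_id
    settings_path.parent.mkdir(parents=True, exist_ok=True)
    settings_path.write_text(json.dumps(settings, indent=2) + "\n", encoding="utf-8")


with tempfile.TemporaryDirectory() as folder:
    path = Path(folder) / ".claude" / "settings.json"
    sample_url = "https://claude.example/project/abc123?tab=files"  # Hypothetical URL
    set_attribution_project(path, project_id_from_url(sample_url))
    saved = json.loads(path.read_text(encoding="utf-8"))
    print(saved)  # {'attributionProject': 'abc123'}
```

Parsing the file and writing it back through a JSON library rules out stray commas.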

View spend by tag

Primary Owners, Owners, and custom roles with Analytics view and Billing view access can view spend by tag:

  1. Navigate to Organization settings > Spend > Usage > Spend by tag.

  2. Use the "Group by" menu to select your tag. Each value shows how much of its spend came from projects and how much came from chats and sessions.

  3. Use the "Period" and "Product" menus to narrow the results.

Data runs through the end of yesterday (UTC). To download the results, click "Export CSV."

Note: The names of private projects are shown as "Private project" on this page and in the CSV. For classic projects, the Analytics dashboard, the Analytics API, and the Compliance API still show their real names.

Keep these points in mind when you read the numbers:

  • Add tags before work starts. Spend only counts toward a tag from the time it's added. Earlier spend in that project doesn't count toward it.

  • Projects with no usage won't appear. A project shows up after it's been used in the dates you pick.

  • Reporting starts when project tags become available to your organization. Don't treat earlier dates as the full history.

  • Recent usage can show under the previous tag or none. This is usually corrected within a few days.

  • Changing a tag doesn't change past spend. Usage stays under whatever tag the project had at the time.

  • Grouped by project, spend outside a project shows as "Not in a project." Grouped by a tag, spend with no value shows as "No tag."

  • Amounts may not match your invoice. They're shown after your discount and before credits. Past months can still change.

  • Usage covered by seats isn't counted. A project used mostly on seats may show little or no spend.
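
The timing rules are easier to see with numbers. This is a simplified sketch that counts each charge under the value a project had when the usage happened. It works in whole days for readability, which is an assumption. The spend_by_value helper, dates, amounts, and the value CC-2001 are hypothetical.

```python
from bisect import bisect_right
from collections import defaultdict
from datetime import date


def spend_by_value(
    history: list[tuple[date, str]],  # (day the value was set, value), oldest first
    usage: list[tuple[date, int]],  # (day of usage, amount in cents)
) -> dict[str, int]:
    """Hypothetical helper: total usage under the value in effect on each day."""
    starts = [start for start, _ in history]
    totals: dict[str, int] = defaultdict(int)
    for day, cents in usage:
        # Find the most recent change on or before this day. -1 means none yet.
        index = bisect_right(starts, day) - 1
        value = history[index][1] if index >= 0 else "No tag"
        totals[value] += cents
    return dict(totals)


# Hypothetical data: tagged on the 10th, changed on the 20th.
history = [(date(2026, 11, 10), "CC-1042"), (date(2026, 11, 20), "CC-2001")]
usage = [(date(2026, 11, 5), 300), (date(2026, 11, 12), 500), (date(2026, 11, 25), 200)]
print(spend_by_value(history, usage))  # {'No tag': 300, 'CC-1042': 500, 'CC-2001': 200}
```

Usage from before the tag was added stays under "No tag," and changing the value on the 20th doesn't move the usage from the 12th.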

Manage tags and pull spend with the APIs

You can set tags with the Admin API and pull spend with the Analytics API from your own systems. Both APIs are in beta, so paths and names may change. Your Primary Owner creates API keys in Organization settings > Organization > API.

Set tags with the Admin API

Create a key with the read:project_tags and write:project_tags scopes. The Admin API can list your tags, add values to a tag's list, and set a project's tags. It can't create tags, archive values, or create projects.

POST /v1/organizations/apps/projects/claude_proj_.../tags

Header: anthropic-version: 2026-10-21

Header: anthropic-beta: ce-project-tags-2026-10-09

Body: {"tags": {"cost_code": "CC-1042"}}

For classic projects, the Admin API uses the claude_proj_ ID, not the ID in the project's URL. For the new version of projects, use the chan_ ID from the URL.

To list IDs, call GET /v1/organizations/analytics/apps/chat/projects?date=YYYY-MM-DD with a date at least one day old. The call only returns projects that had chat activity on that date. It needs the read:analytics scope, so turn on the Analytics API and add that scope to your key. For the full guide, see Classify Claude Enterprise usage and cost with project tags.
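
The request to set a project's tags can be assembled in code. This is a minimal sketch that uses the path, version headers, and body from this article. The base URL, the x-api-key header, and the content-type header are assumptions, so confirm them in the full guide. The helper functions, key, and project ID are hypothetical, and the example builds the request without sending it.

```python
import json
import urllib.request

BASE_URL = "https://api.anthropic.com"  # Assumption: not stated in this article


def build_set_tags_request(
    api_key: str, project_id: str, tags: dict[str, str]
) -> urllib.request.Request:
    """Hypothetical helper: build the POST that sets a project's tags."""
    return urllib.request.Request(
        url=f"{BASE_URL}/v1/organizations/apps/projects/{project_id}/tags",
        data=json.dumps({"tags": tags}).encode("utf-8"),
        headers={
            "x-api-key": api_key,  # Assumption: how the key is passed
            "content-type": "application/json",  # Assumption: JSON body
            "anthropic-version": "2026-10-21",
            "anthropic-beta": "ce-project-tags-2026-10-09",
        },
        method="POST",
    )


def send(request: urllib.request.Request) -> bytes:
    """Hypothetical helper: send the request and return the raw response body."""
    with urllib.request.urlopen(request) as response:
        return response.read()


# Both the key and the project ID are placeholders.
request = build_set_tags_request("YOUR_KEY", "claude_proj_EXAMPLE", {"cost_code": "CC-1042"})
print(request.data.decode("utf-8"))  # {"tags": {"cost_code": "CC-1042"}}
```

To send it, use a real key and project ID and call send(request). Load the key from an environment variable or secret store rather than writing it in the script.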

Pull spend with usage and cost reports

Turn on the Analytics API and create a key with the read:analytics scope. Daily buckets cover up to 31 days per call, so use them to pull a full month. For the full guide, see Report usage and cost by project and project tag.

GET /v1/organizations/analytics/cost?starting_at=...&ending_at=...&time_bucket_width=1d&group_by[]=tags.claude_project[cost_code]&limit=1000

Header: anthropic-version: 2026-10-21

Header: anthropic-beta: analytics-usage-cost-2026-08-24

  • To group by a tag across projects, chats, and sessions, use tags.claude_apps[cost_code]. tags.claude_project[cost_code] only counts projects.

  • Amounts are in cents, can include fractions of a cent, and already include your discount, but may not match your invoice.

  • Each call returns up to 1000 rows. If has_more is true, keep paging or your totals will come up short.

  • Tag filter text travels in the URL, so it may appear in request logs.
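
Paging and fractional cents are the easiest places to lose spend from a total. This is a minimal sketch of a paging loop. The path, query parameters, and has_more come from this article. The page parameter and the data, next_page, group.tags, and cost.amount fields come from the API documentation. The helper functions and sample responses are hypothetical, and no request is sent.

```python
from collections import defaultdict
from decimal import Decimal
from typing import Callable, Optional
from urllib.parse import urlencode


def cost_path(start: str, end: str, group_by: str, page: Optional[str]) -> str:
    """Hypothetical helper: build the path and query string for one call."""
    params = {
        "starting_at": start,
        "ending_at": end,
        "time_bucket_width": "1d",  # Daily buckets cover up to 31 days per call
        "group_by[]": group_by,
        "limit": 1000,
    }
    if page is not None:
        params["page"] = page  # The next_page value from the page before
    return "/v1/organizations/analytics/cost?" + urlencode(params)


def total_cents(
    fetch: Callable[[str], dict], start: str, end: str, tag: str
) -> dict[Optional[str], Decimal]:
    """Hypothetical helper: sum amounts per tag value across every page."""
    totals: dict[Optional[str], Decimal] = defaultdict(Decimal)
    group_by = f"tags.claude_apps[{tag}]"
    page = None
    while True:
        body = fetch(cost_path(start, end, group_by, page))
        for row in body["data"]:
            tags = row["group"].get("tags") or {}
            value = tags.get("claude_apps", {}).get(tag)  # None for a row with no tag value
            totals[value] += Decimal(str(row["cost"]["amount"]))
        if not body["has_more"]:
            return dict(totals)
        page = body["next_page"]


# Hypothetical responses that stand in for two real calls.
responses = iter([
    {
        "data": [
            {
                "group": {"tags": {"claude_apps": {"cost_code": "CC-1042"}}},
                "cost": {"amount": "1250.5"},
            },
            {
                "group": {"tags": {"claude_apps": {"cost_code": "CC-2001"}}},
                "cost": {"amount": "99.25"},
            },
        ],
        "has_more": True,
        "next_page": "page_2",
    },
    {
        "data": [
            {
                "group": {"tags": {"claude_apps": {"cost_code": "CC-1042"}}},
                "cost": {"amount": "749.5"},
            },
        ],
        "has_more": False,
    },
])
totals = total_cents(lambda path: next(responses), "START", "END", "cost_code")
print(totals)  # {'CC-1042': Decimal('2000.0'), 'CC-2001': Decimal('99.25')}
```

Decimal keeps fractions of a cent exact, so round only the final totals. Stopping after the first page here would have left 749.5 cents out of CC-1042.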

Current limitations

  • Sharing: Tag names and values are visible to all users in your organization, so keep sensitive information out of them.

  • Editing: Anyone who can edit a project can change its tags, and can clear one unless it's required. You can't lock a tag.

  • Required tags:

    • For projects, these only apply to new ones created on the web, so existing projects aren't affected. On the web, a required tag's value can be changed but not removed. The Admin API can still remove it.

    • You can require up to five tags on chats and sessions, and each must be set to "Predefined values only." Claude asks for a value before the first message of a new chat, Cowork task, or Claude Code session (2.1.345 or later in the terminal and VS Code), or when someone creates a routine. It doesn't ask in existing chats or in projects.

    • It's a prompt, not a block, so some work can still go untagged. This includes work in Claude Mobile, Claude for Office, Claude in Chrome, voice mode, incognito chats, the Claude API, Remote Control, background sessions, Cowork scheduled tasks, and earlier versions of Claude Code.

  • Characters: Values can be up to 256 characters and can include spaces and commas. Values that rely on invisible characters, like combined emoji or some Persian or Sinhala words, are rejected.

  • Self-reported: People choose the project or tag for their work. Claude doesn't check that the work belongs to it.

  • Chat tags: Some background work isn't tagged, and organization and personal data exports may not include chat tags yet. If a tag can't be checked in time, the message still sends without it, and that usage can't be tagged later.

  • Research: Part of each Research run's cost isn't tagged. The chat's own messages still count under its project or tags.

  • Not included: Splitting spend across tags, renaming tags or values, and spend limits by tag.

  • The new version of projects: Only a project's creator or an Admin API key can tag it. Upgrading a project copies its tags, but projects upgraded on or before November 30, 2026 may need their tags added again. Projects on the new version show as "Private project" in the Spend by tag section of Organization settings > Spend > Usage unless your whole organization can open them. Projects protected with trusted devices can't be tagged yet.
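
You can screen values against the character limits before you import them. This is a rough sketch that checks length and flags characters in the Unicode format category (Cf), which includes the zero-width joiner used in combined emoji. Claude's own check may differ. The value_problems helper and sample values are hypothetical.

```python
import unicodedata

MAX_VALUE_LENGTH = 256  # Limit stated in this article


def value_problems(value: str) -> list[str]:
    """Hypothetical helper: list reasons a tag value might be rejected."""
    problems = []
    if len(value) > MAX_VALUE_LENGTH:
        problems.append(f"longer than {MAX_VALUE_LENGTH} characters")
    # Flag characters in the format category (Cf), such as the zero-width joiner.
    invisible = sorted(
        {f"U+{ord(char):04X}" for char in value if unicodedata.category(char) == "Cf"}
    )
    if invisible:
        problems.append("invisible characters: " + ", ".join(invisible))
    return problems


print(value_problems("CC-1042, Phase 2"))  # []
print(value_problems("CC\u200d1042"))  # ['invisible characters: U+200D']
```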

Frequently asked questions

Can a project have more than one tag?

Yes, using separate tags like cost_center and client_matter, up to 16 per project. Each tag holds one value, so a project's spend can't be split across two values of the same tag.

Does Claude check our tag values?

No. A list limits what users can pick, but values aren't checked against your finance systems.

How do I turn off project tags?

Project tags don't change anything until an Owner creates a tag. To turn them off, reach out to your account team.
