Get started with Claude Sheets

Claude Sheets is a spreadsheet built into Claude. Ask for a tracker, budget, or model, and Claude builds a working sheet that you, your team, and Claude can edit together. This guide covers creating a sheet, working in it with Claude, importing and exporting data, and sharing it.

Claude Sheets is available in beta on Pro, Max, Ultra, Team, and Enterprise plans. It’s on by default on Team plans. On Enterprise plans, it stays off until an Owner or Primary Owner turns it on in Organization settings > Artifacts.

How Claude Sheets works

A sheet is an artifact that you and Claude edit in the same cells. Claude can add tabs, write formulas that work across tabs, apply formatting and conditional formatting, and add dropdowns, checkboxes, and charts. Formulas stay in the cells, so you can see and check how each number was calculated.

When Claude changes a sheet, each edit is outlined as it lands, so you can see what changed. When other people are in the sheet, you all work in the same cells at the same time.

Every sheet you create is saved in the Artifacts tab. Learn more about artifacts and how to use them.

How Claude Sheets differs from Claude for Excel

Claude Sheets puts a spreadsheet inside Claude. Claude for Excel and Claude for Google Workspace bring Claude to the files you already keep in those apps.

Use Claude Sheets for trackers, budgets, plans, and models that you and your team build and update with Claude. If your file has to stay in Excel or Google Sheets, use Claude for Excel or Claude for Google Workspace instead. You can also import the file into Claude Sheets and export it as .xlsx.

Create a sheet

From a chat

Ask Claude for a sheet in any chat. For example:

  • “Build a campaign tracker with owners, dates, and status.”

  • “Make a hiring budget by team and quarter.”

  • “Forecast next quarter from these deals and flag what’s at risk.”

From the Artifacts tab

  1. Go to the Artifacts tab. If you have the new look, open “Library” and click “New” instead.

  2. Select the “Sheets” tile.

  3. Describe the sheet you want, or start with a blank sheet.

Tips for better results

Say what the sheet is for and what you want to track. If you already have the numbers, give them to Claude so the sheet is built from your own data.
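
If your numbers live in a script or another system, one simple way to hand them over is as CSV text with a clear header row. Here is a minimal sketch in Python. The column names, the sample rows, and the `to_csv` helper are hypothetical and only stand in for your own data.

```python
import csv
import io

# Hypothetical campaign data: names, dates, and columns are made up.
CAMPAIGNS = [
    {"campaign": "Spring launch", "owner": "Ana", "due": "2025-03-31", "status": "In progress"},
    {"campaign": "Webinar, part 1", "owner": "Raj", "due": "2025-04-15", "status": "Planned"},
]


def to_csv(rows):
    """Return the rows as CSV text, with the first row's keys as the header."""
    buffer = io.StringIO()
    writer = csv.DictWriter(buffer, fieldnames=list(rows[0]), lineterminator="\n")
    writer.writeheader()
    # The csv module quotes values that contain commas, so they stay in one column.
    writer.writerows(rows)
    return buffer.getvalue()


print(to_csv(CAMPAIGNS))
```

Descriptive headers and year-month-day dates leave less room for guessing what each column means.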

Work in your sheet

  • Ask Claude: Ask for changes, like “Add a column for budget remaining” or “Highlight anything that’s overdue.”

  • Ask about a range: Select cells and ask Claude about them, like “Why is this total higher than last month?”

  • Edit directly: Type in cells, write formulas, and format your data yourself. Claude Sheets includes over 250 functions.

  • Comment: Add comments on cells for your team.

Edit your sheet yourself

You can do everyday spreadsheet work without asking Claude:

  • Sort: Right-click a cell and open the sort menu. To sort by several columns, select “Custom sort.” You can sort for yourself or for all users of the sheet.

  • Filter: Right-click a cell in a table and select “Filter.” You can filter for yourself or for all users of the sheet.

  • Find and replace: Press Ctrl+H (Cmd+Shift+H on Mac) to find and replace text in the current tab or in the selected cells. Formula results, dropdowns, and checkboxes can’t be changed this way.

  • Charts: Select cells with numbers, then select “Insert chart” in the toolbar, or right-click and select “Make chart.” Pick a chart type to add it to your sheet.

  • Conditional formatting: Select cells, then select “Conditional formatting” in the toolbar or the right-click menu to color cells by a rule.

  • People: On Team and Enterprise plans, type @ in a cell, then select a person from your organization. A cell can hold several people: click the cell to add more.

  • Dropdowns, checkboxes, and dates: Right-click a cell, select “Insert,” then select “Dropdown,” “Checkbox,” or “Date.” Double-click a date to change it in a date picker, unless a formula calculates it.

  • Rows and columns: Right-click a row number or column letter to freeze, group, move, or resize it. To merge cells, select them, right-click, and select “Merge cells.”

  • Number formats: Select “Number format” in the toolbar to show numbers as currency, percentages, dates, and more.

  • Tables: When Claude Sheets recognizes a block of cells with a header row as a table, it gives the block a table look and keeps the header in view as you scroll.

  • Cell history: Right-click a cell and select “View history” to see recent edits to that cell or its row, who made them, and when.

  • Keyboard shortcuts: With a cell selected, press Ctrl+/ (Cmd+/ on Mac) to see the full list.
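
If you haven’t sorted by several columns before, this small Python sketch shows the usual idea behind a multi-column sort: the first column decides the order, and later columns only break ties. The sample rows and the `custom_sort` helper are hypothetical.

```python
# Hypothetical hiring budget rows.
ROWS = [
    {"team": "Sales", "quarter": "Q2", "budget": 300},
    {"team": "Design", "quarter": "Q1", "budget": 150},
    {"team": "Sales", "quarter": "Q1", "budget": 200},
]


def custom_sort(rows, columns):
    """Sort ascending by the first column, using each later column to break ties."""
    # Tuples compare item by item, so column order sets the sort priority.
    return sorted(rows, key=lambda row: tuple(row[column] for column in columns))


for row in custom_sort(ROWS, ["team", "quarter"]):
    print(row["team"], row["quarter"], row["budget"])
```

The order of the columns matters: sorting by quarter first would group all Q1 rows together instead of grouping by team.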

Ask Claude from inside the sheet

If you can edit a sheet, you don’t need the chat for every change:

  • Write a formula in plain words: Type = in a cell and describe what you want, then select “Write this formula.” Select “Keep” or “Discard” when you see the result. For something simple, like “=sum B2 to B5,” the formula may appear right away, and you can select it.

  • Fix an error: Select a cell that shows an error, then select “Fix with Claude.” Select “Keep” or “Discard” when you see the fix. If you see “Ask Claude to fix” instead, it opens the chat.

  • Describe a chart: Select your data, select “Insert chart,” describe the chart you want, and select “Make this chart.”

  • Describe a rule: Select “Conditional formatting,” type a rule like “red if over budget,” and select “Write rules.”

  • Describe a filter: Right-click a cell in a table, select “Filter,” and type which rows to show, like “overdue” or “top 10 by revenue.”

  • Ask about cells: Select cells, right-click, and select “Ask Claude.”

  • Send a comment to Claude: When you write a comment, make sure “Send to Claude” is checked.

Note: Work that Claude does in your sheet counts toward your usage limits. On Team and Enterprise plans, an admin can turn off Sheets in Organization settings > Capabilities. Some options, including comments, aren’t available to people from outside your organization.
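
A short description like “overdue” or “red if over budget” can be read in more than one way. This Python sketch spells out one plausible reading of each example, so you can see which details are worth stating. The columns, sample rows, and helper functions are hypothetical, and they don’t describe how Claude interprets your request.

```python
from datetime import date

# Hypothetical tracker rows.
ROWS = [
    {"name": "A", "due": date(2025, 1, 10), "done": False, "spent": 120, "budget": 100, "revenue": 500},
    {"name": "B", "due": date(2025, 1, 5), "done": True, "spent": 80, "budget": 100, "revenue": 900},
    {"name": "C", "due": date(2025, 2, 1), "done": False, "spent": 100, "budget": 100, "revenue": 700},
]


def over_budget(row):
    # Assumption: spending exactly the budget does not count as "over."
    return row["spent"] > row["budget"]


def overdue(rows, today):
    # Assumption: finished items are not overdue, even if their due date has passed.
    return [row for row in rows if row["due"] < today and not row["done"]]


def top_by_revenue(rows, count=10):
    # Keep the rows with the highest revenue, largest first.
    return sorted(rows, key=lambda row: row["revenue"], reverse=True)[:count]


print([row["name"] for row in overdue(ROWS, date(2025, 1, 15))])  # ['A']
```

If a detail like this matters to you, include it in your description, for example “overdue and not done.”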

Undo Claude’s changes

When Claude finishes, a card shows what Claude updated. If the card shows “Undo,” select it to take back only that change. The card disappears a few seconds after you return to the sheet, or as soon as you start working in the cells. After that, use Version history to restore an earlier version. Restoring a version also removes any edits made after it.
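
The difference between “Undo” and restoring a version shows up when someone else edits after Claude. This simplified Python model illustrates it, assuming a teammate changes a different cell while the card is still visible. The `SheetModel` class and its methods are hypothetical and aren’t how Claude Sheets stores changes.

```python
class SheetModel:
    """Hypothetical toy model of a sheet with undo and version history."""

    def __init__(self):
        self.cells = {}
        self.versions = [{}]  # One snapshot per edit, starting with an empty sheet.

    def edit(self, changes):
        """Apply changes and return the old values needed to undo them."""
        previous = {ref: self.cells.get(ref) for ref in changes}
        self.cells.update(changes)
        self.versions.append(dict(self.cells))
        return previous

    def undo(self, previous):
        """Revert only the cells touched by one edit."""
        for ref, old_value in previous.items():
            if old_value is None:
                self.cells.pop(ref, None)
            else:
                self.cells[ref] = old_value

    def restore(self, index):
        """Replace the whole sheet with an earlier snapshot."""
        self.cells = dict(self.versions[index])


def build_example():
    sheet = SheetModel()
    sheet.edit({"A1": "Budget"})                    # Your edit (version 1).
    claude_change = sheet.edit({"B1": "Remaining"})  # Claude's edit (version 2).
    sheet.edit({"C1": "Notes"})                     # A teammate's edit (version 3).
    return sheet, claude_change


undone, change = build_example()
undone.undo(change)
print(undone.cells)  # {'A1': 'Budget', 'C1': 'Notes'}

restored, _ = build_example()
restored.restore(1)
print(restored.cells)  # {'A1': 'Budget'}
```

In this model, undoing keeps the teammate’s edit, while restoring the version from before Claude’s change removes it.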

Import and export

To bring data into a sheet, you can:

  • Import a CSV file

  • Import from Google Sheets

  • Import from Excel

  • Start from a blank sheet and enter the data yourself

You can also paste data from Excel or Google Sheets. To download a sheet, export it as an .xlsx or CSV file. To continue working in another tool, use “Send to.”
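
Once you’ve exported a CSV file, you can use it in your own scripts. As a minimal sketch, this Python example totals one column. It assumes the file has a header row, holds calculated values, and may format amounts like “$1,200.50.” The sample data and the `column_total` helper are hypothetical.

```python
import csv
import io
from decimal import Decimal

# Hypothetical contents of an exported CSV file.
SAMPLE = 'team,spent\nSales,"$1,200.50"\nDesign,300\nSupport,\n'


def column_total(lines, column):
    """Sum a numeric column, skipping blank cells."""
    total = Decimal("0")
    for row in csv.DictReader(lines):
        # Assumption: amounts use "$" and comma thousands separators.
        value = row[column].replace("$", "").replace(",", "").strip()
        if value:
            total += Decimal(value)
    return total


print(column_total(io.StringIO(SAMPLE), "spent"))  # 1500.50
```

To read a real file, pass in the result of `open(path, newline="", encoding="utf-8-sig")`. Using `Decimal` avoids the rounding errors that floating-point numbers can introduce in currency totals.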

Share a sheet

Sheets are private to you when you create them. To share one, open it and click “Share.” People you give “Can edit” access can work on it alongside you and Claude. People from outside your organization can’t add comments. With “Anyone with the link,” only people signed in to Claude can open the sheet, and they can only view it. Learn more about sharing artifacts.

Usage

Claude Sheets counts toward your plan’s usage limits, like the rest of your work with Claude. Learn more about how usage and length limits work.

Turn on Claude Sheets for your organization

This section is for Owners and Primary Owners on Team and Enterprise plans.

Turn Claude Sheets on or off in Organization settings > Artifacts, under Templates. It’s on by default on Team plans and off by default on Enterprise plans. Artifacts must also be on for your organization. On Enterprise plans, once Claude Sheets is on, custom roles can limit it to specific groups. Learn more in the Artifacts admin guide for Team and Enterprise plans.
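
These settings combine to decide whether someone in your organization can use Claude Sheets. The Python sketch here restates them as one check. The `can_use_sheets` function and its parameters are hypothetical.

```python
# Default state of Claude Sheets for each organization plan.
DEFAULT_ON = {"team": True, "enterprise": False}


def can_use_sheets(plan, artifacts_on, sheets_setting=None,
                   allowed_by_custom_roles=True):
    """Hypothetical summary of the organization settings for Claude Sheets."""
    if not artifacts_on:
        return False  # Artifacts must be on for the organization.

    # None means nobody has changed the setting, so the plan default applies.
    sheets_on = DEFAULT_ON[plan] if sheets_setting is None else sheets_setting
    if not sheets_on:
        return False

    # On Enterprise plans, custom roles can limit Claude Sheets to specific groups.
    if plan == "enterprise":
        return allowed_by_custom_roles
    return True


print(can_use_sheets("team", artifacts_on=True))        # True
print(can_use_sheets("enterprise", artifacts_on=True))  # False
```

If someone can’t find Claude Sheets, checking these conditions in the same order can help you narrow down the cause.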

Current limitations

Claude Sheets is in beta and covers common spreadsheet work. We’re adding more features over time.

  • Size: A sheet can hold over 500,000 filled cells.

  • Charts: Bar, line, and pie charts are available, and Claude can generate a wide range of other chart types.

  • Features not available yet: Multi-select dropdowns and PDF export.

  • Excel features not supported: Macros, VBA, Power Query, DAX, and print layout.

  • Live data: Sheets can’t pull live data from connected apps. Docs, decks, and dashboards can’t use a sheet as a data source.

  • Platforms: Web, desktop, Claude for iOS, and Claude for Android.

  • Data controls: Claude Sheets is a beta product. It isn’t yet available to organizations with HIPAA-ready configurations. In organizations with zero data retention (ZDR) for Claude Code, Claude Sheets is available in chat and Cowork but isn’t covered by ZDR. It isn’t available in Claude Code.
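
Before you import a large or complex file, you can check it against two of these limitations. This Python sketch counts the filled cells in CSV data and looks for a VBA project inside an Excel workbook, which is a ZIP archive. It assumes macros are stored at the usual path, `xl/vbaProject.bin`. The helper names and sample data are hypothetical.

```python
import csv
import io
import zipfile


def count_filled_cells(lines):
    """Count the cells that contain something other than whitespace."""
    return sum(1 for row in csv.reader(lines) for cell in row if cell.strip())


def has_vba_project(workbook):
    """Return True if the workbook (a path or binary file object) contains VBA."""
    with zipfile.ZipFile(workbook) as archive:
        # Assumption: macros are stored at the usual path in the archive.
        return "xl/vbaProject.bin" in archive.namelist()


# Hypothetical CSV data with one empty cell.
sample = io.StringIO("team,spent\nSales,100\nDesign,\n")
print(count_filled_cells(sample))  # 5
```

A sheet can hold over 500,000 filled cells. If a workbook depends on macros, note that Claude Sheets doesn’t support macros or VBA.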
