Get started with Claude Whiteboards

Claude Whiteboards is a shared board for thinking through ideas with Claude. Talk, type, or sketch, and Claude organizes your ideas into diagrams, flows, and groups on the board. This guide covers starting a whiteboard, working on it with Claude and your team, using it in a call, and turning it into a doc or deck.

Claude Whiteboards is available in beta on Pro, Max, Ultra, Team, and Enterprise plans, on web, Claude Desktop, and Claude Mobile. On Team plans, it’s on by default. On Enterprise plans, it’s off by default and must be turned on in Organization settings > Artifacts.

Claude Whiteboards isn’t available in Claude for Teachers yet.

How Claude Whiteboards works

A whiteboard is an artifact that you, your team, and Claude work on together. Claude draws what you describe using shapes, arrows, and sections, and anyone on the board can rearrange what’s there.

A board is useful before you know what the final version should look like, such as when you’re planning a launch, laying out the options for a decision, or running a retro. When the structure is settled, Claude can turn the board into a doc or deck.

Every whiteboard you create is saved in the Artifacts tab. Learn more about artifacts and how to use them.

Start a whiteboard

From a chat

Ask Claude for a whiteboard in any chat. For example:

  • “Start a whiteboard to plan our product launch.”

  • “Put the options for this decision on a whiteboard, with the trade-offs of each.”

  • “Map this process on a whiteboard from start to finish.”

From the Artifacts tab

  1. Go to the Artifacts tab. If you have the new look, open “Library,” click “New,” and select “More.”

  2. Select the tile labeled “Whiteboard.”

  3. Type or dictate what you want to work through into the chat box, then send it.

Say it out loud

Dictate a brain dump, like a plan, a list of options, or a messy process. Claude groups related ideas, puts steps in order, and connects the ones that depend on each other. You can also type or sketch.

To dictate:

  1. Select the microphone next to the send button in the chat box.

  2. To stop, select the microphone again or press Escape. Your words stay in the chat box.

  3. Select the send button or press Return to send them to Claude.

Dictation follows your browser’s language and works in Amharic, Chinese (Simplified), Czech, Danish, Dutch, English, French, German, Greek, Hebrew, Hindi, Indonesian, Italian, Japanese, Korean, Norwegian, Polish, Portuguese, Russian, Spanish, Swahili, Swedish, Thai, Turkish, and Ukrainian.
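
If you’re not sure which language your browser is set to, most browsers report it as a language tag like “de-DE” when you enter navigator.language in the developer console. Here’s a minimal sketch that checks such a tag against the list above. The function name, the tag-to-language mapping, and the way Chinese variants are matched are assumptions for illustration, not how Claude picks a dictation language.

```python
from typing import Optional

# Assumption: each listed language is matched by its standard language code.
# Chinese is handled separately because only Simplified is listed.
LISTED_LANGUAGES = {
    "am": "Amharic", "cs": "Czech", "da": "Danish", "nl": "Dutch",
    "en": "English", "fr": "French", "de": "German", "el": "Greek",
    "he": "Hebrew", "hi": "Hindi", "id": "Indonesian", "it": "Italian",
    "ja": "Japanese", "ko": "Korean",
    # Assumption: all three Norwegian codes count as "Norwegian".
    "no": "Norwegian", "nb": "Norwegian", "nn": "Norwegian",
    "pl": "Polish", "pt": "Portuguese", "ru": "Russian", "es": "Spanish",
    "sw": "Swahili", "sv": "Swedish", "th": "Thai", "tr": "Turkish",
    "uk": "Ukrainian",
}


def dictation_language(tag: str) -> Optional[str]:
    """Hypothetical helper: return the listed language for a tag, or None."""
    primary, *rest = tag.lower().split("-")
    subtags = set(rest)
    if primary == "zh":
        # An explicit Traditional script subtag is not on the list.
        if "hant" in subtags:
            return None
        # Assumption: the Hans script or a CN/SG region means Simplified.
        if subtags & {"hans", "cn", "sg"}:
            return "Chinese (Simplified)"
        return None
    return LISTED_LANGUAGES.get(primary)


print(dictation_language("de-DE"))  # German
print(dictation_language("zh-TW"))  # None
```

A result of None means the tag doesn’t match a listed language under these assumptions.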

Work on the board with Claude

  • Reorganize the board: Ask Claude to regroup the board by theme or turn it into a timeline.

  • Find the gaps: Ask what’s missing between two steps. Claude adds its suggestions to the board for you to check.

  • Focus on one area: Drag across a region of the board to ask Claude about just that part.

Work on it together

Everyone on a board works on it in real time and can rearrange what’s there. To see what a teammate is looking at, follow them around the board.

To bring people onto a board, open it and click “Share.” People outside your organization can join if you invite them by email. On Team and Enterprise plans, the “Email invitations outside your organization” setting must be turned on in Organization settings > Artifacts. Learn more about sharing artifacts.

Turn your board into something else

When the thinking is done, ask Claude to turn the board into a doc or deck. For example: “Turn this board into a project plan.”

To continue working in another tool, use “Send to.” You can send a board to Lucid, Miro, or Zoho Vani, and we’re adding more tools over time.

To save a board as a file, click “Share,” go to “Export,” and choose PNG. You can add pictures and videos to a board, but you can’t import a board from a file.

Usage

Claude Whiteboards counts toward your plan’s usage limits, like the rest of your work with Claude.

Current limitations

Claude Whiteboards is in beta. At launch:

  • Connected apps: Claude works from what’s on the board and doesn’t use context from your connected apps.

  • Data controls: Claude Whiteboards isn’t available to organizations with HIPAA-ready configurations. In organizations with zero data retention for Claude Code, it’s available in chat and Cowork but not in Claude Code, and it isn’t covered by zero data retention.
