Set up and manage the new unified Claude experience for your Team organization

The new unified Claude experience brings chat and Cowork together on web, desktop, and mobile. Users no longer choose between chat and Cowork before they start. Every chat starts the same way, and when a task needs to run code or work with files, Claude continues the same chat in an Anthropic-managed cloud environment and returns the finished work for review.

This article explains how Team plan owners manage the new unified Claude experience, which settings apply to it, and how to manage its cost.

The new unified Claude experience is available on Team plans, where it appears in Organization settings as Chat and Cowork unified. It's on by default for new Team organizations. For eligible existing organizations, it turned on by default on December 1, 2026, unless an owner had turned it off or selected "Keep disabled."


How the new unified Claude experience works

  • One conversation, two modes. A chat moves into a Cowork cloud session when a task needs it. Users aren't asked to switch modes.

  • Longer tasks run in an isolated cloud environment. Each chat that needs one gets its own virtual machine, managed by Anthropic. After a few minutes idle, the virtual machine is stopped and its disk is saved as an encrypted snapshot. The environment expires 30 days after it was created.

  • Work moves across devices. A task started on the web can be picked up on desktop or mobile.

  • Local access stays optional. Through Claude Desktop, users can link their computers so Claude can work with local folders and applications.
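
The cloud environment's lifecycle can be sketched as three states, which shows that expiry counts from creation rather than from last use. This is an illustration only: the function and state names are hypothetical.

```python
from datetime import datetime, timedelta, timezone

LIFETIME = timedelta(days=30)      # measured from when the environment was created


def environment_state(created: datetime, idle: bool, now: datetime) -> str:
    """Hypothetical helper: classify a chat's cloud environment."""
    if now >= created + LIFETIME:
        return "expired"   # recent activity doesn't extend the lifetime
    if idle:               # idle for a few minutes
        return "snapshot"  # VM stopped, disk saved as an encrypted snapshot
    return "running"


created = datetime(2026, 12, 1, 9, 0, tzinfo=timezone.utc)
now = datetime(2026, 12, 31, 10, 0, tzinfo=timezone.utc)
# Still active, but created more than 30 days ago.
print(environment_state(created, False, now))  # expired
```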


Before you begin

The new unified Claude experience requires Cloud code execution and file creation to be on for your organization, since longer tasks run remotely.

It doesn't require Cowork or Cowork in the cloud to be on.

The new unified Claude experience isn't available yet for organizations that use zero data retention (ZDR). Learn more in Current limitations below.


Turn on the new unified Claude experience

For your whole organization

  1. Sign in to Claude as an Owner or Primary Owner.

  2. Go to Organization settings > Capabilities and turn on Chat and Cowork unified.

  3. Ask users to refresh the Claude app if they don't see the new experience right away.

When a tool is set to Always ask (previously Needs approval), scheduled tasks in the cloud may wait for approval or finish without using that tool. Scheduled tasks on a member's computer, other than Claude Code routines, behave the same way once Claude Desktop is up to date.

Default-on and deprecation dates

  • December 1, 2026: The new unified Claude experience turned on by default for your organization if no owner had turned it on or off. If an owner had already turned Chat and Cowork unified on or off, that choice stayed. If Cloud code execution and file creation was off, nothing turned on. In that case, before your organization's deprecation date, the new experience turns on as soon as you turn on Cloud code execution and file creation, unless an owner has turned off Chat and Cowork unified. To turn the new experience off, go to Organization settings > Capabilities and turn off Chat and Cowork unified.

  • February 1, 2027: The separate chat and Cowork experience ends. Your organization moves to unified Claude, and Cloud code execution and file creation is turned on even if it was previously saved as off. Before then, ask users to type "/export" in each Cowork task on their computer that they want to keep. Owners can still limit network access, connectors, scheduled tasks, and Computer access.

These dates don't apply to organizations with zero data retention.
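
The dates and settings above interact, so a short sketch of the rules for an existing, eligible organization may help. The function and parameter names are hypothetical and aren't part of any Claude API. The sketch assumes that selecting "Keep disabled" counts as an owner turning the setting off.

```python
from datetime import date
from typing import Optional

DEFAULT_ON = date(2026, 12, 1)
DEPRECATION = date(2027, 2, 1)


def unified_is_on(today: date, owner_choice: Optional[bool],
                  cloud_code_execution: bool, zdr: bool) -> bool:
    """Hypothetical helper. owner_choice is None if no owner set the toggle.

    Assumption: "Keep disabled" is passed as owner_choice=False.
    """
    if zdr:
        return False            # not available, and the dates don't apply
    if today >= DEPRECATION:
        return True             # earlier choices no longer apply
    if not cloud_code_execution:
        return False            # prerequisite is missing
    if owner_choice is not None:
        return owner_choice     # an explicit choice stays
    return today >= DEFAULT_ON  # no choice made, so the default applies


# An owner turned it off: that holds in January but not in February.
print(unified_is_on(date(2027, 1, 15), False, True, False))  # False
print(unified_is_on(date(2027, 2, 1), False, True, False))   # True
```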

The separate chat and Cowork experience isn't planned to get new features, apart from new model launches. New features are planned only for the new unified Claude experience, so if your organization has it turned off, we recommend turning it on before February 1, 2027.


Organization settings that apply to the new unified Claude experience

| Setting | Where | How it applies |
| --- | --- | --- |
| Chat and Cowork unified | Organization settings > Capabilities | Turns the new unified Claude experience on for the organization. |
| Allow network egress | Organization settings > Capabilities > Code execution | Controls which internet destinations code in the cloud environment can reach: off, package managers only, a custom list of domains, or all domains. |
| Connector policies (Blocked, Always ask) | Organization settings > Connectors | Enforced by Anthropic outside the cloud environment, on every connector call. |
| File uploads to connectors and File downloads from connectors | Organization settings > Connectors | Control whether Claude can send files to connected apps and save files from them (beta). Both are off by default. |
| Allow "Always allow" for connector tools | Organization settings > Capabilities | When off, users can't choose "Always allow" for connector tools that can make changes, so Claude asks each time. Read-only tools aren't affected. Claude might still edit a doc in Claude Docs without asking. This setting doesn't cover scheduled tasks, or tasks on a member's computer in Automatically approve mode. To limit a tool in scheduled tasks in the cloud, set it to Always ask or Blocked. |
| Allow "Skip all approvals" mode | Organization settings > Capabilities | When off, users can't choose "Skip all approvals" for scheduled tasks and the built-in browser. |
| Allow "Automatically approve" mode | Organization settings > Capabilities | When off, "Automatically approve" doesn't appear in users' mode selector. |
| Share chats and Share cloud sessions | Organization settings > Data and privacy | A chat that has used its cloud environment can be shared only when both settings are on. |
| Computer access | Organization settings > Capabilities | When off, web, mobile, and scheduled tasks can't use a user's linked computer. |
| Computer use (beta) | Organization settings > Capabilities | Lets Claude use a user's computer through Claude Desktop. Off by default. This is rolling out to organizations gradually. Learn more in Set up computer use for Team and Enterprise plans. |
| Require trusted devices | Organization settings > Capabilities | Requires users to verify each new device before it can connect to Claude on their computer remotely. |
| Scheduled tasks | Organization settings > Capabilities | When off, scheduled tasks that run remotely are disabled for your organization. |
| OpenTelemetry | Organization settings > Data and privacy | If you've set up OpenTelemetry export, a chat's cloud session sends the same events as other cloud sessions. |
| Device policy for Claude Desktop | Your device management (MDM) tool | On managed computers, can disable local MCP servers and desktop extensions, and can turn off computer use. |

For recommended security settings, see Unified Claude and Cowork security best practices.
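
As a rough illustration of how three of these settings (network egress, "Always allow," and sharing) decide an outcome, here is a minimal sketch. All function and mode names are hypothetical.

```python
def egress_allowed(mode: str, is_package_manager: bool, on_custom_list: bool = False) -> bool:
    """Hypothetical check for Allow network egress."""
    if mode == "all":
        return True
    if mode == "package_managers":
        return is_package_manager
    if mode == "custom":
        return on_custom_list
    return False  # "off"


def can_choose_always_allow(setting_on: bool, read_only: bool) -> bool:
    """Read-only connector tools aren't affected by the setting."""
    return setting_on or read_only


def can_share(share_chats: bool, share_cloud: bool) -> bool:
    """A chat that used its cloud environment needs both settings on."""
    return share_chats and share_cloud


print(egress_allowed("package_managers", is_package_manager=False))  # False
print(can_share(True, False))                                        # False
```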


Data retention and deletion

  • Conversations. Conversations are kept until the member deletes them. Conversations in a project are deleted when the user deletes the project.

  • Cloud sessions started from a chat. When a chat is deleted, the cloud sessions Claude started in it are deleted too, including their transcripts. Cowork cloud sessions a member starts directly, scheduled tasks and their runs, and Cowork history on a member's computer aren't deleted with a chat. If a member continued a Cowork task in a chat, deleting that chat can also delete the task.

  • Memory. Project memory is deleted when the project is deleted.

Deletion finishes in the background. We may retain content flagged by our trust and safety systems or as required by law. See How long do you store my organization’s data?
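
What happens when a chat is deleted depends on how each item relates to that chat. The sketch below models those cases with a hypothetical Item record and kind labels. It leaves out background timing and retention exceptions.

```python
from dataclasses import dataclass
from typing import Optional


@dataclass(frozen=True)
class Item:
    """Hypothetical record, not a real Claude data model."""
    kind: str                           # e.g. "cloud_session", "cowork_task"
    started_in: Optional[str] = None    # chat where Claude started it, if any
    continued_in: Optional[str] = None  # chat where a member continued it, if any


def effect_of_deleting(chat: str, item: Item) -> str:
    if item.kind == "cloud_session" and item.started_in == chat:
        return "deleted"         # along with its transcript
    if item.kind == "cowork_task" and item.continued_in == chat:
        return "may be deleted"
    return "kept"                # direct sessions, scheduled tasks, local history


print(effect_of_deleting("chat-1", Item("cloud_session", started_in="chat-1")))  # deleted
print(effect_of_deleting("chat-1", Item("scheduled_task")))                      # kept
```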


Manage usage

Tasks that run code or work with files can use more of a member’s seat allowance than a quick chat. If your organization has turned on usage credits, work beyond that allowance is billed at standard rates, up to any organization-wide spend limit you set in Organization settings > Usage. Per-member limits are also available for some organizations.
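
A simplified sketch of how the allowance, usage credits, and spend limit relate. The usage units, allowance, rate, and member names are made-up values for illustration, and the sketch assumes one member's unused allowance doesn't offset another member's overage. It ignores per-member limits.

```python
from typing import Optional


def credit_spend_cents(usage: dict[str, int], allowance: int, rate_cents: int,
                       credits_on: bool, limit_cents: Optional[int] = None) -> int:
    """Hypothetical estimate of billed usage beyond seat allowances."""
    if not credits_on:
        return 0
    # Assumption: overage is computed per member and allowances aren't pooled.
    overage = sum(max(0, used - allowance) for used in usage.values())
    spend = overage * rate_cents
    # The organization-wide spend limit, if set, caps the total.
    return spend if limit_cents is None else min(spend, limit_cents)


usage = {"member_a": 120, "member_b": 80, "member_c": 150}  # made-up units
print(credit_spend_cents(usage, 100, 10, True))       # 700
print(credit_spend_cents(usage, 100, 10, True, 500))  # 500
```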


Usage and analytics

The new unified Claude experience gets its own line in your reports. When a member has access to the new unified Claude experience, their chat and Cowork usage is reported under Chat and Cowork unified, not under Chat or Cowork. Think of it as a new folder for the same work: the usage is filed in a different place, but it's counted and billed the same way.

How usage is counted

  • Counting follows each member. Usage counts toward the new unified Claude experience if the member has access to it when the usage happens. Your reports can show Chat, Cowork, and Chat and Cowork unified on the same day.

  • It covers chat and Cowork. A member's chats, their cloud sessions, and their use of the Cowork desktop app count toward the new unified Claude experience.

  • Other products keep their own line. For example, Claude Code and Claude in Chrome usage is still reported under those products.

  • Past usage stays where it is. Data for the new unified Claude experience starts the day a member first gets access. Usage from before then stays under Chat or Cowork. If you turn the new unified Claude experience off, past unified usage keeps its Chat and Cowork unified label, and new usage goes back to Chat and Cowork.

  • Include it when you add things up. When you add up spend, tokens, or messages for Chat and Cowork, include Chat and Cowork unified too. Otherwise your Chat and Cowork numbers will seem to drop as members move over. For the number of people, use the overall active users count rather than adding products together, since one person can be active in more than one.
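
The counting rules above can be sketched with a few made-up usage events. The event format, member names, and numbers are hypothetical and don't reflect a real export format. The sketch shows why totals should include all three lines, and why adding per-product user counts overstates the number of people.

```python
from collections import Counter, defaultdict

UNIFIED = "Chat and Cowork unified"


def report_line(product: str, had_access: bool) -> str:
    """Hypothetical helper: access at the time of usage decides the line."""
    if product in ("Chat", "Cowork") and had_access:
        return UNIFIED
    return product  # other products keep their own line


# Made-up events: (member, product, had access at the time, messages)
events = [
    ("member_a", "Chat", False, 10),
    ("member_a", "Cowork", True, 5),
    ("member_b", "Chat", False, 7),
    ("member_b", "Claude Code", False, 20),
]

messages = Counter()
active = defaultdict(set)
for member, product, had_access, count in events:
    line = report_line(product, had_access)
    messages[line] += count
    active[line].add(member)

total = sum(messages[line] for line in ("Chat", "Cowork", UNIFIED))
summed_users = sum(len(members) for members in active.values())  # double counts
unique_users = len(set().union(*active.values()))
print(total, summed_users, unique_users)  # 22 4 2
```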

In the analytics dashboard

A page of its own. Admins who can view analytics will find a Chat and Cowork unified page under Apps. It shows daily active users.

Across the dashboard. You can pick "Chat and Cowork unified" in the Active members and Spend by model charts, and Total spend shows it as its own line. Spend charts appear only if usage credits are on.

Who sees it. The page appears for every organization that can turn on the new unified Claude experience, whether or not it is on yet.

Give it a day or two. New activity can take up to two days to show up.
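
If you build your own reports from daily figures, one cautious option is to leave out days that may still be incomplete. This sketch uses a hypothetical helper and made-up daily active user counts.

```python
from datetime import date, timedelta

REPORTING_LAG = timedelta(days=2)  # new activity can take up to two days


def settled(daily: dict[date, int], today: date) -> dict[date, int]:
    """Hypothetical helper: keep days that ended at least two days ago."""
    cutoff = today - REPORTING_LAG
    return {day: count for day, count in daily.items() if day < cutoff}


daily = {date(2026, 12, 7): 40, date(2026, 12, 8): 38, date(2026, 12, 9): 12}  # made up
print(list(settled(daily, date(2026, 12, 10)).values()))  # [40]
```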


Current limitations

  • ZDR. The new unified Claude experience isn't available to organizations with zero data retention. These organizations keep using chat and Cowork as they do today, and owners can't turn on Chat and Cowork unified.

  • Efficient mode. Efficient mode isn't available on Team plans.
