Model router in unified Claude (beta)

Learn how the model router in unified Claude picks a model and effort level for each chat, and how to turn it on.

The model router is in beta for Enterprise plan organizations. It's available only in the new unified Claude experience, not in the separate chat and Cowork products or Claude Code. It isn’t available for some organizations, including those that use zero data retention, a HIPAA-ready configuration, or customer-managed encryption keys.

Important note:

  • The router is roughly cost neutral overall, but its effect on cost varies by organization. In our testing, total spend across organizations came out about even, though organizations that defaulted to or usually selected less intelligent models tended to pay slightly more. Your cost may go up or down with your mix of work: up when Auto picks a larger model than you'd normally use, down when it picks a smaller one.

How the model router works

The router shows up as "Auto," a new option in the model picker. When someone starts a new chat on Auto, Claude reads their first message and picks the model and effort level for that conversation, choosing among Haiku 5.5, Sonnet 5.5, and Opus 5.5.

[Image: Model picker in Claude with Auto selected above Opus 5.5, Sonnet 5.5, and Haiku 5.5]

  • More details: Simpler tasks tend to route to smaller models, and more complex tasks to larger ones. If the first message has no task yet, like a greeting, the chat usually starts on Sonnet 5.5. If Auto can't match a task, it uses the member's default model. The chat stays on the model Auto picked to preserve the prompt cache, but the model can change if the member switches to another one.

  • Models available to the router: Auto chooses among Haiku 5.5, Sonnet 5.5, and Opus 5.5. This set is not configurable, and it may change over time.
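The selection rules above can be sketched as a small lookup with a fallback. This is a minimal sketch, not how Auto is actually built: the tier labels, their mapping to models, and the Chat class are all hypothetical. It also leaves out effort levels and the way Auto reads later messages after a greeting.

```python
from dataclasses import dataclass
from typing import Optional

# Assumption: these tier labels and this mapping are illustrative only.
TIER_TO_MODEL = {
    "simple": "Haiku 5.5",
    "moderate": "Sonnet 5.5",
    "complex": "Opus 5.5",
    "no_task": "Sonnet 5.5",  # for example, a greeting
}


@dataclass
class Chat:
    """Hypothetical chat that remembers the model it was routed to."""

    member_default: str
    model: Optional[str] = None

    def route(self, tier: Optional[str]) -> str:
        # Pick once, then keep the same model so the prompt cache stays useful.
        if self.model is None:
            # An unmatched task falls back to the member's default model.
            self.model = TIER_TO_MODEL.get(tier, self.member_default)
        return self.model

    def switch(self, model: str) -> None:
        # A manual choice by the member replaces the routed model.
        self.model = model


chat = Chat(member_default="Opus 5.5")
print(chat.route("simple"))   # Haiku 5.5
print(chat.route("complex"))  # Haiku 5.5 (the chat keeps its first pick)
chat.switch("Opus 5.5")
print(chat.route("simple"))   # Opus 5.5
```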


Turn on Auto

Note: Turning on Auto gives members access to Haiku 5.5, Sonnet 5.5, and Opus 5.5 in the unified Claude experience, overriding model and effort entitlements on those models for the role or organization. Other models and Claude Code keep their entitlements.

  1. Find "Auto model for unified Chat and Cowork."

  2. Choose "Default for whole organization," or choose "Default for specific roles" and select your custom roles.

  3. Save your changes.

To start with fewer members, turn Auto on for a custom role. If you don't have a custom role yet, create one and add members to it first. To test the model router before rolling it out to members, choose "Owners and Admins only."

After you save, Auto appears in the model picker for the members you selected and becomes their default. Members can still choose any other model they have access to.
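The effect of Auto on model access can be pictured as a set union that applies only in unified Claude. This is a minimal sketch: the function name and product labels are hypothetical, and effort entitlements are left out for brevity.

```python
from typing import Iterable, Set

AUTO_MODELS = frozenset({"Haiku 5.5", "Sonnet 5.5", "Opus 5.5"})


def accessible_models(entitled: Iterable[str], product: str, auto_on: bool) -> Set[str]:
    """Hypothetical helper: models a member can use in a given product."""
    # Assumption: "unified" and "claude_code" are made-up product labels.
    if auto_on and product == "unified":
        # Auto adds its three models on top of the existing entitlements.
        return set(entitled) | AUTO_MODELS
    # Everywhere else, the original entitlements apply unchanged.
    return set(entitled)


role = {"Haiku 5.5"}
print(sorted(accessible_models(role, "unified", True)))
# ['Haiku 5.5', 'Opus 5.5', 'Sonnet 5.5']
print(sorted(accessible_models(role, "claude_code", True)))
# ['Haiku 5.5']
```

In this example, a role limited to Haiku 5.5 gains Sonnet 5.5 and Opus 5.5 in unified Claude but keeps its original limit in Claude Code.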

Don't see Auto? Check the following:

  • Efficient mode: Members with a role that has Efficient mode on don't get Auto, and Auto and Efficient mode can't both be on for the whole organization. Turn Efficient mode off and save first.

  • Admin testing: To test the model router as an admin before rolling it out to members, choose "Default for specific roles" and select Owners, Admins, or both.

  • Roles: Check that members are testing with a "Custom" role under Organization settings > Members.

  • Reload: Members should reload Claude after you turn on the router.
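These checks, together with the availability limits at the top of this article, can be written as a simple checklist. This is a minimal sketch with hypothetical field names that don't correspond to any real setting keys or API. An empty result doesn't guarantee access, since other organization-level limits may also apply.

```python
from dataclasses import dataclass
from typing import List


@dataclass
class Setup:
    """Hypothetical snapshot of one member's situation (all names assumed)."""

    enterprise_plan: bool = True
    unified_experience: bool = True
    zero_data_retention: bool = False
    hipaa_ready: bool = False
    customer_managed_keys: bool = False
    role_has_auto: bool = True
    efficient_mode: bool = False
    reloaded: bool = True


def blockers(s: Setup) -> List[str]:
    """Return the known reasons this member might not see Auto."""
    checks = [
        (not s.enterprise_plan, "not on an Enterprise plan"),
        (not s.unified_experience, "not in unified Claude"),
        (s.zero_data_retention, "zero data retention"),
        (s.hipaa_ready, "HIPAA-ready configuration"),
        (s.customer_managed_keys, "customer-managed encryption keys"),
        (not s.role_has_auto, "Auto is off for this role"),
        (s.efficient_mode, "Efficient mode is on"),
        (not s.reloaded, "Claude needs a reload"),
    ]
    # Keep only the reasons whose condition is true.
    return [reason for failed, reason in checks if failed]


print(blockers(Setup(efficient_mode=True, reloaded=False)))
# ['Efficient mode is on', 'Claude needs a reload']
```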


Analytics on how your organization uses Auto

Once Auto is on, you can track it in Analytics. To see how many members and chats use Auto, which models handle those chats, and how usage and spend have changed since you turned it on:

  1. Go to Analytics.

  2. Select "Auto model" in the sidebar.

The page shows:

  • Adoption: The share of members who use Auto, and the share of their chats that run on it, week by week.

  • Model mix: The share of chats on Opus, Sonnet, Haiku, and other models, compared with the 30 days before Auto. You can also see which models Auto picked and which ones members picked themselves.

  • Cost: How usage and spend per member have changed since you turned Auto on.

  • Member feedback: Summarized results from the optional survey on Auto's performance that admins can send to members.
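One way to read the Adoption and Model mix figures is as simple shares. This is a minimal sketch with made-up records and hypothetical field names, and it assumes "their chats" means all chats started by members who use Auto. The Analytics page may calculate these figures differently.

```python
from collections import Counter

# Assumption: made-up sample records for one week, not real export data.
week = [
    {"member": "a", "model": "Sonnet", "auto": True},
    {"member": "a", "model": "Opus", "auto": False},
    {"member": "b", "model": "Haiku", "auto": True},
    {"member": "b", "model": "Haiku", "auto": True},
    {"member": "c", "model": "Opus", "auto": False},
]


def adoption(chats, member_count):
    """Return (share of members using Auto, share of their chats on Auto)."""
    auto_users = {c["member"] for c in chats if c["auto"]}
    # Assumption: the denominator is every chat by a member who used Auto.
    theirs = [c for c in chats if c["member"] in auto_users]
    chat_share = sum(c["auto"] for c in theirs) / len(theirs) if theirs else 0.0
    return len(auto_users) / member_count, chat_share


def model_mix(chats):
    """Return each model's share of all chats."""
    counts = Counter(c["model"] for c in chats)
    return {model: n / len(chats) for model, n in counts.items()}


print(adoption(week, member_count=4))  # (0.5, 0.75)
print(model_mix(week))  # {'Sonnet': 0.2, 'Opus': 0.4, 'Haiku': 0.4}
```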

Usage and cost data can take up a couple of days to show up after you turn on Auto. Analytics for Auto isn't available for some organizations.

Under Settings > Usage, members can also see how many of their chats used Auto in the last 30 days and which models it picked. This view requires Member analytics to be on.


Cost and billing

Chats on Auto are billed at the normal price of the model Auto picks. There's no added charge for the router itself.

The router is roughly cost neutral overall, but its effect on cost varies by organization. In our testing, total spend across organizations came out about even, though organizations that defaulted to or usually selected less intelligent models tended to pay slightly more.

Your cost may go up or down with your mix of work: up when Auto picks a larger model than you’d normally use, down when it picks a smaller one.
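A short calculation shows why the same routing can raise one team's spend and lower another's. This is a minimal sketch: the unit costs and chat counts are made up, are not real prices, and assume every chat is the same size. Only the direction of the change is meaningful.

```python
# Assumption: placeholder cost units per chat, not real prices.
UNIT_COST = {"Haiku": 1, "Sonnet": 2, "Opus": 4}


def spend(mix):
    """Total cost of a model mix. The router itself adds no charge."""
    return sum(UNIT_COST[model] * chats for model, chats in mix.items())


# Assumption: hypothetical mixes of 100 chats each.
auto_mix = {"Haiku": 50, "Sonnet": 35, "Opus": 15}
small_leaning = {"Haiku": 60, "Sonnet": 30, "Opus": 10}
large_leaning = {"Haiku": 20, "Sonnet": 40, "Opus": 40}

print(spend(auto_mix) - spend(small_leaning))  # 20 (spend goes up)
print(spend(auto_mix) - spend(large_leaning))  # -80 (spend goes down)
```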


Data handling

To pick a model, Auto has a Claude model read up to 2,000 characters of a chat's first message, plus the types of any attached files. If that message is just a greeting or plain chat, Auto does the same with the next one, up to the third message.

Anthropic keeps each of these requests (including account and tool details) and its answer for 28 days, even if the chat is deleted or your retention period ends sooner. Anthropic keeps a request longer if it's flagged for safety, if it's under a legal hold, or if your agreement with Anthropic sets a longer period. These requests aren't currently part of data exports, and the same terms that cover your chats apply to them.

The router classification is saved with the chat and in Anthropic's usage records, and it stays in those records if the chat is deleted.
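The input limits and the 28-day retention period can be sketched as follows. This is a minimal sketch: the function names, message fields, and has_task check are hypothetical.

```python
MAX_CHARS = 2000
MAX_MESSAGES = 3
RETENTION_DAYS = 28


def router_requests(messages, has_task):
    """Hypothetical view of what gets read to pick a model."""
    requests = []
    for msg in messages[:MAX_MESSAGES]:
        requests.append({
            "text": msg["text"][:MAX_CHARS],
            "file_types": msg.get("file_types", []),  # types only
        })
        # Stop at the first message that contains a task.
        if has_task(msg["text"]):
            break
    return requests


def retention_days(longer_days=None):
    """Baseline period, extended by a safety flag, legal hold, or agreement."""
    return max(RETENTION_DAYS, longer_days) if longer_days else RETENTION_DAYS


thread = [
    {"text": "hi"},
    {"text": "x" * 5000, "file_types": ["pdf"]},
    {"text": "thanks"},
]
# Assumption: a stand-in check that treats only "hi" as having no task.
sent = router_requests(thread, has_task=lambda text: text != "hi")
print([len(r["text"]) for r in sent])    # [2, 2000]
print(retention_days())                  # 28
```

Neither chat deletion nor a shorter organization retention period is an input to retention_days, because neither one shortens the 28 days.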


Share feedback

Once Auto is on, tell us what's working and what isn't. Go to the "Auto model" page in Analytics and scroll to the bottom, where you'll see a box that asks "How is Auto working for your organization?"