Move from Claude Enterprise to Claude Desktop on a cloud provider

This guide explains how to move, or migrate, from Claude Enterprise to Claude Desktop on your own cloud provider. It covers what moves, what changes for users and admins, and the steps to take for Chat, Claude Cowork, and Claude Code.

This guide is for admins of organizations on Claude Enterprise plans.

This guide doesn't cover contracts, pricing, procurement, API workloads, or how to interpret compliance statements.

With Claude Enterprise, Anthropic hosts the models and stores your conversation history. The alternative is Claude Desktop on a third-party provider, which our docs call Claude Desktop on 3P. The desktop app routes all model inference through a provider you configure, so prompts and responses go through that provider. It can be Amazon Bedrock, Google Cloud's Agent Platform (formerly Vertex AI), Microsoft Foundry, or your own LLM gateway.

The move has two parts. You deploy Claude Desktop on 3P, and each user copies their own history into it.

Before you begin

You'll need:

  • An Owner or Primary Owner of your Claude Enterprise organization. Only the Primary Owner can run an organization export.

  • An admin for the cloud account, project, or subscription that will run inference.

  • A way to deliver settings to devices: the Enterprise Admin Console, an MDM profile, or a bootstrap server.

  • The latest Claude Desktop release on each device. A device that moves from an earlier third-party configuration to the console should be on 5.11492.0 or later before its user signs in, because earlier releases migrate fewer items. Session export needs 4.23118.0 or later on both devices.
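If you keep a device inventory, you can check it against these minimum releases before rollout. This is a minimal sketch, assuming your inventory gives each version as a dotted string of numbers. The device names, the 4.9000.0 version, and the requirement labels are hypothetical.

```python
def parse_version(text: str) -> tuple:
    """Turn a dotted release string such as "4.23118.0" into comparable integers."""
    return tuple(int(part) for part in text.split("."))


# Minimum releases from this guide. The labels are hypothetical.
MINIMUMS = {
    "console_migration": parse_version("5.11492.0"),
    "session_export": parse_version("4.23118.0"),
}


def devices_below(inventory: dict, requirement: str) -> list:
    """Return the names of devices that are older than the required release."""
    minimum = MINIMUMS[requirement]
    return sorted(
        name for name, version in inventory.items()
        if parse_version(version) < minimum
    )


# Hypothetical inventory: device name -> installed release.
inventory = {"laptop-a": "5.11492.0", "laptop-b": "4.23118.0", "laptop-c": "4.9000.0"}
print(devices_below(inventory, "console_migration"))  # ['laptop-b', 'laptop-c']
print(devices_below(inventory, "session_export"))  # ['laptop-c']
```

The versions are compared as numbers because a plain text comparison would sort 4.9000.0 after 4.23118.0.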

What to expect

  • Each user moves their own history. They run a one-time import on their own computer. Chats and projects come over, but uploaded files don't. See Import history from claude.ai.

  • Work is stored on the device. Conversation history, projects, and memory are stored on the user's computer. Prompts, responses, files, and tool outputs still go to your inference provider. There's no mobile app and no claude.ai web app. Claude runs only in the desktop app, on macOS and Windows (Linux is in beta). Users can't share chats or projects with each other. See the feature comparison.

  • Your cloud provider bills you. You pay for the tokens you use, and there are no seat licenses. See the feature comparison.

  • Your provider determines who processes your data. On Amazon Bedrock and Google Cloud, the cloud provider processes conversation data in the region or routing option you choose, and the app doesn't send user data, prompts, or completions to Anthropic. On Microsoft Foundry, Anthropic operates the Claude models as an independent processor for Microsoft. Some models add their own data retention and data sharing requirements. See Compare cloud providers.

You can run Claude Enterprise and Claude Desktop on 3P side by side during the move. Claude Desktop on 3P keeps its application data in a separate directory, so the two can coexist on one computer. They share a few folders, such as ~/Claude/ and ~/.claude/. If you need to go back later, see Migrate Claude Desktop from a cloud provider to Claude Enterprise.

Most of this guide applies to every provider. For details specific to Amazon Bedrock, Google Cloud, or Microsoft Foundry, see Compare cloud providers.

Note: Settings and version requirements change between releases. Check the linked page before you change a setting.

What moves and what doesn't

The import brings over each user's own chats and projects, plus any Cowork and Code sessions already on their computer. Plan to move everything else by hand before your cutoff date, which is the last day users can access work in claude.ai. You set this date.

The import is a one-time copy. It doesn't stay in sync with claude.ai, but you can run it again to pick up newer chats without creating duplicates.

| Item | Does the import bring it over? | What to do |
| --- | --- | --- |
| Each user's own chats | Yes | Run the import. Run it again on your cutoff date to pick up newer chats. |
| Each user's own projects and project instructions | Yes. The user reviews and accepts the instructions before they take effect. | Check each project after the import. If a project with the same name already exists, choose "Merge into existing" or "Keep separate." |
| Project knowledge files and chat attachments | No. A user's export never includes file contents. Chats keep the messages that mention a file, but not the file itself. | Gather the original files and add them back to the project in Claude Desktop. The Primary Owner's organization export is the only export that includes file contents. It doesn't include Word, Excel, PowerPoint, or PDF files that Claude created. Keep it as an archive. |
| Cowork and Claude Code sessions already on the computer | Yes, in the Cowork & Code step. Sessions are copied, not moved. | Choose how far back to go. This step isn't available if you limit import to specific organizations. |
| Cowork and Code sessions in the cloud | No. The wizard imports only sessions on the computer. | Finish or download the work before your cutoff date. |
| Other users' content | No. The import brings over the user's own data only. | If users rely on a project that someone else created, ask its creator to import it. See Replace shared projects. |
| Memory | An export contains the user's memory, but the import brings over chats and projects. | Copy it by hand. See Move memory by hand. |
| Personal instructions | Plan to move these by hand. | Copy the text from Instructions for Claude (called Instructions in the newer Settings layout) in claude.ai settings. |
| Artifacts | Partly. The final version of artifacts Claude created in a conversation comes over as an output file. Earlier versions don't, and a size limit applies. | Export or download the ones you need. |
| Files Claude created | Partly. The final version of files written with Claude's file-creation tool comes over as an output file. Word, Excel, PowerPoint, and PDF files aren't in exports. | Download them from the conversation. |
| Skills users built | Plan to move these by hand. | Download them from Customize > Skills. Admins can share skills with everyone through a plugin marketplace. |
| Connectors | No. They're part of the new configuration. | Admins set them up as managed MCP servers. |
| Audit logs | No | An Owner or Primary Owner can export the past 180 days before you close the organization. If you use customer-managed encryption keys, use the Compliance API instead. |
| Claude Code CLI settings, memory, and local sessions | No need. Each developer's own settings, memory, and local sessions already live on the computer. Organization-managed settings and skills synced from claude.ai work differently. | Leave them in place. See Move Claude Code CLI users. |
| Custom roles and model access settings | No. They stay in your Claude Enterprise organization. | Set them up again at your provider and in the new configuration. See Plan for restricted models and access programs. |

Note: Primary Owners don't see the personal "Export data" button. Use your pilot to test how the Primary Owner's own history will move.

Important: Content that a user has deleted, or that your retention settings have removed, isn't included in any export. Check your retention period before you set your timeline.
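To see how retention affects your timeline, you can work out which content ages out during the overlap period. This is a rough sketch, assuming retention is a simple rolling window counted in whole days. The dates and the 90-day retention period are hypothetical, and the 180-day audit log window comes from this guide.

```python
from datetime import date, timedelta

AUDIT_LOG_DAYS = 180  # audit log export window from this guide


def oldest_available(export_day: date, window_days: int) -> date:
    """Return the oldest date still inside a rolling window on export_day."""
    # Assumption: the window is counted back in whole days from the export date.
    return export_day - timedelta(days=window_days)


def ages_out_during_move(first_wave: date, cutoff: date, retention_days: int) -> tuple:
    """Return the date range that's exportable at the first wave but gone by the cutoff."""
    return (
        oldest_available(first_wave, retention_days),
        oldest_available(cutoff, retention_days),
    )


# Hypothetical timeline and retention period.
first_wave, cutoff, retention_days = date(2026, 5, 1), date(2026, 6, 30), 90
start, end = ages_out_during_move(first_wave, cutoff, retention_days)
print(start, end)  # 2026-01-31 2026-04-01
print(oldest_available(cutoff, AUDIT_LOG_DAYS))  # 2026-01-01
```

In this example, a user who waits until the cutoff date to import could miss content from the end of January through March that an earlier import would have included.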

Replace shared projects

In Claude Desktop on 3P, projects live on each user's computer and aren't shared with other users. To give a team the same starting point, we recommend the following:

  • Shared instructions and reference material: Package them as a skill or plugin and distribute it to everyone. See Distribute skills and plugins.

  • Shared files: Keep them in the file sharing or repository tools you already use. Claude writes artifacts and scheduled-task results to ~/Claude/ in the user's home directory. In Cowork sessions, files that Claude creates in a project are saved in the project's folders.

Move memory by hand

In claude.ai, each user can ask Claude to write out their memories and copy the text. They then paste what they want to keep into one of these places in Claude Desktop:

  • Global instructions: Go to Settings > Cowork and click "Edit" next to Global instructions. They're included in every session.

  • Project instructions: Add the text to a project's instructions. They apply to every session in that project.

Set up the import tools

Claude Desktop includes tools for this move, and most are off until an admin turns them on. We recommend the latest Claude Desktop release.

Turn on import

Both of these settings must be on before users can import history from your Claude Enterprise organization. Both are off by default.

  1. In claude.ai: Have an Owner or Primary Owner go to Organization settings > Data and privacy and turn on Allow members to export their own data.

  2. In Claude Desktop: Turn on the import wizard. In the Enterprise Admin Console, go to Capabilities > Claude.ai data import and turn on Enable import. With MDM or a bootstrap server, set enabled to true under claudeAiImport.

Users then go to Settings > Import & export and click "Import…" to open the import wizard.
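For MDM or a bootstrap server, the second setting might look like the output of this sketch. It assumes claudeAiImport is a nested object with enabled as a boolean, so check the exact format your delivery method expects. The import_available helper is hypothetical and only restates the rule that both settings must be on.

```python
import json

# Assumption: claudeAiImport is a nested object and enabled is a boolean.
desktop_settings = {"claudeAiImport": {"enabled": True}}


def import_available(member_export_on: bool, settings: dict) -> bool:
    """Hypothetical check: both the claude.ai and the Desktop setting must be on."""
    # Both settings are off by default, so a missing key counts as off.
    wizard_on = settings.get("claudeAiImport", {}).get("enabled", False)
    return member_export_on and wizard_on


print(json.dumps(desktop_settings, indent=2))
print(import_available(True, desktop_settings))  # True
print(import_available(False, desktop_settings))  # False
```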

Optional settings and tools

| Tool | What it does | How to use it |
| --- | --- | --- |
| Import prompt | Prompts users to import when they start a new chat or task, so they don't have to find the setting. | Set bannerBehavior under claudeAiImport to off (the default), detect, or show. |
| Organization allowlist | Limits import to the claude.ai organizations you list, by sign-in only. Personal accounts are refused. Import from a file or from earlier local sessions is turned off. Automatic import of earlier third-party sessions isn't affected. | Set allowedOrganizationUuids under claudeAiImport. Requires 2.26454.0 or later. |
| Rollout by group | Turns on Claude.ai data import for one group at a time. If a user is in several groups, only the highest-ranked policy that sets it applies. | Use permission policies in the console. |
| Automatic import of earlier third-party sessions | For computers that already ran Claude Desktop on 3P under an earlier configuration, such as a pilot on MDM that moves to the console. It runs once per computer, in the background, and brings over local data such as sessions, projects, and memory. It doesn't bring over claude.ai history, which still needs the wizard. | On by default in Enterprise Admin Console organizations, under Capabilities > Claude.ai data import > Automatically import earlier third-party sessions. Elsewhere, it runs only if an organization ID is configured and an admin sets automatic3pImport. |
| Session export | Saves a user's Claude Desktop data, such as sessions, projects, memory, scheduled tasks, skills, and uploaded plugins, to an unencrypted zip file. The wizard on another device with the same operating system and organization can import it, unless you limit import to specific organizations. Both devices need 4.23118.0 or later. It doesn't include Claude Code CLI sessions. | Set exportEnabled under claudeAiImport. It has no effect unless enabled is also true. |
| Import event in your telemetry | Logs desktop_claude_ai_import for each claude.ai history import. For sign-in imports, it names the source organization. Use it to count who has imported. | Requires OpenTelemetry export to your collector with otlpDesktopLogLevel set to info, on 2.26454.0 or later. |
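Some of these settings depend on each other, so it can help to check a draft before you deploy it. This sketch flags combinations that won't do what you expect and models the rule for users in several groups. The function names, the policy records, and the group names are hypothetical, and it assumes the claudeAiImport settings are available as a plain dictionary.

```python
from typing import Optional

BANNER_VALUES = {"off", "detect", "show"}


def check_import_block(block: dict) -> list:
    """Return warnings for a draft claudeAiImport block (assumed to be a dict)."""
    problems = []
    if block.get("bannerBehavior", "off") not in BANNER_VALUES:
        problems.append("bannerBehavior must be off, detect, or show")
    if block.get("exportEnabled") and not block.get("enabled"):
        problems.append("exportEnabled has no effect unless enabled is true")
    if block.get("exportEnabled") and block.get("allowedOrganizationUuids"):
        problems.append("session exports can't be imported while the allowlist is set")
    return problems


def import_setting_for(user_groups: set, ranked_policies: list) -> Optional[bool]:
    """Return the value from the highest-ranked policy that sets import, if any."""
    for policy in ranked_policies:  # ordered from highest rank to lowest
        if policy["group"] in user_groups and "import" in policy:
            return policy["import"]
    return None  # no policy for this user sets it


# Hypothetical policy records, highest rank first.
policies = [
    {"group": "security"},  # doesn't set import, so it's skipped
    {"group": "wave-2", "import": False},
    {"group": "wave-1", "import": True},
]
print(check_import_block({"exportEnabled": True}))
print(import_setting_for({"security", "wave-1"}, policies))  # True
print(import_setting_for({"wave-1", "wave-2"}, policies))  # False
```

The last line shows why rank matters: a user in both waves gets the value from the higher-ranked policy.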

Note: While a user signs in and fetches an export, the wizard needs access to claude.ai, hcaptcha.com, *.hcaptcha.com, api.anthropic.com, and storage.googleapis.com. Importing a downloaded export file needs none of them. Keep these hosts open until your cutoff date. If you use the console, it still needs all of them except storage.googleapis.com after that date.

With MDM or a bootstrap server, auto-updates and other features can also use claude.ai and api.anthropic.com, so check Telemetry and egress before you close them.
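The host rules for the period after your cutoff date can be sketched as three groups. The function name, the delivery labels, and the group names are hypothetical. The sketch assumes only what this guide says about these hosts, so it doesn't account for other software on your network that uses them.

```python
# Hosts the wizard needs for sign-in import, from this guide.
IMPORT_HOSTS = {
    "claude.ai",
    "hcaptcha.com",
    "*.hcaptcha.com",
    "api.anthropic.com",
    "storage.googleapis.com",
}


def hosts_after_cutoff(delivery: str) -> dict:
    """Sort the import hosts by what to do with them after the cutoff date."""
    if delivery == "console":
        keep = IMPORT_HOSTS - {"storage.googleapis.com"}
        check_first = set()
    elif delivery in ("mdm", "bootstrap"):  # hypothetical labels
        keep = set()
        # Auto-updates and other features can also use these two hosts.
        check_first = {"claude.ai", "api.anthropic.com"}
    else:
        raise ValueError(f"unknown delivery method: {delivery}")
    return {
        "keep": sorted(keep),
        "check_first": sorted(check_first),
        "import_only": sorted(IMPORT_HOSTS - keep - check_first),
    }


print(hosts_after_cutoff("console")["import_only"])  # ['storage.googleapis.com']
print(hosts_after_cutoff("mdm")["check_first"])  # ['api.anthropic.com', 'claude.ai']
```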

Important: In a HIPAA-ready organization, member data export can't be turned on, so users can't import claude.ai chats or projects. If you don't limit import to specific organizations, they can still import Cowork and Claude Code sessions already on their computer.

Checklist for users

Share this checklist with each wave of users before they move. For the full walkthrough, see Import history from claude.ai.

Before you move, in claude.ai

  • Download any Word, Excel, PowerPoint, and PDF files Claude created for you, and export any artifacts you need in another format.

  • Gather the original files you uploaded to projects and chats. They don't come over.

  • Copy your memory and your Instructions for Claude (called Instructions in the newer Settings layout) into a local file.

  • Download the skills you built from Customize > Skills.

  • Make a note of the connectors you use, so you can ask for any that are missing.

On the day you move, in Claude Desktop

  1. Open Claude Desktop and sign in the way your IT team described.

  2. Go to Settings > Import & export and click "Import…" to open the wizard.

  3. Click "Sign in to claude.ai…" and, in the browser, choose your work organization and click "Authorize."

  4. Return to Claude Desktop and click "Fetch export," then "Continue."

  5. Choose how far back to include local sessions in the Cowork & Code step, or skip the step.

  6. Click "Import" in the Review step.

  7. If a Duplicates step appears, choose "Merge into existing" or "Keep separate" for each project.

After the import

  • Open each imported project. Review and accept its instructions, then add your files back. To use a project's folder in Chat, add the folder to the project again.

  • Open an imported chat and send a message. Click "Trust and resume" when asked.

  • Paste your saved memory and instructions into Claude Desktop.

  • Reconnect the connectors you use.

  • Run the import once more on your organization's cutoff date to pick up newer chats. It won't create duplicates.

What changes for users

Most day-to-day work stays the same. Chat, Cowork, projects, artifacts, memory, scheduled tasks, file upload, skills, plugins, connectors, and Code are all features of Claude Desktop on 3P. The main differences are where work is stored and what admins control. Voice mode, Claude Security, and Claude Tag aren't available, and Claude in Chrome works only with the Enterprise Admin Console.

| Area | What changes | What to tell users |
| --- | --- | --- |
| Where users work | Claude runs only in the desktop app. There's no mobile app and no claude.ai web app. | Use Claude Desktop on your work computer. After your cutoff date, you won't have the Claude mobile apps or claude.ai. |
| Sign-in | With per-user sign-in, users sign in inside the app through AWS IAM Identity Center, Google or Workforce Identity, or Microsoft Entra ID. With the Enterprise Admin Console, users sign in with their work email, restart, then sign in to the provider. | Expect a new sign-in screen, and expect to sign in again occasionally. |
| History | It's stored on the device. Except for SSH remote sessions and any export or copy that was made, it exists only on that device, so deleted history can't be recovered. | Your history doesn't follow you to another computer. Talk to IT before you change devices. |
| Sharing | Users can't share chats or projects with each other. | Share the output file instead of a link to the chat or project. |
| Long tasks and scheduled tasks | Sessions are local. The device must be awake to run long processes and scheduled tasks. | Keep your computer on and awake while a task runs. |
| Memory and search | Memory is stored on the device. Chat-history search and nightly summaries aren't available in Chat. | In Chat, Claude won't search your past chats. |
| Imported chats | When a user sends the first message in an imported chat, the app asks them to confirm. The reply then comes from your configured provider, not from claude.ai. | Click "Trust and resume" to continue. |
| Web search and fetch | Google Cloud and Microsoft Foundry offer native search. Amazon Bedrock doesn't, so you add a search provider. In Chat and Cowork, fetch reaches only the hosts you allow. | Search may look different, and Claude may only be able to open approved sites. |

Note: Unified Claude combines Chat and Cowork into one experience. It's on by default in current versions of Claude Desktop, even if you turned Cowork off earlier. Turning it off turns off both Chat and Cowork. Code isn't affected. Where your earlier settings leave only Code on, the newest versions keep it that way until December 17, 2026. Base your screenshots and training on the Unified Claude layout.

What changes for admins

You take on more after the move. You're now responsible for the cloud account, the device configuration, cost controls, and monitoring.

| Task | How it works in Claude Desktop on 3P |
| --- | --- |
| Where you manage settings | Choose the web-based Enterprise Admin Console, an MDM profile, or a bootstrap server. |
| Identity and groups | In the console, you add users and groups, connect SSO and SCIM, and set permission policies for each group. With MDM or a bootstrap server, you manage access through those tools and your cloud provider's identity tools. See Plan identity and sign-in. |
| Model access | Model settings and custom roles in your Claude Enterprise organization stay there, so you set model access again in the new configuration. The model picker comes from inferenceModels, and a console policy can narrow it for each group. See Plan for restricted models and access programs. |
| Cost control | There are no seats and no claude.ai spend limits. In the app, inferenceMaxTokensPerWindow limits each user's tokens per window on each device. It has no effect unless inferenceTokenWindowHours is also set. Cached tokens don't count, so it doesn't cap your provider's bill. Budgets, alerts, and quotas come from your cloud provider. |
| Usage reporting by user or team | Per-user sign-in gives each user an identity at the provider. Shared keys don't. Cost attribution tools differ by provider. The console has optional usage analytics, which is off by default. |
| Monitoring and audit | OpenTelemetry export to your own collector covers many capabilities of the Compliance API and Analytics API. It sends metadata only by default. Metadata includes the user's identity and the paths of connected folders. If you turn on skill scanning, a scan summary can quote the skill. You can opt in to prompt and tool content, which goes only to your collector. With the console, you can also turn on the Compliance API to record administrator activity. It starts recording in every organization under the same parent organization, so check what it captures first. Decide what to capture before rollout. An LLM gateway sees model requests and responses, but not session events recorded on the device, such as permission decisions. To include the shell commands Claude runs in the export, add toolDetails to otlpContentCapture. Long commands are shortened. Your receiver must accept OTLP over HTTP in both protobuf and JSON. If your monitoring platform accepts only its own format, run an OpenTelemetry Collector that forwards to it. |
| Claude Code CLI policy | Server-managed settings don't apply on a cloud provider. Deliver policy by file, macOS profile, or Windows registry. See Move Claude Code CLI users. |
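The in-app token cap under Cost control is easy to mistake for a spend limit. This minimal sketch shows why it isn't one. The setting values, the usage records, and the function names are hypothetical, and it assumes that every uncached token in the window counts toward the cap.

```python
def cap_reached(settings: dict, window_usage: list) -> bool:
    """Model the per-device cap for one user in one window."""
    cap = settings.get("inferenceMaxTokensPerWindow")
    # The cap has no effect unless the window length is also set.
    if cap is None or settings.get("inferenceTokenWindowHours") is None:
        return False
    # Assumption: all uncached tokens count. Cached tokens are left out.
    return sum(request["uncached"] for request in window_usage) >= cap


def total_tokens(window_usage: list) -> int:
    """Count everything sent through the provider, cached or not."""
    return sum(request["uncached"] + request["cached"] for request in window_usage)


# Hypothetical settings and usage.
settings = {"inferenceMaxTokensPerWindow": 100_000, "inferenceTokenWindowHours": 5}
usage = [
    {"uncached": 20_000, "cached": 180_000},
    {"uncached": 30_000, "cached": 170_000},
]
print(total_tokens(usage))  # 400000
print(cap_reached(settings, usage))  # False
```

Here the user has used 400,000 tokens in total, but only 50,000 count toward the cap. The cap also applies per device, so a user with two computers has two allowances.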

For network hosts, updates, retention on devices, and what the app sends to Anthropic, see Installation and setup, Telemetry and egress, and User identity and local data.
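The two telemetry choices this guide calls out, logging import events and capturing shell commands, could be recorded as a small settings fragment. In this sketch, otlpContentCapture is set to an array of categories. The telemetry_settings helper is hypothetical, and the settings that point the app at your collector are left out.

```python
import json


def telemetry_settings(log_imports: bool, capture_commands: bool) -> dict:
    """Hypothetical helper that builds only the opt-in telemetry keys."""
    settings = {}  # with no content opt-in, the export sends metadata only
    if log_imports:
        # desktop_claude_ai_import is an info-level event.
        settings["otlpDesktopLogLevel"] = "info"
    if capture_commands:
        # otlpContentCapture is an array of categories.
        settings["otlpContentCapture"] = ["toolDetails"]
    return settings


print(json.dumps(telemetry_settings(log_imports=True, capture_commands=True), indent=2))
```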

Distribute skills and plugins

In Claude Desktop on 3P, you distribute skills and plugins through your configuration. For full details, see MCP, plugins, skills, and hooks.

Use a plugin marketplace (recommended): Host a marketplace in git or over HTTPS and point to it with allowedPluginMarketplaces. You roll out updates by changing one configuration value instead of pushing files to every device. You can also set this in the console.

Review web search and web fetch

Google Cloud and Microsoft Foundry support native search. On Google Cloud, an organization policy turns it off by default, so allow it there first. Amazon Bedrock doesn't support native search, so you add a search provider. In Cowork and Chat, web fetch reaches only the hosts you list in coworkEgressAllowedHosts. In Code, that list doesn't block fetches to other hosts. For who sees search queries, and how to limit, log, or turn off search, see Web search and web fetch.
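To check a draft host list against the sites your users need, you can model where the list applies. This sketch handles entries that are a host, a wildcard such as `*.corp.com` (subdomains only), or `*` for all. It doesn't cover other entry forms, such as `$packageManagers`. The hosts, the surface labels, and the function name are hypothetical.

```python
from urllib.parse import urlsplit


def blocked_by_allowlist(url: str, surface: str, allowed_hosts: set) -> bool:
    """Return True if coworkEgressAllowedHosts would block this fetch."""
    if surface == "code":
        return False  # in Code, the list doesn't block fetches to other hosts
    # An entry is a host, a wildcard (subdomains only), or * for all.
    host = urlsplit(url).hostname or ""
    return not any(
        entry == "*"
        or entry == host
        or (entry.startswith("*.") and host.endswith(entry[1:]))
        for entry in allowed_hosts
    )


allowed = {"docs.example.com"}  # hypothetical coworkEgressAllowedHosts value
print(blocked_by_allowlist("https://docs.example.com/guide", "chat", allowed))  # False
print(blocked_by_allowlist("https://news.example.org/", "cowork", allowed))  # True
print(blocked_by_allowlist("https://news.example.org/", "code", allowed))  # False
```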

Test web search before rollout on each operating system and each network your users work from, such as the office and home. If you add a search provider, its host must be reachable through your firewall and proxy. The app can't prompt for a proxy username and password. If your proxy requires sign-in, such as with NTLM, plan extra testing. You may need a local forwarding proxy on each device that signs in to yours. Another option is a remote MCP search server that you host.

To learn how we approach prompt injection, see Mitigating the risk of prompt injections in browser use, How we contain Claude across products, and the Security page in the Claude Code docs. For security documents in the Trust Center, see the Security posture section of the overview.

Decisions to make before your pilot

These choices set your configuration and what users experience. Start with these four, because they affect the pilot most.

  1. Which provider to use

     Options: Amazon Bedrock, Google Cloud's Agent Platform, Microsoft Foundry, or your own LLM gateway.

     What to consider: Your existing cloud agreements and identity setup, who processes conversation data, native web search, data residency options, and public sector needs. Compare them in Compare cloud providers.

  2. How configuration reaches devices

     Options: The Enterprise Admin Console, an MDM profile, a bootstrap server, or your own tool.

     What to consider: Choose this early, and evaluate the console first. With the console, you don't run a server or push a profile for each change.

     Console: It gives you SSO, SCIM, policies for each group, and Claude in Chrome. It needs api.anthropic.com at every launch, and users hold an Anthropic account for sign-in. Sign-in also needs claude.ai, hcaptcha.com, and *.hcaptcha.com. If a device can't reach api.anthropic.com at launch, the app can't connect to your provider until it can. The inference connection applies to the whole organization.

     MDM: It doesn't need api.anthropic.com to get its configuration, or an Anthropic account to sign in, though other features can use that host. Settings for different groups mean separate profiles. Each change means pushing an updated profile. If another team runs your MDM, agree on how quickly it can deploy one.

     Bootstrap server: You host and run it. If it's unreachable when the app launches, the app has no inference provider until it recovers, so run it across multiple replicas or regions.

     Your own tool: If you build a tool to deliver settings, you also maintain and version it. If it writes to the local configuration file, users can edit those settings.

     In all cases: Deliver your main configuration one way per device. On Claude Desktop 2.37337.0 or later, a user who signs in to any organization that uses the console can move a device off a managed profile. To prevent that, set deploymentMode to 3p in the profile (devices before 4.16336.0 also need disableDeploymentModeChooser). To allow only your organization, set forceLoginOrgUUID, which can be used alongside the console.

  3. How users authenticate to the provider

     Options: Per-user sign-in inside the app, a credential helper, your own authenticating proxy or gateway, or a shared key.

     What to consider: Per-user sign-in gives each user an identity at the provider. Shared keys (bearer token, service account key, API key) are for a proof of concept with a single team. See the setup guide for Bedrock, Google Cloud, or Foundry. The console doesn't offer static keys or bearer tokens.

  4. What users can import

     Options: Open import, or allowedOrganizationUuids set to your organization's ID.

     What to consider: With the list set, users import by sign-in only, and only from the organizations you list. Personal accounts are refused. Import from a file and from earlier sessions on the computer is turned off. The list needs Claude Desktop 2.26454.0 or later, and earlier releases ignore it. Decide whether users who used personal accounts for work should bring that history in.
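The fourth decision can be sketched as a short rule, which shows that the allowlist depends on the installed release. It assumes import is already turned on. The function name, the source labels, the organization ID, and the older version number are hypothetical.

```python
from typing import Optional

ALLOWLIST_MINIMUM = (2, 26454, 0)  # earlier releases ignore the list


def import_allowed(source: str, org_id: Optional[str], allowlist: list, version: tuple) -> bool:
    """Model allowedOrganizationUuids for one import attempt.

    source is a hypothetical label: "sign_in", "file", or "local_sessions".
    org_id is None for a personal account.
    """
    if not allowlist or version < ALLOWLIST_MINIMUM:
        return True  # open import, or a release that ignores the list
    # With the list in effect: sign-in only, and only from listed organizations.
    return source == "sign_in" and org_id in allowlist


allowlist = ["your-org-id"]  # hypothetical placeholder
current, old = (2, 26454, 0), (2, 100, 0)
print(import_allowed("sign_in", "your-org-id", allowlist, current))  # True
print(import_allowed("sign_in", None, allowlist, current))  # False
print(import_allowed("file", None, allowlist, current))  # False
print(import_allowed("file", None, allowlist, old))  # True
```

The last case is the one to plan for: a device on an older release still allows every import source.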

Then settle the rest:

  • Which parts of the app each group gets: Unified Claude, which combines Chat and Cowork, and Code.

  • Which permission modes users get. Agree on this with your security team before rollout. If users must approve every action, they may start to approve without reading, so decide which actions need a prompt. Decide on Auto mode, bypass permissions mode, and which tools always ask. New Code sessions normally start in Auto mode unless you turn it off.

  • How web search works. See Review web search and web fetch.

  • How to control cost: the in-app token cap, plus your provider's budgets, alerts, and quotas.

  • What telemetry to send to Anthropic and to your own collector.

  • How to handle data on devices: retention and legal hold, and session export for device changes. For a legal hold, set the chat, Cowork, and Code retention periods to 3650 days for the users on hold. The sessionRetentionHold setting stops working on December 17, 2026.

  • How to configure Claude Code CLI users.

  • When to make any IdP change: before the first wave moves, between waves, or after the last import.

  • What to do about restricted models and access programs: turn them on for the cloud account, keep some Claude Enterprise seats for that work, or stop using them.

Plan your move

We recommend moving in waves, one set of users at a time, with an overlap period when both Claude Enterprise and Claude Desktop on 3P are running. Set a clear cutoff date, and give each user a short checklist to finish before they move. Keep claude.ai available until the last wave has imported.

Phase 1: Plan for migration

Who's involved: AI program lead, IT, and your Anthropic account team

  • Make the choices listed in Decisions to make before your pilot.

  • Name one owner each for the cloud account, device management, identity, network, and communications and training.

  • List what's in your Claude Enterprise organization: users, shared projects, skills your organization provides, and connectors in use.

  • List the users who rely on the Claude mobile apps or on claude.ai in a browser, such as executives who work from a phone or tablet. Claude Desktop on 3P has neither, so decide whether those users keep Claude Enterprise seats.

  • Agree on how you'll measure success, the order of your waves, and your cutoff date for claude.ai.

  • Count who uses the Claude Code CLI. Note the server-managed settings, cloud sessions, and claude.ai connectors they depend on.

  • List every sign-in your users will see, and note any IdP change planned for the same period. See Plan identity and sign-in.

  • List the access programs, restricted models, and custom roles you use today. See Plan for restricted models and access programs.

Phase 2: Set up the new environment

Who's involved: cloud, device management, network, and identity admins

  • Enable or deploy the models with your provider, grant the inference role, and request enough quota for your users. Follow your provider's setup guide, linked in Compare cloud providers.

  • Connect your IdP to the cloud provider and test sign-in with a small group.

  • Run the Cowork readiness check on each hardware model. Cowork needs hardware virtualization and, on Windows, the Virtual Machine Platform feature.

  • Package the app and test automated deployment with the team that manages your devices. Allow time for this work. On Windows, use the .msix package, which Cowork requires. Installing it needs administrator rights.

  • Build the configuration in the console, or build it in the app and export it for MDM. Plan for the latest Claude Desktop release on every device.

  • Decide which settings users shouldn't change, and set each one before the first user signs in. For example, Code offers Auto mode unless you set autoModeEnabled to false. Deliver these settings from the console, an MDM profile, or a bootstrap server, because users can edit the local configuration file.

    The console alone doesn't keep a device on your settings. To enforce them, also deploy forceLoginOrgUUID in a machine-level managed profile. The key limits which organizations users can sign in to in Claude Desktop, so list your Enterprise Admin Console organization and every other organization they still need during the overlap period.

    Then check on a test device which settings users can still change. With MDM, confirm that the in-app configuration window opens read-only. On Windows, a misspelled value also locks the window, so compare each value in the diagnostic report's managed-config.txt with the value you set.

  • Open the required network hosts, and allow the app in your endpoint security tools by its signing identity.

  • Configure connectors, the plugin marketplace, web search, the banner, the token cap, and OpenTelemetry export.

  • Set up model access rules at the provider and in the app's model list.

  • Set budget alerts with your provider, and turn on cost attribution before the first user signs in.

  • For CLI users, deploy Claude Code managed settings with the provider variables, pinned models, model limits, and allowedProviders. See Move Claude Code CLI users.

  • If you hold an access program grant, link the cloud account in the Verification Portal and turn on access. Allow for the lead time.
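Comparing managed-config.txt with the values you meant to set is easy to script. This is a minimal sketch that reads the report's key = value entries. The function names and sample values are hypothetical.

```python
def parse_report(text: str) -> dict:
    """Read key = value lines."""
    values = {}
    for line in text.splitlines():
        key, separator, value = line.partition("=")
        if separator:  # skip lines that aren't key = value pairs
            values[key.strip()] = value.strip()
    return values


def config_drift(intended: dict, reported: dict) -> dict:
    """Return {key: (intended, reported)} for every missing or different value."""
    return {
        key: (value, reported.get(key))
        for key, value in intended.items()
        if reported.get(key) != value
    }


# Hypothetical values. The report shows a different value from the one intended.
intended = {"autoModeEnabled": "false", "deploymentMode": "3p"}
report = "autoModeEnabled = true\ndeploymentMode = 3p\n"
print(config_drift(intended, parse_report(report)))
# {'autoModeEnabled': ('false', 'true')}
```

A check like this catches the Windows case where a read-only window looks correct but a value is misspelled.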

Phase 3: Prepare your existing users

Who's involved: Owner, Primary Owner, and communications lead

  • Turn on member data export and the import wizard. See Turn on import.

  • Choose any optional import settings, such as the import prompt, the organization allowlist, and rollout by group.

  • Confirm that devices can reach the hosts that sign-in import needs.

  • Have the Primary Owner run an organization export for your records. The download link expires after 24 hours and may work only once, so download the file right away.

  • Send each wave the Checklist for users, along with your cutoff date.

  • Send developers the Checklist for developers, so they pull down cloud sessions before the cutoff date.

  • Postpone any changes to the claude.ai SSO connection and SCIM directory until the last import, or schedule the switch between waves.

Phase 4: Run a pilot, then move in waves

Who's involved: device management, your champions, and your Anthropic account team

  • Check a device with Help > Troubleshooting > Generate Diagnostic Report. In the exported file, deployment-mode.txt shows whether the app is in third-party mode.

  • Pilot with a mix of roles. Where they apply, include a CLI developer, a user of each restricted model, and a user from each identity group.

  • Test the import, each connector, web search on each network users work from, the Primary Owner's history, and what users see when a request is flagged. Also test resuming a CLI session, cost reporting by user, and how spend appears in your provider's billing console.

  • Fix what the pilot finds and update your user guide. Then move each wave, with launch training and office hours.

  • For each wave, track how many users have installed the app, signed in, imported, and are still active in week two. The desktop_claude_ai_import event in your telemetry is logged for each claude.ai history import. Users can import more than once, so count distinct users. It's an info-level event, so set otlpDesktopLogLevel to info to receive it.
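Counting distinct users per wave might look like this sketch. It assumes you've already pulled log records from your collector into simple dictionaries. The event and user field names, the other_event name, the users, and the waves are hypothetical, so map them to the attributes your collector stores.

```python
IMPORT_EVENT = "desktop_claude_ai_import"


def imported_per_wave(records: list, waves: dict) -> dict:
    """Return {wave: (users who imported, users in the wave)}."""
    # A set removes repeats, because users can import more than once.
    # Assumption: each record has "event" and "user" fields.
    importers = {r["user"] for r in records if r["event"] == IMPORT_EVENT}
    return {
        wave: (len(importers & members), len(members))
        for wave, members in waves.items()
    }


# Hypothetical records and waves.
records = [
    {"event": IMPORT_EVENT, "user": "ana"},
    {"event": IMPORT_EVENT, "user": "ana"},  # second import by the same user
    {"event": IMPORT_EVENT, "user": "cy"},
    {"event": "other_event", "user": "ben"},
]
waves = {"wave-1": {"ana", "ben"}, "wave-2": {"cy"}}
print(imported_per_wave(records, waves))  # {'wave-1': (1, 2), 'wave-2': (1, 1)}
```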

Phase 5: Wind down Claude Enterprise

Who's involved: Primary Owner, identity admins, and network admins

  • On the cutoff date, have users finish their work in claude.ai and run the import one last time. Do this before you block claude.ai on your network, because sign-in import needs it.

    If you use the console, don't block claude.ai, api.anthropic.com, or the hcaptcha.com hosts. Limit claude.ai and api.anthropic.com to your organizations with Tenant Restrictions instead.

    With MDM or a bootstrap server, the app also reads its update feed from claude.ai and api.anthropic.com by default. Before you block them, set updateViaUpdatesHost to true and allow releases.claude.com, or turn off auto-update and distribute new versions yourself. In Code sessions, Web Fetch checks each domain with api.anthropic.com and refuses the fetch if it can't, so also set skipWebFetchPreflight to true before you block that host.

    Keep admin access after the cutoff date, so you can run final exports and remove users.

  • Keep users in the new deployment. With MDM or a bootstrap server, set deploymentMode to 3p in the managed profile that sets your provider or bootstrap keys (Claude Desktop 4.16336.0 or later). Until every device is on that release or later, also set disableDeploymentModeChooser to true in the profile and, with a bootstrap server, in the server's response. Don't set either key on devices that use the console.

  • With the console, turn on Require this organization in Claude Desktop so members of both organizations must switch. That setting doesn't enforce sign-in. To enforce sign-in, remove your Claude Enterprise organization's ID from forceLoginOrgUUID after the last wave has moved, except for users who keep Claude Enterprise.

  • For CLI users, retire your server-managed settings and narrow allowedProviders to the new provider. Don't narrow it on computers where users stay signed in to claude.ai in Claude Desktop.

  • Control personal accounts on your domain and network with Restrict organization creation and Tenant Restrictions. If you use the console, include the new organization's ID in the allowed list.

  • Run a final organization export and audit log export. A removed user's data is still included in the Primary Owner's exports.

  • Some work may have to stay on Claude Enterprise, for example under an access program your cloud provider doesn't support yet, or for users who need the mobile apps. If so, keep those seats and reduce the size of the organization instead of closing it.

  • Remove users. With SCIM, users you remove from your IdP app are removed from the organization automatically. With JIT, they stay in your member list until an admin removes them. A user you remove only in Claude is added again the next time they sign in with SSO. If your Enterprise Admin Console organization shares the SCIM directory, first check how removing users from the IdP app affects that organization. Removed users lose access immediately, but removal doesn't delete their account or data.

  • To clear stored data sooner, you can shorten your custom data retention period. Anything outside the new period is scheduled for permanent deletion as soon as you save, so finish your exports first. The minimum period is 30 days. The retention period doesn't cover the memory of users you've already removed, chats in projects follow the project retention period instead, and artifacts published with a public link aren't deleted.

  • Before you close anything, confirm with your Anthropic account team which domain and SSO settings the new deployment still relies on. Then talk to them about ending the plan. To delete the organization, the Primary Owner sends a request to Support.
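
The order of the network changes in this phase matters, so here's a minimal sketch of a check you could run before you block any host. The hosts and the two setting keys come from this guide. The function, its parameters, the delivery labels ("console", "mdm", "bootstrap"), and the dictionary form of the settings are hypothetical. It checks a plan you describe and doesn't read real device settings.

```python
# Hosts named in this guide.
CLAUDE_AI = "claude.ai"
API_HOST = "api.anthropic.com"
UPDATES_HOST = "releases.claude.com"


def blocking_problems(delivery, blocked, allowed, settings,
                      final_import_done, auto_update_off):
    """Hypothetical helper: list what to fix before blocking the given hosts."""
    problems = []
    # Sign-in import needs claude.ai, whichever delivery method you use.
    if CLAUDE_AI in blocked and not final_import_done:
        problems.append("Run the final import before blocking claude.ai.")

    if delivery == "console":
        # Assumption: "the hcaptcha.com hosts" means the domain and its subdomains.
        for host in sorted(blocked):
            is_captcha = host == "hcaptcha.com" or host.endswith(".hcaptcha.com")
            if host in (CLAUDE_AI, API_HOST) or is_captcha:
                problems.append(f"Don't block {host} with the console.")
        return problems

    # MDM or bootstrap server: keep a working path for app updates.
    if blocked & {CLAUDE_AI, API_HOST}:
        uses_updates_host = (settings.get("updateViaUpdatesHost") is True
                             and UPDATES_HOST in allowed)
        if not (uses_updates_host or auto_update_off):
            problems.append("Move updates to releases.claude.com or turn off auto-update.")

    # Web Fetch checks each domain with api.anthropic.com unless told to skip it.
    if API_HOST in blocked and settings.get("skipWebFetchPreflight") is not True:
        problems.append("Set skipWebFetchPreflight to true first.")
    return problems


plan = blocking_problems(
    delivery="mdm",
    blocked={CLAUDE_AI, API_HOST},
    allowed={UPDATES_HOST},
    settings={"updateViaUpdatesHost": True},
    final_import_done=True,
    auto_update_off=False,
)
print(plan)  # ['Set skipWebFetchPreflight to true first.']
```

An empty list means only that the plan meets the conditions coded here.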
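
Which keys keep users in the new deployment depends on how you deliver settings and which releases your devices run. Here's a minimal sketch of that decision. The key names, their values, and the 4.16336.0 release come from this guide. The function, the delivery labels, the dictionary output, and the sample version numbers are hypothetical, and your MDM profile or bootstrap response has its own format.

```python
MIN_VERSION = (4, 16336, 0)  # Release this guide lists for deploymentMode.


def parse_version(text):
    """Turn "4.16336.0" into (4, 16336, 0) so versions compare numerically."""
    return tuple(int(part) for part in text.split("."))


def lock_in_keys(delivery, device_versions):
    """Hypothetical helper: return (profile keys, bootstrap response keys)."""
    if delivery == "console":
        return {}, {}  # Neither key belongs on devices that use the console.

    profile = {"deploymentMode": "3p"}
    response = {}
    if any(parse_version(v) < MIN_VERSION for v in device_versions):
        # At least one device hasn't updated yet.
        profile["disableDeploymentModeChooser"] = True
        if delivery == "bootstrap":
            response["disableDeploymentModeChooser"] = True
    return profile, response


# "4.9000.0" is a made-up older version for illustration.
profile, response = lock_in_keys("bootstrap", ["4.16336.0", "4.9000.0"])
print(profile)   # {'deploymentMode': '3p', 'disableDeploymentModeChooser': True}
print(response)  # {'disableDeploymentModeChooser': True}
```

Compare versions as numbers, not as text. As text, "4.9000.0" sorts after "4.16336.0", which would hide a device that still needs to update.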
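
Before you shorten the retention period, it helps to work out which date the new period reaches back to. Here's a minimal sketch. The period is measured from a conversation's most recent activity, and deletion occurs at midnight UTC on the scheduled day: with a 30-day period, a conversation whose last message is on March 1 is deleted at midnight UTC on March 31. The 30-day minimum comes from this guide. The function and the sample date are hypothetical, and the sketch doesn't model the exceptions for projects, memory, and public artifacts.

```python
from datetime import date, timedelta

MIN_RETENTION_DAYS = 30  # Minimum period from this guide.


def retention_cutoff(save_date, retention_days):
    """Hypothetical helper: the last-activity date (UTC) whose scheduled deletion day is the save date."""
    if retention_days < MIN_RETENTION_DAYS:
        raise ValueError("The retention period must be at least 30 days.")
    # Scheduled deletion day = date of last activity + retention days.
    return save_date - timedelta(days=retention_days)


# Made-up save date for illustration.
cutoff = retention_cutoff(date(2025, 6, 30), 30)
print(cutoff.isoformat())  # 2025-05-31
```

Make sure your exports include every conversation last active on or before the cutoff date before you save the new period.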

Get help

After the move, contact your cloud provider about the inference service, and contact us about the desktop app and your rollout.

Topic | Who to contact
--- | ---
Inference service, model access, quotas, and cloud billing | Your cloud provider
Installing or configuring Claude Desktop | Your Anthropic account team. Generate a diagnostic report first and send the file. Conversations aren't included, but log lines can quote text from a file, a message, or a tool's output, so review the report before you send it.
Setting up an Enterprise Admin Console organization |
Deleting a removed user's data, or deleting the organization | Anthropic Support. The Primary Owner must request organization deletion.
Claude Code CLI problems on a cloud provider | Your Anthropic account team. Run /feedback first. On a cloud provider, it writes a local archive, and nothing leaves the computer until you send that file.
Nobody can sign in to claude.ai after an IdP change | Anthropic Support, from an Owner's or Primary Owner's email address
Access programs and restricted models | The Verification Portal for applications and linked cloud accounts. Your Anthropic account team for limited-availability models and grants.
Planning your rollout |
