Use the cloud browser in Claude

The cloud browser is a browser that runs on Anthropic’s servers. This article explains how to take control of it, what Claude can see, and what to do before you hand it back.

The cloud browser is in beta and is rolling out gradually on Pro, Max, and Ultra plans, on web, desktop, and mobile. It isn't available on Free, Team, or Enterprise plans.

What Claude can see

Claude can see what you enter while you’re in control, as well as any pages that are still open when you hand the browser back.

We try to hide passwords, card numbers, card security codes, and one-time codes from Claude. Whether this works depends on how the website is built, so don’t rely on it. For example, a one-time code can be hidden only if the website marks the field as a one-time code field.

If you sign in to a site

If you sign in, Claude stays signed in to that site in that chat or task, and can act as you.

If you don’t want that, sign out before you hand the browser back. Sign out of the site and of any account you used to sign in to it (such as Google or Apple). Control also returns to Claude when you close the browser’s panel or when the time limit runs out, so sign out before either happens. If control has already gone back to Claude, take control again and sign out.

Take control of the cloud browser

You can take control of the cloud browser, for example to sign in to a site, and then hand it back to Claude. Follow these steps:

  1. Open the cloud browser from its card in your chat or task:

    1. On web and desktop, select the side panel icon (its tooltip reads "Open browser in side panel").

    2. On iPhone and Android, tap the card, or "Open."

  2. Select "Take control."

  3. Complete your step, such as signing in. Claude can’t use the browser while you’re in control, but it can see what you enter.

  4. Select "Hand back to Claude" (or "Hand back" on iPhone and Android).

Note: Control also goes back to Claude automatically after a time limit, or when you close the browser's panel. "Take control" appears only while a page is open in the cloud browser. If the browser has stopped, ask Claude to open the page again.
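
The handoff rules in this article can be sketched as a small model. It shows that every way of returning control leaves your sign-ins in place until you sign out. The CloudBrowser class, its methods, the event names, and the account names are all hypothetical and exist only for illustration; they are not an API.

```python
from dataclasses import dataclass, field

# Hypothetical names for the three ways control returns to Claude.
HANDBACK_EVENTS = {"hand_back", "close_panel", "time_limit"}


@dataclass
class CloudBrowser:
    """Hypothetical model of one chat or task's browser, not a real API."""
    page_open: bool = True
    controller: str = "claude"
    signed_in: set = field(default_factory=set)

    def take_control(self):
        # "Take control" is offered only while a page is open.
        if not self.page_open:
            raise RuntimeError("Ask Claude to open the page again")
        self.controller = "you"

    def sign_in(self, account):
        self._require_control()
        self.signed_in.add(account)

    def sign_out(self, account):
        self._require_control()
        self.signed_in.discard(account)

    def on_event(self, event):
        # Returning control does not touch signed_in.
        if event in HANDBACK_EVENTS:
            self.controller = "claude"

    def _require_control(self):
        if self.controller != "you":
            raise RuntimeError("Take control first")


browser = CloudBrowser()
browser.take_control()
browser.sign_in("google")   # account used to sign in to the site
browser.sign_in("site")
browser.sign_out("site")    # only the site is signed out
browser.on_event("time_limit")
print(browser.controller, browser.signed_in)  # claude {'google'}

# Control already went back, so take it again and finish signing out.
browser.take_control()
browser.sign_out("google")
browser.on_event("hand_back")
print(browser.controller, browser.signed_in)  # claude set()
```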
