Plan for restricted models and access programs

Some access is granted to your organization through a verification program and then turned on separately for each platform you use. If your organization relies on a program or a restricted model today, plan that access as a separate step of the move and allow lead time for it.

This guide is for admins of organizations on Claude Enterprise plans.

This article is part of Move from Claude Enterprise to Claude Desktop on a cloud provider, which defines the terms wave, overlap period, and cutoff date.

Custom roles and model access settings belong to your Claude Enterprise organization. In Claude Desktop on 3P (a third-party platform), your own configuration decides which models the picker offers, so plan to set up these controls again.

Cyber Verification Program (CVP)

For eligibility, access tiers, data retention, and how to apply, see Cyber Verification Program. For the move, plan for these points:

  • Link each cloud account: In the Verification Portal, link your AWS account, Google Cloud project, or Azure subscription. The program article gives the steps for each platform. You need an Anthropic account to use the portal, even if you use Claude only through a cloud provider.

  • Check availability: On Amazon Bedrock, availability is limited. Check the program article for who's eligible. On Google Cloud's Agent Platform, accept the Advanced AI Safety Addendum, then enable advanced AI capabilities and data sharing for each model and location you use. See Google's enrollment steps.

  • Allow lead time: On cloud providers, access to the program's restricted model arrives about five business days after approval. A committed contract also requires a form and a private offer in the cloud marketplace.

  • Credentials: The program's security requirements don't permit long-lived cloud credentials (for Defense Access, the program article explains when this applies), and each approved user must sign in as themselves. Check these requirements before you decide how users authenticate to your provider.

  • If you're already approved: Each Claude organization needs its own application, but adding a cloud account doesn't require a new one. Link the account to the same Anthropic organization in the Verification Portal, then turn on your tier for the new account.
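
To turn the lead time into a planning date, count back from the day users need the restricted model. This is a minimal sketch, assuming a Monday to Friday week with no holidays. The function name, the example date, and the extra_days buffer for committed-contract steps are hypothetical, and five business days is an estimate, not a guarantee.

```python
from datetime import date, timedelta

ACCESS_LEAD_DAYS = 5  # About five business days from approval to access


def latest_approval_date(needed_by: date, extra_days: int = 0) -> date:
    """Hypothetical helper: count back business days from needed_by.

    Assumption: only Saturday and Sunday are skipped; holidays are ignored.
    extra_days is a buffer you choose for the form and private offer.
    """
    remaining = ACCESS_LEAD_DAYS + extra_days
    day = needed_by
    while remaining > 0:
        day -= timedelta(days=1)
        if day.weekday() < 5:  # 0 to 4 are Monday to Friday
            remaining -= 1
    return day


# Hypothetical date on which a wave needs access (a Monday)
wave_start = date(2025, 6, 16)
print(latest_approval_date(wave_start))                # 2025-06-09
print(latest_approval_date(wave_start, extra_days=3))  # 2025-06-04
```

The result is the latest date for approval, so submit your application earlier to leave time for review.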

Other programs

Each program lists the platforms it supports. For example, the Life Sciences Verification Program is in beta and isn't yet available on third-party platforms. Access under it stays on Enterprise plans, Team plans, and the API.

Restricted models

Some models are available only through limited access programs such as the verification programs above. Covered Models lists these models, and each model's page lists the platforms it's available on.

Control who can use which models

Where | Control | Good to know
--- | --- | ---
Claude Desktop on 3P | | A user in several groups gets the model list from their highest-ranked policy that sets one. The lists aren't combined.
Claude Code CLI | Set availableModels in managed settings. Add enforceAvailableModels to cover the Default option. | On a cloud provider, managed settings arrive by file, by OS policy, or through a Claude apps gateway.
Your cloud provider | AWS: To block a model from the start, deny bedrock:InvokeModel by IAM policy or service control policy. For a model already in use, deny all Bedrock actions on that model's ARN. | These controls apply at the provider, outside the app.
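
The two app-level controls can be sketched as follows. The first part models the Claude Desktop on 3P rule that one policy's list applies and lists aren't combined. The second builds a managed settings fragment for the Claude Code CLI. The Policy class, the helper names, the group and model names, and the convention that a lower number means a higher rank are hypothetical. The value types for availableModels (a list) and enforceAvailableModels (a boolean) are assumptions, so check them against the Claude Code settings reference.

```python
import json
from dataclasses import dataclass
from typing import List, Optional, Sequence


@dataclass(frozen=True)
class Policy:
    """Hypothetical stand-in for a group policy."""
    name: str
    rank: int  # Assumption: a lower number means a higher rank
    models: Optional[Sequence[str]] = None  # None: this policy sets no list


def effective_models(policies: Sequence[Policy]) -> Optional[List[str]]:
    """Return the list from the highest-ranked policy that sets one."""
    for policy in sorted(policies, key=lambda p: p.rank):
        if policy.models is not None:
            return list(policy.models)  # First match wins; no merging
    return None  # No policy sets a list


def managed_settings(models: Sequence[str]) -> str:
    """Serialize a managed settings fragment as JSON."""
    return json.dumps(
        {
            "availableModels": list(models),  # Assumption: list of names
            "enforceAvailableModels": True,   # Assumption: boolean value
        },
        indent=2,
    )


# Hypothetical groups and model names
user_policies = [
    Policy("everyone", rank=3, models=["model-a", "model-b"]),
    Policy("security", rank=2, models=["model-c"]),
    Policy("admins", rank=1),  # Highest rank, but sets no list
]
print(effective_models(user_policies))  # ['model-c']
print(managed_settings(["model-a"]))
```

In this example, the user loses model-a and model-b because the security policy outranks the everyone policy. If a group needs both sets of models, list all of them in the higher-ranked policy.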

Important: Set hard limits at your provider. The Claude Desktop on 3P and Claude Code lists above set what users can pick in those apps. Sessions on a cloud provider authenticate against your provider, and its access policies govern them. Removing a user from the console doesn't end their access to the provider.
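
As an illustration of a hard limit on AWS, this minimal sketch builds the deny policy for the two cases: a model you block from the start and a model already in use. The helper name and the model ID are hypothetical, and the sketch assumes the model is identified by a foundation model ARN. Have your AWS admin review the policy before you attach it as an IAM policy or service control policy.

```python
import json


def deny_model_policy(model_arn: str, already_in_use: bool) -> dict:
    """Hypothetical helper: build a policy document that denies one model."""
    # In use: deny all Bedrock actions. Not yet used: deny InvokeModel.
    action = "bedrock:*" if already_in_use else "bedrock:InvokeModel"
    return {
        "Version": "2012-10-17",
        "Statement": [
            {
                "Effect": "Deny",
                "Action": action,
                "Resource": model_arn,
            }
        ],
    }


# Assumption: foundation model ARN in any Region, with a placeholder model ID
arn = "arn:aws:bedrock:*::foundation-model/example-model-id"
print(json.dumps(deny_model_policy(arn, already_in_use=True), indent=2))
```

In AWS policy evaluation, an explicit deny overrides any allow, so the limit holds whatever the apps offer in their pickers. Streaming calls use a separate action, bedrock:InvokeModelWithResponseStream, so check whether your policy also needs to list it.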
