Offer linked billing in your platform

This article explains how to offer linked billing, which lets your customers link their own Claude Console organization to your app. We bill them directly, and you never hold their API key.

Linked billing is in beta.

How linked billing works

A customer links its Claude Console organization to your platform using OAuth instead of pasting in an API key. Your platform holds a connection ID, not a key. You run Claude for the customer, and we bill the customer directly.

What linked billing covers

Linked billing covers the /v1/messages and /v1/chat/completions endpoints. You choose who pays on each request: the customer or you.

The Message Batches API and Claude Managed Agents aren't covered yet.

Customer-paid requests can't use billable code execution. If one tries to, the API returns a 400 error, so send those requests as platform-paid.

If only some features bill the customer, tell customers which ones. Don't say all Claude usage is billed to their organization unless it is.
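
One way to apply these coverage rules is to decide the payer in a single place. This is a minimal sketch, not an official helper. The endpoint paths come from this article, while the function, its parameters, and the feature names are hypothetical.

```python
# Endpoints that linked billing covers, per this article.
COVERED_ENDPOINTS = {"/v1/messages", "/v1/chat/completions"}

# Hypothetical: the features you told customers are billed to them.
CUSTOMER_PAID_FEATURES = {"chat", "summaries"}


def choose_payer(endpoint: str, feature: str, uses_code_execution: bool) -> str:
    """Hypothetical helper: return "customer" or "platform" for one request."""
    if endpoint not in COVERED_ENDPOINTS:
        return "platform"  # linked billing doesn't cover this endpoint
    if uses_code_execution:
        return "platform"  # billable code execution gets a 400 if customer-paid
    if feature in CUSTOMER_PAID_FEATURES:
        return "customer"
    return "platform"
```

Keeping the feature list in one constant also gives you a single source for what you tell customers they pay for.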

Linked billing works only for customers whose Claude Console organization is billed directly by Anthropic.

The following can't be linked:

  • Customers who get Claude through a cloud provider, such as Bedrock, Vertex AI, or Foundry

  • Claude subscription plans (Pro, Max, Ultra, Team, and Enterprise)

  • Claude Console organizations that pay through the AWS, Google Cloud, or Azure marketplace
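
You might screen customers before you show the link button. This sketch assumes the customer tells you how they access Claude, for example in an onboarding form, because this article doesn't describe an API for checking it. All names are hypothetical. The HIPAA, FERPA, and CMEK check comes from the frequently asked questions in this article.

```python
from enum import Enum
from typing import Iterable, Optional


class Access(Enum):
    """Hypothetical: how the customer says they access Claude."""
    CONSOLE_DIRECT = "console_direct"            # billed directly by Anthropic
    CONSOLE_MARKETPLACE = "console_marketplace"  # AWS, Google Cloud, or Azure marketplace
    CLOUD_PROVIDER = "cloud_provider"            # Bedrock, Vertex AI, Foundry
    SUBSCRIPTION = "subscription"                # a Claude subscription plan


UNSUPPORTED_REQUIREMENTS = {"HIPAA", "FERPA", "CMEK"}


def link_blocker(access: Access, requirements: Iterable[str] = ()) -> Optional[str]:
    """Hypothetical helper: return why a customer can't link, or None."""
    if access is not Access.CONSOLE_DIRECT:
        return "Needs a Claude Console organization billed directly by Anthropic."
    blocked = UNSUPPORTED_REQUIREMENTS & {r.upper() for r in requirements}
    if blocked:
        return "Not supported during the beta: " + ", ".join(sorted(blocked))
    return None
```

A check like this only spares customers a failed attempt. It relies on self-reported answers, so it doesn't guarantee that linking will succeed.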

Requests run in your platform's organization, not the customer's. Only the billing goes to the customer. Settings in the customer's organization, such as IP allowlists, encryption keys, and data retention, don't apply, and content is handled under your organization's agreement with Anthropic.

All of your linked customers share your organization's rate limits, model access, and service tier.
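
Because the rate limits are shared, one busy customer can use capacity that others need. One possible safeguard is a token bucket per customer on your side. This is a sketch of that general technique, not something linked billing provides or requires. The class names and any rate or burst values you pass in are assumptions.

```python
import time
from typing import Callable, Dict


class TokenBucket:
    """Hypothetical: allows `burst` requests at once, refilled at `rate` per second."""

    def __init__(self, rate: float, burst: int, clock: Callable[[], float]):
        self.rate, self.burst, self.clock = rate, burst, clock
        self.tokens = float(burst)
        self.last = clock()

    def allow(self) -> bool:
        now = self.clock()
        # Refill for the elapsed time, capped at the burst size.
        self.tokens = min(self.burst, self.tokens + (now - self.last) * self.rate)
        self.last = now
        if self.tokens >= 1:
            self.tokens -= 1
            return True
        return False


class PerCustomerLimiter:
    """Hypothetical: keeps one bucket per customer, in memory only."""

    def __init__(self, rate: float, burst: int, clock: Callable[[], float] = time.monotonic):
        self.rate, self.burst, self.clock = rate, burst, clock
        self.buckets: Dict[str, TokenBucket] = {}

    def allow(self, customer_id: str) -> bool:
        if customer_id not in self.buckets:
            self.buckets[customer_id] = TokenBucket(self.rate, self.burst, self.clock)
        return self.buckets[customer_id].allow()
```

This version counts requests in a single process. A deployment with several servers would likely need a shared store for the buckets.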

Move customers from API keys

You can keep offering customer API keys alongside linked billing and move customers over at your own pace.

To move a customer:

  1. Keep using the customer's API key until you've stored their connection ID.

  2. Mark the customer's requests as customer-paid.

  3. Delete the stored API key and tell the customer you did.
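
The order of these steps matters: the key stays in place until the connection ID is stored. The steps can be sketched as follows, assuming a hypothetical Customer record and notify callback in place of your own database and messaging code.

```python
from dataclasses import dataclass
from typing import Callable, Optional


@dataclass
class Customer:
    """Hypothetical record in your platform's database."""
    name: str
    api_key: Optional[str] = None
    connection_id: Optional[str] = None
    customer_paid: bool = False


def migrate(customer: Customer, notify: Callable[[str, str], None]) -> bool:
    """Hypothetical helper: return True once the customer is on linked billing."""
    # Step 1: without a stored connection ID, keep using the API key.
    if customer.connection_id is None:
        return False
    # Step 2: mark the customer's requests as customer-paid.
    customer.customer_paid = True
    # Step 3: delete the stored key and tell the customer, only once.
    if customer.api_key is not None:
        customer.api_key = None
        notify(customer.name, "We deleted your stored API key.")
    return True
```

Running migrate again for the same customer changes nothing and sends no second message, so it can run on a schedule while customers link at their own pace.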

Set up linked billing

To set up linked billing:

  1. Create an OAuth app in the Claude Console.

  2. Under What the app can do, select "Bill and link to organizations."

  3. Accept the Linked Billing Terms when prompted.

  4. On the app's Client authentication tab, set up client authentication, an operator service account, and a default workspace.

  5. Add a button to your app that starts linking, such as "Link your Claude organization." Use our branding samples.

  6. Create one user profile for each customer organization that will pay. Each app allows one profile per customer organization, and one customer organization per profile.

  7. On each request the customer should pay for, send the customer's profile ID, the billing beta header, and billing_policy with bill_to set to user_profile.

  8. Publish the app when you're ready for customers.
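
Step 7 can be sketched as a function that adds the billing fields to a request. The names billing_policy, bill_to, and user_profile come from this article. The rest comes from the Claude Platform Docs: the beta value goes in the anthropic-beta header, billing_policy is a nested object in the request body, and the profile ID goes in the anthropic-user-profile-id header. Authentication is left out.

```python
from typing import Optional, Tuple

# Beta value from the Claude Platform Docs.
BILLING_BETA_VALUE = "user-profiles-billing-2026-10-01"


def build_request(
    body: dict, profile_id: Optional[str], customer_paid: bool
) -> Tuple[dict, dict]:
    """Hypothetical helper: return (headers, body) without auth headers."""
    headers = {"anthropic-version": "2026-10-21", "content-type": "application/json"}
    body = dict(body)  # shallow copy, so the caller's dict isn't changed
    if not customer_paid:
        return headers, body  # no billing_policy, so your platform pays
    if profile_id is None:
        raise ValueError("A customer-paid request needs a profile ID.")
    headers["anthropic-beta"] = BILLING_BETA_VALUE
    headers["anthropic-user-profile-id"] = profile_id
    body["billing_policy"] = {"type": "billing_policy", "bill_to": "user_profile"}
    return headers, body
```

Raising an error when the profile ID is missing keeps a request meant for a customer from going out without one.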

A new app starts in testing. Only the test users you list (up to 10) can link it, each with a monthly spend limit of $50 or less. Unless your organization has invoiced billing, you verify your app's domain, and Anthropic reviews the app before it goes live.

Linking rules

  • If a customer's organization is already linked to your app through another profile, the link is refused.

  • A profile that's already linked to your app can't be linked to a second organization.

  • To move a link, unlink it first, and then link again.

  • You can't link your app to the Claude Console organization that owns it. To test linked billing as a customer would, use a second Claude Console organization that can link.

  • Use the same user profile ID to start the link and to make that customer's requests.

  • A customer-paid request that names a profile with no link is refused with a 403 error, even when the customer's Console shows your platform as Linked.

  • A customer-paid request that names a different customer's profile is billed to that other customer.
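
The first four rules describe a one-to-one mapping between profiles and organizations. This sketch models them for one app, for example as a stand-in for your tests. It isn't how Anthropic implements the checks. All names are hypothetical.

```python
from typing import Dict, Optional


class LinkModel:
    """Hypothetical in-memory model of the linking rules for one app."""

    def __init__(self, owner_org: str):
        self.owner_org = owner_org
        self.org_by_profile: Dict[str, str] = {}
        self.profile_by_org: Dict[str, str] = {}

    def refusal_reason(self, profile: str, org: str) -> Optional[str]:
        if org == self.owner_org:
            return "organization owns the app"
        if self.profile_by_org.get(org, profile) != profile:
            return "organization is linked through another profile"
        if self.org_by_profile.get(profile, org) != org:
            return "profile is linked to another organization"
        return None  # none of the rules above applies

    def link(self, profile: str, org: str) -> None:
        reason = self.refusal_reason(profile, org)
        if reason is not None:
            raise ValueError(reason)
        self.org_by_profile[profile] = org
        self.profile_by_org[org] = profile

    def unlink(self, profile: str) -> None:
        # Freeing both sides is what lets a link move: unlink, then link again.
        org = self.org_by_profile.pop(profile, None)
        if org is not None:
            del self.profile_by_org[org]
```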

To pay for your own usage, send requests without billing_policy.

For the full steps and header values, see the Claude Platform Docs.

What customers see when they link

When customers link their organization:

  1. They click the button you added to your app, such as "Link your Claude organization."

  2. They sign in to Claude. If their email belongs to more than one organization, they pick one. If they don't have a Claude account or Claude Console organization yet, they can create them at this step, add credits, and then come back to finish linking.

  3. They read how billing works, then set a monthly spend limit for your app or continue without one. If your app is still in testing, they must set a limit of $50 or less.

  4. They see an approval page with your app's name and what you're asking for. It says usage is billed under the organization's existing billing terms.

  5. They approve and return to your app.

Only a user with the Admin or Billing role can approve. If anyone else tries, we send them back to your app with an access denied error. Plan a handoff, such as a way to pass the request to an administrator. Learn more about Claude Console roles and permissions.
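
Your redirect handler is a natural place to start that handoff. This sketch assumes the redirect follows the standard OAuth 2.0 authorization code format, with code, state, and error=access_denied as query parameters. This article doesn't confirm those names, and the function and its return values are hypothetical.

```python
import hmac
from urllib.parse import parse_qs, urlparse


def handle_callback(url: str, expected_state: str) -> str:
    """Hypothetical helper: return the next action for an OAuth redirect."""
    params = parse_qs(urlparse(url).query)
    state = params.get("state", [""])[0]
    # Reject redirects that don't match the link attempt you started.
    if not hmac.compare_digest(state.encode(), expected_state.encode()):
        return "reject"
    error = params.get("error", [None])[0]
    if error == "access_denied":  # assumed error value, from OAuth 2.0
        return "offer_admin_handoff"
    if error is None and "code" in params:
        return "exchange_code"
    return "show_error"
```

In standard OAuth 2.0, access_denied can also mean the user declined, so neutral wording works best on the handoff screen.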

One approval covers the whole organization. The link belongs to the organization, so it stays active if the approver leaves. Each organization can have one link per app.

After the approval, the customer's Admin and Billing members usually get an email that confirms the link, and another if they unlink.

How customers manage a link

Customers manage every link on the Linked platforms page in the Claude Console. They can set a monthly spend limit for your platform and unlink at any time. Link to that page from your app.

You can unlink a customer too, in one of two ways. An Admin in your organization can unlink them on the User profiles page in the Console. The customer gets no email in that case, so tell them yourself. Or you can unlink them from your back end, and Anthropic usually emails them when you do.

To create, list, and update your customers' profiles, use the User Profiles API.

Manage unlinked customers

Anthropic doesn't send your app a notification when a customer unlinks. You find out when a customer-paid request for that customer is refused with a 403 error, or from the Link status on your User profiles page in the Console. A 403 can also mean the customer can't be billed for another reason.

A Linked status only says that the link exists. A request can still be refused, for example, when the customer is out of credit or has reached a spend limit.

Unlinking usually stops new calls within about 10 seconds. Calls already running finish and are billed to the customer. Show the customer a clear message and a way to link again.
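
Because a 403 alone doesn't prove the customer unlinked, the message you show can depend on what else you know. In this sketch, is_linked is a hypothetical value you take from the Link status, with None when you haven't checked it. The function and message wording are also assumptions.

```python
from typing import Optional, Tuple


def message_for_403(is_linked: Optional[bool]) -> Tuple[str, bool]:
    """Hypothetical helper: return (message, whether to show the link button)."""
    if is_linked is False:
        return "Your Claude organization isn't linked. Link it again to continue.", True
    if is_linked is True:
        # The link exists, so the refusal has another cause.
        return "We couldn't bill your Claude organization for this request.", False
    # Status unknown: don't claim the customer unlinked, but offer a way to link.
    return "We couldn't bill your Claude organization. Check that it's still linked.", True
```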

Manage billing errors

If a customer can't be billed, we refuse the request. We don't bill you for that request.

  • If the customer has reached its spend limit or Anthropic can't currently bill it (for example, because it's out of credits or suspended), you get a 402 error.

  • If Anthropic can't bill the customer for any other reason, you get a 403 error.

  • If Anthropic can't confirm right now whether the customer can be billed, you may get a 503 error. Retry with backoff, and don't show the customer an error.

A 402 means that the customer has to act. Ask them to check their limits and billing in the Claude Console.

You decide what happens next. You can pause the feature until the customer acts, or you can cover the usage yourself by resending the request as platform-paid. If you cover it, tell the customer for how long.
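
A minimal sketch of this handling follows, using exponential backoff for 503 errors. The send callback is a hypothetical stand-in for your API call and returns only the HTTP status. The outcome names, attempt count, and delays are assumptions, as is treating every 402 or 403 as a billing refusal.

```python
import time
from typing import Callable


def send_for_customer(
    send: Callable[[bool], int],  # hypothetical: send(customer_paid) -> HTTP status
    cover_usage: bool,
    max_attempts: int = 4,        # assumed value, must be at least 1
    base_delay: float = 1.0,      # assumed value, in seconds
    sleep: Callable[[float], None] = time.sleep,
) -> str:
    """Hypothetical helper: send as customer-paid and return an outcome name."""
    for attempt in range(max_attempts):
        status = send(True)
        if status != 503:
            break
        if attempt < max_attempts - 1:
            sleep(base_delay * 2 ** attempt)  # the delay doubles after each 503

    if status == 200:
        return "customer_paid"
    if status == 503:
        return "retry_later"  # don't show the customer an error
    if status in (402, 403):
        if cover_usage:
            # Resend once as platform-paid, without billing_policy.
            return "platform_paid" if send(False) == 200 else "failed"
        return "ask_customer_to_check_billing" if status == 402 else "paused"
    return "failed"
```

Making cover_usage an explicit argument keeps the fallback a deliberate choice, since every covered request is billed to you.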

Monitor usage and spend

You see each customer's usage and what it costs you. You never see what the customer actually pays.

You can monitor each customer's usage in two ways:

  • In the Claude Console: Select a customer on the User profiles page to see its usage. Your spend there counts only what you paid on the customer's behalf.

  • With the API: Group results by user_profile_id in the Usage and Cost Analytics API, which is in beta. The usage endpoint returns tokens. On the cost endpoint, amount is your cost before credits, and it's 0 for requests that your customer pays for. list_amount is the cost at list price, whoever pays.

Both views include every request for the customer, whoever paid. Keep your own record of which requests were customer-paid. API data typically refreshes within four hours and can take up to 24 hours.
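
To see how amount and list_amount differ, you can total both per customer. The three field names come from this article. The flat row shape and the decimal-string values are assumptions about data you've already fetched, so check the real response format and units in the Claude Platform Docs.

```python
from collections import defaultdict
from decimal import Decimal
from typing import Dict, Iterable


def totals_by_profile(rows: Iterable[dict]) -> Dict[str, Dict[str, Decimal]]:
    """Hypothetical helper: sum cost rows per user_profile_id."""
    totals = defaultdict(lambda: {"amount": Decimal(0), "list_amount": Decimal(0)})
    for row in rows:  # assumed shape: one flat dict per row, values as strings
        entry = totals[row["user_profile_id"]]
        entry["amount"] += Decimal(row["amount"])            # your cost before credits
        entry["list_amount"] += Decimal(row["list_amount"])  # list price, whoever pays
    return dict(totals)
```

Decimal avoids floating-point rounding when you add up money. Neither total, nor the difference between them, tells you what the customer actually paid.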

Frequently asked questions

Can customers with HIPAA, FERPA, or CMEK requirements link?

Not during the beta. Linked requests run in your organization, so a customer's business associate agreement (BAA), encryption keys, and retention settings, including zero data retention, don't apply. Don't link customers who need HIPAA, FERPA, or CMEK coverage.

Which credits can pay for linked usage?

Linked usage is billed to the customer's prepaid balance or invoice. Some promotional credits can't be used.

What can pay

  • Credit the customer purchased (its prepaid balance)

  • The customer's invoice, if it's billed monthly

  • Billing corrections from Anthropic

  • Credits written into the customer's agreement

What can't pay

  • Some promotional credits

If nothing on the customer's account can pay, its requests may be refused. After the customer adds funds, the purchase can take some time to apply. We may update this list as our credit programs change.