Use your Claude Platform account in a third-party app

This article explains linked billing, which lets a user with the Admin or Billing role link your Claude Console organization to an app. You pay Anthropic directly for your usage in that app, and you never share an API key.

Linked billing is in beta, and not every app offers it yet.

How linked billing works

Some apps run Claude for you, and you may have shared your API key with one. With linked billing, you approve a connection instead. The app never receives your API key or your Claude password. Anthropic bills your organization directly for Claude usage in that app.

The app runs Claude in its own organization, not yours. Only the billing goes to you. Settings in your organization, such as IP allowlists, encryption keys, and data retention (including zero data retention), don't apply to these requests.

This connection changes how this usage is billed. It doesn't change the terms or data arrangements that apply to your organization's use of Claude in the app.
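
The split between where a request runs and who pays for it can be modeled in a few lines. This is a minimal sketch, not an Anthropic API. The Org class, its fields, the function name, and the organization names are all hypothetical.

```python
from dataclasses import dataclass


# Hypothetical model for illustration only; this is not an Anthropic API.
@dataclass(frozen=True)
class Org:
    name: str
    zero_data_retention: bool


def route_linked_request(app_org: Org, your_org: Org) -> dict:
    """Show which organization runs a linked request and which one pays."""
    return {
        # The request runs in the app's organization.
        "runs_in": app_org.name,
        # Only the billing goes to your organization.
        "billed_to": your_org.name,
        # Settings in your organization don't apply to these requests.
        # Your own setting is never read here.
        "your_zero_data_retention_applies": False,
    }


example = route_linked_request(
    app_org=Org("example-app", zero_data_retention=False),
    your_org=Org("your-company", zero_data_retention=True),
)
print(example)
```

In this example, your organization has zero data retention turned on and pays for the request, but the setting doesn't carry over.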

Who can link an app

Your organization must be billed directly by Anthropic, and only a user with the Admin or Billing role in your organization can approve a connection. If you don't have one of these roles, pass the request to someone who does. Learn more about Claude Console roles and permissions.

The following can't be linked:

  • Organizations that get Claude through a cloud provider, such as Bedrock, Vertex AI, or Foundry

  • Claude subscription plans (Pro, Max, Ultra, Team, and Enterprise)

  • Claude Console organizations that pay through the AWS, Google Cloud, or Azure marketplace
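
These eligibility rules reduce to two checks: how the account is billed and what role the approver has. Here is a rough sketch. The enum, its values, the role strings, and the function name are hypothetical labels, not identifiers from the Console.

```python
from enum import Enum


# Hypothetical labels for the account types described in this article.
class AccountType(Enum):
    CONSOLE_DIRECT = "Console organization billed directly by Anthropic"
    CLOUD_PROVIDER = "Claude through a cloud provider"
    SUBSCRIPTION = "Claude subscription plan"
    MARKETPLACE = "Console organization paying through a marketplace"


# Hypothetical spellings of the two roles that can approve a connection.
APPROVER_ROLES = {"admin", "billing"}


def can_approve_link(role: str, account: AccountType) -> bool:
    """Return True only when both the role and the account type qualify."""
    return role in APPROVER_ROLES and account is AccountType.CONSOLE_DIRECT


print(can_approve_link("billing", AccountType.CONSOLE_DIRECT))  # True
print(can_approve_link("admin", AccountType.MARKETPLACE))  # False
```

Both conditions must hold, so an Admin of a marketplace-billed organization still can't link.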

If you don't have a Claude account or Claude Console organization yet, you can create them for free while you link. Add credits before the app makes requests.

One approval covers your whole organization. The link belongs to the organization, so it stays active if the approver leaves. Your organization can have one link per app.

Link an app

To link an app:

  1. In the app, click the button to link your Claude organization.

  2. Sign in to Claude. If you have more than one organization, pick the one to link.

  3. Read how billing works, then set a monthly spend limit or select "Continue without a limit." If the app is still in testing, you must set a limit of $50 or less.

  4. Review the approval screen. It shows the app's name and asks for permission to bill your organization for the Claude requests the app makes for you. It also says usage is billed under your organization's existing billing terms.

  5. Select "Link and authorize." You return to the app.

Your organization's Admin and Billing members usually get an email that confirms the link.

Set a spend limit

Set a monthly limit (the Console calls this a spend cap) for each app on the Linked platforms page in the Claude Console. You can also set a default limit, which applies to each app separately and isn't a shared cap across apps.

To set a limit for one app, open its page under Linked platforms. A limit set there replaces your default limit for that app. Your organization's own monthly limit is under Spend limits.

Limits are in US dollars and are optional, except for an app in testing, which needs a limit of $50 or less. Set a whole-dollar amount of $1 or more, or set $0 to refuse every request from the app. Your organization's own monthly limit still applies, and requests are refused when you reach either limit.
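
The way these limits combine can be sketched as three small checks: which values are allowed, which limit applies to an app, and when a request is refused. This is an illustration, not Anthropic's implementation. The function names are hypothetical, None stands for "no limit set," and "reach" is assumed to mean spend at or above the limit.

```python
from typing import Optional

TESTING_MAX_USD = 50  # Highest limit allowed for an app in testing.


def is_valid_limit(limit_usd: Optional[int], app_in_testing: bool) -> bool:
    """Hypothetical helper: check a limit against the rules in this article."""
    if limit_usd is None:
        # Having no limit is allowed unless the app is in testing.
        return not app_in_testing
    if not isinstance(limit_usd, int) or limit_usd < 0:
        # Only whole-dollar amounts of $0 or more are accepted.
        return False
    return not app_in_testing or limit_usd <= TESTING_MAX_USD


def effective_limit(
    app_limit: Optional[int], default_limit: Optional[int]
) -> Optional[int]:
    """Hypothetical helper: a limit set on the app replaces the default."""
    return app_limit if app_limit is not None else default_limit


def is_refused(
    app_spend: float,
    app_limit: Optional[int],
    org_spend: float,
    org_limit: Optional[int],
) -> bool:
    """Hypothetical helper: refuse when either limit has been reached."""
    # Assumption: a limit is reached when spend is at or above it.
    app_reached = app_limit is not None and app_spend >= app_limit
    org_reached = org_limit is not None and org_spend >= org_limit
    return app_reached or org_reached


# The app is under its own limit, but the organization has reached its limit.
print(is_refused(20, effective_limit(None, 100), 500, 500))  # True
```

A $0 limit needs no special case in this sketch, because any spend, including none, is already at or above zero.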

When you reach the limit, requests from that app are refused until you raise the limit or it resets on the 1st of the month (UTC).
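
Because the reset follows UTC, it may not line up with your local calendar. This minimal sketch finds the next reset, assuming it happens at 00:00 UTC on the 1st. The function name and the sample date are hypothetical.

```python
from datetime import datetime, timedelta, timezone


def next_reset(now: datetime) -> datetime:
    """Hypothetical helper: return the start of the next month in UTC."""
    utc_now = now.astimezone(timezone.utc)
    # Assumption: the reset happens at 00:00 UTC on the 1st.
    if utc_now.month == 12:
        return datetime(utc_now.year + 1, 1, 1, tzinfo=timezone.utc)
    return datetime(utc_now.year, utc_now.month + 1, 1, tzinfo=timezone.utc)


# 18:00 on January 31 at UTC-8 is already 02:00 on February 1 in UTC.
local_time = datetime(2025, 1, 31, 18, 0, tzinfo=timezone(timedelta(hours=-8)))
print(next_reset(local_time).date())  # 2025-03-01
```

For someone at UTC-8, usage late on the last day of the local month would already count toward the new month.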

The limit isn't exact. The request that crosses the limit is still served, and calls already running also finish, so your total can end up a little above the limit.
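
A short simulation shows how the total can pass the limit. It's a simplified sketch that assumes requests arrive one at a time and that the limit is checked before each request is served. The function name and the costs are made up for illustration.

```python
def simulate_month(costs_cents: list[int], limit_cents: int) -> tuple[int, int]:
    """Hypothetical helper: return (requests served, total cents spent)."""
    served = 0
    total = 0
    for cost in costs_cents:
        # Assumption: the check looks only at spend so far, not at this
        # request's cost, so the request that crosses the limit is served.
        if total >= limit_cents:
            continue  # Refused: the limit has already been reached.
        total += cost
        served += 1
    return served, total


# Five hypothetical $3 requests against a $10 limit.
print(simulate_month([300] * 5, 1000))  # (4, 1200)
```

The fourth request starts at $9, so it's served and brings the total to $12. Only the fifth is refused. Calls running at the same time, which this sketch leaves out, can add to the overage.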

Your organization's admins get an email when usage in an app reaches 80% of the limit, and another at 100%. A $0 limit sends no email. Some organizations don't get these emails.
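
The two email thresholds can be sketched as a check on spend before and after a request. The function name and amounts are hypothetical, and the sketch assumes each email is triggered when spend first reaches its threshold.

```python
ALERT_PERCENTS = (80, 100)


def alerts_crossed(
    before_cents: int, after_cents: int, limit_cents: int
) -> list[int]:
    """Hypothetical helper: list the thresholds that new spend has reached."""
    if limit_cents == 0:
        return []  # A $0 limit sends no email.
    # Assumption: an alert fires when spend moves from below a threshold to
    # at or above it. Multiplying by 100 keeps the comparison in integers.
    return [
        percent
        for percent in ALERT_PERCENTS
        if before_cents * 100 < limit_cents * percent <= after_cents * 100
    ]


# With a $50 limit, moving from $35 to $41 passes the 80% mark ($40).
print(alerts_crossed(3500, 4100, 5000))  # [80]
```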

Usage is counted at list price. It includes tokens and web searches. The amount counted can differ from the amount on your invoice.

Unlink an app

A user with the Admin or Billing role can unlink an app on the Linked platforms page. Some apps also let you unlink from inside the app, and the app's team can unlink from their side. However the link ends, the app then shows as Unlinked on the Linked platforms page.

If you unlink the app, your organization's Admin and Billing members usually get an email. If the app's team unlinks it, they may not get one.

After the link ends, new calls usually stop within about 10 seconds. Calls already running finish and are billed to your organization. Past usage stays in Usage and Billing. To relink the app, approve the connection again.

How linked usage is billed

Anthropic, not the app, bills you for linked usage. The app bills any subscription it charges separately. Learn more about how to pay for your Claude API usage.

Linked usage is billed to your organization's prepaid balance or invoice. Some promotional credits can't be used.

What can pay

  • Credit you've purchased (your prepaid balance)

  • Your invoice, if you're billed monthly

  • Billing corrections from Anthropic

  • Credits written into your agreement

What can't pay

  • Some promotional credits

What to expect

  • If nothing on your account can pay, the app's requests may be refused. After you add funds, the purchase can take some time to apply.

  • Your purchased balance may go down while a promotional balance stays the same.

  • We may update this list as our credit programs change.
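
The payment rules can be sketched as a check for whether anything on the account can pay. This is only an illustration. The balance names, function names, and amounts are hypothetical, and it assumes the promotional balance is one of the kinds that can't be used.

```python
# Hypothetical labels for the balances that can pay for linked usage.
ELIGIBLE_BALANCES = {"purchased", "billing_correction", "agreement_credit"}


def usable_cents(balances: dict[str, int]) -> int:
    """Hypothetical helper: sum only the balances that can pay."""
    return sum(
        cents for kind, cents in balances.items() if kind in ELIGIBLE_BALANCES
    )


def can_pay(balances: dict[str, int], invoiced_monthly: bool) -> bool:
    """Hypothetical helper: an invoice or a usable balance can pay."""
    return invoiced_monthly or usable_cents(balances) > 0


# Assumption: this promotional credit is a kind that can't be used.
account = {"purchased": 0, "promotional": 500}
print(can_pay(account, invoiced_monthly=False))  # False
```

An account like this one still shows credit, but the app's requests may be refused until you add funds.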

View linked usage

The Linked platforms page in the Console lists each linked app, and you can set limits and unlink there. The page also shows what each app has cost you this month.

Frequently asked questions

Can my organization link if it has HIPAA, FERPA, or CMEK requirements?

Not during the beta. Linked requests run in the app's organization, so your organization's business associate agreement (BAA), encryption keys, and retention settings, including zero data retention, don't apply.

Get help

For questions about the app, contact the app's team. For questions about your organization or your bill, contact our support team.
