Install an artifact as an app

You can install an artifact that Claude makes for you as an app on your Mac, Windows, or Linux computer. The app gets its own window and icon, opens like any other app, and can even interact with the operating system. This lets you build and share custom apps. This article explains how to build, install, open, and uninstall apps, and how their permissions work.

Installing artifacts as apps is rolling out in beta on Free, Pro, Max, Ultra, Team, and Enterprise plans. You need Claude for Mac or Claude for Windows, version 6.28899.0 or later. On Linux, you need version 18.19841.1 or later.
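
To check a version against these minimums, compare each part as a number, not as text. Here's a minimal sketch, assuming versions are whole numbers separated by dots. The function names, platform labels, and the sample version 6.9000.0 are hypothetical.

```python
# Minimum versions from this article. The platform labels are hypothetical.
MIN_VERSIONS = {
    "mac": "6.28899.0",
    "windows": "6.28899.0",
    "linux": "18.19841.1",
}


def parse_version(version: str) -> tuple:
    """Turn "6.28899.0" into (6, 28899, 0). Assumes every part is a whole number."""
    return tuple(int(part) for part in version.split("."))


def meets_minimum(platform: str, installed: str) -> bool:
    """Return True if the installed version is at or above the minimum."""
    # Tuples compare part by part, from left to right.
    return parse_version(installed) >= parse_version(MIN_VERSIONS[platform])


print(meets_minimum("mac", "6.28899.0"))  # True
print(meets_minimum("mac", "6.9000.0"))   # False, because 9000 is less than 28899
```

A plain text comparison would rank 6.9000.0 above 6.28899.0, because the character "9" sorts after "2."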

On Team plans, the feature is on by default, but the highest permission tier, full access to the computer, stays off until an admin enables it. On Enterprise plans, the entire feature is off until an owner turns it on in Organization settings > Artifacts. Learn more in the Artifacts admin guide for Team and Enterprise plans.

How it works

An installed app shows your artifact in a window of its own. It's still the same artifact: when you or another editor changes it, the app changes too. To open an app, you need to be online and signed in to Claude Desktop.

An app can use Claude and your connectors the same way the artifact does. With your explicit permission, it can also interact with the operating system: depending on what you allow, it can run programs, read files, send notifications, or add macOS menu bar items. Learn more about artifacts and how to use them.

Note: "Add to Dock," "Add browser shortcut," and "Add to Home Screen" in your browser only add a shortcut. These shortcuts don't have the desktop features described here.

Build an app

Describe the app you want in a chat. For example:

  • "Make a Pomodoro timer that lives in my menu bar."

  • "Make a small Mac app that reminds me to stretch every hour."

  • "Make a Windows app that renames the photos in a folder by date."

Install an app

To install an artifact as an app:

  1. Open the artifact in the main Claude Desktop window.

  2. Open the artifact's title menu, or right-click the artifact.

  3. Select "Install as app." If you don't see it, look under Details.

  4. Select "Install" to confirm.

You can also find "Install as app" under Share, or ask Claude to give the artifact its own install button. Whichever path you take, Claude asks you to confirm the installation.

If you don't see "Install as app," update Claude Desktop. On macOS, go to Claude > Check for Updates. On Windows, go to Help > Check for Updates under the menu button (☰). On Team and Enterprise plans, ask an owner whether the feature is turned on. Some kinds of artifacts can't be installed. See Current limitations below.

Open an app

To open an installed app:

  • macOS: Open it from the Claude Apps folder inside the Applications folder in your home folder. To keep an app in the Dock, right-click its icon and select Options > Keep in Dock. You can also find your apps in macOS Spotlight and the Apps launcher.

  • Windows: Open it from the Start menu (Claude Apps folder) or from the shortcut on your desktop.

  • In Claude Desktop: Select "Open installed app" on the artifact, or go to File > Apps, select the app, and select "Open." On Windows, File is under the menu button (☰).
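
On macOS, one way to see what's installed is to list the Claude Apps folder. This is a minimal sketch that lists the contents of ~/Applications/Claude Apps. The function name is hypothetical.

```python
from pathlib import Path
from typing import List, Optional


def list_installed_apps(folder: Optional[Path] = None) -> List[str]:
    """Return the sorted names of the items in the folder."""
    if folder is None:
        # This path matches the macOS location described above.
        folder = Path.home() / "Applications" / "Claude Apps"
    if not folder.is_dir():
        return []  # The folder doesn't exist, so there's nothing to list.
    # Skip hidden files, whose names start with a dot.
    return sorted(path.name for path in folder.iterdir() if not path.name.startswith("."))


for name in list_installed_apps():
    print(name)
```

The script only reads the folder and doesn't change anything in it.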

An app with a menu bar item or system tray icon keeps running after you close its window. To stop it on macOS, quit it from the Dock, or press Cmd+Q while it's the active app. On Windows, select "Exit" in its tray icon's menu.

Permissions

An app has to ask before it uses any of these features. You answer each request with "Allow" or "Don't allow."

| Permission | What the app can do |
| --- | --- |
| Notifications | Show notifications while you use other apps |
| Keyboard shortcuts | Respond to key combinations while you use other apps |
| Float over other windows | Draw content above other windows, and read where the mouse cursor is on your screens |
| Menu bar item (macOS) or system tray icon (Windows) | Show an item there while the app is open |
| Full access to this computer | Run programs and read, change, or delete your files without asking each time. Also covers the permissions above, unless you or your organization turned them off. |

An "Allow" covers one version of the app. After any update, including your own edits, Claude asks again. A "Don't allow" stays until you change it. If an app loads code from another site, that code can change without a new request.
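
These rules can be modeled in a few lines of code. The sketch below is only an illustration of the behavior described here, not how Claude Desktop stores your answers. The class, method, permission, and version names are hypothetical, and it leaves out organization settings.

```python
FULL_ACCESS = "full_access"  # Hypothetical permission name.


class PermissionAnswers:
    """Hypothetical model of one app's "Allow" and "Don't allow" answers."""

    def __init__(self) -> None:
        self._allowed = {}    # Maps a permission to the version it was allowed for.
        self._denied = set()  # Not tied to a version, so it survives updates.

    def answer(self, permission: str, version: str, allow: bool) -> None:
        """Record an answer, replacing any earlier one for this permission."""
        if allow:
            self._denied.discard(permission)
            self._allowed[permission] = version
        else:
            self._allowed.pop(permission, None)
            self._denied.add(permission)

    def status(self, permission: str, version: str) -> str:
        """Return "allowed", "denied", or "ask" for this version of the app."""
        if permission in self._denied:
            return "denied"  # Checked first, so full access can't override it.
        if self._allowed.get(permission) == version:
            return "allowed"
        if self._allowed.get(FULL_ACCESS) == version:
            return "allowed"  # Full access covers the other permissions.
        return "ask"


answers = PermissionAnswers()
answers.answer("notifications", "v1", allow=True)
answers.answer("keyboard_shortcuts", "v1", allow=False)

print(answers.status("notifications", "v1"))       # allowed
print(answers.status("notifications", "v2"))       # ask
print(answers.status("keyboard_shortcuts", "v2"))  # denied
```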

If an app comes from outside your organization, or Claude can't tell who made it, the request shows a warning.

Full access

Warning: An app with full access can run any program and read, change, or delete your files. Only allow it if you trust everyone who wrote the app. Anthropic doesn't review apps before you install them.

  • Claude generally doesn't let an app request full access if someone outside your organization wrote part of it, or if Claude can't confirm who made it.

  • On Free, Pro, Max, and Ultra plans, "outside your organization" means any user other than you.
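
Taken together, these two points can be sketched as a simple check on who wrote the app. This is a rough model of the general rule, not Claude's actual check, and it ignores admin settings and exceptions. The function, parameters, and user names are hypothetical.

```python
from typing import AbstractSet, Optional

INDIVIDUAL_PLANS = {"free", "pro", "max", "ultra"}


def can_request_full_access(
    plan: str,
    you: str,
    authors: Optional[AbstractSet[str]],
    org_members: AbstractSet[str] = frozenset(),
) -> bool:
    """Hypothetical check: every author must be known and inside your organization."""
    if not authors:
        return False  # Assumption: None or an empty set means the authors are unknown.
    if plan in INDIVIDUAL_PLANS:
        insiders = {you}  # On these plans, anyone else counts as outside.
    else:
        insiders = {you} | set(org_members)
    return set(authors) <= insiders


print(can_request_full_access("pro", "ana", {"ana"}))                   # True
print(can_request_full_access("pro", "ana", {"ana", "ben"}))            # False
print(can_request_full_access("team", "ana", {"ana", "ben"}, {"ben"}))  # True
```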

Change or take back a permission

To change or take back a permission:

  • macOS: With the app open, click the app's name in the menu bar and select "Permissions."

  • Windows: Right-click the app's title bar (or press Alt+Space) and select "Permissions."

  • In Claude Desktop: While the app is open, go to File > Apps, select the app, and select "Permissions."

Turning off full access can reload or close the app, so save your work first. Turning it off also stops the programs the app started, except any that detached themselves from the app. It doesn't undo changes the app already made.

If you lose access to an app, for example because its owner stops sharing it with you, the programs it started stop too. This can take up to about 20 minutes, or longer if Claude can't check your access, such as when it's offline, signed out, or switched to another organization.

To report an app, select "Report Artifact" in the same menu as "Permissions," if it's available.

Uninstall an app

To uninstall an app:

  1. Go to File > Apps in Claude Desktop.

  2. Select the app.

  3. Select "Uninstall."

On macOS, the app moves to the Trash. On Windows, its shortcuts are removed. If you kept the app in the Dock or pinned it to the taskbar or Start, remove it there too.

Uninstalling removes the permissions you allowed, but it doesn't delete the artifact. If the artifact is deleted, taken down, or no longer shared with you, Claude usually offers to uninstall the app when you open it.

Usage limits

Building an app, and any requests an app makes to Claude, count toward your plan's usage limits. Learn more about how usage and length limits work.

Current limitations

Installing artifacts as apps is in beta. At launch:

  • Platforms: Apps aren't available on web or mobile.

  • Templates: Artifacts made from a template, such as Docs, Slides, or Sheets, can't be installed. Neither can legacy artifacts or live artifacts from Claude Cowork.

  • HIPAA: Apps aren't available to organizations with HIPAA-ready configurations.

  • Education: Full access isn't available in Claude for Teachers or to K-12 organizations. Installing apps may also be off or unavailable.

  • Zero data retention (ZDR): In organizations with zero data retention for Claude Code, you can install apps once an owner turns on Artifacts and Install as app. These apps aren't covered by zero data retention.

  • Computer use: On macOS, Claude can see an installed app when it uses your computer, but can't click or type in it.
