Manage Anthropic email updates for your organization members

This article explains how Owners and Primary Owners on Enterprise plans can turn Anthropic email updates on or off for members of their organization.

What this setting does

When the Email updates from Anthropic setting is on, Anthropic sends members of your organization emails that help them get more from Claude, including new features, tips, and occasional offers. Members can manage their preferences or unsubscribe at any time. They receive account, security, and billing emails whether the setting is on or off.

This setting doesn’t affect updates sent to Owners and Primary Owners. Members with a custom role are affected, even if the role includes Owner access. The Email updates from Anthropic setting is on by default.

  • The setting applies to email only, and to one organization. If your company has more than one organization, change the setting in each one.

  • Members can unsubscribe at any time using the link in any marketing email. While this setting is off, members cannot restart these emails on their own.

  • Members are not notified when you change this setting.
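
The rules above can be summarized as a short decision function. This is a minimal sketch for illustration, not how Anthropic implements the setting. The function name, parameters, and role labels are hypothetical.

```python
# Hypothetical role labels, used for illustration only.
EXEMPT_ROLES = {"owner", "primary_owner"}


def receives_updates(role, setting_on=True):
    """Return True if the setting doesn't stop email updates for a person in one organization.

    setting_on defaults to True because the setting is on by default.
    """
    if role in EXEMPT_ROLES:
        # Owners and Primary Owners are not affected by the setting.
        return True
    # Everyone else follows the setting, including custom roles
    # that include Owner access.
    return setting_on
```

For example, `receives_updates("custom", setting_on=False)` returns `False`, while `receives_updates("owner", setting_on=False)` returns `True`.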

What members receive when this setting is off

Stops

Continues

Emails that help members get more from Claude, including new features, tips, and occasional offers

Transactional notices, such as account, security, billing, and legal emails and sign-in links

Invitations an admin sends from Claude to try a product or use credits, such as Claude Code invites

Product notifications, such as invitations to join your organization, a colleague sharing a project, comments on an artifact, seat updates, and answers to requests a member made

Emails a member asked for or opted into, such as data exports

Webinar and event invitations

Note: This setting doesn't affect emails to Owners, Primary Owners, and admins about running your organization.

Who can change this setting

Owners and Primary Owners of Enterprise plans can change this setting. Members with a custom role that includes Owner access can change it too.

The setting isn't available for every Enterprise organization. If you're an Owner and don't see it, contact Support.
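
These permissions can be sketched as a simple check. The function name, parameters, and role labels are hypothetical and only restate the rules in this section. They are not part of any Anthropic API.

```python
def can_change_setting(role, has_owner_access=False, available=True):
    """Return True if this person can change the setting.

    Hypothetical helper: role labels and parameters are illustrative.
    """
    if not available:
        # Not every Enterprise organization has the setting.
        return False
    if role in ("owner", "primary_owner"):
        return True
    # A custom role qualifies only if it includes Owner access.
    return role == "custom" and has_owner_access
```

A member with a custom role that includes Owner access can change the setting, but the setting still applies to the emails that member receives.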

Turn email updates off or on

To turn email updates off or on:

  1. Go to Anthropic support and updates. In some organizations, this section is called Anthropic updates.

  2. Find Email updates from Anthropic.

To turn email updates off: Turn the switch off, then select “Turn off” in the dialog.

To turn email updates back on: Turn the switch on. There is nothing to confirm. The switch shows as on right away, but the change itself can take longer, as the note below explains.

  • The setting saves automatically. There is no Save button or confirmation message, so the switch position shows the current setting.

  • If the change doesn’t save, you see this message: “Email updates from Anthropic could not be saved. You can try again.”

  • Each change is recorded in your organization's audit log and in the Compliance API.

Note: Changes to this setting may not take effect immediately. After you turn it off, members may still receive an email until the change is applied.

Common questions

Why is this setting already off?

The setting may already be off if your organization asked Anthropic to stop emailing its members before the setting existed. You can turn it on or leave it off.

Can I turn this off for only some members?

No. The setting applies to the whole organization. Individual members can use the unsubscribe link in any marketing email.

What if someone belongs to more than one organization?

If the setting is off in any organization they belong to as a member, they stop receiving email updates from Anthropic.
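
As a rough sketch, one organization with the setting off is enough to stop the emails. The function name and data format below are hypothetical, and the sketch assumes that "as a member" means any role other than Owner or Primary Owner.

```python
def updates_stopped(memberships):
    """Return True if any organization's setting stops the emails.

    memberships is a hypothetical list of (role, setting_on) pairs,
    one pair per organization the person belongs to.
    """
    # Assumption: Owner and Primary Owner roles don't count as "member".
    exempt = {"owner", "primary_owner"}
    return any(
        not setting_on and role not in exempt
        for role, setting_on in memberships
    )
```

For example, `updates_stopped([("member", True), ("member", False)])` returns `True`, even though the first organization has the setting on.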

Can I stop product notifications too?

Not with this setting. Product notifications are separate from Anthropic email updates. To ask about turning off some product notifications, contact our support team.
