Send files to connected apps and save files from them

Claude can send a file to an app you've connected, and it can save a file that the app offers. For example, Claude can upload a presentation it just made to your cloud storage, or pull in a contract so you can review it together. This article explains where file transfers work, how to use them, and how your files are handled.

File transfers with connectors are in beta. They're rolling out gradually on Pro, Max, and Ultra plans, and the Free plan will follow. On Team and Enterprise plans, they're off until an owner turns them on. File transfers work in Claude on the web, Claude Desktop, Claude for iOS, Claude for Android, and Claude Code.


Where file transfers work

File transfers work in:

  • Chats in the new Claude experience on the web, Claude Desktop, and Claude for iOS and Android

  • Claude Code in your terminal, in VS Code, and on the web

File transfers don't work in:

  • Incognito chats

  • Scheduled tasks

  • Claude Code sessions started with Remote Control

Which apps you can use

The app needs to be in the connectors directory, and its developer needs to have added file support. Custom connectors and MCP servers you add yourself don't work with file transfers.
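
Both conditions have to hold: you need to be somewhere file transfers work, and the app needs to qualify. This minimal sketch restates those rules as a single check. The labels, the Connector class, and the function are hypothetical names for illustration, not part of any Claude API, and the sketch leaves out plan and organization settings.

```python
from dataclasses import dataclass

# Hypothetical labels for the places where file transfers work.
# Incognito chats, scheduled tasks, and Remote Control sessions are left out.
SUPPORTED_SURFACES = {"chat", "code_terminal", "code_vscode", "code_web"}


@dataclass
class Connector:
    """Hypothetical stand-in for a connected app."""
    in_directory: bool    # False for custom connectors and self-added MCP servers
    supports_files: bool  # True if the developer added file support


def transfers_possible(surface: str, connector: Connector) -> bool:
    """Return True only if both the surface and the app qualify."""
    return (
        surface in SUPPORTED_SURFACES
        and connector.in_directory
        and connector.supports_files
    )


print(transfers_possible("chat", Connector(True, True)))            # True
print(transfers_possible("incognito_chat", Connector(True, True)))  # False
print(transfers_possible("chat", Connector(False, True)))           # False
```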


Send a file to an app

To send a file:

  1. Connect the app from the connectors directory.

  2. Drag in or attach a file, or tell Claude which file to send. It can be a file Claude made.

  3. Tell Claude where the file goes. For example, "Put this in my Receipts folder."

  4. If Claude asks for approval, check the file and the app before you allow it.

When Claude asks before sending

Claude asks before it sends the first file to each app, even in Auto mode or if the connector's tool is set to "Always allow." After that, Claude may send files without asking, depending on your permission settings.
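
The order of these two rules matters, so here is a rough sketch of it. The function and parameter names are hypothetical. The sketch doesn't specify how long Claude remembers that a first file was sent.

```python
def asks_before_sending(app: str, apps_sent_to: set[str],
                        settings_skip_approval: bool) -> bool:
    """Hypothetical model of when Claude asks for approval."""
    # The first file to each app needs approval, even in Auto mode or with "Always allow".
    if app not in apps_sent_to:
        return True
    # Later sends depend on your permission settings.
    return not settings_skip_approval


# First send with "Always allow" set: Claude still asks.
print(asks_before_sending("storage", set(), True))        # True
# Later send to the same app, when your settings let Claude send without asking.
print(asks_before_sending("storage", {"storage"}, True))  # False
```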


Save a file from an app

To save a file, ask Claude for it. For example, "Get the Q3 report from my Finance folder." Saving follows the permission you set for that connector tool.

Files you save in a chat

The file is saved to that chat, where Claude can open it. You can open or download it from the chat.

Files you save in Claude Code on your computer

The file is saved in a connector-downloads folder under ~/.claude/projects, and Claude Code shows the path. To use the file in your project, ask Claude to copy it there.

By default, Claude Code deletes saved files after 30 days, so copy anything you want to keep. Nothing is saved in plan mode.
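
To see which saved files are oldest, you could list them by age. This sketch searches for connector-downloads folders at any depth under ~/.claude/projects and measures age from each file's modification time. The function name is hypothetical.

```python
import time
from pathlib import Path

SECONDS_PER_DAY = 86_400


def saved_files(root: Path) -> list[tuple[Path, float]]:
    """Return (path, age in days) pairs, oldest first."""
    if not root.is_dir():
        return []
    now = time.time()
    results = []
    for folder in root.rglob("connector-downloads"):
        for path in folder.rglob("*"):
            if path.is_file():
                age_days = (now - path.stat().st_mtime) / SECONDS_PER_DAY
                results.append((path, age_days))
    return sorted(results, key=lambda item: item[1], reverse=True)


if __name__ == "__main__":
    for path, age_days in saved_files(Path.home() / ".claude" / "projects"):
        print(f"{age_days:5.1f} days old  {path}")
```

The script only reads file details. It doesn't copy, move, or delete anything.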


File limits

Files you send

  • Claude Code on your computer: You can send files up to 500 MB each and up to eight files at a time.

  • Chats and Claude Code on the web: You can send up to 10 files at a time, up to 500 MB in total. Files you attach can be up to 400 MB each.

If several files are too large together, ask Claude to send them one at a time. Claude can send files but not folders. A photo you attach may be sent as a smaller copy.
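
The 500 MB limit applies to each file in Claude Code on your computer, but to the whole batch in chats and on the web. This sketch shows the difference. It assumes 1 MB means 1,000,000 bytes, and the function and parameter names are hypothetical.

```python
MB = 1_000_000  # assumption: decimal megabytes


def send_problems(files: list[tuple[int, bool]], on_computer: bool) -> list[str]:
    """Hypothetical check. Each file is (size in bytes, attached by you)."""
    problems = []
    if on_computer:
        # Claude Code on your computer: limits on count and on each file.
        if len(files) > 8:
            problems.append("more than 8 files")
        if any(size > 500 * MB for size, _ in files):
            problems.append("a file is over 500 MB")
    else:
        # Chats and Claude Code on the web: limits on count, total, and attachments.
        if len(files) > 10:
            problems.append("more than 10 files")
        if sum(size for size, _ in files) > 500 * MB:
            problems.append("total is over 500 MB")
        if any(attached and size > 400 * MB for size, attached in files):
            problems.append("an attached file is over 400 MB")
    return problems


batch = [(300 * MB, True), (300 * MB, True)]
print(send_problems(batch, on_computer=True))   # []
print(send_problems(batch, on_computer=False))  # ['total is over 500 MB']
```

In a chat, the two 300 MB files would fit if sent one at a time.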

Files you save

You can save files up to 500 MB each and up to 10 files at a time. Most files need to finish downloading within five minutes.
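
For a rough sense of what the time limit means for large files, this sketch works out the average speed a download would need. It assumes decimal megabytes, a steady rate, and that the full five minutes are available for the transfer. The function name is hypothetical.

```python
def minimum_mbps(size_mb: float, window_seconds: int = 5 * 60) -> float:
    """Average megabits per second needed to finish within the window."""
    # Assumption: steady rate with no protocol overhead; 8 bits per byte.
    return size_mb * 8 / window_seconds


print(round(minimum_mbps(500), 1))  # 13.3
```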

Claude Code adds .bin or .txt to the names of some file types, such as .html. To open one of these files, rename it to remove the added extension.
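
A minimal sketch of the rename, for names where the extra extension comes after the original one (for example, report.html.txt). The function name and file names are hypothetical.

```python
from pathlib import Path

ADDED_SUFFIXES = {".bin", ".txt"}


def restore_name(path: Path) -> Path:
    """Drop an added .bin or .txt and return the file's resulting path."""
    # Only names with a second extension are renamed,
    # so a plain notes.txt is left alone.
    if path.suffix not in ADDED_SUFFIXES or not Path(path.stem).suffix:
        return path
    target = path.with_suffix("")  # report.html.txt becomes report.html
    if target.exists():
        raise FileExistsError(target)  # avoid overwriting an existing file
    return path.rename(target)
```

A name like notes.v2.txt also matches this pattern, so check the name before you rename it.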

Limits set by the app

An app can set a lower size limit or accept only some file types.

Files Claude Code checks before sending

  • Files named like credentials: Claude Code refuses most of these files, such as .env or .pem, unless you attached them yourself.

  • Files outside your working folders: Claude Code asks before it sends one, even in Auto mode or if the tool is set to "Always allow," unless you bypass permissions. To send a file from outside your home or temporary folder, add its folder with /add-dir first.
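
These checks can be sketched as one decision. The credential list holds only the two examples named above, and all function names, parameters, and paths are hypothetical. Claude Code's own checks may differ.

```python
from pathlib import Path

CREDENTIAL_MARKERS = {".env", ".pem"}  # examples only, not a complete list


def is_inside(path: Path, folders: list[Path]) -> bool:
    """Return True if path is inside any of the given folders."""
    return any(path.is_relative_to(folder.resolve()) for folder in folders)


def send_decision(path: Path, working_dirs: list[Path], home_and_temp: list[Path],
                  attached: bool = False, bypass: bool = False) -> str:
    """Hypothetical model of the checks."""
    path = path.resolve()
    # ".env" has no suffix in pathlib, so check the full name as well.
    credential_like = (path.name in CREDENTIAL_MARKERS
                       or path.suffix in CREDENTIAL_MARKERS)
    if credential_like and not attached:
        return "refuse"
    if is_inside(path, working_dirs):
        return "follow permissions"
    if not is_inside(path, home_and_temp):
        return "use /add-dir first"
    return "follow permissions" if bypass else "ask"


work = [Path("/home/sam/project")]
roots = [Path("/home/sam"), Path("/tmp")]
print(send_decision(Path("/home/sam/project/.env"), work, roots))  # refuse
print(send_decision(Path("/home/sam/notes.pdf"), work, roots))     # ask
```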


How your files are handled

Files you attach or save in a chat or cloud session stay with that chat or session. They’re retained and deleted according to our data retention practices for consumer plans or Team and Enterprise plans. Files that Claude Code saves to your computer are stored on your computer.

Remember that photos and videos may include metadata, such as the location where they were taken. The connected app handles a file you send under its own terms and privacy policy, or under your organization’s agreement with the app. Deleting your chat or session from Claude doesn’t delete the file from the connected app.

Files pass through Anthropic’s servers, and we keep a temporary encrypted copy of files you send. We may also keep a temporary copy of some images and videos for safety scanning. Deleting your chat or session doesn’t delete the scanning copy, which is typically deleted within two weeks unless we need to keep it longer for safety or legal reasons.

Important: A file from an app can contain text written to mislead Claude. Connect only apps you trust.


Troubleshooting file transfers

Claude can't send or save files

  • Update Claude Code or the Claude app to the latest version, then start a new session or chat. Some chats, including many older ones, can't send or save files.

  • In Claude Code, sign in with your Claude account. File transfers don't work with an API key or through a cloud provider.

  • In Claude Code, check that DISABLE_TELEMETRY, DO_NOT_TRACK, and CLAUDE_CODE_DISABLE_NONESSENTIAL_TRAFFIC aren't set. Each one turns off file transfers in Claude Code.
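
One way to check the three variables is to run a short script in the same terminal you use to start Claude Code. This sketch lists the variables that are present, and it only sees that terminal's environment, so a variable set somewhere else, such as a settings file, won't show up. The function name is hypothetical.

```python
import os
from collections.abc import Mapping

BLOCKING_VARS = (
    "DISABLE_TELEMETRY",
    "DO_NOT_TRACK",
    "CLAUDE_CODE_DISABLE_NONESSENTIAL_TRAFFIC",
)


def blocking_vars(env: Mapping[str, str]) -> list[str]:
    """Return which of the three variables are present in env."""
    return [name for name in BLOCKING_VARS if name in env]


if __name__ == "__main__":
    found = blocking_vars(os.environ)
    print("Unset: " + ", ".join(found) if found else "None of the three are set")
```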

Claude says the connector is custom or can't be confirmed

Remove the connector and add it again from the connectors directory, or ask an Owner or Primary Owner in your organization to do it for you.

A send fails or you stop it

Check the app before you try again. The file may have arrived.

A file doesn't finish uploading from your phone

Keep Claude open and your screen turned on until the file finishes uploading.


Manage file transfers on Team and Enterprise plans

Turn on file transfers

Sending and saving files are both off by default. Owners and Primary Owners can turn on one or both:

  1. Navigate to Organization settings > Connectors.

  2. Under File transfers, turn on File uploads to connectors, File downloads from connectors, or both.

  3. Ask users to start a new chat or Claude Code session.

Each setting applies to the whole organization. Connector tools you've blocked stay blocked. To transfer files in chats, members also need Chat and Cowork unified, which you set in Organization settings > Capabilities.

Compliance records

On Enterprise plans with the Compliance API enabled, sent files are usually recorded in its activity feed. Saved files may not be recorded. Learn more about accessing the Compliance API.

Organizations that can't use file transfers

Some organizations can't use file transfers, including:

  • Organizations that use HIPAA settings, zero data retention, customer-managed encryption keys, Access Transparency, or an IP allowlist

  • Organizations whose default workspace keeps data outside the US

  • Organizations set up for FERPA, and Claude for Teachers accounts

Sending files isn't available to organizations that allow inference hooks.
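
Most of these conditions block both directions, while inference hooks block only sending. This sketch combines them with the two File transfers settings. The labels and function are hypothetical, not real setting names, and the list of blocking conditions may not be complete.

```python
# Hypothetical labels for the conditions that block both sending and saving.
BLOCKS_BOTH = {
    "hipaa", "zero_data_retention", "customer_managed_keys",
    "access_transparency", "ip_allowlist", "data_outside_us",
    "ferpa", "claude_for_teachers",
}


def available_transfers(features: set[str], uploads_on: bool = False,
                        downloads_on: bool = False) -> dict[str, bool]:
    """Both settings default to off, as they do for Team and Enterprise plans."""
    if features & BLOCKS_BOTH:
        return {"send": False, "save": False}
    return {
        # Allowing inference hooks rules out sending only.
        "send": uploads_on and "inference_hooks" not in features,
        "save": downloads_on,
    }


print(available_transfers({"inference_hooks"}, True, True))
# {'send': False, 'save': True}
```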

What to do if a connector can't receive files

Remove the connector and add it again from the connectors directory. Afterward, check who has access to it, because removing a connector can reset its access.
