Claude Sonnet 4.6 was removed from the model selector and model list

We removed Claude Sonnet 4.6 from the model selector in Claude and the model list in Claude Code for some plans. We recommend Claude Sonnet 5.5 as a replacement. This article explains what changed and when, where Sonnet 4.6 is still available, and what happened to your existing chats and Claude Code sessions.

Sonnet 4.6 was removed from the model selector in chat and Claude Cowork on the Free, Pro, Max, and Ultra plans, including in Claude Desktop and Claude Mobile. It was also removed from the model list in Claude Code on the Pro, Max, and Ultra plans.

What changed and when

In Claude

As of December 8, 2026, you can no longer choose Sonnet 4.6 from the model selector in Claude on the Free, Pro, Max, and Ultra plans.

In Claude Code

As of December 17, 2026, you can no longer choose Sonnet 4.6 from the model list in Claude Code on the Pro, Max, and Ultra plans.

Where Sonnet 4.6 is still available

This change didn't affect access to Sonnet 4.6 through:

  • Team and Enterprise plans, including Claude Code

  • Claude Platform (API)

What happened to your existing chats in Claude

Your Sonnet 4.6 chats are still in your account, and nothing was deleted. As of December 8, 2026, a chat moves to Sonnet 5.5 or your default model when you continue it. Not every chat, task, or scheduled task switches automatically, so we recommend choosing Sonnet 5.5 in each one. You can switch to a different model at any time.

To keep a copy of your chats, you can export your data at any time. Learn more about exporting your Claude data.

What happened in Claude Code

As of December 17, 2026, Sonnet 4.6 no longer appears in the Claude Code model list on the Pro, Max, and Ultra plans.

Sessions you started on Sonnet 4.6 may not have switched automatically. Use the /model command in those sessions to switch to Sonnet 5.5.

Switch models

In a chat

You can change the model at any point in a chat. The change applies starting with Claude’s next response.

  1. Click the model name next to the send button.

  2. Choose a model, or click “More models” to see additional options.

In Claude Code

You can change the model during a session. The change takes effect immediately.

  1. Type /model in your session.

  2. Choose a model from the menu.