Block files and email from Claude by sensitivity label

Owners and Primary Owners can choose Microsoft Purview sensitivity labels to block in Claude. Claude then doesn't work with content that has those labels, either in the Microsoft 365 connector or in Claude for Excel, PowerPoint, Word, and Outlook.

You connect your Microsoft Entra tenant to Claude, then pick labels from a list. You can connect one tenant to each Claude organization.

Sensitivity label blocking is in beta for Enterprise plans. Label blocking isn't available to organizations that have enabled HIPAA, to hybrid deployments, or in government and national clouds. It also isn't available to organizations with FERPA or zero data retention terms.

Important: When label blocking is enabled, Claude can't reach files with the Purview labels you chose, even if the user can normally access them. Not all files or surfaces are covered, so this setting shouldn't replace your organization's own access controls. See “What label blocking doesn't cover.”

How label blocking works

Label blocking uses the sensitivity labels on your Microsoft 365 content. It limits what Claude can work with, and doesn't change the permissions people have in Microsoft 365. It applies differently in each product:

  • Microsoft 365 connector: labels are blocked for everyone who uses Anthropic's Microsoft 365 connector with a work or school account from your tenant, including people outside your Claude organization.

    • If another Claude organization connects to the same tenant, the connector blocks the labels that either organization chose.

  • Claude for Excel, PowerPoint, Word, and Outlook: labels are blocked for members who are signed in to the add-in with an account in your Claude organization. Add-ins that use a third-party platform, such as Amazon Bedrock or a gateway, have their own settings. See “Local connector and third-party platforms.”
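
The difference in scope can be sketched as two lookups. This is a minimal model, not Claude's implementation: ClaudeOrg, both functions, and the organization, tenant, and label names are hypothetical.

```python
# Hypothetical model of label scope. All names are illustrative, not a Claude API.
from dataclasses import dataclass


@dataclass(frozen=True)
class ClaudeOrg:
    name: str
    tenant_id: str             # The one Entra tenant this organization connected
    blocked_labels: frozenset  # The labels this organization chose to block


def connector_blocklist(account_tenant_id, orgs):
    """Combine the lists of every organization connected to the account's tenant."""
    labels = set()
    for org in orgs:
        if org.tenant_id == account_tenant_id:
            labels |= org.blocked_labels
    return labels


def addin_blocklist(member_org, orgs):
    """Combine the lists of every organization connected to the member organization's tenant."""
    return connector_blocklist(member_org.tenant_id, orgs)


# Two hypothetical organizations connected to the same tenant.
sales = ClaudeOrg("Sales", "tenant-a", frozenset({"Confidential"}))
legal = ClaudeOrg("Legal", "tenant-a", frozenset({"Privileged"}))
orgs = [sales, legal]

print(sorted(connector_blocklist("tenant-a", orgs)))
print(sorted(addin_blocklist(sales, orgs)))
```

In this model, the connector follows the tenant of the Microsoft account, while the add-in follows the Claude organization. When two organizations connect the same tenant, both block the labels that either organization chose.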

In the Microsoft 365 connector

When Claude tries to | What happens
--- | ---
Open or download a file with a blocked label, or one whose label can't be determined, such as a password-protected file | Claude gets a notice instead of the content.
Rename, move, copy, or delete a file with a blocked label, or one whose label can't be determined | Refused.
Replace the content of a labeled file | Refused when Microsoft reports any label on the file, because replacing the content could remove the label.
Search SharePoint and OneDrive, or a whole mailbox | Files and emails with a blocked label are left out when Microsoft's search index holds the label.
List a SharePoint or OneDrive folder | Files with a blocked label are listed by name. Claude can't open them.
Open an email with a blocked label, or one of its attachments | Claude gets a notice instead of the content.
List or search a mail folder, or search a shared mailbox | Emails with a blocked label, and emails whose label can't be determined, are left out.
Reply to, forward, move, change, send, or delete an email or draft with a blocked label, or one whose label can't be determined | Refused. If the action covers a thread or several emails, one blocked email refuses the whole action.
Open a Word, Excel, PowerPoint, or PDF attachment with a blocked label | Refused, even when the email itself isn't blocked. Password-protected PDFs and encrypted Office attachments are refused regardless of their label.
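
The email rules above can be read as two checks: one for actions on a group of emails, and one for attachments. The following is a minimal sketch of that reading. The functions, the UNDETERMINED marker, the attachment kinds, and the label names are hypothetical, and None stands for "no label."

```python
# Hypothetical sketch of the email rules. Names are illustrative, not a Claude API.
UNDETERMINED = object()  # Marks a label that can't be determined
CHECKED_ATTACHMENTS = {"word", "excel", "powerpoint", "pdf"}


def email_action_allowed(labels, blocked):
    """Reply, forward, move, change, send, or delete. One blocked email refuses all."""
    return all(
        label is not UNDETERMINED and label not in blocked for label in labels
    )


def attachment_allowed(email_label, kind, own_label, protected, blocked):
    """Decide whether Claude can open one attachment."""
    if email_label is UNDETERMINED or email_label in blocked:
        return False  # A blocked email blocks all of its attachments
    if kind in CHECKED_ATTACHMENTS:
        # Password-protected PDFs and encrypted Office files are always refused
        return (
            not protected
            and own_label is not UNDETERMINED
            and own_label not in blocked
        )
    return True  # Other kinds are covered only by the email's own label


blocked = {"Confidential"}
thread = [None, "General", "Confidential"]
print(email_action_allowed(thread, blocked))
print(attachment_allowed(None, "pdf", "Confidential", False, blocked))
```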

The connector checks Word, Excel, and PowerPoint files, PDFs, and MP4 videos. While your list has at least one label, it also refuses OneNote, Loop, and Whiteboard items, regardless of their label.
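
The file rules can be sketched as one decision. This is an illustration: file_outcome, the kind and action names, and the order of the checks are hypothetical, and it covers a list that has at least one label.

```python
# Hypothetical sketch of the file rules. Names and check order are illustrative.
UNDETERMINED = object()  # For example, a password-protected file
CHECKED_KINDS = {"word", "excel", "powerpoint", "pdf", "mp4"}
ALWAYS_REFUSED_KINDS = {"onenote", "loop", "whiteboard"}
READ_ACTIONS = {"open", "download"}


def file_outcome(action, kind, label, blocked):
    """Return "allowed", "notice", or "refused". A label of None means unlabeled."""
    if kind in ALWAYS_REFUSED_KINDS:
        return "refused"  # Refused regardless of label
    if action == "replace" and label is not None:
        return "refused"  # Any label refuses, even one that isn't on the list
    if kind not in CHECKED_KINDS:
        return "allowed"  # Other file types aren't checked
    if label is UNDETERMINED or label in blocked:
        # Reads get a notice; rename, move, copy, and delete are refused
        return "notice" if action in READ_ACTIONS else "refused"
    return "allowed"


blocked = {"Confidential"}
print(file_outcome("open", "word", "Confidential", blocked))
print(file_outcome("replace", "excel", "General", blocked))
```

The second call shows why a file can be refused even though its label isn't on your list.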

In Claude for Excel, PowerPoint, Word, and Outlook

Claude doesn't work with an open document, email, or draft that has a blocked label, or whose label it can't check. The pane shows a message instead. If an add-in can't load your organization's list, Claude may read and work with content that has a blocked label until the list loads.
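
The two failure cases go in opposite directions: an unreadable label stops Claude, but an unloaded list may not. A minimal sketch follows, with a hypothetical addin_can_work function. In Excel, PowerPoint, and Word, if the list can't load and the device already knows that your organization blocks labels, the pane shows "Can't check your organization's policy".

```python
# Hypothetical sketch of the add-in check. Names are illustrative, not a Claude API.
UNCHECKABLE = object()  # The add-in can't check the item's label


def addin_can_work(label, blocklist, device_knows_policy):
    """blocklist is None until the organization's list loads."""
    if blocklist is None:
        if device_knows_policy:
            return False  # "Can't check your organization's policy"
        return True   # Claude may work with blocked content until the list loads
    if label is UNCHECKABLE:
        return False  # The pane shows a message instead
    return label not in blocklist


print(addin_can_work("Confidential", {"Confidential"}, True))
print(addin_can_work("Confidential", None, False))
```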

For what each message means, how to check that it works, and what isn't covered in the add-ins, see Block documents and email by sensitivity label.

Before you start

In Claude

You need to be an Owner or Primary Owner on an Enterprise plan. A custom role with Owner access works too. The Admin role, and a custom role with only the Privacy permission, can't manage labels.

In Microsoft Entra

The Microsoft account you sign in with needs one of these roles:

  • Global Administrator

  • Privileged Role Administrator

  • Compliance Administrator

  • Compliance Data Administrator

  • Security Administrator

  • Azure Information Protection Administrator

The first time, Microsoft may also ask for an admin's approval. A Global Administrator or Privileged Role Administrator can approve while connecting. Otherwise, ask one of them to approve, then connect again. If your organization uses Privileged Identity Management, activate your role before you sign in.
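
The role requirements in Claude and in Microsoft Entra can be combined into one preflight check. This is a sketch for planning only: next_step, its parameters, and its messages are hypothetical, and it assumes you pass only roles that are currently active.

```python
# Hypothetical preflight check. The role names come from the requirements above.
CONSENT_ROLES = {"Global Administrator", "Privileged Role Administrator"}
SIGN_IN_ROLES = CONSENT_ROLES | {
    "Compliance Administrator",
    "Compliance Data Administrator",
    "Security Administrator",
    "Azure Information Protection Administrator",
}


def next_step(has_owner_access, active_entra_roles, approval_requested):
    """Return what to do next. active_entra_roles excludes inactive PIM roles."""
    roles = set(active_entra_roles)
    if not has_owner_access:
        return "get Owner access in Claude"
    if not roles & SIGN_IN_ROLES:
        return "get or activate an eligible Entra role"
    if approval_requested and not roles & CONSENT_ROLES:
        return "ask for approval, then connect again"
    return "connect"


print(next_step(True, ["Security Administrator"], approval_requested=True))
```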

In SharePoint and Purview

The connector can only block a label that Microsoft reports. Ask your Microsoft 365 admin to check these settings:

  • Files: turn on co-authoring for files with sensitivity labels, and turn on PDF support. If you label videos, turn on video support too. Otherwise, SharePoint may report no label for a file, and Claude can read it.

  • Email: in Purview, include emails in the scope of each label you want to block on email.

  • Multi-Geo tenants: run Set-SPOTenant -EnableAIPIntegration $true in each geo location.
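
For Multi-Geo tenants, the command has to be repeated per location. This sketch prints a PowerShell script for your admin to review and run. It assumes the SharePoint Online Management Shell (Connect-SPOService and Disconnect-SPOService) and one admin URL per geo location. The function name and both URLs are hypothetical.

```python
# Hypothetical helper. It only builds text and doesn't run any command.
def build_multi_geo_script(admin_urls):
    """Return PowerShell lines that enable the setting in each geo location."""
    lines = []
    for url in admin_urls:
        lines.append(f"Connect-SPOService -Url {url}")
        lines.append("Set-SPOTenant -EnableAIPIntegration $true")
        lines.append("Disconnect-SPOService")
    return "\n".join(lines)


# Placeholder URLs: replace them with the admin URL of each geo location.
geo_admin_urls = [
    "https://contoso-admin.sharepoint.com",
    "https://contosoeur-admin.sharepoint.com",
]
script = build_multi_geo_script(geo_admin_urls)
print(script)
```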

Connect your tenant

  1. Navigate to Organization settings > Data and privacy in your web browser.

  2. Open “Blocked sensitivity labels.”

  3. Click “Connect tenant.”

  4. Sign in with a Microsoft account that has one of the Microsoft Entra roles in “Before you start.” If Microsoft asks, a Global Administrator or Privileged Role Administrator can select “Consent on behalf of your organization.”

  5. Check the name and tenant ID, then click “Connect tenant” to confirm. Confirm promptly, because your Microsoft sign-in expires after a short time.

Claude uses this sign-in to check the role and read your list of labels. It doesn't read files or email with it.

Choose labels to block

To choose labels to block:

  1. Open “Blocked sensitivity labels.”

  2. Click “Add labels.”

  3. Search for and select each label you want to block, then click the button that adds them.

When you choose labels, keep these rules in mind:

  • Sublabels are separate. Blocking a parent label doesn't block its sublabels, so select them too. Sublabels added later aren't blocked automatically.

  • A new label can take time to appear. If a label is missing, sign in to Microsoft again to refresh the list.

  • Only your own tenant's labels work. Content labeled by another Microsoft Entra tenant has that tenant's labels, so your list doesn't match it.

  • You can block up to 48 labels in each tenant, counted across every Claude organization that's connected to it.
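
Because each sublabel is selected separately, it can help to plan your list before you add it. This sketch expands parent labels. The function and label names are hypothetical.

```python
# Hypothetical planning helper. Names are illustrative, not a Claude API.
def with_sublabels(parents, sublabels):
    """Return the parents plus their current sublabels, which must each be selected."""
    selected = set(parents)
    for parent in parents:
        selected.update(sublabels.get(parent, []))
    return selected


sublabels = {"Confidential": ["Confidential/Finance", "Confidential/HR"]}
selected = with_sublabels(["Confidential"], sublabels)
print(sorted(selected))
```

Repeat the expansion whenever someone adds a sublabel in Purview, since the new one isn't picked up for you.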

Changes to your label blocklist usually reach the Microsoft 365 connector within 30 minutes. People may need to reload or reopen an add-in. See Set up label blocking.

Once a change takes effect, Claude can't open newly blocked content. Content Claude already read stays in existing chats.

Check that blocking works

Use a OneDrive or SharePoint file with a blocked label that doesn't apply encryption, and an email with a blocked label sent from another account. Allow a few minutes after you label them, and 30 minutes after you change your list.

Ask Claude to open the file and the email with the connector. Claude should say either that it can't show their content or that it can't find them.

To check the add-ins, see Check that blocking works.

Remove a label or disconnect

To stop blocking a label, open “Blocked sensitivity labels,” then remove it.

To stop blocking all of your organization's labels, disconnect the tenant. If another Claude organization is connected to your tenant, the labels it blocks stay blocked in the Microsoft 365 connector.

The approval you gave Claude in Microsoft Entra stays until you remove it in Microsoft Entra. To remove it, an admin with at least the Cloud Application Administrator role can follow these steps:

  1. Go to Entra ID > Enterprise apps.

  2. Set the application type filter to All applications.

  3. Open M365 Tenant Verification for Claude.

  4. Go to Properties, and click “Delete.”

This removes the approval for every Claude organization connected to your tenant.
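
To see which labels the connector keeps blocking after one organization disconnects, drop that organization's list and combine the rest. This is a minimal sketch with a hypothetical function, organizations, and labels.

```python
# Hypothetical model: each connected organization maps to its blocked labels.
def still_blocked_after_disconnect(lists_by_org, leaving_org):
    """Return the labels the remaining organizations keep blocked in the connector."""
    remaining = [labels for org, labels in lists_by_org.items() if org != leaving_org]
    return set().union(*remaining)


lists_by_org = {
    "Sales": {"Confidential", "Internal"},
    "Legal": {"Confidential", "Privileged"},
}
print(sorted(still_blocked_after_disconnect(lists_by_org, "Sales")))
```

Here "Confidential" stays blocked after Sales disconnects, because Legal also blocks it.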

If your organization moves off the Enterprise plan or enables HIPAA, label blocking isn't available anymore. You can't add labels, and the ones on your list may not be blocked. You can still remove the labels from your list.

What label blocking doesn't cover

Claude compares your list with the label that Microsoft reports, or the label stored in the document or email attachment. Content that is unlabeled or mislabeled, or whose label Microsoft hasn't recorded yet, may not be blocked.

Names and details can still appear. Claude can still see some information about blocked content:

  • SharePoint and OneDrive folder listings show a blocked file's name, size, modified time, and link.

  • Until Microsoft's search index holds the label, a search can return a blocked file's name, or a blocked email's subject, sender, recipients, and date. Labeled email in Sent Items and Drafts might still appear in a search of the whole mailbox.

  • An email that isn't blocked lists its attachments by name, type, and size, including a blocked attachment.
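
The folder case shows the split between details and content. In this sketch, the field names, notice text, file, and link are all hypothetical.

```python
# Hypothetical model of a folder listing versus opening a file.
LISTED_FIELDS = ("name", "size", "modified", "link")
NOTICE = "Content is blocked by its sensitivity label."  # Placeholder wording


def list_folder(files):
    """Listings include these details for every file, blocked or not."""
    return [{field: f[field] for field in LISTED_FIELDS} for f in files]


def open_file(file, blocked):
    """A file with a blocked label returns a notice instead of the content."""
    return NOTICE if file["label"] in blocked else file["content"]


plan = {
    "name": "merger-plan.docx",
    "size": 2048,
    "modified": "2025-01-06",
    "link": "https://example.com/merger-plan.docx",
    "label": "Confidential",
    "content": "draft terms",
}
print(list_folder([plan]))
print(open_file(plan, {"Confidential"}))
```

A descriptive file name can reveal information on its own, even when the content is blocked.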

Some content isn't checked:

  • Other file types: for example, text files, images, archives, and email messages saved as files.

  • Files inside a folder: when Claude moves, copies, or deletes a folder, the files inside aren't checked.

  • Other attachments: images, text files, attached emails, and cloud links are covered only by the email's own label.

  • Other Microsoft 365 content: calendar events, Teams messages, meeting transcripts, and SharePoint pages and lists. A blocked meeting invitation can still be read as a calendar event.

  • Files given to Claude directly, outside the connector: files attached in chat, projects, or Cowork, and local files in Cowork.

  • People outside your tenant: labels aren't blocked for someone who connects with another tenant's account or a personal Microsoft account, even for a file you shared with them.

  • Pasted, typed, or quoted text: for example, text copied from a blocked document, or an unlabeled reply, forward, or draft that quotes a blocked email.

  • Linked or embedded content in documents: only the document's own label is checked.

  • Content Claude creates: new files and emails.

  • Inbox rules: a rule Claude creates applies to email that arrives later, including email with a blocked label. The rule can move or copy that email, mark it as read, or set its category or importance. It can't forward, redirect, or delete email. Label blocking still applies when Claude tries to read the email.

  • The add-ins: see What is not covered.
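
Two of these gaps, folder actions and inbox rules, are easier to see side by side. This is a minimal sketch under stated assumptions: the functions, item fields, and action names are hypothetical.

```python
# Hypothetical model of two coverage gaps. Names are illustrative, not a Claude API.
ALLOWED_RULE_ACTIONS = {"move", "copy", "mark_read", "set_category", "set_importance"}


def can_move(item, blocked):
    """A file's own label is checked, but the files inside a folder aren't."""
    if item["type"] == "folder":
        return True
    return item["label"] not in blocked


def rule_allowed(actions):
    """Forward, redirect, and delete aren't allowed. Labels play no part here."""
    return set(actions) <= ALLOWED_RULE_ACTIONS


blocked = {"Confidential"}
report = {"type": "file", "label": "Confidential"}
folder = {"type": "folder", "children": [report]}

print(can_move(report, blocked), can_move(folder, blocked))  # False True
print(rule_allowed(["move", "mark_read"]), rule_allowed(["forward"]))  # True False
```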

Labels that encrypt content: add each one you want blocked to your list. Don't rely on the encryption alone to keep the content from Claude.

A newly applied label can take time to register. Microsoft records labels on its own schedule, including labels from auto-labeling policies and library defaults. Until it does, Claude can read the content.

Local connector and third-party platforms

The list in Organization settings doesn't apply to the local connector, or to add-ins that use a third-party platform, such as Amazon Bedrock or a gateway. These setups have their own settings.

Local MCP servers and desktop extensions that people add themselves in Claude Desktop aren't covered either. To stop them for people signed in to your organization, turn off “Allow local MCP servers” and choose “Block all desktop extensions” in Organization settings > Plugins > Connectors (beta). A policy on the computer can override these settings. See Manage Claude Desktop from Organization settings.

Troubleshooting

A file or email without a blocked label is refused

Claude blocks content when it can't determine the label. For files, check whether the file is encrypted, password-protected, or damaged, and whether the settings under “Before you start” are on. OneNote, Loop, and Whiteboard items are always refused while your list has a label. Claude also can't replace the content of a file when Microsoft reports any label on it.

A labeled file or email wasn't blocked

  • Check that the exact label or sublabel is on your list.

  • If you just applied the label, wait a few minutes and try again. If you just changed the list, wait 30 minutes.

  • Check the settings under “Before you start.” If Microsoft doesn't report a label, the connector can't block it.
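
These checks can be run as a short checklist that returns every likely cause. It's a sketch, not a diagnostic tool from Anthropic or Microsoft: the function, parameters, and messages are hypothetical.

```python
# Hypothetical troubleshooting checklist.
LIST_WAIT_MINUTES = 30


def likely_causes(label, blocklist, label_just_applied, list_age, label_reported):
    """list_age is minutes since the list changed."""
    causes = []
    if label not in blocklist:  # Exact match: a parent doesn't cover its sublabels
        causes.append("label not on list")
    if label_just_applied:
        causes.append("label just applied")
    if list_age < LIST_WAIT_MINUTES:
        causes.append("list just changed")
    if not label_reported:
        causes.append("Microsoft doesn't report the label")
    return causes


print(likely_causes("Confidential/HR", {"Confidential"}, False, 10, True))
```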

Frequently asked questions

Does label blocking work with Microsoft Purview data loss prevention?

Label blocking doesn't evaluate your data loss prevention policies, or policies you set for Microsoft Copilot. It only compares labels with your list.

Can I see which files or emails were blocked?

Claude's audit logs don't include an event for each blocked item. Connecting or disconnecting a tenant, and adding or removing a label, are recorded in your organization's audit logs.

Does label blocking change people's access in Microsoft 365?

No. People can still open the content in Microsoft 365.
