Set an internal help contact for your organization

Available on Team and Enterprise plans, and configurable by Primary Owners and Owners.

An internal help contact is the person or team inside your organization that members contact about access, seats, and features your organization manages. When you set one, members see it in Settings > Account in place of your Primary Owner's name and email.

Note: Setting a help contact doesn't change who your Primary Owner is, or anyone's role or permissions. It's also separate from support contacts, which control who can reach Anthropic's human support team on Enterprise plans. See Designate support contacts for human support.

Set a help contact

  1. Find the Internal help contact section.

  2. Enter an address in Email. This can be a shared inbox, such as your IT help desk.

  3. Optionally, enter the name of the person or team in Name (optional), up to 100 characters.

  4. Click "Save changes."

The contact must be an email address, not a link, and the address can't include accented or non-Latin characters. No confirmation email is sent, so check the address before you save.
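
If you want to check a contact before entering it, these rules can be sketched as a short script. This is a minimal sketch, not the product's actual validation. The function name check_help_contact is hypothetical, the email pattern is a simplified assumption, and it treats any non-ASCII character as accented or non-Latin.

```python
import re

MAX_NAME_LENGTH = 100  # limit for the optional Name field

# Assumption: a simplified pattern, not the product's real check.
# Excluding "/" and ":" rejects links such as https://... or mailto:...
EMAIL_PATTERN = re.compile(r"[^@\s/:]+@[^@\s/:]+\.[^@\s/:]+")


def check_help_contact(email: str, name: str = "") -> list:
    """Hypothetical helper: return the problems found (empty if none)."""
    problems = []
    # Assumption: non-ASCII stands in for "accented or non-Latin".
    if not email.isascii():
        problems.append("address has accented or non-Latin characters")
    if not EMAIL_PATTERN.fullmatch(email):
        problems.append("not an email address")
    if len(name) > MAX_NAME_LENGTH:
        problems.append("name is longer than 100 characters")
    return problems


print(check_help_contact("helpdesk@example.com", "IT Help Desk"))  # []
print(check_help_contact("https://help.example.com"))  # ['not an email address']
```

A format check like this can't catch a misspelled address that is still well formed, so read the address over yourself as well.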

To change the contact later, edit the fields and save again.

What members see

In Settings > Account, members see "Your organization's help contact" with the email address and, if you added one, the name. If no contact is set, they see your Primary Owner's name and email instead.

  • The Primary Owner doesn't see the contact on their own account page. To check how it looks, ask another member.

  • Members of more than one organization see the contact for the organization they're currently using.

  • The contact doesn't appear in the Claude mobile apps.
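
The display rules above can be summarized as a small decision function. This is an illustrative sketch, not how the product is built. The names Contact, Organization, and contact_shown are hypothetical, and a return value of None stands for the two cases where the help contact isn't shown: the Primary Owner's own account page and the mobile apps.

```python
from dataclasses import dataclass
from typing import Optional


@dataclass
class Contact:  # hypothetical type for this sketch
    email: str
    name: str = ""  # the name is optional


@dataclass
class Organization:  # hypothetical type for this sketch
    primary_owner: Contact
    help_contact: Optional[Contact] = None  # None means no contact is set


def contact_shown(
    current_org: Organization,
    is_primary_owner: bool = False,
    on_mobile_app: bool = False,
) -> Optional[Contact]:
    """Hypothetical helper: which contact a person sees, or None where the help contact isn't shown."""
    # The help contact isn't shown in these two cases.
    if is_primary_owner or on_mobile_app:
        return None
    # Only the organization currently in use is consulted.
    if current_org.help_contact is not None:
        return current_org.help_contact
    # With no help contact set, fall back to the Primary Owner.
    return current_org.primary_owner


owner = Contact("owner@example.com", "Example Owner")
desk = Contact("helpdesk@example.com", "IT Help Desk")
print(contact_shown(Organization(owner, desk)).email)  # helpdesk@example.com
print(contact_shown(Organization(owner)).email)  # owner@example.com
```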

Remove a help contact

  1. In the Internal help contact section, click "Remove contact."

After you remove the contact, members see your Primary Owner's name and email again.
