Turn on the new version of projects for your Team or Enterprise organization

This article explains how owners turn the new version of projects on or off for their organization, and what happens to existing projects.

Claude projects are in public beta on Team and Enterprise plans. Projects aren't available to some organizations, including those that:

  • Have enabled HIPAA.

  • Use zero data retention (ZDR), including ZDR for Claude Code.

  • Use customer-managed encryption keys (CMEK).

  • Have some custom data retention settings.

  • Use Claude through a third-party provider, such as Amazon Bedrock.

In a project, users describe what needs to be done in one conversation. Claude starts a thread for each piece of the work, runs the threads in parallel, and reports back on anything that needs the user's attention.

All threads share the project's instructions. Cloud threads also start with the project's memory, and the project's files are kept in Context. Each new project is private to the user who creates it and isn't shared with other members.

On Enterprise plans, Owners, Primary Owners, and users whose custom role has Owner access can turn on the new version of projects.

On Team plans, Owners and Primary Owners can turn on the new version of projects. In eligible Team organizations, the new version starts turning on by default on December 9, 2026, unless an Owner or Primary Owner chooses to keep it off before then.

Who can use it

On Team plans, every seat can use Projects. On Enterprise plans, Premium seats, Standard seats, and usage-based seats other than Lite can use Projects.

For threads to run on a user's own computer, Remote Control must be turned on in Organization settings > Claude Code. Remote Control is off by default on Team and Enterprise plans.

On Enterprise plans, users with custom roles need these capabilities:

  • Projects (beta)

  • Chat

  • Code execution and file creation

  • Chat and Cowork unified

  • Claude Code

  • Claude Code cloud sessions
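
If you keep your own list of members, the seat and role rules above can be checked roughly as in this minimal sketch. It isn't a Claude API: the function name, its parameters, and the plan and seat labels are hypothetical, and it assumes Projects is already on for the organization. Only the capability names come from this article.

```python
from typing import Iterable, Optional

# Capability names as listed in this article.
REQUIRED_CAPABILITIES = frozenset({
    "Projects (beta)",
    "Chat",
    "Code execution and file creation",
    "Chat and Cowork unified",
    "Claude Code",
    "Claude Code cloud sessions",
})

# Assumption: hypothetical seat labels. Lite is modeled as its own label,
# so "usage_based" here means usage-based seats other than Lite.
ELIGIBLE_ENTERPRISE_SEATS = frozenset({"premium", "standard", "usage_based"})


def can_use_projects(
    plan: str,
    seat: str,
    custom_role_capabilities: Optional[Iterable[str]] = None,
) -> bool:
    """Hypothetical check of seat and custom role rules only."""
    if plan == "team":
        return True  # Every Team seat can use Projects.
    if plan != "enterprise":
        raise ValueError(f"unknown plan: {plan}")
    if seat not in ELIGIBLE_ENTERPRISE_SEATS:
        return False  # For example, a Lite seat.
    if custom_role_capabilities is None:
        return True  # No custom role, so there is no capability list to check.
    # A custom role must include every required capability.
    return REQUIRED_CAPABILITIES <= set(custom_role_capabilities)
```

In this sketch, an Enterprise user on a Premium seat whose custom role has only Chat and Claude Code would not qualify, because a custom role needs all six capabilities.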

Before you start

Projects needs two settings turned on: Chat and Cowork unified (in Organization settings > Capabilities) and Claude Code cloud sessions. On Team plans, Chat and Cowork unified turns on by default on December 1, 2026, unless an admin chose “Keep disabled.”
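
As a rough checklist, the settings this article mentions can be written as a small sketch that lists what's still off. The function name, its parameters, and the dictionary of settings are hypothetical; you would fill in the values by hand from Organization settings.

```python
from typing import List, Mapping

# Settings this article says Projects needs.
BASE_SETTINGS = ("Chat and Cowork unified", "Claude Code cloud sessions")


def settings_to_turn_on(
    settings: Mapping[str, bool],
    run_threads_on_user_computers: bool = False,
) -> List[str]:
    """Hypothetical helper: return the required settings that are still off."""
    required = list(BASE_SETTINGS)
    if run_threads_on_user_computers:
        # Remote Control is needed only for threads on a user's own computer.
        required.append("Remote Control")
    # Assumption: a setting missing from the mapping is treated as off.
    return [name for name in required if not settings.get(name, False)]
```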

Data exports don't include the new version of projects yet.

Turn it on or keep it off

On Enterprise plans, Projects stays off during beta until an Owner, Primary Owner, or user whose custom role has Owner access turns it on. Admins and custom roles that can manage members can view the setting but can't change it.

When Projects is off, existing projects on the new version are read-only for everyone except some early access users, and scheduled tasks in those projects stop.

To turn Projects on for your organization:

  1. Turn on Project coordinator.

Users then open Projects in the sidebar on the web, in Claude Desktop, or in Claude Mobile, and select “New project.”

On Team plans, Projects starts turning on by default on December 9, 2026. To keep Projects off:

  1. Click "Keep disabled" before December 9, 2026.
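
The defaults for the two plans can be summarized in a minimal sketch. It assumes an eligible organization, that the beta is still running, and that any "Keep disabled" choice was made before December 9, 2026. The function, its parameters, and the labels it returns are hypothetical.

```python
from datetime import date
from typing import Optional

# Date the Team default starts turning on, from this article.
TEAM_DEFAULT_START = date(2026, 12, 9)


def projects_state(plan: str, today: date, owner_choice: Optional[str] = None) -> str:
    """Hypothetical summary of whether Projects is on for an eligible organization."""
    # Assumption: owner_choice is "turn_on", "keep_disabled", or None (no choice made).
    if owner_choice == "turn_on":
        return "on"
    if owner_choice == "keep_disabled":
        return "off"
    if plan == "team" and today >= TEAM_DEFAULT_START:
        # The default starts on this date, so it may not be on everywhere yet.
        return "turning on by default"
    # Enterprise during beta, or Team before the default date.
    return "off"
```

The sketch returns "turning on by default" rather than "on" because December 9, 2026 is when the default starts turning on.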

What happens to classic projects

Classic projects stay where they are, and classic and new projects appear in the same list. Users can still create classic projects by turning off Project coordinator in the New project dialog in chat or Cowork. Project coordinator is on by default in that dialog when Projects is on for your organization.

Upgrading is optional and happens one project at a time. When a user upgrades a project, the original is archived and can be restored, but work done in the new project doesn't move back to the original.

Most projects can be upgraded by the user who created them, with some exceptions:

  • Shared projects and some projects with scheduled tasks or local folders can't be upgraded.

  • Organizations with custom data retention can't upgrade at launch.

  • Upgrades can't be started in Claude Mobile.

Projects that can't be upgraded stay on the classic version, and Claude tells the user why. Tasks that ran in Claude Desktop stay on that computer after an upgrade.
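
To estimate which classic projects can be upgraded, the exceptions above can be sketched as follows. The class, its fields, and the returned labels are hypothetical. Because only some projects with scheduled tasks or local folders are blocked, the sketch marks those as "maybe" instead of guessing which ones.

```python
from dataclasses import dataclass


@dataclass
class ClassicProject:
    """Hypothetical description of a classic project."""
    shared: bool = False
    has_scheduled_tasks: bool = False
    has_local_folders: bool = False


def upgrade_outlook(
    project: ClassicProject,
    org_has_custom_retention: bool = False,
    client: str = "web",
) -> str:
    """Return "no", "maybe", or "likely" for an upgrade by the project's creator."""
    # Assumption: client is a hypothetical label such as "web", "desktop", or "mobile".
    if project.shared or org_has_custom_retention or client == "mobile":
        return "no"  # Exceptions the article lists; the custom data retention one applies at launch.
    if project.has_scheduled_tasks or project.has_local_folders:
        return "maybe"  # Only some of these projects are blocked.
    return "likely"  # Most other projects can be upgraded.
```

A "no" caused only by Claude Mobile applies to where the upgrade is started, so the same project may still be upgradable from another client.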

Usage

Spend limits and admin model settings apply to projects.

Usage is billed based on where the project was created: projects created from the Chat tab are billed as Cowork, and projects created from the Code tab are billed as Claude Code. Prices don't change on either plan.