Manage Claude in Academy for your organization

Claude in Academy is an organization setting that controls whether your users can use Claude while they learn in Claude Academy. This article explains what the setting controls, how Owners and Primary Owners can turn it on or off, and how usage and data are handled.

Claude in Academy is available on Team and Enterprise plans. Starting December 10, 2026, it turns on by default for organizations that haven't chosen a setting, even if it shows as off today. If an Owner or Primary Owner has already turned it on or off, that choice stays in place.

It isn't available to organizations that have a HIPAA-ready configuration or that run Claude through their own cloud provider. For organizations that use customer-managed encryption keys (CMEK) and K-12 organizations with FERPA protections, it stays off until an Owner or Primary Owner turns it on.
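
If it helps to see how these rules combine, here's a minimal Python sketch for a Team or Enterprise organization. The Org class, its fields, and setting_is_on are hypothetical names, not a Claude API. The order of the checks is an assumption based on the rules above, as is treating an unchosen setting as off before December 10, 2026.

```python
from dataclasses import dataclass
from datetime import date
from typing import Optional

# Date the default changes for organizations that haven't chosen a setting.
DEFAULT_ON_DATE = date(2026, 12, 10)


@dataclass
class Org:
    """Hypothetical model of a Team or Enterprise organization."""
    owner_choice: Optional[bool] = None  # None means no one has chosen yet
    hipaa_ready: bool = False
    own_cloud_provider: bool = False
    uses_cmek: bool = False
    k12_ferpa: bool = False


def setting_is_on(org: Org, today: date) -> bool:
    # Assumption: unavailability overrides every other rule.
    if org.hipaa_ready or org.own_cloud_provider:
        return False
    # An Owner's or Primary Owner's choice stays in place.
    if org.owner_choice is not None:
        return org.owner_choice
    # CMEK and K-12 FERPA organizations stay off until someone opts in.
    if org.uses_cmek or org.k12_ferpa:
        return False
    # Assumption: off before the default date, on from that date onward.
    return today >= DEFAULT_ON_DATE


print(setting_is_on(Org(), date(2026, 12, 10)))                # True
print(setting_is_on(Org(uses_cmek=True), date(2026, 12, 10)))  # False
```

In this sketch, the date only matters for organizations that haven't chosen a setting and don't fall under one of the exceptions.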

What the setting controls

When Claude in Academy is on, users with an eligible seat in your organization can use these features while they're signed in to Claude Academy:

  • Ask Claude: Ask a question about what you're learning. Claude answers based on Academy lessons, with links to courses, tutorials, and use cases.

  • Chat with Claude: Get suggestions for what to learn next.

  • Visualize: Turn a passage in a lesson into a diagram.

  • Quiz me: Test yourself on a passage in a lesson.

  • Knowledge checks: Chat with Claude and get feedback on your understanding.

When the setting is off, your users can't use these features. They can still sign in, take courses, and earn completion badges.

The setting doesn't apply when someone signs in to Claude Academy with a personal Claude account.
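
These access rules can be sketched as a short check. The function can_use_claude_features and its parameters are hypothetical and for illustration only. The sketch assumes a personal account is on a Free, Pro, or Max plan, and it ignores usage limits.

```python
def can_use_claude_features(
    signed_in: bool,
    personal_account: bool,
    org_setting_on: bool = False,
    eligible_seat: bool = False,
) -> bool:
    """Hypothetical check for features such as Ask Claude and Quiz me."""
    if not signed_in:
        return False
    # Assumption: a personal account is on Free, Pro, or Max,
    # so the organization setting doesn't apply.
    if personal_account:
        return True
    # Organization accounts need both the setting and an eligible seat.
    return org_setting_on and eligible_seat


# An organization user with an eligible seat while the setting is off.
print(can_use_claude_features(True, False, org_setting_on=False, eligible_seat=True))  # False
```

A False result here covers only the Claude features. Turning the setting off doesn't stop users from signing in, taking courses, or earning badges.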

Turn Claude in Academy on or off

Owners and Primary Owners can change this setting at any time. To turn it on or off:

  1. Find Claude in Academy.

  2. Click the toggle.

  3. To keep it off after the default changes, click "Keep disabled" before December 10, 2026. To turn it on sooner, click "Enable now."

The Compliance API records changes to this setting. Learn more about accessing the Compliance API.

Note: If your organization has a HIPAA-ready configuration, the toggle is locked and shows "Your organization's policy doesn't allow changing this setting." Your users can still sign in to Claude Academy and view courses. Learn more about HIPAA-ready Enterprise plans.

Use Claude in Claude Academy

If you're on a Team or Enterprise plan

After an Owner or Primary Owner turns on the setting, sign in to Claude Academy with your account in that organization.

To ask a question:

  1. Click "Ask Claude," or press ⌘K on Mac or Ctrl+K on Windows.

  2. Type your question.

  3. Press Enter.

To get help with a passage:

  1. Select text in a lesson.

  2. Click "Visualize," "Quiz me," or "Ask Claude" in the toolbar that appears.

Claude may consider the page you're on and your course progress when it responds.

If you see "Claude in Academy is off for your organization," ask an Owner or Primary Owner of your organization to turn it on. If you use Claude with more than one organization, check that you're signed in to the right one.

If you're on an individual plan

On Free, Pro, and Max plans, you can use Claude in Claude Academy without an admin turning it on. Sign in with your Claude account. Your questions count toward your plan's usage.

Usage and cost

There's no separate charge for Claude in Academy, and it doesn't add or use up seats. A question asked in Claude Academy counts toward that user's normal Claude usage, the same as a chat message. On usage-based Enterprise plans, questions are billed as usage, the same as chat.

On Team and seat-based Enterprise plans, your existing monthly spend limits apply if your organization has usage credits turned on. Learn more about managing usage credits for Team and seat-based Enterprise plans.

Data and privacy

What happens to questions and answers

Questions and answers aren't saved to chat history in Claude Academy or Claude, aren't added to memory, and aren't used to train models. They're kept for a limited time for safety purposes.

What admins can see

Organization reports in Claude Academy, including the CSV download, don't show what your users asked Claude. They show:

  • The courses each user enrolled in and their status

  • Each user's email address or Claude account ID

  • The dates each user enrolled in a course, finished it, and earned a badge
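
As one way to work with the CSV download, here's a minimal sketch that counts badges earned per course. The column names are the ones in the Org reports CSV download. The sample rows and badges_per_course are hypothetical, and the sketch counts only rows that have a value in badge_issued_at.

```python
import csv
import io
from collections import Counter

# The report's column names with placeholder rows, not real report output.
SAMPLE_REPORT = """claude_account_id,learner_email,course_slug,course_title,state,enrolled_at,completed_at,badge_issued_at
account-a,a@example.com,course-a,Course A,Badge earned,2026-12-11,2026-12-14,2026-12-14
account-b,b@example.com,course-a,Course A,In progress,2026-12-12,,
account-b,b@example.com,course-b,Course B,Badge earned,2026-12-12,2026-12-15,2026-12-15
"""


def badges_per_course(csv_text: str) -> Counter:
    """Count rows that have a badge date, grouped by course."""
    counts = Counter()
    for row in csv.DictReader(io.StringIO(csv_text)):
        # A row whose badge was deleted has an empty badge_issued_at, so it isn't counted.
        if row["badge_issued_at"].strip():
            counts[row["course_title"]] += 1
    return counts


print(dict(badges_per_course(SAMPLE_REPORT)))  # {'Course A': 1, 'Course B': 1}
```

To run it on a downloaded report, read the file's text and pass it to badges_per_course in place of SAMPLE_REPORT.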
