Get started with the new look in Claude

This article explains how to find your way around the new look for Claude on the web and in Claude Desktop, and how to switch back to the old look. Your chats, projects, artifacts, plan, and models stay the same.

The new look is in beta and rolling out gradually on Free, Pro, Max, and Ultra plans. It's available in recent versions of Chrome, Edge, and Firefox, in Safari 26 or later on Mac, in Claude for Mac, and in Claude for Windows and Claude Desktop for Linux (version 6.0 or later). It isn't available on Team or Enterprise plans, in phone or iPad browsers, or in Claude for Android.

If your account menu shows "Try the new look," select it. Otherwise, there's nothing to turn on.
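
The availability rules above combine your plan, your browser or app, and its version. Here's a minimal sketch that restates them as a single check. The names (Client, may_get_new_look, and labels such as "safari_mac") are hypothetical and aren't part of any Claude API. The sketch assumes that "version 6.0 or later" applies to both the Windows and Linux apps, and it treats "recent version" as a yes/no value because no cutoff is given.

```python
from dataclasses import dataclass

# Plans included in the rollout. Team and Enterprise aren't included.
ELIGIBLE_PLANS = {"free", "pro", "max", "ultra"}


@dataclass
class Client:
    """Hypothetical description of the browser or app you're using."""
    name: str                  # hypothetical label, e.g. "chrome"
    version: tuple = (0, 0)    # (major, minor)
    on_computer: bool = True   # False for phone or iPad browsers
    is_recent: bool = True     # assumption: "recent version" as yes/no


def may_get_new_look(plan: str, client: Client) -> bool:
    """Return True if the plan and client meet the listed requirements."""
    if plan not in ELIGIBLE_PLANS:
        return False
    if not client.on_computer:
        return False
    if client.name in {"chrome", "edge", "firefox"}:
        return client.is_recent
    if client.name == "safari_mac":
        return client.version >= (26, 0)
    if client.name == "claude_mac":
        return True
    if client.name in {"claude_windows", "claude_linux"}:
        # Assumption: the 6.0 minimum applies to both apps.
        return client.version >= (6, 0)
    # Anything else, such as Claude for Android, isn't supported.
    return False


print(may_get_new_look("pro", Client("safari_mac", (26, 1))))  # True
print(may_get_new_look("team", Client("chrome")))              # False
```

A result of True only means your setup meets the requirements. Because the rollout is gradual, your account may not have the new look yet.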

Check if you have the new look

Click your initials or name in the lower left corner. If you see "Back to the old look," you have the new look.

What's in the sidebar

The sidebar includes:

  • New chat: Start a chat. To start a project, doc, deck, or design, hover over "New chat" and click the arrow (or "Create," if you see it).

  • Pinned: Find your pins at the top. To pin a chat, hover over it, click the three-dot menu "···," and select "Pin." To pin a connector app, hover over Library, click "+," and select "Pin to sidebar."

  • Sections: Group chats, artifacts, projects, and apps under your own headings. Drag an item into a section, or click the three-dot menu "···" on the item and select "Move to section."

  • Recents: See chats from the last day, or your most recent chats. Click "Show all" to see the rest in Library. To show the last week or "All chats," hover over Recents and click the filter icon.

  • Projects: Find all your projects.

  • Library: Find your chats and artifacts, organized by day. To find a chat in a project, open the project.

  • Explore: Find plugins, connectors, and skills, plus scheduled tasks and other features on your plan.

Where features moved

Use this table to find features that moved:

| What                             | Where to find it                                                             |
|----------------------------------|------------------------------------------------------------------------------|
| Older chats                      | Library, or your recent chats                                                |
| Artifacts                        | Library > Type > Artifacts > All types                                       |
| Templates                        | The arrow next to New chat (or Create, if you see it), or New in Library     |
| Share or unshare a chat          | Share in the upper right corner, or ··· next to the chat's title             |
| Shared chats                     | Library > Anyone > Shared by you                                             |
| Archived chats (if you have any) | Library > filter icon > Status > Archived                                    |
| Delete several chats             | Library > Type > Chats, then filter icon > Select                            |
| Plugins, connectors, and skills  | Explore                                                                      |
| Scheduled tasks (paid plans)     | Explore > Scheduled                                                          |
| Search                           | Search at the bottom of the sidebar, or Cmd+K (Ctrl+K on Windows and Linux)  |

On iPhone and iPad

If you have the new look, the side menu in Claude for iOS may show your pins and sections in the same order as on your computer. This menu requires iOS 26 or later and the latest version of the app, and it's rolling out gradually. Pinned connector apps don't appear in it. If you unpin an older project there, you may need to unpin it on the web too.

In this menu, projects you've added to a section appear with your pins, and apps don't appear in sections. Touch and hold an item to move it up, down, or into a section. Tap "View all" or "Show more" to see older chats.

To turn off this menu, switch back to the old look on your computer.

Switch back to the old look

To switch back to the old look on your computer:

  1. Click your initials or name in the lower left corner.

  2. Select "Back to the old look."

  3. Click "Switch back."

You keep your chats and pins. On some plans, sections are hidden until you return to the new look. Your layout choice and sidebar setup are saved to your account. Your other devices, including your iPhone or iPad, also switch back.

To return to the new look, open the same menu and select "Try the new look" in each browser where you switched back.

Why you might see the old look

You may see the old look the first time Claude loads after you sign in, or when you use a new device. If that happens, reload the page, then open a new chat. Shared artifact links also open with the old look.

Limitations of the new look

Some Free accounts don't have the "+" for pinning connector apps, and health and banking apps can't be pinned yet.