Restrict access to Claude Mobile apps

Owners, Primary Owners, and users in custom roles with Owner access can use the Mobile app restriction setting to choose whether members of their organization can use Claude Mobile apps and Claude in mobile browsers with their work account. This article explains the restriction options, how to apply them to your organization or to specific roles, and what users see when they're blocked.

Starting December 9, 2026, existing restrictions also cover Claude in mobile browsers. Admins don't need to do anything.

This setting is available on Team and Enterprise plans. Restricting by role is only available on Enterprise plans.

Choose an option

The Mobile app restriction setting has three options. These options determine which Claude Mobile apps users can use with their work account, and whether they can use Claude in mobile browsers.

The default setting is No restriction, except for organizations that enable HIPAA for the first time on or after December 2, 2026. Both block options also cover Claude in mobile browsers on phones and tablets. The setting doesn't affect Claude Desktop or Claude in a computer's browser.

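| Setting option        | Claude for iOS | Claude for Android | Claude for Intune | Claude in mobile browsers |
|-----------------------|----------------|--------------------|-------------------|---------------------------|
| No restriction        | Works          | Works              | Works             | Works                     |
| Block unmanaged apps  | Blocked        | Blocked            | Works             | Blocked                   |
| Block all mobile apps | Blocked        | Blocked            | Blocked           | Blocked                   |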

Claude for Intune is available for iOS on Enterprise plans and must be set up first. If it isn't set up, Block unmanaged apps leaves users with no mobile app. With Block unmanaged apps, users can still sign in to Claude for Intune through their browser. Learn more about setting up Claude for Intune.

Claude Duet’s mobile apps are treated like Claude for iOS and Android, so both block options also block them.
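If you want to check which option fits your organization, the rules in this section can be written as a small lookup. This is a minimal sketch of the documented behavior, not how Claude enforces it. The client labels, the enum member names, and the function is_blocked are hypothetical names used only for illustration. Some mobile browsers can't be detected and aren't blocked, so the mobile_browser label covers only those that can be detected.

```python
from enum import Enum


class Restriction(Enum):
    """The three options of the Mobile app restriction setting."""
    NONE = "No restriction"
    BLOCK_UNMANAGED = "Block unmanaged apps"
    BLOCK_ALL = "Block all mobile apps"


# Hypothetical client labels, grouped by how the setting treats them.
# "mobile_browser" means a mobile browser that can be detected.
BLOCKED_BY_EITHER = {"ios", "android", "duet_mobile", "mobile_browser"}
BLOCKED_BY_ALL_ONLY = {"intune"}
UNAFFECTED = {"desktop", "computer_browser"}


def is_blocked(option: Restriction, client: str) -> bool:
    """Return True if the given option blocks the given client."""
    if client in BLOCKED_BY_EITHER:
        # Both block options apply to these clients.
        return option is not Restriction.NONE
    if client in BLOCKED_BY_ALL_ONLY:
        # Claude for Intune is blocked only by the strictest option.
        return option is Restriction.BLOCK_ALL
    if client in UNAFFECTED:
        return False
    raise ValueError(f"unknown client: {client}")


print(is_blocked(Restriction.BLOCK_UNMANAGED, "intune"))          # False
print(is_blocked(Restriction.BLOCK_UNMANAGED, "mobile_browser"))  # True
```

Claude for Intune is the only client in this sketch where the two block options differ.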

Restrict your whole organization

To restrict your whole organization:

  1. Go to Organization settings > Capabilities > Claude mobile apps.

  2. Select an option under Mobile app restriction.

  3. If you're adding a restriction or making it stricter, confirm the change.

This applies to every user in your organization, including owners. A blocked owner can change the setting from a computer.

Allow up to 15 minutes for a change to take effect. Some sessions that are already open, such as voice calls, can continue longer. See Current limitations.

Restrict specific people on Enterprise plans

To use a custom role to restrict only some people:

  1. Go to Organization settings > Roles, and create or open a custom role.

  2. On the Restrictions tab, select an option. A new role starts with all the capabilities, connectors, and models your organization allows, and access adds up across custom roles. Before you save, turn off anything these people shouldn't have.

  3. Click "Save."

  4. Assign the role to a group, and add people to that group.

  5. On the Members page, set each person's role to Custom. They'll then have only the access their custom roles give. Learn more about managing custom roles.
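Step 2 matters because access adds up across custom roles. The sketch below models that as a set union to show how a new role left at its defaults can widen someone's access. The access names and the function combined_access are hypothetical, and treating access as a flat set of names is a simplifying assumption.

```python
def combined_access(roles: list) -> set:
    """Access adds up: a user gets anything granted by any of their custom roles."""
    return set().union(*roles)


# Hypothetical names for the capabilities, connectors, and models an org allows.
org_allows = {"capability_a", "connector_b", "model_c"}

# An existing role that deliberately grants only one model.
existing_role = {"model_c"}

# A new role starts with everything the organization allows.
new_role_default = set(org_allows)

# The same new role after turning off what these people shouldn't have.
new_role_trimmed = new_role_default - {"capability_a", "connector_b"}

print(sorted(combined_access([existing_role, new_role_default])))
# ['capability_a', 'connector_b', 'model_c']
print(sorted(combined_access([existing_role, new_role_trimmed])))
# ['model_c']
```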

If the organization setting and a user's custom roles differ, the most restrictive option applies. A role can tighten your organization's restriction but can't loosen it, and one restricting role is enough to block someone. To block everyone except a few people, leave the organization at No restriction. Then assign a custom role with a restriction to a group that contains everyone else, and set each group member's role to Custom on the Members page.
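The "most restrictive option applies" rule can be sketched as taking the maximum over an ordered list of options. The numeric ranks, the names Level and effective_restriction, and the has_custom_role flag are hypothetical. The sketch assumes role restrictions count only for people whose role is set to Custom.

```python
from enum import IntEnum


class Level(IntEnum):
    """Hypothetical ranks: a higher value is more restrictive."""
    NO_RESTRICTION = 0
    BLOCK_UNMANAGED = 1
    BLOCK_ALL = 2


def effective_restriction(org: Level, role_levels: list, has_custom_role: bool) -> Level:
    """Return the strictest option among the org setting and the user's roles."""
    # Assumption: role restrictions apply only when the member's role is Custom.
    applicable = role_levels if has_custom_role else []
    # The org setting is always included, so a role can never loosen it.
    return max([org, *applicable])


# One restricting role is enough to block someone.
print(effective_restriction(
    Level.NO_RESTRICTION, [Level.NO_RESTRICTION, Level.BLOCK_ALL], True).name)
# BLOCK_ALL

# An unrestricted role can't loosen the organization setting.
print(effective_restriction(
    Level.BLOCK_UNMANAGED, [Level.NO_RESTRICTION], True).name)
# BLOCK_UNMANAGED
```

This is also why exempting a few people means leaving the organization at No restriction: any organization-level block is a floor that applies to everyone.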

Anyone who can manage roles can remove a role's restriction, including one that applies to them. These changes are recorded in your audit logs and in the Compliance API.

What blocked users see

When a blocked user opens your organization in a blocked Claude Mobile app, they see "Not available in this app" in place of the chat. In a mobile browser, they see "Not available in a mobile browser" in place of Claude. Claude Duet may show different wording. Users can log out, or switch to another organization if they have one. Newer app versions may also hide your organization and later remove its saved copy, including unsent drafts, from the phone. Nothing is deleted from the user's account.

Users stay signed in and can still use their personal account or other organizations. They aren't notified ahead of time, so tell them before you turn on a restriction.

Older app versions are blocked too, but they may show a generic error and don't remove saved data. A phone that's offline keeps its saved copy.

Current limitations

  • Blocked apps may still show some notifications, such as those sent before the restriction, product updates from Anthropic (not in Claude Duet), and ones from users' other accounts or organizations. Mobile browsers may still show notifications, including short previews of Claude's responses.

  • Voice calls that are already open continue until they end, for up to about an hour.

  • Dictation and read aloud may occasionally work in blocked apps, including Claude Duet.

  • Claude Code and Cowork screens that are already open can keep updating. Most stop within an hour, but on some older app versions an open Claude Code session has no time limit.

  • With Block unmanaged apps, some web content inside Claude for iOS, such as artifacts, may still open.

  • On older Claude for iOS versions, files and images already on screen may still open.

  • Some mobile browsers can't be detected and aren't blocked. A few parts of Claude, such as Claude Design, still open in a mobile browser.

  • A tab that's already open may keep showing its current content for a while.

  • With Block unmanaged apps, links to Claude that open in a browser from Claude for Intune are blocked too.

  • Computers that run Android are treated as mobile devices.

This setting is a policy control for official Claude apps and mobile browsers. It isn't designed to stop a modified app, a custom client, or a browser that disguises its identity. For stronger controls, combine it with SSO, IP allowlisting (public beta, Enterprise plans), and device management.

HIPAA-ready organizations

Organizations that enable HIPAA for the first time on or after December 2, 2026 start with Block all mobile apps, which also covers mobile browsers that we can detect. Users' phone apps may hide your organization and later remove its saved copy.

Owners, Primary Owners, and users in custom roles with Owner access can change the Mobile app restriction setting. Changing this setting doesn't change which features your BAA covers. Learn more about HIPAA-ready Enterprise plans.

Organizations that enabled HIPAA before December 2, 2026 start with No restriction. Applying the HIPAA configuration later doesn't change the setting.
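The starting value depends only on when HIPAA was first enabled, as this minimal sketch shows. The function initial_setting is a hypothetical name.

```python
from datetime import date
from typing import Optional

HIPAA_CUTOFF = date(2026, 12, 2)


def initial_setting(hipaa_first_enabled: Optional[date]) -> str:
    """Return the starting option. Pass None if HIPAA was never enabled."""
    if hipaa_first_enabled is not None and hipaa_first_enabled >= HIPAA_CUTOFF:
        return "Block all mobile apps"
    return "No restriction"


print(initial_setting(date(2026, 12, 2)))  # Block all mobile apps
print(initial_setting(date(2026, 12, 1)))  # No restriction
print(initial_setting(None))               # No restriction
```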

Audit logs and the Compliance API on Enterprise plans

Changes to the Mobile app restriction setting are recorded as these events in your audit logs and the Compliance API:

| Change               | Audit log | Compliance API |
|----------------------|-----------|----------------|
| Organization setting | org_public_mobile_apps_enabled, org_public_mobile_apps_disabled, org_managed_mobile_apps_enabled, org_managed_mobile_apps_disabled | claude_organization_settings_updated |
| Role restriction     | org_role_permission_added, org_role_permission_removed | rbac_role_permission_added, rbac_role_permission_removed |

In both the audit log and the Compliance API, the action field of the role events shows the restriction. Block unmanaged apps appears as taint_public_mobile_apps_blocked. Block all mobile apps appears as both taint_public_mobile_apps_blocked and taint_managed_mobile_apps_blocked. Individual blocked attempts aren't logged.
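One way to work out a role's current restriction is to replay its role events in order. This is a sketch that takes a single role's full history, oldest first, as pairs of event name and action value. The event names, the action field, and its values come from this article. The function role_restriction is this example's own helper.

```python
PUBLIC = "taint_public_mobile_apps_blocked"
MANAGED = "taint_managed_mobile_apps_blocked"

# Role event names from the audit log and the Compliance API.
ADDED = {"org_role_permission_added", "rbac_role_permission_added"}
REMOVED = {"org_role_permission_removed", "rbac_role_permission_removed"}


def role_restriction(events: list) -> str:
    """Replay one role's events, oldest first, and name the resulting option."""
    active = set()
    for event_name, action in events:
        if action not in (PUBLIC, MANAGED):
            continue  # Skip permission changes unrelated to mobile apps.
        if event_name in ADDED:
            active.add(action)
        elif event_name in REMOVED:
            active.discard(action)

    if active == {PUBLIC, MANAGED}:
        return "Block all mobile apps"
    if active == {PUBLIC}:
        return "Block unmanaged apps"
    if not active:
        return "No restriction"
    return "Unrecognized combination"  # MANAGED alone matches no listed option.


# Illustrative (event name, action) pairs, not real log output.
sample = [
    ("org_role_permission_added", PUBLIC),
    ("org_role_permission_added", MANAGED),
    ("org_role_permission_removed", MANAGED),
]
print(role_restriction(sample))  # Block unmanaged apps
```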

Frequently asked questions

Can users still use Claude in their phone’s browser?

With No restriction, yes. Both block options also cover mobile browsers, though some can't be detected. Users can still use Claude in a computer's browser.
