Restrict access to Claude Mobile apps

Owners, Primary Owners, and users in custom roles with Owner access can use the Mobile app restriction setting to choose whether members of their organization can use Claude Mobile apps with their work account. This article explains the restriction options, how to apply them to your organization or to specific roles, and what users see when they're blocked.

This setting is available on Team and Enterprise plans. Restricting by role is only available on Enterprise plans.

Choose an option

The Mobile app restriction setting has three options, which determine the Claude Mobile apps that users can use with their work account.

The default is No restriction, except for organizations that enable HIPAA for the first time on or after December 2, 2026, which begin with Block all mobile apps. The setting doesn't affect Claude Desktop or Claude on the web, including in a phone's browser.

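Setting option        | Claude for iOS | Claude for Android | Claude for Intune
----------------------|----------------|--------------------|------------------
No restriction        | Works          | Works              | Works
Block unmanaged apps  | Blocked        | Blocked            | Works
Block all mobile apps | Blocked        | Blocked            | Blocked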

Claude for Intune is available for iOS on Enterprise plans and has to be set up before users can use it. Without it, Block unmanaged apps leaves users with no mobile app. Learn more about setting up Claude for Intune.

Claude Duet's mobile apps are treated like Claude for iOS and Android, so both block options also block them.
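
If you keep your own inventory of which apps people use, a small model of these rules can help you preview who an option would affect. The following is a minimal sketch of the rules described in this section, not a Claude API. The Restriction enum, the is_blocked function, and the client labels such as "ios" and "duet_mobile" are hypothetical names chosen for illustration.

```python
from enum import Enum


class Restriction(Enum):
    """Hypothetical model of the three setting options."""
    NO_RESTRICTION = "No restriction"
    BLOCK_UNMANAGED = "Block unmanaged apps"
    BLOCK_ALL = "Block all mobile apps"


# Hypothetical client labels. Claude Duet's mobile apps are grouped
# with Claude for iOS and Android.
UNMANAGED_APPS = {"ios", "android", "duet_mobile"}
MANAGED_APPS = {"intune"}


def is_blocked(restriction: Restriction, client: str) -> bool:
    """Return True if the option blocks this client."""
    if client in UNMANAGED_APPS:
        # Both block options cover unmanaged apps.
        return restriction is not Restriction.NO_RESTRICTION
    if client in MANAGED_APPS:
        # Only Block all mobile apps covers Claude for Intune.
        return restriction is Restriction.BLOCK_ALL
    # Any other label, such as web or desktop, is outside this setting.
    return False


# List the clients that still work under Block unmanaged apps.
clients = ["ios", "android", "duet_mobile", "intune", "web", "desktop"]
still_working = [
    c for c in clients if not is_blocked(Restriction.BLOCK_UNMANAGED, c)
]
print(still_working)  # ['intune', 'web', 'desktop']
```

In this sketch, Claude for Intune is the only mobile app left under Block unmanaged apps, which is why it needs to be set up first.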

Restrict your whole organization

To restrict your whole organization:

  1. Go to Organization settings > Capabilities > Claude mobile apps.

  2. Select an option under Mobile app restriction.

  3. If you're adding a restriction or making it stricter, confirm the change.

The restriction applies to every user in your organization, including owners. Allow up to 15 minutes for a change to take effect. Activity that's already in progress, such as a voice call, can continue longer. See Current limitations.

Restrict specific people on Enterprise plans

To use a custom role to restrict only some people:

  1. Go to Organization settings > Roles, and create or open a custom role.

  2. On the Restrictions tab, select an option. A new role starts with all the capabilities, connectors, and models your organization allows, and access adds up across custom roles. Before you save, turn off anything these people shouldn't have.

  3. Click "Save."

  4. Assign the role to a group, and add people to that group.

  5. On the Members page, set each person's role to Custom. They'll then have only the access their custom roles give. Learn more about managing custom roles.

If the organization setting and a user's custom roles differ, the most restrictive option applies. A role can add to your organization's restriction but can't loosen it, and one restricting role is enough to block someone.

To block everyone except a few people, leave the organization at No restriction. Then assign a custom role with a restriction to a group that contains everyone else, and set each group member's role to Custom on the Members page.
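
One way to picture the "most restrictive option applies" rule is to rank the three options and take the highest. This is a minimal sketch, not how Claude implements the check. The Restriction enum, its numeric ranks, and effective_restriction are hypothetical, and it assumes role restrictions only count once a person's role is set to Custom.

```python
from enum import IntEnum
from typing import Iterable


class Restriction(IntEnum):
    """Hypothetical ranking: a higher value is more restrictive."""
    NO_RESTRICTION = 0
    BLOCK_UNMANAGED = 1
    BLOCK_ALL = 2


def effective_restriction(
    org: Restriction,
    custom_roles: Iterable[Restriction],
    role_is_custom: bool,
) -> Restriction:
    """Return the most restrictive option that applies to one user."""
    # Assumption: custom roles are ignored until the role is set to Custom.
    if not role_is_custom:
        return org
    # The org setting is always included, so a role can't loosen it.
    return max([org, *custom_roles])


# Block everyone except a few people: the org stays at No restriction,
# and only members of the restricted group have a restricting role.
org_setting = Restriction.NO_RESTRICTION
in_group = effective_restriction(org_setting, [Restriction.BLOCK_ALL], True)
exempt = effective_restriction(org_setting, [], False)
print(in_group.name, exempt.name)  # BLOCK_ALL NO_RESTRICTION
```

Because the organization setting is always part of the comparison, an exception can't be granted through a role. That's why the exempt people are left out of the restricted group instead.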

Anyone who can manage roles can remove a role's restriction, including one that applies to them. These changes are recorded in your audit logs and in the Compliance API.

What blocked users see

When a blocked user opens your organization in a blocked Claude Mobile app, they see "Not available in this app" in place of the chat. Claude Duet may show different wording. Newer app versions may also hide your organization and later remove its saved copy, including unsent drafts, from the phone. Nothing is deleted from the user's account.

Users stay signed in and can still use their personal account or other organizations. They aren't notified ahead of time, so tell them before you turn on a restriction.

Older app versions are blocked too, but they may show a generic error and don't remove saved data. A phone that's offline keeps its saved copy.

Current limitations

  • Push notifications may still arrive, including short previews of Claude's responses and iOS Live Activities.

  • Voice calls that are already open continue until they end, for up to about an hour.

  • Dictation, read aloud, and new voice calls may still work in Claude Duet's mobile apps. Dictation and read aloud may occasionally work in Claude for iOS and Android.

  • Claude Code and Cowork screens that are already open can keep updating. Most stop within an hour, but on some older app versions an open Claude Code session has no time limit.

  • With Block unmanaged apps, some web content inside Claude for iOS, such as artifacts, may still open.

  • On older Claude for iOS versions, files and images already on screen may still open.

This setting is a policy control for official Claude apps. It isn't designed to stop a modified app or a custom client, and a restriction may briefly stop applying during a service disruption. For stronger control, combine it with SSO, IP allowlisting (public beta, Enterprise plans), and device management.

HIPAA-ready organizations

Organizations that enable HIPAA for the first time on or after December 2, 2026 begin with Block all mobile apps, so the apps on users' phones may hide your organization and later remove its saved copy.

Owners, Primary Owners, and users in custom roles with Owner access can change the Mobile app restriction setting. Changing this setting doesn't change which features your BAA covers. Learn more about HIPAA-ready Enterprise plans.

Organizations that enabled HIPAA before December 2, 2026 start with No restriction. Applying the HIPAA configuration later doesn't change the setting.
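
The starting option depends only on when HIPAA was first enabled, which can be sketched as a date check. The function name starting_restriction is hypothetical, and the sketch assumes a plain calendar date comparison, since this article doesn't specify a time zone for the cutoff.

```python
from datetime import date
from typing import Optional

# Assumption: the cutoff is compared as a calendar date, ignoring time zones.
HIPAA_CUTOFF = date(2026, 12, 2)


def starting_restriction(hipaa_first_enabled: Optional[date]) -> str:
    """Hypothetical helper that returns the option an org starts with.

    Pass None for an organization that hasn't enabled HIPAA.
    """
    if hipaa_first_enabled is not None and hipaa_first_enabled >= HIPAA_CUTOFF:
        return "Block all mobile apps"
    return "No restriction"


print(starting_restriction(date(2026, 12, 1)))  # No restriction
print(starting_restriction(date(2026, 12, 2)))  # Block all mobile apps
```

This only models the starting value. Anyone with Owner access can still change the setting afterward.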

Audit logs and the Compliance API on Enterprise plans

Changes to the Mobile app restriction setting are recorded as these events in your audit logs and the Compliance API:

Change               | Audit log | Compliance API
---------------------|-----------|---------------
Organization setting | org_public_mobile_apps_enabled, org_public_mobile_apps_disabled, org_managed_mobile_apps_enabled, org_managed_mobile_apps_disabled | claude_organization_settings_updated
Role restriction     | org_role_permission_added, org_role_permission_removed | rbac_role_permission_added, rbac_role_permission_removed

In both places, the action field of the role events shows the restriction. Block unmanaged apps appears as taint_public_mobile_apps_blocked. Block all mobile apps appears as both taint_public_mobile_apps_blocked and taint_managed_mobile_apps_blocked. Individual blocked attempts aren't logged.
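
To review a role's history, you could replay its events in order and map the remaining action values back to an option. The event names and action values come from this section. The rest is a sketch under assumptions: role_restriction is a hypothetical helper, each event is assumed to carry one action value, and the events are assumed to be already reduced to (event name, action) pairs for a single role, sorted oldest first. Real exports may be shaped differently.

```python
from typing import Iterable, Tuple

PUBLIC = "taint_public_mobile_apps_blocked"
MANAGED = "taint_managed_mobile_apps_blocked"

# Audit log and Compliance API names for the same kinds of change.
ADDED = {"org_role_permission_added", "rbac_role_permission_added"}
REMOVED = {"org_role_permission_removed", "rbac_role_permission_removed"}


def role_restriction(events: Iterable[Tuple[str, str]]) -> str:
    """Hypothetical helper: infer one role's option from its events.

    Assumption: events are (event name, action) pairs, oldest first,
    with one action value per event.
    """
    active = set()
    for name, action in events:
        if action not in (PUBLIC, MANAGED):
            continue  # Skip permission changes unrelated to mobile apps.
        if name in ADDED:
            active.add(action)
        elif name in REMOVED:
            active.discard(action)

    if active == {PUBLIC, MANAGED}:
        return "Block all mobile apps"
    if active == {PUBLIC}:
        return "Block unmanaged apps"
    if not active:
        return "No restriction"
    return "Unrecognized combination"


# Illustrative history: both values are added, then one is removed.
history = [
    ("org_role_permission_added", PUBLIC),
    ("org_role_permission_added", MANAGED),
    ("org_role_permission_removed", MANAGED),
]
print(role_restriction(history))  # Block unmanaged apps
```

The last branch flags a combination that doesn't match any option, which could mean the history you exported is incomplete.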

Frequently asked questions

Can users still use Claude in their phone’s browser?

Yes. This setting only covers Claude Mobile apps, so users can still sign in to Claude from a phone’s browser.
