# Use Intuit QuickBooks in Claude

Intuit QuickBooks in Claude is a plugin that lets you categorize transactions, reconcile accounts, and manage bills in QuickBooks directly from Claude. This article explains how to set it up, what you can do with it, and how to control when Claude asks for your approval.

Intuit QuickBooks in Claude is available in the United States on all Claude plans, on web and desktop. Some features depend on your QuickBooks plan. On Team and Enterprise plans, an Owner or Primary Owner needs to add the plugin and connector first.

## How the plugin differs from the QuickBooks connector

The plugin uses a new Intuit QuickBooks connector and adds skills for common bookkeeping tasks. It also lets Claude read and update your general ledger, the main record of your business's transactions.

If you already use the older QuickBooks connector, add the plugin and sign in with your Intuit account. If you use QuickBooks Labs, you'll need to sign in again.

## Set up Intuit QuickBooks in Claude

### Install the plugin

1. Navigate to **[Plugins](https://claude.ai/plugins)**.

2. Search for "QuickBooks."

3. Select "Intuit QuickBooks," then click "Add."

4. If you see "Finish setup," click it.

5. Click "Try in chat."

Learn more about **[using plugins in Claude](https://support.claude.com/en/articles/13837440-use-plugins-in-claude)**.

### Connect your QuickBooks account

You'll connect your account the first time you use the plugin.

1. When Claude asks you to connect QuickBooks, sign in with your Intuit account.

2. Choose the company you want to use with Claude.

3. Select the permissions you want to grant.

If you're new to QuickBooks, ask Claude to help you create an account.

### Bring in your transactions

Once you're connected, ask Claude to help you connect your bank accounts and cards. You can also bring in sales from services like Shopify, PayPal, Stripe, and Square.

## What you can do

- **Catch up on your books:** Categorize a backlog of transactions, match them to invoices and bills, and reconcile your accounts against your bank statements.

- **Set rules for vendors:** Tell Claude how to categorize a vendor, such as "My web hosting bill is always software."

- **Follow up on late invoices:** Find out which customers owe you money and have Claude draft a reminder email.

- **Check your cash:** See whether you have enough to cover payroll and bills.

- **See how your business is doing:** Ask for your profit and loss or cash flow, then ask about anything that looks off.
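
You don't need to write code to use the plugin, but a short sketch can show the idea behind a vendor rule. This is a minimal illustration, assuming a rule matches on the exact vendor name. It isn't how QuickBooks or Claude implements rules. The `Transaction` type, the `categorize` function, and the vendor names and amounts are all hypothetical.

```python
from dataclasses import dataclass


# Hypothetical record type, not a QuickBooks data model.
@dataclass(frozen=True)
class Transaction:
    vendor: str
    amount_cents: int


def categorize(transactions, rules):
    """Hypothetical helper: split transactions into rule matches and leftovers."""
    categorized, needs_review = [], []
    for txn in transactions:
        # Assumption: match on vendor name, ignoring case and outer spaces.
        category = rules.get(txn.vendor.strip().lower())
        if category is None:
            needs_review.append(txn)
        else:
            categorized.append((txn, category))
    return categorized, needs_review


# Made-up rule for "My web hosting bill is always software."
rules = {"example web hosting": "Software"}

# Made-up transactions.
backlog = [
    Transaction("Example Web Hosting", 2500),
    Transaction("Example Hardware Store", 8999),
]

categorized, needs_review = categorize(backlog, rules)
```

In this sketch, the hosting charge is categorized as software, and the transaction with no matching rule is set aside for review instead of being guessed.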

To get started, try asking:

- "Catch me up on my books for November."

- "Can I cover payroll this month?"

- "Which customers owe me money?"

## Review and approve changes

You control when Claude asks for approval before making changes in QuickBooks. You can set this for each tool in your connector settings. Changes are logged.

**Important:** Claude can make changes without asking you each time if you select "Always allow" or "Allow for all scheduled runs," or if you use Auto or Skip mode. If you approve a rule that adds transactions automatically, future matches are added without asking you. "Always allow" is also offered for actions that send or delete items. On Team and Enterprise plans, Owners and Primary Owners can limit this option.

To review and approve a change:

1. Ask Claude to make a change, such as categorizing last month's transactions.

2. Review the change Claude proposes.

3. Select "Allow once," "Always allow," or "Decline." In Cowork, select "Allow for this task," "Allow for all tasks," or "Deny."

**Note:** Claude can make mistakes. Check each change before you approve it, and talk to a qualified accountant about financial or tax decisions.
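
The cases where Claude can act without asking can be summarized as a simple check. This is a minimal sketch of only the cases named in the "Important" note, plus the exception for a connector tool set to "Always ask," not Claude's actual approval logic. The function and parameter names are hypothetical, and the sketch doesn't model Cowork's options or limits set by an Owner.

```python
# Choices and modes named in the "Important" note.
STANDING_CHOICES = {"Always allow", "Allow for all scheduled runs"}
NO_PROMPT_MODES = {"Auto", "Skip"}


def can_act_without_asking(
    choice=None, mode=None, matches_auto_add_rule=False, tool_always_ask=False
):
    """Hypothetical helper: True if any one of the listed cases applies."""
    return (
        choice in STANDING_CHOICES
        # Claude is built to ask before using an "Always ask" tool, even in Skip.
        or (mode in NO_PROMPT_MODES and not tool_always_ask)
        # A transaction matching an approved rule that adds it automatically.
        or matches_auto_add_rule
    )


print(can_act_without_asking(choice="Allow once"))               # False
print(can_act_without_asking(choice="Allow once", mode="Auto"))  # True
```

In this sketch, any one condition is enough for Claude to act without asking each time, except that Claude is built to ask before each use of a connector tool set to "Always ask," even in Skip, so check your tool settings, your mode, and your approved rules together.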

## Manage your data and disconnect

You choose what to share with Claude, and you can disconnect at any time.

To disconnect QuickBooks:

1. Navigate to **[Plugins](https://claude.ai/plugins)**.

2. Find "Intuit QuickBooks."

3. Click the "..." button.

4. Click "Disconnect."

For details on how Intuit handles your data, see **[Intuit's privacy statement](https://www.intuit.com/privacy/statement/)**.

## Connect Intuit Accountant Suite

Accountants can use the QuickBooks plugin for routine client work, such as categorizing transactions and reconciling statements. A separate plugin for Intuit Accountant Suite is available in beta in the United States. To add it, search for "Intuit Accountant Suite" in **[Plugins](https://claude.ai/plugins)**.

## Troubleshooting

### You can't find the plugin

Check that you're in the United States. If you're on a Team or Enterprise plan, an Owner or Primary Owner needs to add the plugin and connector first.

### You can't sign in or connect

Check that you're signing in with the Intuit account that has access to your QuickBooks company. Then disconnect QuickBooks in Claude and connect it again.

### Claude keeps asking you to reconnect

Disconnect QuickBooks, wait a moment, then reconnect once.

### Your numbers look wrong

Compare the numbers Claude shows you with what you see in QuickBooks. If the data is wrong there too, contact Intuit.

## Get help

- **Contact Intuit** about your Intuit sign-in, QuickBooks subscription, or data in QuickBooks. Visit **[QuickBooks support](https://quickbooks.intuit.com/learn-support/en-us)**.

- **Contact us** about your Claude account, your Claude plan, or installing the plugin. Learn more about **[how to get support](https://support.claude.com/en/articles/9015913)**.