Find your way around Organization settings

This article explains how to find your way around the new menu in Organization settings. The new menu doesn't change your settings, permissions, or saved links.

Organization settings is getting a new menu on Team and Enterprise plans. You have the new menu if the search box is at the top of the page rather than in the menu.

Sections

The menu groups pages into sections: Organization, Spend, People, Products, and Library (named Plugins or Libraries in some organizations). Select a section's name to show its pages. You see only the pages you could see before.

  • Spend contains Billing and Usage. If your organization has a History page, it's also in Spend and is now named Billing history.

  • Organization contains Organization and access, Data and privacy, Capabilities, API, Git providers, and other pages that apply to your whole organization.

  • If your organization has Home, Home appears above the sections.

At the top of the page

  • To find a setting by name, use Search. On most pages, Cmd+K (Ctrl+K on Windows) opens it.

  • To see notifications and requests, select the bell. If your organization has Home, notifications and requests appear there instead.

  • To invite members, select the plus button.

Leave Organization settings

  • To return to Claude, select "Back to app" at the bottom of the menu, if you see it.

  • To change your own settings, open your profile menu and select "Settings."