Use two-step verification by text message

Two-step verification helps protect your Claude account if someone else gets access to your email. After you sign in with your email, Google, or Apple, we text a six-digit code to your phone, and you enter it to confirm it's you. This article explains how to turn two-step verification on or off, change your number, and get help with codes.

Two-step verification by text message is available on Free, Pro, Max, Ultra, and Team plans. It isn't available to users in an organization on the Enterprise plan or in an organization that requires single sign-on (SSO).
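
If it helps to see the availability rule as logic, here is a minimal sketch. The plan names come from this article, but the function and parameter names are hypothetical and aren't part of any Claude API.

```python
# Plan names are taken from this article.
SUPPORTED_PLANS = {"Free", "Pro", "Max", "Ultra", "Team"}


# Hypothetical helper and parameters, for illustration only.
def can_use_text_verification(
    plan: str, in_enterprise_org: bool, org_requires_sso: bool
) -> bool:
    """Return True if text message codes should be available."""
    # Either organization restriction rules the feature out, whatever the plan.
    if in_enterprise_org or org_requires_sso:
        return False
    return plan in SUPPORTED_PLANS


print(can_use_text_verification("Pro", False, False))  # True
print(can_use_text_verification("Team", False, True))  # False
```

The organization checks come first because a supported plan isn't enough on its own: a Team plan user whose organization requires SSO still can't use text message codes.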

Two-step verification is separate from the phone verification you complete when you create an account. To learn more about phone verification, see "Verify your phone number."

Turn on two-step verification

You'll need a mobile number that can receive text messages and is from a supported location. You can't use a landline or a number created with a calling app.

Important: Choose a number you expect to keep. If you can't receive texts at it, you won't be able to sign in, and our Support team can't turn off two-step verification for you.

You can turn on two-step verification only in a web browser.

  1. Go to claude.ai in a web browser and sign in.

  2. Click your profile icon in the bottom-left corner, then navigate to Settings > Account.

  3. In the Two-step verification section, click "Set up" beside Text message codes.

  4. Enter your phone number and click "Text me a code."

  5. Enter the six-digit code we texted you and click "Confirm."

You'll see a message that starts with "Two-step verification is on."

If no code arrives, check the number shown above the code box. To correct it, click "Use a different number" and enter it again.
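
The setup steps above can be sketched as a small state machine in which a number is saved only after you confirm the code sent to it. This is a simplified model, not how Claude implements the feature. The class, its methods, the `send_text` callback, the way the code is generated, and the sample phone number are all assumptions for illustration.

```python
import secrets
from typing import Callable, Optional


# Hypothetical model of the setup flow; all names are illustrative.
class TwoStepSetup:
    def __init__(self, send_text: Callable[[str, str], None]) -> None:
        self._send_text = send_text  # assumed callback: (number, code)
        self._pending_number: Optional[str] = None
        self._pending_code: Optional[str] = None
        self.confirmed_number: Optional[str] = None

    def text_me_a_code(self, number: str) -> None:
        # Assumption: a random six-digit code, zero-padded (for example "004217").
        code = f"{secrets.randbelow(1_000_000):06d}"
        # Calling this again with another number replaces the pending request.
        self._pending_number, self._pending_code = number, code
        self._send_text(number, code)

    def confirm(self, entered: str) -> bool:
        if self._pending_code is None:
            return False
        if not secrets.compare_digest(entered.encode(), self._pending_code.encode()):
            return False
        # The number is saved only after a matching code is entered.
        self.confirmed_number = self._pending_number
        self._pending_number = self._pending_code = None
        return True


inbox = []  # stands in for your phone's text messages
setup = TwoStepSetup(lambda number, code: inbox.append(code))
setup.text_me_a_code("555-0100")  # fictional number
print(setup.confirm(inbox[-1]))  # True
```

In this model a mistyped number is never saved, because the code goes to a phone you don't have and you can't confirm it.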

Sign in with two-step verification

  1. Sign in with your email, Google, or Apple as usual.

  2. On the "Confirm it's you" screen, enter the code we texted you.

  3. Click "Continue."

You'll enter a code each time you sign in with your email, Google, or Apple, including in Claude Desktop, Claude Mobile, and the Claude Console.

If you can't sign in to Claude Mobile or you see "Update the app to sign in to this account," update the app and try again. You'll need Claude for iOS version 1.261023 or later, or Claude for Android version 1.261030 or later.
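
To check whether an installed version meets the minimum, you could compare it part by part, as in this minimal sketch. The minimum versions come from this article. The helper names are hypothetical, and the sketch assumes version strings are whole numbers separated by dots.

```python
# Minimum versions are taken from this article.
MINIMUM_VERSIONS = {"ios": "1.261023", "android": "1.261030"}


# Hypothetical helpers. Assumption: versions are dot-separated integers.
def parse_version(version: str) -> tuple:
    return tuple(int(part) for part in version.split("."))


def meets_minimum(platform: str, installed: str) -> bool:
    # Tuples compare left to right, one numeric part at a time.
    return parse_version(installed) >= parse_version(MINIMUM_VERSIONS[platform])


print(meets_minimum("ios", "1.261023"))      # True
print(meets_minimum("android", "1.261023"))  # False
```

Comparing integer parts avoids a pitfall of plain text comparison, where "1.9" would sort after "1.261023" even though 9 is smaller than 261023.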

Troubleshoot sign-in codes

If your code doesn't arrive or doesn't work, try the following:

  • Check your phone: Make sure it can receive text messages. The sign-in screen shows the last two digits of the number we texted.

  • Request a new code: Click "Send a new code." If you don't see that option, click "Use a different email" or "Start again," then sign in again.

  • Follow any message under the code box: For example, if you see "That code didn't match. Check it and try again," re-enter the code.

If you no longer have that number or don't recognize the digits, see "If you can't receive texts at your number" below.
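
If you have more than one number, the two digits on the sign-in screen can tell you which phone to check. This minimal sketch shows that comparison. The function name and the sample numbers are hypothetical.

```python
# Hypothetical helper, for illustration only.
def numbers_matching_hint(numbers: list, last_two: str) -> list:
    """Return the numbers whose last two digits match the on-screen hint."""
    matches = []
    for number in numbers:
        # Drop spaces, dashes, and other formatting before comparing.
        digits = "".join(ch for ch in number if ch.isdigit())
        if digits[-2:] == last_two:
            matches.append(number)
    return matches


# Fictional numbers.
print(numbers_matching_hint(["555-0100", "555-0142"], "42"))  # ['555-0142']
```

An empty result means none of your numbers match the hint, which is the case where you don't recognize the digits.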

Change your phone number

Change your number while you can still receive texts at your current one.

  1. Go to claude.ai in a web browser, then navigate to Settings > Account.

  2. In the Two-step verification section, click "Change" beside Text message codes.

  3. Enter your new number and click "Text me a code."

  4. Enter the six-digit code we texted to your new number and click "Confirm."

From then on, we'll text codes to your new number.

Turn off two-step verification

  1. Go to claude.ai in a web browser, then navigate to Settings > Account.

  2. In the Two-step verification section, click "Turn off" beside Turn off two-step verification.

  3. In the dialog that appears, click "Turn off" to confirm.

You'll see "Two-step verification is off," and you'll stay signed in.

If you're asked to sign in again

You can set up, change, or turn off two-step verification only shortly after you sign in. If you see "For your security, sign in again to change this setting," log out, sign in again, and go straight back to Settings > Account.

Warning: If two-step verification is already on, you'll need a texted code to sign back in. Don't log out or click "Sign in again" if you can't receive texts at your number.
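
The guidance in this section can be sketched as a short decision, which shows when logging out is risky. The function, parameters, and return strings are hypothetical. This article doesn't say how long "shortly after you sign in" lasts, so the sketch treats it as a yes-or-no input.

```python
# Hypothetical helper; names and return values are illustrative.
def next_step(
    signed_in_recently: bool, two_step_on: bool, can_receive_texts: bool
) -> str:
    # Assumption: "recently" is a simple flag, since no time limit is stated.
    if signed_in_recently:
        return "change the setting"
    # Signing in again would need a code you can't receive.
    if two_step_on and not can_receive_texts:
        return "stay signed in"
    return "sign in again"


print(next_step(False, True, False))  # stay signed in
print(next_step(False, True, True))   # sign in again
```

This is also why it's best to change your number while your current one still works: reaching the setting may require a fresh sign-in, and that sign-in requires a texted code.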

If you can't receive texts at your number

You can't get past the "Confirm it's you" screen without a code. Our Support team can't turn off two-step verification for you or sign you in without one.

  • If you lost your phone or SIM card: If the number is still yours, your mobile carrier can usually move it to a new SIM card so you can receive codes again.

  • If you're still signed in somewhere: Don't log out. Any browser or app where you're already signed in should keep working for now.

If you didn't set up two-step verification

If two-step verification is on and you didn't set it up, or if you don't recognize the number, someone else may have access to your account. Report it to our Support team using the message icon at the bottom right of any Help Center page. Learn more about how to get support.

Support can't sign you in without a code in this case either.

Single sign-on (SSO) and Enterprise plans

You can't set up two-step verification by text message if your organization requires SSO for your email domain or if you're in an organization on the Enterprise plan. You'll see a message saying so when you click "Text me a code."

When you sign in through your organization's SSO, you won't be asked for a texted code.
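
As a minimal sketch, whether you're asked for a texted code depends on how you sign in. The sign-in methods come from this article, while the function name and method labels are hypothetical.

```python
# Sign-in methods that are followed by a texted code, per this article.
# The lowercase labels are hypothetical.
CODE_METHODS = {"email", "google", "apple"}


def needs_texted_code(method: str, two_step_on: bool) -> bool:
    # Organization SSO sign-ins skip the texted code.
    if method == "sso":
        return False
    return two_step_on and method in CODE_METHODS


print(needs_texted_code("google", True))  # True
print(needs_texted_code("sso", True))     # False
```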
