User profiles for platforms FAQ

This article answers common questions about user profiles for platforms that build products on Claude.

What are user profiles?

A user profile assigns an opaque identifier to one of your end customers. You send that ID with every request you make on that customer's behalf.

User profiles let Anthropic tell each end customer's traffic apart. That way, if there's misuse, a restriction or ban can apply to one user profile instead of your whole organization.

To get started, see the user profiles guide or run /claude-api user-profiles in the latest version of Claude Code.

Do we need to implement user profiles?

User profiles are designed for platforms that offer Claude in a product or service to people outside their company. They're required in some cases, including when Anthropic has told you to use them. If only your own company uses Claude, you don't need them.

Do user profiles apply to gateways and resellers?

Yes. Create a profile for each company that buys API access from you, and set its access_type to passthrough.
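
As a minimal sketch of the one-profile-per-company rule, the function below prepares one creation payload for each distinct buyer. Only access_type and its passthrough value come from this article. The function name and the sample IDs are hypothetical, so check the user profiles guide for the full request format.

```python
from typing import Iterable


def passthrough_payloads(company_refs: Iterable[str]) -> dict[str, dict[str, str]]:
    """Build one profile-creation payload per distinct company (hypothetical helper)."""
    # dict.fromkeys drops duplicate companies while keeping first-seen order.
    unique_refs = dict.fromkeys(company_refs)
    return {
        ref: {
            "access_type": "passthrough",  # setting for gateways and resellers
        }
        for ref in unique_refs
    }


if __name__ == "__main__":
    # Hypothetical internal IDs; "buyer-1" appears twice but gets one payload.
    for ref, payload in passthrough_payloads(["buyer-1", "buyer-2", "buyer-1"]).items():
        print(ref, payload)
```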

What information do we need to share about our customers?

You don't need to share identifying information about your end customers to create or use user profiles. Anthropic gives each profile an opaque ID that doesn't contain any customer details.

Don't include protected health information (PHI) in a user profile, because the user profiles API isn't a HIPAA-eligible service.

Do we create one user profile per company or per person?

Create one profile for each end customer. If your customer is a company, create one profile for the company. If your customer is a person, create one for that person. To tell people within a company apart, you can also send an opaque identifier in metadata.user_id.
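
The sketch below shows one way to combine the two identifiers: people at the same company share a profile ID but get different metadata.user_id values. Using HMAC-SHA256 to make the user ID opaque is an illustrative choice, not a requirement. The function names, the secret, and the sample IDs are hypothetical.

```python
import hashlib
import hmac
from typing import Optional


def opaque_user_id(secret: bytes, customer_id: str, person_id: str) -> str:
    """Derive a stable ID that doesn't reveal who the person is (hypothetical helper)."""
    message = f"{customer_id}:{person_id}".encode("utf-8")
    return hmac.new(secret, message, hashlib.sha256).hexdigest()


def request_identity(
    profile_ids: dict[str, str],
    customer_id: str,
    secret: bytes,
    person_id: Optional[str] = None,
) -> dict:
    """Collect the identifiers to attach to one request (hypothetical helper)."""
    # The profile ID goes in the anthropic-user-profile-id request header.
    identity: dict = {
        "headers": {"anthropic-user-profile-id": profile_ids[customer_id]}
    }
    if person_id is not None:
        # Only needed to tell apart people within the same company.
        identity["metadata"] = {
            "user_id": opaque_user_id(secret, customer_id, person_id)
        }
    return identity


if __name__ == "__main__":
    profiles = {"company-1": "example-profile-id"}  # hypothetical stored mapping
    key = b"load-this-from-a-secret-store"  # placeholder secret
    print(request_identity(profiles, "company-1", key, "person-a"))
    print(request_identity(profiles, "company-1", key, "person-b"))
```

A keyed hash gives the same person the same ID on every request. Unlike a plain hash, it can't be matched against a list of guessed emails or usernames without the secret.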

Should we create profiles for our own employees?

No. Profiles are for your end customers. Your own usage doesn't need a user profile.

Can we use our own customer IDs instead of profile IDs?

Not currently. Requests need the ID that Anthropic returns when you create the profile. Store that ID and send it with each request. You can add your own customer ID to the profile as a reference.
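
In practice, this usually means keeping a table that maps your customer IDs to the returned profile IDs. Here is a minimal sketch, assuming SQLite for storage. The table layout and function names are hypothetical, and create_profile stands in for whatever call you use to create a profile and read back its ID.

```python
import sqlite3
import uuid
from typing import Callable


def init_store(conn: sqlite3.Connection) -> None:
    """Create the mapping table (hypothetical schema)."""
    with conn:
        conn.execute(
            "CREATE TABLE IF NOT EXISTS profiles ("
            "customer_id TEXT PRIMARY KEY, profile_id TEXT NOT NULL)"
        )


def get_or_create_profile_id(
    conn: sqlite3.Connection,
    customer_id: str,
    create_profile: Callable[[str], str],  # ASSUMPTION: wraps the real API call
) -> str:
    """Return the stored profile ID, creating the profile on first use."""
    row = conn.execute(
        "SELECT profile_id FROM profiles WHERE customer_id = ?", (customer_id,)
    ).fetchone()
    if row is not None:
        return row[0]

    profile_id = create_profile(customer_id)
    with conn:  # commits the insert, or rolls it back on error
        conn.execute(
            "INSERT INTO profiles (customer_id, profile_id) VALUES (?, ?)",
            (customer_id, profile_id),
        )
    return profile_id


if __name__ == "__main__":
    db = sqlite3.connect(":memory:")
    init_store(db)

    def fake_create(customer_id: str) -> str:
        return uuid.uuid4().hex  # stub; the real ID format may differ

    print(get_or_create_profile_id(db, "customer-1", fake_create))
```

If several workers can handle the same new customer at once, add a lock around the lookup and creation so they don't create duplicate profiles.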

Are there limits on profile creation?

Your organization can hold any number of profiles. Creating profiles is rate limited, so contact your account team before you create profiles for a large number of existing customers.
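
Once you've agreed on a pace with your account team, a bulk creation job might space out its calls and retry with exponential backoff when it's rate limited. In this sketch, RateLimited, create_profile, and the interval and attempt defaults are all hypothetical placeholders, not published limits.

```python
import time
from typing import Callable, Iterable, Iterator


class RateLimited(Exception):
    """Hypothetical error your create_profile wrapper raises when throttled."""


def backfill_profiles(
    customer_ids: Iterable[str],
    create_profile: Callable[[str], str],  # ASSUMPTION: wraps the real API call
    interval: float = 0.5,  # ASSUMPTION: placeholder pace in seconds
    max_attempts: int = 5,  # ASSUMPTION: placeholder retry budget
    sleep: Callable[[float], None] = time.sleep,
) -> Iterator[tuple[str, str]]:
    """Yield (customer_id, profile_id) pairs, pausing between creations."""
    for customer_id in customer_ids:
        for attempt in range(1, max_attempts + 1):
            try:
                profile_id = create_profile(customer_id)
            except RateLimited:
                if attempt == max_attempts:
                    raise  # out of retries for this customer
                sleep(interval * 2**attempt)  # wait doubles after each failure
            else:
                yield customer_id, profile_id
                break
        sleep(interval)  # steady pause after each customer


if __name__ == "__main__":
    # Stub that always succeeds, with a short interval for the demo.
    for pair in backfill_profiles(["c1", "c2"], lambda c: f"stub-{c}", interval=0.01):
        print(pair)
```

Yielding each pair as it's created lets you save the ID right away, so a failure partway through doesn't lose the profiles you've already made.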

Do user profiles work on cloud platforms?

Yes. You can use them on AWS, Google Cloud, and Microsoft Foundry, but setup and support differ by platform and model. In some cases, you need to link your cloud account to your Claude organization. Before you create your first profile, see "Use user profiles on a cloud platform."
