Install and use Claude Duet for Mac

Claude Duet for Mac gives Claude Duet its own window with the same account, chats, and tasks as on your phone and the web. This article explains how to install, sign in to, and update the app, and what it can use on your Mac.

Claude Duet for Mac is available on Pro, Max, Ultra, and Team plans, and on Enterprise plans in the private beta.

What you need

  • A Mac with Apple silicon and macOS 26.5 or later

  • A supported plan. On Team and Enterprise plans, Claude Duet must be on for your organization.

  • A location in a country where Claude Duet is available. Learn more about getting started with Claude Duet.

On other Macs, use Claude Duet at claude.ai/duet.
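If you check many Macs by script, the chip and macOS requirements can be tested in a few lines. This is a minimal sketch that covers only those two requirements, not your plan or country. The function name is hypothetical, and it assumes Python runs natively, where Apple silicon reports itself as "arm64."

```python
import platform

MIN_MACOS = (26, 5)  # macOS 26.5 or later


def meets_mac_requirements(machine: str, macos_version: str) -> bool:
    """Hypothetical helper: True for Apple silicon on macOS 26.5 or later."""
    # Assumption: native Python, where Apple silicon reports "arm64".
    if machine != "arm64":
        return False
    try:
        numbers = [int(part) for part in macos_version.split(".")[:2]]
    except ValueError:
        return False  # Empty or unparsable version, such as on a non-Mac
    numbers += [0] * (2 - len(numbers))  # Treat "27" as 27.0
    return tuple(numbers) >= MIN_MACOS


if __name__ == "__main__":
    ok = meets_mac_requirements(platform.machine(), platform.mac_ver()[0])
    print("Use the Mac app" if ok else "Use claude.ai/duet")
```

Python running under Rosetta reports "x86_64" even on Apple silicon, so confirm an unexpected result in About This Mac.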

Install the app

To install Claude Duet for Mac:

  1. Open the file you downloaded.

  2. Drag Claude Duet to Applications.

  3. Open Claude Duet from Applications and sign in.

If the app asks you to move it to Applications, it's running from the downloaded file and can't update itself there. To move it:

  1. Click "Quit and show in Finder."

  2. Drag the app to Applications. If your Mac asks for an administrator's password, drag the app to your home folder instead.

  3. Open the app again.

Sign in

Sign in with Google, your email address, or your organization's single sign-on. macOS may ask to share your age range first. You must be 18 or older.

To sign in by email, click "Sign in" in the email we send. The page that opens shows a six-digit code. Type that code into Claude Duet.

If you have trouble signing in:

  • If Google blocks sign-in with your work account, sign in with your email instead.

  • Sign in with Apple isn't available in the Mac app. If you made your account with Apple, use the email address shown in your Claude account settings.

  • If your Mac uses Reduced Security on macOS 27 and you can't sign in, use claude.ai/duet.

  • If your organization requires a specific browser for single sign-on, sign-in may not finish in the app. Use claude.ai/duet for now.

You buy plans and usage credits on the web, not in the app. The app opens claude.ai for you.

Get updates

The app downloads updates automatically and usually installs them when you quit. To check now, choose Claude Duet > Check for Updates.

If your Mac account isn't an administrator and the app is in Applications:

  1. Click "Install Update" when asked.

  2. Enter an administrator's password.

  3. Click "Install and Relaunch" if asked.

If you see "Can't update on this Mac," follow the message in the alert. If your organization manages updates, ask your admin.

Choose what the app can use

macOS asks you before the app sends notifications or uses your microphone, camera, photos, location, calendars, or reminders. Change these permissions in System Settings > Privacy & Security and System Settings > Notifications.

To share a file, attach it, drop it in, or open it with the app.

To attach a picture of another app's window, click "+" and choose "Take Window Screenshot." The picture uploads when you pick the window, and Claude sees it when you send it.

"Show your status in the menu bar," in Settings > General, is off by default. To use it, first turn on "Show Claude Duet in the menu bar." When the status setting is on, a short status like "In a call" appears only in your menu bar. To determine your status, the app checks:

  • When you last typed, clicked, or scrolled

  • The app in front

  • Other apps' microphone use and calls

  • Screen mirroring, screen lock, sleep, the screen saver, and user switching

  • Connected displays, power, and time zone

Use calls, Calendar, Reminders, apps, and folders

Calls

Choose "Talk with Claude" or press Control-Command-T to start a voice call.

The call keeps listening for up to an hour while you use other apps, and it keeps listening after you minimize or close the window or hide the app. The call ends sooner if nobody speaks. Locking your Mac or putting it to sleep also ends the call.

Claude may act on requests it hears without waiting for you to click "Send." On Enterprise plans and in some organizations, requests Claude hears while you're in other apps wait until you click "Send."

Note: What's said on a call, including by people nearby, can be saved in the chat, so let anyone nearby know before you start.

Calendar and Reminders

Calendar and Reminders are available on Pro, Max, and Ultra plans in the United States. Claude can read, add, change, and delete events and reminders on your Mac after you allow it.

Choose whether Claude asks first in Settings > This Mac. Even with "Always" selected, Claude still asks before deleting, changing more than five items at once, changing an event with invitees, or changing a whole repeating series. It can also ask when the chat isn't on screen, such as when you send a message from your phone.
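The cases where Claude still asks can be read as four independent conditions, and any one of them triggers a prompt. This is a minimal sketch of those rules as described here, not the app's code. The class, field, and function names are hypothetical.

```python
from dataclasses import dataclass


@dataclass
class CalendarRequest:
    """Hypothetical description of one Calendar or Reminders request."""
    deletes: bool = False               # Deletes an event or reminder
    items_changed: int = 1              # Number of items changed at once
    event_has_invitees: bool = False    # Changes an event with invitees
    changes_whole_series: bool = False  # Changes a whole repeating series


def still_asks(request: CalendarRequest) -> bool:
    """Hypothetical helper: True if a prompt is expected even with "Always"."""
    return (
        request.deletes
        or request.items_changed > 5  # Exactly five items doesn't trigger it
        or request.event_has_invitees
        or request.changes_whole_series
    )


if __name__ == "__main__":
    print(still_asks(CalendarRequest(items_changed=6)))  # True
```

A result of False doesn't guarantee there's no prompt, because the sketch leaves out the case where the chat isn't on screen.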

Apps and folders

Claude can see, click, and type in apps you allow. You approve each app, not each step, and Claude can see your whole screen when it has full control. This feature, called computer use, is in beta and off by default. On Team and Enterprise plans, an Owner must turn on computer use for your organization first. To use it on your Mac, turn it on in Settings > This Mac, then allow Accessibility and Screen Recording in System Settings.

Claude takes screenshots as it works, even if your Mac is locked, and saves them with your conversation. It can do anything the apps you allow can do, including changing or deleting files anywhere on your computer. What Claude sees on screen can contain instructions meant to mislead it. This is called prompt injection. Claude can make mistakes, no safeguards are perfect, and some actions can't be undone.

Claude can also search and read files in folders you add in Settings > This Mac, even while your Mac is locked. It's designed to ask first unless "Always allow" is on. Adding a folder doesn't let Claude change the files in it. You can add your home folder, except its Library and hidden files. You can't add system or source code folders. Files Claude uses are processed on Anthropic's servers, and what it finds stays with your conversation even if you remove the folder. On Team and Enterprise plans, your organization's computer use setting covers folders too.

To use apps and folders from your phone, turn on "Use this Mac from your other devices" in Settings > This Mac and allow computer use there. You can use one Mac at a time. The Mac must be awake with Claude Duet open, and it must be unlocked for Claude to use apps. To keep your Mac available, confirm it's you on the Mac every 18 hours. On Team and Enterprise plans, your organization must also have Remote Control (a Claude Code setting that's off by default) and Computer access turned on.
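These conditions work as a checklist when your phone can't reach your Mac. This is a minimal sketch of that checklist, not the app's code. All names are hypothetical.

```python
from dataclasses import dataclass


@dataclass
class MacState:
    """Hypothetical snapshot of the Mac and its organization settings."""
    remote_use_on: bool         # "Use this Mac from your other devices"
    computer_use_allowed: bool
    awake: bool
    app_open: bool
    unlocked: bool
    confirmed: bool             # Confirm it's you on the Mac every 18 hours
    team_or_enterprise: bool = False
    org_remote_control: bool = False
    org_computer_access: bool = False


def blockers(mac: MacState, needs_apps: bool) -> list:
    """Hypothetical helper: list what to fix before using the Mac remotely."""
    checks = [
        (mac.remote_use_on, "turn on use from other devices"),
        (mac.computer_use_allowed, "allow computer use"),
        (mac.awake, "wake the Mac"),
        (mac.app_open, "open Claude Duet"),
        # Only apps need an unlocked Mac; folders work while it's locked.
        (mac.unlocked or not needs_apps, "unlock the Mac"),
        (mac.confirmed, "confirm it's you on the Mac"),
    ]
    if mac.team_or_enterprise:
        checks.append((mac.org_remote_control, "turn on Remote Control"))
        checks.append((mac.org_computer_access, "turn on Computer access"))
    return [fix for passed, fix in checks if not passed]


if __name__ == "__main__":
    locked = MacState(True, True, True, True, False, True)
    print(blockers(locked, needs_apps=True))   # ['unlock the Mac']
    print(blockers(locked, needs_apps=False))  # []
```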

The first time you use your Mac from your phone, Claude asks to limit the chat to your trusted devices. This can't be undone. Sign in again if prompted. To keep using that chat, verify each device every 18 hours with your face, fingerprint, or passkey, or by signing in again. Some features, such as routines, work differently in that chat.

What's not in the Mac app yet

You can't look up people in your Mac's contacts yet.

Remove the app

To remove Claude Duet from your Mac:

  1. Log out of each account.

  2. Quit the app.

  3. Move the app from Applications to the Trash.

Your chats stay in your Claude account.

Manage the app for your organization

The Mac app follows your organization's Claude Duet setting. The Mobile app restriction setting doesn't apply to it.

Apps and folders follow your organization's Computer use setting for Claude Desktop, which is off by default. An Owner or Primary Owner can turn it on in Organization settings > Capabilities > Claude Desktop > Computer use. If the setting is already on for Claude Desktop, it's on for Claude Duet too. Members with a custom role also need the Computer use permission. Each member still chooses whether to use computer use.

Your App access list also applies to Claude Duet, except when a member shares their screen on a call. Computer use and folders aren't available to organizations with the HIPAA-ready configuration, zero data retention (ZDR) for Claude Code, customer-managed encryption keys (CMEK), a custom data retention period, or FERPA or K-12 settings. If you limit Claude Desktop's folders in Organization settings, folders aren't available in Claude Duet. If your organization blocks unattended use, computer use and folders aren't available.
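The organization rules above combine into two answers: whether computer use is available and whether folders are available. This is a minimal sketch of how they appear to combine, not the product's logic. All names and labels are hypothetical, and it ignores the custom role permission, configuration profile limits, and each member's own choice.

```python
# Hypothetical labels for configurations that rule out both features.
BLOCKING_CONFIGS = {
    "hipaa_ready", "zdr_claude_code", "cmek",
    "custom_retention", "ferpa", "k12",
}


def availability(
    computer_use_on: bool,
    configs: frozenset = frozenset(),
    blocks_unattended_use: bool = False,
    limits_desktop_folders: bool = False,
) -> dict:
    """Hypothetical helper: which features a member could choose to use."""
    allowed = (
        computer_use_on
        and BLOCKING_CONFIGS.isdisjoint(configs)
        and not blocks_unattended_use
    )
    return {
        "computer_use": allowed,
        # Limiting Claude Desktop's folders removes folders only.
        "folders": allowed and not limits_desktop_folders,
    }


if __name__ == "__main__":
    print(availability(True, limits_desktop_folders=True))
```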

Claude Duet chats, including screenshots and text from files, aren't in the Compliance API yet. Don't rely on Cowork monitoring for a record of these chats. Turning off Cowork or auto mode for your organization doesn't affect Claude Duet. Using hooks to restrict computer use or folders isn't supported. Rules for other tools, such as Read, don't apply to either feature.

Computer use and folders follow the computer use, folder, and organization limits in Claude Desktop's configuration profile, but not its tool policies. To apply other settings, deploy a second profile for the preference domain com.anthropic.aibo.macOS, using the same key names as Claude Desktop's profile.

You can use the following keys:

  • forceLoginOrgUUID: Only users in the listed organizations can sign in.

  • disableMultiAccount: When true, allows one account at a time and removes the others from the Mac.

  • disableAutoUpdates: When true, turns automatic updates off. It also turns off Check for Updates, so deploy new versions yourself.

  • computerUseEnabled: When false, turns computer use off. It doesn't turn off folders.
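The keys above can be packaged as a configuration profile that enforces them. This is a minimal sketch using Apple's managed preferences payload (com.apple.ManagedClient.preferences) with forced values. The domain and key names come from this article. The function name, profile identifier, and display name are hypothetical placeholders.

```python
import plistlib
import uuid

DOMAIN = "com.anthropic.aibo.macOS"


def build_profile(settings: dict, identifier: str) -> bytes:
    """Hypothetical helper: return an XML profile that enforces settings."""
    payload = {
        "PayloadType": "com.apple.ManagedClient.preferences",
        "PayloadIdentifier": identifier + ".preferences",
        "PayloadUUID": str(uuid.uuid4()).upper(),
        "PayloadVersion": 1,
        # "Forced" marks these values as enforced for the domain.
        "PayloadContent": {
            DOMAIN: {"Forced": [{"mcx_preference_settings": settings}]}
        },
    }
    profile = {
        "PayloadType": "Configuration",
        "PayloadDisplayName": "Claude Duet settings",  # Placeholder name
        "PayloadIdentifier": identifier,
        "PayloadUUID": str(uuid.uuid4()).upper(),
        "PayloadVersion": 1,
        "PayloadScope": "System",
        "PayloadContent": [payload],
    }
    return plistlib.dumps(profile)


if __name__ == "__main__":
    example = {
        "disableMultiAccount": True,
        "disableAutoUpdates": True,
        "computerUseEnabled": False,
    }
    # "com.example.claude-duet" is a placeholder identifier.
    print(build_profile(example, "com.example.claude-duet").decode("utf-8"))
```

Save the output as a .mobileconfig file and test it on one Mac before you deploy it through your device management tool.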

To block all Claude accounts, do both of the following:

  • Set inferenceProvider or bootstrapUrl.

  • Set deploymentMode to 3p, or set disableDeploymentModeChooser to true.

bootstrapUrl doesn't count toward the block when bootstrapEnabled is false. Setting deploymentMode to 1p lifts the block.
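Because two either-or conditions and two exceptions interact, it can help to check a planned set of keys before you deploy it. This is a minimal sketch of the rule as written here, not the app's code. The function name and the example URL are hypothetical, and it assumes every value passed in is enforced by the profile.

```python
def blocks_claude_accounts(keys: dict) -> bool:
    """Hypothetical helper: True if enforced keys should block all accounts."""
    mode = keys.get("deploymentMode")
    if mode == "1p":
        return False  # 1p lifts the block regardless of the other keys

    # bootstrapUrl is ignored when bootstrapEnabled is explicitly false.
    bootstrap_counts = (
        "bootstrapUrl" in keys
        and keys.get("bootstrapEnabled") is not False
    )
    has_source = "inferenceProvider" in keys or bootstrap_counts
    has_mode = mode == "3p" or keys.get("disableDeploymentModeChooser") is True
    return has_source and has_mode


if __name__ == "__main__":
    planned = {
        "bootstrapUrl": "https://example.com/bootstrap",  # Placeholder URL
        "deploymentMode": "3p",
    }
    print(blocks_claude_accounts(planned))  # True
    print(blocks_claude_accounts({**planned, "bootstrapEnabled": False}))  # False
```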

Values take effect only when the profile enforces them. Sign-in limits apply the next time the app opens. Claude Duet doesn't read Claude Desktop's other keys, such as its proxy settings.
