Make your own home screen widgets with Claude for Android

You can ask Claude to make a widget in a chat, then add it to the home screen of your Android phone or tablet. This article explains how to make, change, and delete a widget, what it can access, and where its data is saved.

Widgets are in beta on the Pro, Max, and Ultra plans.

These widgets are separate from the Claude widget that starts a new chat. Learn more about using the Claude widget on Android.

Before you begin

  • You need the latest version of the Claude app on Android 12 or later, and Android System WebView 140 or later.

  • Claude makes the best widgets with the newest Opus or Sonnet model.

Make a widget

Ask Claude for a widget in a chat. For example, "Make me a home screen widget that tracks my water." You can also start from a template in Settings > Widgets in the Claude app.

You can't make a widget in an incognito chat.

Add a widget to your home screen

Add it from the chat

  1. On the widget's card in the chat, tap "Allow" if it asks.

  2. Pick a size.

  3. Tap "Add to home screen."

  4. Confirm when your home screen asks.

Add it from your home screen

  1. Touch and hold your home screen, then tap "Widgets."

  2. Find Claude, then add "Widget" in the size you want.

  3. Choose your widget from the list.

Widgets work in your default home app, and aren't made for the lock screen.

Change the size

Touch and hold the widget, then drag its edges. Widget text grows with your font size where it has room. If the text is too small, ask Claude for larger text, or make the widget larger.

Open the widget's page

To open the widget's page, tap any part of the widget that isn't a button, or tap the widget in Artifacts.

Change or fix a widget

To change or fix a widget, ask Claude in the chat where you made it, or use the "Tell Claude what to change" box on the widget's page. If a widget can't load or a new version can't be installed, you may see "Fix with Claude."

Changes to widgets usually install by themselves. If the widget shows "Update," the old version runs until you update it. You'll see the option to update your widget when:

  • It has a scheduled task

  • You asked for the change on another device, and the widget uses a connected app, uses Claude, or sends your text to a website

If a new version needs more access, you're asked to allow it before the widget updates.
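
The two conditions for seeing "Update" can be written as one rule. This is a minimal sketch of the rule as described here, not the app's own code. The function and parameter names are hypothetical, and it leaves out the extra prompt for more access.

```python
def shows_update(
    has_scheduled_task: bool,
    changed_on_other_device: bool,
    uses_connected_app: bool = False,
    uses_claude: bool = False,
    sends_text_to_site: bool = False,
) -> bool:
    """Hypothetical model: True if the widget waits for a manual update."""
    # First condition: a scheduled task is enough on its own.
    if has_scheduled_task:
        return True
    # Second condition: the change came from another device AND the
    # widget uses at least one outside service.
    uses_outside_service = uses_connected_app or uses_claude or sends_text_to_site
    return changed_on_other_device and uses_outside_service


# A water counter with no outside services, changed from a tablet.
print(shows_update(False, True))  # False
# The same change to a widget that uses Claude.
print(shows_update(False, True, uses_claude=True))  # True
```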

Sharing

You can't share a widget. Another person can ask Claude for their own.

What a widget can access

Allow access

A widget that uses a connected app (a connector), Claude, or an outside website waits until you tap "Allow" in the Claude app. After that, it can use them even while the app is closed. Each widget can use one connected app, but a scheduled task can combine content from more than one.

A widget that gets an app's content from a scheduled task doesn't ask you to allow access. A scheduled task can use most apps you've connected to Claude, including ones you connect later.

To stop new content from reaching the widget, delete the task. Deleting a widget removes the content it holds, but copies may remain in other places, such as the chat where you made the widget.

For some sites that ask to be credited, the widget's page names the source of the data. You're responsible for following the terms of the services your widget uses, including any limits on automated access.

  • Changes: A widget normally changes things in a connected app only after you tap it. For a deletion or a similar action, it usually shows "Tap again," and a second tap runs the action. In some cases, the Claude app shows the details and asks first, for example before it sends an email or a message, or when the widget also uses Claude.

  • Safety checks: Claude can check what a widget sends out, including between your taps. These checks count toward your usage limits.

  • Links: The app usually shows the address and asks before it opens a link. A link to a site you allowed can open right away.

  • Your home screen app: This app shows the widget, so it can read what the widget shows and press its buttons.
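
The "Tap again" behavior is a two-step confirmation. The sketch below shows one way such a button could work and isn't the app's own code. The class name and the "Done" label are hypothetical.

```python
from typing import Callable


class TapAgainButton:
    """Hypothetical button that runs its action only on a second tap."""

    def __init__(self, action: Callable[[], None]) -> None:
        self.action = action
        self.armed = False  # True once the first tap has happened

    def tap(self) -> str:
        if not self.armed:
            # First tap: change nothing, only ask for confirmation.
            self.armed = True
            return "Tap again"
        # Second tap: run the action, then require two taps next time.
        self.armed = False
        self.action()
        return "Done"  # placeholder label


deleted = []
button = TapAgainButton(lambda: deleted.append("note"))
print(button.tap(), deleted)  # Tap again []
print(button.tap(), deleted)  # Done ['note']
```

With this design, a single accidental tap can't delete anything.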

Take back access

To take back access to Claude or a connected app:

  1. Open the widget's page.

  2. Tap the menu at the top, then tap "Permissions."

  3. Turn off the switch.

The widget pauses until you tap "Allow" again. If it uses a connected app or a scheduled task's data, the Claude app asks you to confirm first, because taking back access deletes the widget's saved data.

You can also delete the widget, or disconnect its app in Settings. When you disconnect an app, a widget that uses it loses its saved data. So does a widget whose scheduled task was set up to read that app, but the task keeps running. Data that a task took from your other connected apps can stay until you delete the widget. To take back access to a website, delete the widget.

Type or share text

Some widgets take text, up to 500 characters at a time. You can type it in a sheet that the Claude app shows, or choose "Send to widget" in another app's share or text menu. What you type or share can go to Claude, a connected app, or a site you allowed, and the sheet says where. Be mindful of the content you enter, and avoid sharing sensitive information like passwords or verification codes.
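
Longer text has to be sent in pieces. This minimal sketch splits text at spaces into pieces that fit the limit. The function name is hypothetical.

```python
import textwrap

MAX_CHARS = 500  # limit per entry


def split_for_widget(text: str) -> list[str]:
    """Hypothetical helper: split text into pieces of at most MAX_CHARS."""
    # textwrap.wrap breaks at whitespace and turns newlines into spaces.
    # A single word longer than the limit is cut mid-word.
    return textwrap.wrap(text, width=MAX_CHARS, break_on_hyphens=False)


pieces = split_for_widget("word " * 300)
print(all(len(piece) <= MAX_CHARS for piece in pieces))  # True
```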

Apps and sites a widget can't use

A widget can't use:

  • Most apps for finance, health, or fitness. This kind of information can still reach a widget through a connector you add yourself, a website, an email, or text that you type or share.

  • Zapier, Square, and Amazon Selling Partner.

  • Claude Docs (Google Sheets works), Claude Data, and the connector that starts Claude Code sessions.

  • Sites that need a key.

  • Your location. Tell Claude the city instead.

A timer or reminder on a widget doesn't ring or send a notification.

How often a widget updates

A widget usually loads new data every 15 to 60 minutes, even while the screen is off. It loads less often when the phone isn't being used. With Battery Saver on, it updates only when you tap a button on it or open Claude.
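
To put that range in daily terms, here is a rough calculation. It assumes a steady interval for a full 24 hours with Battery Saver off, so real counts are likely lower when the phone sits unused. The function name is hypothetical.

```python
MINUTES_PER_DAY = 24 * 60


def loads_per_day(interval_minutes: int) -> int:
    """Hypothetical estimate of loads in a day at a fixed interval."""
    # Assumption: the interval stays the same all day.
    return MINUTES_PER_DAY // interval_minutes


print(loads_per_day(15))  # 96
print(loads_per_day(60))  # 24
```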

Open the Claude app while you're online at least once a week. Otherwise, the widget can stop getting new content from connected apps, Claude, or a scheduled task, and it shows "Update in Claude." The scheduled task itself keeps running until you delete it.

Usage and limits

Making or changing a widget counts toward your plan's usage limits. So does each answer a widget gets from Claude. Each widget can ask Claude 30 times a day on each device. After that, it says "Daily limit reached."
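
As a rough illustration of the daily limit, this sketch estimates how soon a widget would use all 30 requests if it asked Claude once per fixed interval. The function name is hypothetical.

```python
from typing import Optional

DAILY_LIMIT = 30  # requests per widget, per device, per day
MINUTES_PER_DAY = 24 * 60


def hours_until_limit(interval_minutes: float) -> Optional[float]:
    """Hypothetical estimate: hours until the limit is used up, or None."""
    # One request per interval.
    if MINUTES_PER_DAY / interval_minutes <= DAILY_LIMIT:
        return None  # stays within the limit all day
    return DAILY_LIMIT * interval_minutes / 60


print(hours_until_limit(15))  # 7.5
print(hours_until_limit(60))  # None
```

Asking once every 48 minutes or less often stays within the limit, since 1,440 minutes divided by 30 requests is 48.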

After you reach your plan's limit, new widgets, changes, answers, task runs, and safety checks draw on your usage credits if credits are turned on, even while the app is closed. If you turned on auto-reload, it can buy more credits. To stop this, open the widget's page in the Claude app and delete the widget, or turn off usage credits. Deleting the widget usually stops its scheduled task too. If it doesn't, delete the task under Scheduled. Learn more about managing usage credits.

Without credits, a widget that asks Claude says "Usage limit reached." The message can stay for 30 minutes or more after you add credits.

Widgets with a scheduled task

For content such as a morning digest, Claude sets up a scheduled task in the chat, and each run counts toward your usage limits. Claude is told not to send email or messages from a widget's task. It can save a Gmail draft, or show the text on the widget.

The task keeps running if you remove the widget from the home screen, sign out, or uninstall the app. To stop it, delete the task under Scheduled. Deleting the widget in the app usually deletes the task too. Learn more about scheduled tasks.

Your widget's data

Counts, lists, and other things you enter are saved on the device where you entered them. They don't sync to another device, and they aren't in your backups. A widget can send them to a site you allowed, a connected app, or Claude.

You lose them when you:

  • Sign out of Claude, or your session ends (for example, it expires or you use "Log out of all devices")

  • Uninstall Claude, or clear its storage

  • Move to a new phone

  • Switch to another account or organization, if the widget uses a connected app or a scheduled task

  • Delete the widget or its artifact

  • Disconnect or turn off an app the widget uses

  • Take back the widget's access under Permissions, if it uses a connected app or a scheduled task's data

  • Ask Claude to change which services or actions the widget uses
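
Most of these events always clear what you entered, and two depend on what the widget uses. A minimal sketch of that split follows. The event names and the function are hypothetical.

```python
# Hypothetical event names for the cases in the list.
ALWAYS_CLEARS = {
    "sign_out", "session_ended", "uninstall", "clear_storage",
    "new_phone", "delete_widget", "delete_artifact",
    "disconnect_used_app", "change_services",
}


def loses_data(
    event: str,
    uses_app: bool = False,
    uses_task: bool = False,
    uses_task_data: bool = False,
) -> bool:
    """Hypothetical model: True if the event clears what you entered."""
    if event in ALWAYS_CLEARS:
        return True
    # These events matter only for widgets tied to an app or a task.
    if event == "switch_account":
        return uses_app or uses_task
    if event == "revoke_permission":
        return uses_app or uses_task_data
    return False


print(loses_data("switch_account"))  # False
print(loses_data("switch_account", uses_app=True))  # True
```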

If you get signed out and sign back in to the same account within 30 days, your widgets usually come back by themselves, without what you entered. Otherwise, open each widget in Artifacts, tap "Allow" if it asks, and choose it again on your home screen.

Sensitive information

Claude is told not to show passwords or bank, card, or government ID numbers in a widget. Text from a connected app can still include them.

If a widget shows a notice

  • "Couldn't update": Tap it. If it stays, open the widget's page and tap "Fix with Claude" or "Ask Claude" if one shows.

  • "Couldn't load widget": Tap it, or ask Claude to fix it.

  • "Update the Claude app" or "Update Android System WebView": Update it in Google Play.

  • "This widget isn't available for this account": Your plan doesn't include widgets. If the widget has a scheduled task, delete the task under Scheduled.

Report a widget

Open the widget's page, tap the menu at the top, then tap "Report content."

Remove or delete a widget

To remove a widget, drag it to "Remove" on your home screen. This doesn't delete the widget or stop its scheduled task.

To delete a widget, open its page, tap the menu at the top, then tap "Delete widget." This also deletes its artifact and its copies on your other devices. It usually deletes its scheduled task too, along with the task's past runs and their chats. You can't undo this. If you delete the artifact somewhere else, delete its task under Scheduled too.

Requests the widget already sent to Claude, including safety checks, are kept according to our data retention practices, even after you delete the widget. Learn more in "How long do you store my data?"
