Make your own Home Screen widgets with Claude for iOS

You can ask Claude to make a widget in a chat, then add it to the Home Screen on your iPhone or iPad. This article explains how to make, change, and delete a widget, what it can access, and where its data is saved.

Widgets are in beta on the Pro, Max, and Ultra plans.

These widgets are separate from the Claude widget that starts a new chat, dictation, or a photo. Learn more about using the Claude widget on iOS.

Before you begin

  • You need the latest version of the Claude app on an iPhone or iPad with iOS 26.4 or iPadOS 26.4 or later. On older versions, Widgets isn't in the Add Widget list.

  • The extra large size needs an iPhone with iOS 27.

  • Claude makes the best widgets with the newest Opus or Sonnet model.
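The version requirement above can be written as a quick check. This is a minimal sketch, not code from the Claude app. The function names are hypothetical, and it doesn't check whether the Claude app itself is up to date.

```python
def parse_version(text: str) -> tuple[int, ...]:
    """Turn a version such as "26.4" into (26, 4)."""
    return tuple(int(part) for part in text.split("."))


# Hypothetical helper: iOS 26.4 or iPadOS 26.4 or later lists Widgets.
def supports_widgets(os_version: str) -> bool:
    return parse_version(os_version) >= (26, 4)


print(supports_widgets("26.3"))              # False
print(supports_widgets("26.4"))              # True
```

Comparing each part as a number, rather than as text, keeps a version such as 26.10 sorted after 26.4.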

Make a widget

Ask Claude for a widget in a chat. For example, "Make me a water tracker widget." You can also start from a template in Settings > Widgets in the Claude app.

You can't make a widget in an incognito chat.

Add a widget to your Home Screen

On iPhone or iPad:

  1. Open the Claude app once so your device gets the widget.

  2. Touch and hold the Home Screen, then tap "Edit."

  3. Tap "Add Widget."

  4. Choose Claude, then swipe to Widgets in the size you want.

  5. Tap "Add Widget." A sheet opens.

  6. Tap "Choose," then tap your widget.

  7. Tap outside the sheet to close it.

A small widget can also appear in StandBy, in CarPlay, and on an iPad Lock Screen.

Show another widget

Touch and hold the widget, tap "Edit Widget," and choose another.

Change the size

Touch and hold the widget, then tap a size.

If your device's text size is above the default, widget text gets larger where it has room. At accessibility text sizes, a large widget shows less content in larger text.

If you can't find or use Widgets

  • Claude isn't in the Add Widget list: iOS hides the widgets of apps that require Face ID or Touch ID. Touch and hold the Claude icon, then tap "Don't Require Face ID" (or the Touch ID equivalent).

  • Claude is in the Add Widget list, but Widgets isn't: Update to iOS 26.4 or iPadOS 26.4 or later, and update the Claude app.

  • You see "This widget isn't available for this account": Your plan doesn't include widgets.

Change or fix a widget

To change or fix a widget, ask Claude in the chat where you made it. For example, "Set the goal to 10." You can also open the widget in Artifacts and type the change in the box at the bottom, which starts a new chat. If the widget fails to load, you may see "Fix with Claude." If colors are hard to tell apart, ask Claude to add words or symbols.

A new version usually installs by itself. If it needs more access, or changes a widget that gets its content from a scheduled task or a chat, the widget shows "Update." Tap it, then tap "Allow" or "Update" in the Claude app.
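A rough sketch of when a new version waits for you. The function and the source labels ("scheduled_task", "chat", "device") are hypothetical.

```python
# Hypothetical labels for where a widget gets its content.
RELAYED_SOURCES = {"scheduled_task", "chat"}


def shows_update_prompt(needs_more_access: bool, content_source: str) -> bool:
    """Return True in the two cases above where the widget shows "Update.\""""
    return needs_more_access or content_source in RELAYED_SOURCES


print(shows_update_prompt(False, "device"))          # False
print(shows_update_prompt(True, "device"))           # True
print(shows_update_prompt(False, "scheduled_task"))  # True
```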

Sharing

You can't share a widget, in the app or on the web. If you copy its link, the link opens only for you. Another person can ask Claude for their own widget.

What a widget can access

Allow access

A widget that uses a connected app (a connector), your location, Claude, or an outside website waits until you tap "Allow" in the Claude app. After that, it can use them even while the app is closed. Each widget can use one connected app, and a scheduled task can combine content from more. You're responsible for following the terms of the services your widget uses, including any limits on automated access.

A widget that gets an app's content from a scheduled task or a chat doesn't ask you to tap "Allow." A scheduled task can use most apps you've connected to Claude, including ones you connect later.

To stop new content from a scheduled task, delete the task. Deleting a widget removes the content it holds, but copies may remain in other places, such as the chat where you made the widget.

If the sheet where you tap "Allow" says "Can read and make changes," tapping a button in the widget can change things in the connected app, such as archiving an email. For some sites that ask to be credited, the widget's page names the source of the data.

Claude can check a widget's actions for safety. These checks count toward your usage limits.
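The rules for when a widget waits for "Allow" can be summed up in a short sketch. The function, the labels, and the app name "mail" are hypothetical and only model the behavior described in this section.

```python
# Hypothetical labels for access a widget uses directly, besides a connected app.
DIRECT_ACCESS = {"location", "claude", "website"}


def waits_for_allow(connected_apps: list[str], other_sources: set[str]) -> bool:
    """Return True if the widget would wait until you tap "Allow"."""
    if len(connected_apps) > 1:
        # Each widget can use one connected app.
        raise ValueError("A widget can use only one connected app")
    # Content relayed by "scheduled_task" or "chat" is not in DIRECT_ACCESS,
    # so on its own it doesn't trigger the prompt.
    return bool(connected_apps) or bool(other_sources & DIRECT_ACCESS)


print(waits_for_allow(["mail"], set()))           # True
print(waits_for_allow([], {"location"}))          # True
print(waits_for_allow([], {"scheduled_task"}))    # False
```

The last case is the one to watch: a widget can show an app's content without asking when a scheduled task fetches it.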

Take back access

  • For a connected app or Claude: Open the widget in Artifacts, tap "···," then "Permissions," and turn off the switch. For a connected app, tap "Pause widget and delete data." On the web, open the menu on the widget's title, then "Details," then "Permissions." The widget stops at once on the device you're using. On other devices, it stops the next time it tries to use the app or Claude, or when you open the Claude app. It then says "Update in Claude." If you take back access to a connected app, the widget also loses its saved data.

  • For websites or your location: Delete the widget. Turning off location for Claude in your iOS Settings stops new location readings.

If you disconnect an app

If you disconnect an app or turn off its connector, a widget that uses the app or connector loses its saved data. A widget that gets the app's content from a scheduled task loses its data if Claude also listed that app in the widget. The task keeps running, and its last content comes back when you connect again and open the Claude app.

Apps and sites a widget can't use

A widget can't use:

  • Claude Docs, including documents and sheets (Google Sheets works)

  • Claude Data

  • Most apps for finance, health, or fitness, such as QuickBooks, TurboTax, Credit Karma, Stripe, and Strava. This kind of information can still reach a widget through a connector you add yourself, a website, or an email.

  • Zapier, Square, and Amazon Selling Partner

  • Connectors that start Claude Code sessions

A widget that needs one of these apps says so, for example, "Can't use Stripe."

Some widgets can't use sites that need a key.

If the card says it "Can't reach" a connector you added yourself, give it a short, plain name and try again.

Use your location

Add the widget like any other, then tap "Allow." iOS asks for location access once for Claude widgets. The request may appear on a widget that doesn't use your location. If the Claude app has no location access yet, iOS asks for that too.

If the widget shows "Tap to use location," "Turn on location," or "Allow location for widgets," tap it. A widget that uses your location can send it to Claude and to the sites you allowed, even while the app is closed. By default, the location is rounded to about one kilometer.

To give a widget your exact location, turn on Exact location on its page. To update a widget as you move, turn on Update when you move. iOS then asks to always allow location. This setting applies to all your location widgets and lets them access your location in the background. You can change this permission at any time in iOS Settings.

How often a widget updates

iOS decides when a widget loads new data. For a widget you look at often, expect new data every 15 to 60 minutes. Updates can take longer at certain times of day, such as at night.

Open the Claude app at least once a week if the widget uses a connected app, Claude, or your location, or gets its content from a scheduled task or a chat. After about seven days without the app, the widget can stop getting new content and say "Update in Claude." It stops reading your location after seven days. A scheduled task keeps running until you delete it.
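The seven-day rule can be sketched as a date check. The function, labels, and dates are hypothetical, and it assumes a cutoff of exactly seven days, while the real one is only "about" seven.

```python
from datetime import date, timedelta

# Assumption: a hard seven-day cutoff stands in for "about seven days".
STALE_AFTER = timedelta(days=7)

# Hypothetical labels for sources that need you to open the Claude app.
NEEDS_APP = {"connected_app", "claude", "location", "scheduled_task", "chat"}


def may_stop_updating(sources: set[str], last_opened: date, today: date) -> bool:
    """Return True if the widget could stop and say "Update in Claude"."""
    return bool(sources & NEEDS_APP) and today - last_opened >= STALE_AFTER


opened = date(2030, 1, 1)
print(may_stop_updating({"location"}, opened, date(2030, 1, 5)))  # False
print(may_stop_updating({"location"}, opened, date(2030, 1, 9)))  # True
print(may_stop_updating(set(), opened, date(2030, 1, 9)))         # False
```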

Usage and limits

Making or changing a widget counts toward your plan's usage limits. So does each answer a widget gets from Claude. Each widget can ask Claude 30 times a day on each device. After that, it can say "Daily limit reached."
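A minimal sketch of a limit that is counted per widget, per device, per day. The class, widget name, and device names are hypothetical.

```python
from collections import Counter

DAILY_LIMIT = 30  # Asks per widget, per device, per day.


# Hypothetical counter for one day's asks.
class AskCounter:
    def __init__(self) -> None:
        self._counts: Counter = Counter()

    def try_ask(self, widget: str, device: str) -> bool:
        """Record one ask, or return False once the limit is reached."""
        key = (widget, device)
        if self._counts[key] >= DAILY_LIMIT:
            return False
        self._counts[key] += 1
        return True


counter = AskCounter()
results = [counter.try_ask("digest", "iphone") for _ in range(31)]
print(sum(results))                       # 30
print(counter.try_ask("digest", "ipad"))  # True, each device has its own count
```

If a widget asked Claude on every update (an assumption, since not every widget does), updates every 15 minutes would use all 30 asks in about 7.5 hours. Hourly updates would use at most 24 a day and stay under the limit.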

Past your plan's limit, new widgets, changes, answers, and safety checks use your usage credits if they're on, even while the app is closed. If auto-reload is on, this usage can trigger a purchase of more credits. To stop this, delete the widget and check Scheduled for its task, or turn off usage credits in Settings > Usage. Without credits, a widget that asks Claude says "Usage limit reached." Learn more about managing usage credits.
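One way to picture what covers a widget's request, as a sketch. The function, parameters, and return labels are hypothetical. It leaves out auto-reload, which makes a purchase when your balance falls below a threshold you set.

```python
# Hypothetical helper: what covers one request from a widget.
def what_covers_request(within_plan_limit: bool, credits_on: bool,
                        has_credits: bool) -> str:
    if within_plan_limit:
        return "plan"
    if not credits_on:
        # With usage credits off, nothing is spent or bought.
        return "Usage limit reached"
    if has_credits:
        return "usage credits"
    return "Usage limit reached"


print(what_covers_request(False, True, True))    # usage credits
print(what_covers_request(False, False, True))   # Usage limit reached
```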

Widgets with a scheduled task

For content such as a morning digest, Claude sets up a scheduled task. Each run counts toward your usage limits, and past them it uses usage credits if you have them on.

The task keeps running if you remove the widget from the Home Screen, sign out, or delete the app. To stop it, ask Claude, delete the task under Scheduled, or delete the widget. Deleting the widget doesn't stop a task in a project or a task you made yourself. Learn more about scheduled tasks.
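The rules for what stops a task can be sketched like this. The function and action labels are hypothetical.

```python
# Hypothetical labels for actions that always stop the task.
ALWAYS_STOPS = {"ask_claude_to_stop", "delete_under_scheduled"}

# Hypothetical labels for actions that leave the task running.
KEEPS_RUNNING = {"remove_from_home_screen", "sign_out", "delete_app"}


def task_stops(action: str, in_project: bool = False, made_by_you: bool = False) -> bool:
    """Return True if this action would stop the widget's scheduled task."""
    if action in ALWAYS_STOPS:
        return True
    if action == "delete_widget":
        # Deleting the widget skips tasks in a project and tasks you made yourself.
        return not (in_project or made_by_you)
    # Removing the widget from the Home Screen, signing out, or deleting the app
    # leaves the task running.
    if action in KEEPS_RUNNING:
        return False
    raise ValueError(f"Action not covered by this sketch: {action}")


print(task_stops("remove_from_home_screen"))         # False
print(task_stops("delete_widget"))                   # True
print(task_stops("delete_widget", in_project=True))  # False
```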

Report a widget

Open the widget in Artifacts, or tap it on the Home Screen outside its buttons. Then tap "···" and "Report content."

If you change to a plan without widgets

The next time you open the Claude app, the widget says "This widget isn't available for this account." If your new plan doesn't include scheduled tasks, the widget's task is saved but won't run. If it does include them, delete the task under Scheduled to stop it.

Your widget's data

Counts, streaks, lists, and other things you enter are saved on the device where you entered them. They don't sync to another device, and they aren't in your device's backups. A widget can send them to a site you allowed, a connected app, or Claude.

You lose them when you:

  • Sign out of Claude or lose your session (for example, it expires or you use Log out of all devices)

  • Switch to another account or organization, if the widget uses a connected app or your location, or gets its content from a scheduled task or a chat (other widgets keep them until you switch back)

  • Delete the Claude app

  • Move to a new device

  • Delete the widget or its artifact

  • Disconnect or turn off an app the widget uses

  • Disconnect or turn off an app the widget's scheduled task uses, if Claude listed that app in the widget

  • Take back the widget's access to an app

  • Ask Claude for a change that adds a site or more access, or that removes a connected app, your location, Claude, or content from a scheduled task or a chat

After you sign in again, reinstall the app, or move to a new device, your widgets come back when you open the Claude app. What you entered is gone. You may need to add the widgets to the Home Screen and tap "Allow" again.
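Most events in the list above always clear what you entered, and two depend on how the widget is set up. This sketch separates them. The function, event labels, and source labels are hypothetical.

```python
# Hypothetical labels for events that always clear what you entered.
ALWAYS_CLEARS = {
    "sign_out", "session_ends", "delete_app", "new_device",
    "delete_widget", "delete_artifact", "disconnect_widget_app",
    "take_back_app_access", "change_adds_access", "change_removes_source",
}

# Sources that make an account or organization switch clear the data.
CLEARS_ON_SWITCH = {"connected_app", "location", "scheduled_task", "chat"}


def loses_data(event: str, sources: set[str], task_app_listed: bool = False) -> bool:
    """Return True if this event would clear counts, streaks, and lists."""
    if event in ALWAYS_CLEARS:
        return True
    if event == "switch_account":
        return bool(sources & CLEARS_ON_SWITCH)
    if event == "disconnect_task_app":
        # Only if Claude listed that app in the widget.
        return task_app_listed
    raise ValueError(f"Event not covered by this sketch: {event}")


print(loses_data("switch_account", set()))                    # False
print(loses_data("switch_account", {"location"}))             # True
print(loses_data("disconnect_task_app", {"scheduled_task"}))  # False
```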

Hide private values on a locked device

Claude tries to mark values such as money, health, and messages as private, but it can miss some. iOS hides marked values only if you turn off Lock Screen Widgets in Settings > Face ID & Passcode.

Claude is told not to show passwords or bank, card, or government ID numbers in a widget. Text from a connected app can still show one.

Remove or delete a widget

To remove a widget from your Home Screen, touch and hold it, tap "Remove Widget," then tap "Remove." This doesn't delete the widget or stop its scheduled task.

To delete a widget:

  1. Open the widget in Artifacts.

  2. Tap the three-dot menu "···."

  3. Tap "Delete."

If the alert names a scheduled task, that task and its past runs are deleted with the widget. Chats from those runs can be deleted too.

Requests that the widget already sent to Claude, including safety checks, are kept according to our data retention practices, even after you delete it. Learn more in How long do you store my data?
