Make your own Home Screen widgets with Claude for iOS

You can ask Claude to make a widget in a chat, then add it to the Home Screen on your iPhone or iPad. This article explains how to make, change, and delete a widget, what it can access, and where its data is saved.

Widgets are in beta on the Pro, Max, and Ultra plans.

These widgets are separate from the Claude widget that starts a new chat, dictation, or a photo. Learn more about using the Claude widget on iOS.

Before you begin

  • You need the latest version of the Claude app on an iPhone with iOS 26.4 or later, or an iPad with iPadOS 26.4 or later. On older versions, the Widgets option isn't in the Add Widget list.

  • The extra large size needs an iPad, or an iPhone with iOS 27. If an older widget doesn't offer it, ask Claude to add the iPad size.

  • Claude makes the best widgets with the newest Opus or Sonnet model.
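
The version requirements above can be sketched as a small check. This is only an illustration, not code from the Claude app: the function name is hypothetical.

```python
def widget_support(device, os_version):
    """Return (widgets available, extra large size available).

    Hypothetical helper that restates the requirements in this article.
    """
    # Compare integer tuples so that "26.10" counts as newer than "26.4".
    version = tuple(int(part) for part in os_version.split("."))
    widgets = version >= (26, 4)
    # The extra large size needs an iPad, or an iPhone with iOS 27.
    extra_large = widgets and (device == "iPad" or version[0] == 27)
    return widgets, extra_large


print(widget_support("iPhone", "26.4"))  # (True, False)
print(widget_support("iPad", "26.4"))    # (True, True)
```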

Make a widget

Ask Claude for a widget in a chat. For example, "Make me a water tracker widget." You can also start from a template in Settings > Widgets in the Claude app.

You can't make a widget in an incognito chat.

Add a widget to your Home Screen

On iPhone or iPad:

  1. Open the Claude app once so your device gets the widget.

  2. Touch and hold the Home Screen, then tap "Edit."

  3. Tap "Add Widget."

  4. Choose Claude, then swipe to Widgets in the size you want.

  5. Tap "Add Widget." A sheet opens.

  6. Tap "Choose," then tap your widget.

  7. Tap outside the sheet to close it.

A small widget can also appear in StandBy, in CarPlay, and on an iPad Lock Screen.

Show another widget

Touch and hold the widget, tap "Edit Widget," and choose another widget.

Change the size

Touch and hold the widget, then tap a size.

If your device's text size is above the default, widget text gets larger where it has room. At accessibility text sizes, a large widget shows less content in larger text.

If you can't find or use Widgets

  • Claude isn't in the Add Widget list: iOS hides the widgets of apps that require Face ID or Touch ID. Touch and hold the Claude icon, then tap "Don't Require Face ID."

  • Claude is in the Add Widget list, but Widgets isn't: Update to iOS 26.4 or iPadOS 26.4 or later, and update the Claude app.

  • You see "This widget isn't available for this account": Your plan doesn't include widgets.
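
These three cases can be read as checks made in order. The sketch below is a rough summary of the list, with hypothetical function and parameter names, and it assumes you fix the earliest problem first.

```python
def next_step(claude_listed, widgets_listed, plan_includes_widgets):
    """Hypothetical summary of the troubleshooting list, checked in order."""
    if not claude_listed:
        # iOS hides widgets of apps that require Face ID or Touch ID.
        return "Stop requiring Face ID for the Claude app"
    if not widgets_listed:
        return "Update iOS or iPadOS and the Claude app"
    if not plan_includes_widgets:
        return "Your plan doesn't include widgets"
    # Assumption: with all three checks passing, none of these cases applies.
    return None


print(next_step(True, False, True))  # Update iOS or iPadOS and the Claude app
```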

Add a widget to your Lock Screen

To add a widget to your Lock Screen:

  1. Touch and hold the Lock Screen.

  2. Tap "Customize."

  3. Tap the area above or below the clock.

  4. Choose "Claude."

  5. Add "Widgets."

Tap the widget you just added to choose which one it shows.

Use a widget from Control Center

A control runs your widget's main action, such as logging a glass of water. To add one:

  1. Open Control Center.

  2. Tap "+."

  3. Tap "Add a Control."

  4. Under Claude, choose "Widget action."

  5. Choose your widget.

You can also use this control as a Lock Screen button or with the Action button.

Not every widget has a Lock Screen version or a control. If yours doesn't, ask Claude to add one.

Change or fix a widget

To change or fix a widget, ask Claude in the chat where you made it. For example, "Set the goal to 10." You can also open the widget in Artifacts and type the change in the box at the bottom, which starts a new chat.

If the widget fails to load, you may see "Fix with Claude." If colors are hard to tell apart, ask Claude to add words or symbols.

A new version usually installs by itself. If it needs more access, or changes a widget that gets its content from a scheduled task or a chat, the widget shows "Update." Tap it, then tap "Allow" or "Update" in the Claude app.
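
One way to picture this rule is to compare the access each version uses. This is a minimal sketch, assuming access can be written as a set of labels; the function name and the labels are hypothetical.

```python
def shows_update(old_access, new_access, fed_by_task_or_chat):
    """Hypothetical check: True if the widget shows "Update" and waits for you."""
    # More access means the new version uses something the old one didn't.
    needs_more_access = not set(new_access) <= set(old_access)
    return needs_more_access or fed_by_task_or_chat


# The labels "website" and "location" are made up for this example.
print(shows_update({"website"}, {"website"}, False))              # False
print(shows_update({"website"}, {"website", "location"}, False))  # True
```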

Sharing

You can't share a widget, in the app or on the web. If you copy its link, the link opens only for you. Another person can ask Claude for their own widget.

What a widget can access

Allow access

A widget that uses a connected app (a connector), your location, Claude, or an outside website waits until you tap "Allow" in the Claude app. After that, it can use what you allowed even while the app is closed. Each widget can use one connected app, but a scheduled task can combine content from more than one. You're responsible for following the terms of the services your widget uses, including any limits on automated access.

A widget that gets an app's content from a scheduled task or a chat doesn't ask for access. A scheduled task can use most apps you've connected to Claude, including ones you connect later.
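
The difference between direct access and content passed along by a task or a chat can be sketched as follows. The function name and source labels are hypothetical and only restate the rules described here.

```python
# Hypothetical labels for the sources a widget uses directly.
DIRECT_SOURCES = {"connector", "location", "claude", "website"}


def waits_for_allow(sources):
    """True if the widget uses at least one source that needs "Allow"."""
    # Sources such as "scheduled task" or "chat" aren't in the set,
    # so on their own they don't trigger the prompt.
    return not DIRECT_SOURCES.isdisjoint(sources)


print(waits_for_allow({"location"}))        # True
print(waits_for_allow({"scheduled task"}))  # False
```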

To stop new content, delete the task. Deleting a widget removes the content it holds, but copies may remain in other places, such as the chat where you made the widget.

If the sheet where you tap "Allow" says "Can read and make changes," tapping a button in the widget can change things in the connected app, such as archiving an email. For some sites that ask to be credited, the widget's page names the source of the data.

Claude can check a widget's actions for safety. These checks count toward your usage limits.

Take back access

  • For a connected app or Claude: Open the widget in Artifacts, tap "···," then "Permissions," and turn off the switch. For a connected app, tap "Pause widget and delete data." On the web, open the menu on the widget's title, then "Details," then "Permissions." The widget stops at once on the device you're using. On your other devices, it stops the next time it tries to use the app or Claude, or when you open the Claude app. The widget then says "Update in Claude." If you take back access to a connected app, the widget also loses its saved data.

  • For websites or your location: Delete the widget. Turning off location for Claude in your iOS Settings stops new location readings.

If you disconnect an app

If you disconnect an app or turn off its connector, a widget that uses the app or connector loses its saved data. A widget that gets the app's content from a scheduled task loses its data if Claude also listed that app in the widget. The task keeps running, and its last content comes back when you connect again and open the Claude app.

Apps and sites a widget can't use

A widget can't use:

  • Claude Docs, including documents and sheets (Google Sheets works)

  • Claude Data

  • Most apps for finance, health, or fitness, such as QuickBooks, TurboTax, Credit Karma, Stripe, and Strava. This kind of information can still reach a widget through a connector you add yourself, a website, or an email.

  • Some other connectors that the directory lists under finance or health

  • Connectors that start Claude Code sessions

A widget that needs one of these apps says so, for example, "Can't use Stripe."

Some widgets can't use sites that need a key.

If the card says it "Can't reach" a connector you added yourself, give the connector a short, plain name and try again.

Use your location

Add the widget like any other, then tap "Allow." iOS asks for location access once for Claude widgets. The request may appear on a widget that doesn't use your location. If the Claude app has no location access yet, iOS asks for that too.

If the widget shows "Tap to use location," "Turn on location," or "Allow location for widgets," tap it. A widget that uses your location can send it to Claude and to the sites you allowed, even while the app is closed. By default, the location is rounded to about one kilometer.

To give a widget your exact location, turn on Exact location on its page. To update a widget as you move, turn on Update when you move. iOS then asks you to always allow location access. This setting applies only to that widget (or to all your location widgets in app versions before 1.261218) and lets the widget access your location in the background. You can change this permission at any time in iOS Settings.

How often a widget updates

iOS decides when a widget loads new data. For a widget you look at often, expect new data every 15 to 60 minutes. Updates may take longer at certain times of day, for example at night.

Open the Claude app at least once a week if the widget uses a connected app, Claude, or your location, or gets its content from a scheduled task or a chat. If you don't open the app for about seven days, the widget can stop getting new content and say "Update in Claude." It also stops reading your location after seven days. A scheduled task may keep running until you delete it.
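
These timings can be worked out with a little arithmetic. The sketch below assumes a steady interval all day, which iOS doesn't promise, and treats "about seven days" as exactly seven. The function names are hypothetical.

```python
from datetime import date, timedelta


def updates_per_day(interval_minutes):
    """Updates in 24 hours, assuming a steady interval."""
    return 24 * 60 // interval_minutes


def may_stop_updating(last_opened, today):
    """Assumption: "about seven days" is treated as exactly seven."""
    return today - last_opened >= timedelta(days=7)


print(updates_per_day(60), updates_per_day(15))               # 24 96
print(may_stop_updating(date(2030, 1, 1), date(2030, 1, 8)))  # True
```

The real number of updates may be lower, since iOS can slow them down at night.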

Usage and limits

Making or changing a widget counts toward your plan's usage limits. So does each answer a widget gets from Claude. Each widget can ask Claude 30 times a day on each device. After that, it can say "Daily limit reached."
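
Because the limit applies per widget, per device, and per day, it behaves like a counter kept for each combination. This is a minimal sketch under that reading; the class and method names are hypothetical, and it makes no claim about when the app's day resets.

```python
from collections import Counter

DAILY_LIMIT = 30


class AskCounter:
    """Hypothetical model of the daily limit on asking Claude."""

    def __init__(self):
        self._used = Counter()

    def try_ask(self, widget, device, day):
        """Record one request, or return False if the limit is reached."""
        key = (widget, device, day)
        if self._used[key] >= DAILY_LIMIT:
            return False  # the widget can say "Daily limit reached"
        self._used[key] += 1
        return True


counter = AskCounter()
results = [counter.try_ask("digest", "iPhone", "Monday") for _ in range(31)]
print(results.count(True))                          # 30
print(counter.try_ask("digest", "iPad", "Monday"))  # True
```

For example, if a widget asked Claude once every 15 minutes, 30 requests would last about seven and a half hours.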

Past your plan's limit, new widgets, changes, answers, and safety checks use your usage credits if you have them on, even while the app is closed. If you turned on auto-reload, this usage can buy more credits. To stop this, delete the widget and check Scheduled for its task, or turn off usage credits in Settings > Usage. Without credits, a widget that asks Claude says "Usage limit reached." Learn more about managing usage credits.
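
The order in which a request is covered can be sketched like this. It's a simplified reading with hypothetical names, and it leaves out auto-reload, which can buy more credits if you turned it on.

```python
def covered_by(within_plan_limit, credits_on, has_credits):
    """Hypothetical summary of what covers a widget's request to Claude."""
    if within_plan_limit:
        return "plan"
    if credits_on and has_credits:
        return "credits"
    return "Usage limit reached"


print(covered_by(False, True, True))    # credits
print(covered_by(False, False, True))   # Usage limit reached
```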

Widgets with a scheduled task

For content such as a morning digest, Claude sets up a scheduled task. Each run counts toward your usage limits. Past those limits, each run uses usage credits if you have them on.

The task may keep running if you remove the widget from the Home Screen, sign out, or delete the app. To stop it, ask Claude, delete the task under Scheduled, or delete the widget. Deleting the widget doesn't stop a task in a project or a task you made yourself. Learn more about scheduled tasks.
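
Which actions stop a task can be summed up in a short sketch. The function name and action labels are hypothetical, and "False" here means the task may keep running.

```python
def stops_task(action, in_project=False, made_yourself=False):
    """Hypothetical check: True if the action stops the scheduled task."""
    if action in {"ask Claude", "delete task"}:
        return True
    if action == "delete widget":
        # Tasks in a project and tasks you made yourself keep running.
        return not (in_project or made_yourself)
    # Removing the widget from the Home Screen, signing out,
    # or deleting the app may leave the task running.
    return False


print(stops_task("delete widget"))                   # True
print(stops_task("delete widget", in_project=True))  # False
```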

Report a widget

Open the widget in Artifacts, or tap it on the Home Screen outside its buttons. Then tap "···" and "Report content."

If you change to a plan without widgets

The next time you open the Claude app, the widget says "This widget isn't available for this account." If your new plan doesn't include scheduled tasks, the widget's task is saved but won't run. If it does include them, delete the task under Scheduled to stop it.

Your widget's data

Counts, streaks, lists, and other things you enter are saved on the device where you entered them. They don't sync to another device, and they aren't in your device's backups. A widget can send them to a site you allowed, a connected app, or Claude.

You lose them when you:

  • Sign out of Claude or lose your session (for example, it expires or you use Log out of all devices)

  • Switch to another account or organization, if the widget uses a connected app or your location, or gets its content from a scheduled task or a chat (other widgets keep them until you switch back)

  • Delete the Claude app

  • Move to a new device

  • Delete the widget or its artifact

  • Disconnect or turn off an app the widget uses

  • Disconnect or turn off an app the widget's scheduled task uses, if Claude listed that app in the widget

  • Take back the widget's access to an app

  • Ask Claude for a change that adds a site or more access, or that removes a connected app, your location, Claude, or content from a scheduled task or a chat

After you sign in again, reinstall the app, or move to a new device, your widgets come back when you open the Claude app. What you entered is gone. You may need to add the widgets to the Home Screen and tap "Allow" again.
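
Most of the events in the list above always clear what you entered, and two depend on how the widget is set up. The sketch below restates that split; the event labels, function name, and parameters are hypothetical.

```python
# Hypothetical labels for events that always clear entered data.
ALWAYS_CLEARS = {
    "sign out", "session ends", "delete app", "new device",
    "delete widget", "disconnect widget's app", "take back app access",
    "add site or access", "remove a source",
}


def loses_entered_data(event, uses_app_or_location=False,
                       fed_by_task_or_chat=False, app_listed_in_widget=False):
    """True if a listed event clears counts, streaks, lists, and similar entries."""
    if event in ALWAYS_CLEARS:
        return True
    if event == "switch account":
        # Other widgets keep their data until you switch back.
        return uses_app_or_location or fed_by_task_or_chat
    if event == "disconnect task's app":
        return app_listed_in_widget
    raise ValueError(f"Not an event in the list above: {event}")


print(loses_entered_data("switch account"))                             # False
print(loses_entered_data("switch account", uses_app_or_location=True))  # True
```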

Hide private values on a locked device

Claude tries to mark values such as money, health, and messages as private, but it can miss some. iOS hides marked values only if you turn off Lock Screen Widgets in Settings > Face ID & Passcode.

Claude is told not to show passwords or bank, card, or government ID numbers in a widget. Text from a connected app can still show one.

Remove or delete a widget

To remove a widget from your Home Screen, touch and hold it, tap "Remove Widget," then tap "Remove." This doesn't delete the widget and may not stop its scheduled task.

To delete a widget:

  1. Open the widget in Artifacts.

  2. Tap the three-dot menu "···."

  3. Tap "Delete."

If the alert names a scheduled task, that task and its past runs are deleted too, and chats from those runs may be deleted as well. If you delete the artifact somewhere else, also delete its task under Scheduled.

Requests that the widget already sent to Claude, including safety checks, are kept according to our data retention practices, even after you delete the widget. Learn more in How long do you store my data?
