You can save a website login so Claude can sign in for you when it uses its browser. This article explains how saving works, what you can save, and how to remove a login.
Saved logins are in beta and are rolling out gradually on Pro, Max, and Ultra plans in the US.
Saved logins are for the sites you want Claude to use. They don't replace your password manager, and you can't view or export a saved password.
Where you can use saved logins
Saved logins work in:
Claude on the web
Claude for Mac (macOS 15 or later)
Claude for iOS
Claude Duet, except in the Android and Windows apps
Claude can use your saved logins in the cloud browser and in the built-in browser in Claude for Mac. They don't yet work in Claude for Android, Claude for Windows, or Claude in Chrome.
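The availability rules can be summarized as a small check. This is a minimal sketch, not Anthropic's code: the function name, its parameters, and the string labels are hypothetical, and it doesn't cover Claude Duet.

```python
from typing import Optional

# Plans and the macOS minimum come from this article; the labels are hypothetical.
ELIGIBLE_PLANS = {"pro", "max", "ultra"}
MIN_MACOS_VERSION = 15


def saved_logins_available(
    plan: str,
    country: str,
    app: str,
    rolled_out: bool,
    macos_version: Optional[int] = None,
) -> bool:
    """Hypothetical helper: True if saved logins should be available."""
    # The beta is gradual, US-only, and limited to certain plans.
    if not rolled_out or country != "US" or plan not in ELIGIBLE_PLANS:
        return False
    # The Mac app also needs a recent enough version of macOS.
    if app == "mac":
        return macos_version is not None and macos_version >= MIN_MACOS_VERSION
    # Android, Windows, and Chrome fall through to False.
    return app in {"web", "ios"}


print(saved_logins_available("max", "US", "mac", True, 15))  # True
print(saved_logins_available("max", "US", "android", True))  # False
```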
Save a login
To save a login:
Ask Claude to do something that needs a sign-in.
When the sign-in card appears, open the form and type your details.
Check "Save for next time" and select "Continue."
Choose "Ask every time" or "Always allow."
Select "Save and sign in" or "Always allow and sign in."
To skip saving, leave the box unchecked or select "Sign in without saving." You can save one login per site. If the site rejects the password, Claude may remove the login you just saved.
Choose how Claude uses a saved login
You choose a permission mode for each login, and you can change it later.
| | Ask every time (default) | Always allow |
| --- | --- | --- |
| Signing in | You approve each sign-in with your passkey | Claude can sign in without asking |
| How it's stored | Encrypted and locked with your passkey | Encrypted with a key Anthropic holds |
| If you lose your passkey | You must enter the password again | Claude can keep using the stored login |
| Scheduled tasks | Requires your approval to sign in each time | You approve each task the first time |
In either permission mode, Anthropic can see the site and your username. After Claude signs in to a site, it can stay signed in without asking again. See "How long Claude stays signed in" below.
Ask every time
This mode requires a passkey, which you confirm with your face, fingerprint, screen lock, or phone. Claude helps you set one up the first time you save a login. You can use Apple Passwords, 1Password, or Google Password Manager, but a Google passkey works only in Chrome. Choose a provider that works on all your devices. We recommend 1Password, or Apple Passwords if you only use Apple devices.
When Claude needs a login saved in this mode, check the site and username on the card, then select "Allow once" and confirm it's you with your passkey. You can also select "Enter manually" or "Deny."
Always allow
To save a login in this mode, confirm it's you by signing in to Claude again. "Always allow" applies to that site only.
Claude may still ask you to approve a sign-in. For example, it may ask when your message doesn't name the site, when you're on a new device, when you haven't signed in to Claude recently, or when a site splits sign-in across multiple pages.
Important: With "Always allow," Claude can sign in and act on your behalf on that site without confirming with you first. Only use it for sites where you're comfortable with this level of autonomy. Learn more in "Use Claude Cowork safely."
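The difference between the two permission modes can be sketched as a decision rule. The class, field, and function names are hypothetical, and the sketch covers only the four example triggers listed for "Always allow."

```python
from dataclasses import dataclass
from enum import Enum


class Mode(Enum):
    ASK_EVERY_TIME = "Ask every time"
    ALWAYS_ALLOW = "Always allow"


@dataclass
class SignInContext:
    """Hypothetical signals, one for each example trigger in this article."""
    message_names_site: bool = True
    new_device: bool = False
    signed_in_to_claude_recently: bool = True
    multi_page_sign_in: bool = False


def may_ask_for_approval(mode: Mode, ctx: SignInContext) -> bool:
    # "Ask every time" always needs a passkey approval.
    if mode is Mode.ASK_EVERY_TIME:
        return True
    # The four example triggers from this article.
    return (
        not ctx.message_names_site
        or ctx.new_device
        or not ctx.signed_in_to_claude_recently
        or ctx.multi_page_sign_in
    )


print(may_ask_for_approval(Mode.ALWAYS_ALLOW, SignInContext()))  # False
print(may_ask_for_approval(Mode.ALWAYS_ALLOW, SignInContext(new_device=True)))  # True
```

A False result here means none of the listed triggers apply. The article lists them as examples, so Claude may still ask you to approve a sign-in.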
Scheduled tasks
A scheduled task that uses the cloud browser can use a login set to "Always allow." The first time a task needs the login, Claude asks you to approve it for that task. You can approve it on the web, in Claude for Mac, or in Claude for iOS. Later runs usually don't need to ask. Claude asks again if you edit the task or the login, log out of all devices, or haven't used Claude in about 45 days.
Important: Once you approve using a saved login for a task, Claude can sign in and act as you on that site while you're away. To stop this, switch the login to "Ask every time," remove the login, or delete the task.
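One way to picture when a scheduled task asks again is to compare the approval time with later events. This is a rough sketch with hypothetical names, and its inactivity limit is approximate because the article says "about 45 days."

```python
from dataclasses import dataclass
from datetime import datetime, timedelta
from typing import Optional

# Approximate: the article says "about 45 days."
INACTIVITY_LIMIT = timedelta(days=45)


@dataclass
class TaskLogin:
    """Hypothetical record linking one scheduled task to one saved login."""
    always_allow: bool
    last_used_claude_at: datetime
    approved_at: Optional[datetime] = None
    task_edited_at: Optional[datetime] = None
    login_edited_at: Optional[datetime] = None
    logged_out_everywhere_at: Optional[datetime] = None


def needs_approval(t: TaskLogin, now: datetime) -> bool:
    # "Ask every time" logins and first runs always need approval.
    if not t.always_allow or t.approved_at is None:
        return True
    # An edit or a full logout after the approval cancels it.
    resets = (t.task_edited_at, t.login_edited_at, t.logged_out_everywhere_at)
    if any(r is not None and r > t.approved_at for r in resets):
        return True
    # A long stretch without using Claude also triggers a new request.
    return now - t.last_used_claude_at >= INACTIVITY_LIMIT


task = TaskLogin(True, datetime(2025, 1, 10), approved_at=datetime(2025, 1, 1))
print(needs_approval(task, datetime(2025, 1, 20)))  # False
task.task_edited_at = datetime(2025, 1, 15)
print(needs_approval(task, datetime(2025, 1, 20)))  # True
```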
Claude Duet
Claude Duet uses the same saved logins as Claude. With "Always allow," Claude Duet can sign in without asking after you send it a message, including in tasks it starts for you. It may still ask you to approve a sign-in.
What you can save
You can save a website username and password. Saved logins may not be available on all sites. If Claude can't save a login for a site, you won't see the option to save it.
What Claude can see
Your password goes to the site's sign-in page, not into your chat. We hide password fields from Claude, but Claude may see your password if the site shows it on the page. A saved login is only filled in on the exact site you saved it for.
When Claude uses the cloud browser, your password is entered in a browser that runs on Anthropic's servers. This is true for both permission modes. After sign-in, Claude can see and use what's on the site.
We don't use saved passwords to train our models. Learn more in "Is my data used for model training?"
How your login information is encrypted
All saved passwords are encrypted at rest and in transit. At rest, we use AES-256-GCM. Each login has its own key, which Anthropic holds. Usernames are also encrypted with a key Anthropic holds.
"Ask every time" adds a second lock. The password gets another layer of AES-256-GCM encryption, using a key that your passkey unlocks and Anthropic doesn't hold.
When logins expire
Saved passwords expire 90 days after you last saved them, regardless of permission mode. Passwords can't be used once they expire, and we delete them from our database.
Sites and associated usernames don't automatically expire. They stay in your list until you remove the login.
After a password expires, you can enter it again the next time Claude tries to sign in. You may need to turn "Always allow" on again.
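The expiry rule can be worked through with dates. This is a minimal sketch with hypothetical names.

```python
from dataclasses import dataclass
from datetime import date, timedelta
from typing import Optional

PASSWORD_LIFETIME = timedelta(days=90)


@dataclass
class SavedLogin:
    """Hypothetical record; only the password has an expiry date."""
    site: str
    username: str
    password: Optional[str]
    last_saved: date

    def expires_on(self) -> date:
        # The clock runs from the last save, in either permission mode.
        return self.last_saved + PASSWORD_LIFETIME

    def purge_if_expired(self, today: date) -> None:
        # The password expires 90 days after the last save.
        if today >= self.expires_on():
            self.password = None  # the site and username are kept


login = SavedLogin("example.com", "sam", "hunter2", date(2025, 1, 1))
print(login.expires_on())  # 2025-04-01
login.purge_if_expired(date(2025, 4, 1))
print(login.password, login.username)  # None sam
```

Because the count starts from the last save, saving the same login again on 2025-03-01 would move the expiry date to 2025-05-30.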
How long Claude stays signed in
Saving a login and signing in to a site are separate actions. After Claude signs in to a site, the browser it used can stay signed in until the site ends the session or someone signs out. The behavior depends in part on the browser Claude uses:
Cloud browser (Claude and Claude Duet): can stay signed in for up to seven days after it's last used. In Claude Duet, this applies across your chats and tasks.
Built-in browser in Claude for Mac: can stay signed in for future sessions on that computer.
To end a session, ask Claude to sign out, or take control of the browser and sign out yourself. Deleting a Claude chat clears only that chat's cloud browser. It doesn't clear Claude Duet's browser or the built-in browser, and it doesn't remove the saved login.
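Saved logins and signed-in sessions can be pictured as separate stores, which shows what deleting a chat does and doesn't clear. This is a simplified model under that assumption, and all names in it are hypothetical.

```python
from dataclasses import dataclass, field
from datetime import datetime, timedelta

CLOUD_SESSION_LIMIT = timedelta(days=7)


@dataclass
class AccountState:
    """Hypothetical model: each field tracks site names independently."""
    saved_logins: set = field(default_factory=set)
    chat_sessions: dict = field(default_factory=dict)  # chat id -> set of sites
    duet_sessions: set = field(default_factory=set)    # shared across chats and tasks
    mac_sessions: set = field(default_factory=set)     # kept on that computer


def delete_chat(state: AccountState, chat_id: str) -> None:
    # Only this chat's cloud browser is cleared; nothing else changes.
    state.chat_sessions.pop(chat_id, None)


def cloud_session_may_be_active(last_used: datetime, now: datetime) -> bool:
    # An upper bound: the site or a sign-out can end the session sooner.
    return now - last_used <= CLOUD_SESSION_LIMIT


state = AccountState(
    saved_logins={"example.com"},
    chat_sessions={"chat-1": {"example.com"}},
    duet_sessions={"example.com"},
    mac_sessions={"example.com"},
)
delete_chat(state, "chat-1")
print(state.chat_sessions)  # {}
print(state.duet_sessions)  # {'example.com'}
```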
Manage or remove a login
Go to Settings > Capabilities > Saved logins.
Select the login.
Switch between "Ask every time" and "Always allow," select "Update password," or select "Remove."
Switching modes requires your passkey, and you may need to enter the password again. If you switch back to "Ask every time," finish the step that locks the login with your passkey. Until you do, Anthropic still holds the key to decrypt the password.
Note: Removing a login deletes the password, site, and username from your saved logins. This can't be undone. It doesn't sign Claude out of sites where it's already signed in.
Claude and Claude Duet share the same saved logins. Selecting "Delete data" in Claude Duet doesn't remove them, but it turns off "Always allow" for all of them, so Claude asks before using them again.
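It may help to treat the permission mode and the passkey lock as two separate settings, since switching back to "Ask every time" isn't complete until the lock step is done. This sketch uses hypothetical names.

```python
from dataclasses import dataclass


@dataclass
class Login:
    """Hypothetical model of one saved login's settings."""
    site: str
    always_allow: bool = False
    locked_with_passkey: bool = True

    def switch_to_always_allow(self) -> None:
        self.always_allow = True
        self.locked_with_passkey = False

    def switch_to_ask_every_time(self) -> None:
        # The mode changes now, but the passkey lock is a separate step.
        self.always_allow = False

    def finish_passkey_lock(self) -> None:
        self.locked_with_passkey = True


login = Login("example.com")
login.switch_to_always_allow()
login.switch_to_ask_every_time()
print(login.locked_with_passkey)  # False
login.finish_passkey_lock()
print(login.locked_with_passkey)  # True
```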
Backups
We back up the database that holds saved logins so we can recover this data in the event of an outage. Removed, replaced, or expired passwords can remain in these encrypted backups for up to about three weeks.
To learn more about how we handle your data, see our Privacy Policy.
Emails about your logins
We email you when a passkey is set up for your logins, when a login is set to "Always allow," when a login is removed, or when you select "Start over" after losing your passkey (this deletes the logins that passkey locked). We also email you about once a month for each device that uses a login, and up to once a day when a scheduled task signs in.
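These emails fall into two groups: events that send one each time, and events limited to a set interval. The sketch below is only an illustration. The event labels and function are hypothetical, and the device interval is approximate because the article says "about once a month."

```python
from datetime import datetime, timedelta
from typing import Optional

# Hypothetical labels for events that send an email each time.
ALWAYS_EMAIL = {"passkey_set_up", "always_allow_on", "login_removed", "start_over"}

# Hypothetical labels for rate-limited events.
MIN_INTERVAL = {
    "device_used_login": timedelta(days=30),  # approximate: "about once a month"
    "scheduled_task_signed_in": timedelta(days=1),
}


def should_email(event: str, now: datetime, last_sent: Optional[datetime]) -> bool:
    """last_sent is the previous email for this event (per device, for devices)."""
    if event in ALWAYS_EMAIL:
        return True
    interval = MIN_INTERVAL.get(event)
    if interval is None:
        return False  # not an event this article lists
    return last_sent is None or now - last_sent >= interval


noon = datetime(2025, 1, 2, 12)
print(should_email("scheduled_task_signed_in", noon, datetime(2025, 1, 2, 8)))  # False
print(should_email("login_removed", noon, datetime(2025, 1, 2, 8)))  # True
```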
If you don't recognize the activity:
Go to Settings > Account and select "Log out of all devices." Claude then asks before using any login set to "Always allow."
Remove the login.
Change your password on that site.
Troubleshooting
I don't see the option to save
Claude may not be able to save a login for that site, or saved logins may not have reached your account yet. Some browsers and older apps can't use passkeys for saved logins, so try updating or using Claude on the web.
Saved logins are only available while you're in the US. If you travel abroad, you won't be able to see or manage them until you're back. Scheduled tasks you already approved keep signing in while you're away. To stop one, delete the task or log out of all devices.
I lost my passkey
Check your other devices first, or select "Use your phone" and scan the code. If the passkey is gone, select "Start over" on the sign-in card or in your saved logins. This deletes the logins locked with that passkey and can't be undone. Claude may stay signed in to sites where it's already signed in. Your accounts on those sites aren't affected. If you also lost the device, go to Settings > Account and log it out, because it may still be able to use your saved logins.
I changed my password on a site where I saved the login
Select "Update password" in your saved logins. This changes the saved copy only, not the password on the site. It also restarts the 90-day period before your saved password expires.
