Use your Claude account to sign in to other apps

You can use your Claude account to sign up for and sign in to other apps, so you have one less login to manage. This article explains how to sign in, what apps can see, and how to remove their access.

Signing in to other apps with Claude is in beta, and not every app offers it. On Enterprise plans, you can't sign up for an app while you connect it to Claude.

What apps can see

Before anything is shared, an approval page lists what the app is asking for. The list can include:

  • Confirm your identity: An ID that only this app gets, plus when and how you last logged in to Claude.

  • Share your email address: Your email address, and whether it's verified.

  • Share your name: The full name on your Claude account.

  • Let (app) keep this access without you signing in again: The app can check your current name and email address later, until you unlink it or the access expires.
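
You can think of this list as an allowlist: the app receives only the details tied to the items you approve. The following is a minimal sketch of that idea, not how Claude is built. The permission keys, the field names, the sample account, and the shared_details function are all hypothetical.

```python
# Assumption: these permission keys and field names are hypothetical labels.
FIELDS_BY_PERMISSION = {
    "identity": ("app_user_id", "last_login_time", "last_login_method"),
    "email": ("email", "email_verified"),
    "name": ("full_name",),
}


def shared_details(account, approved):
    """Return only the account fields covered by the approved permissions."""
    return {
        field: account[field]
        for permission in approved
        # A permission that isn't in the table contributes no fields.
        for field in FIELDS_BY_PERMISSION.get(permission, ())
    }


# Hypothetical account. No permission maps to "chats", so it is never returned.
account = {
    "app_user_id": "id-for-this-app-only",
    "last_login_time": "2025-01-01T09:00:00Z",
    "last_login_method": "email",
    "email": "sam@example.com",
    "email_verified": True,
    "full_name": "Sam Example",
    "chats": ["private"],
}

print(shared_details(account, ["email"]))
# {'email': 'sam@example.com', 'email_verified': True}
```

The sketch leaves out ongoing access, because that item controls when the app can check your details rather than adding new ones.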

Approving a sign-in doesn't share your chats, projects, files, or memory. The app can't use Claude on your behalf, use your plan, or bill you through Claude. However, if you also connect the app to Claude, Claude can send it information from your chats.

Important: Anthropic doesn't manage these apps. Check the app's name and web address before you approve. The app's own terms and privacy policy apply to what you share.

Sign up for an app while you connect it to Claude

Some apps show "No account needed" in the list of apps you can connect, or when Claude suggests them in a chat. For these apps, you can create an account as you connect them. This works on the web and in Claude Desktop, but not in Claude Mobile.

  1. Click "Connect" or "Connect to Claude."

  2. When you're asked how to sign in, select "Continue with Claude."

  3. If the app's own page opens, click "Continue with Claude" there.

  4. Log in to Claude if you're asked.

  5. Review what the app is asking for.

  6. Click "Authorize."

  7. Finish any sign-up steps the app has.

  8. On the app's permission page, allow Claude to access your account with the app.

You approve twice. The first approval tells the app who you are, and the second lets Claude work in your account with the app.
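
One way to picture this is as two separate switches that you turn on in order. This is a rough sketch for illustration, assuming the order in the steps above. The SignUpFlow class and its names are hypothetical.

```python
from dataclasses import dataclass


@dataclass
class SignUpFlow:
    """Hypothetical model of the two approvals."""

    app_knows_who_you_are: bool = False  # set by the first approval
    claude_can_use_app: bool = False     # set by the second approval

    def authorize_sign_in(self):
        # First approval: you click "Authorize" on the Claude approval page.
        self.app_knows_who_you_are = True

    def allow_claude_access(self):
        # Second approval: given on the app's permission page.
        # Assumption: it can only follow the first approval in this flow.
        if not self.app_knows_who_you_are:
            raise RuntimeError("Approve the sign-in first")
        self.claude_can_use_app = True


flow = SignUpFlow()
flow.authorize_sign_in()
print(flow.claude_can_use_app)  # False
flow.allow_claude_access()
print(flow.claude_can_use_app)  # True
```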

Sign in on an app's site

To sign in with your Claude account:

  1. Click "Sign in with Claude" or "Continue with Claude" on the app's site.

  2. Log in to Claude if you're asked.

  3. Check the email address at the bottom of the approval page. To use another account, click "Switch account."

  4. Review what the app is asking for.

  5. Click "Authorize."

You return to the app, which may ask you to finish its own sign-up steps.

If you already have an account with the app

What to do depends on how that account is set up:

  • You created it with Claude: Select "Continue with Claude" to sign back in.

  • It uses the same email as your Claude account: The app may open that account, or ask you to log in to it once. Each app decides.

  • It uses a different email: Select "Use a different login." Continuing with Claude may create a second account.

If you end up with two accounts, contact the app's team. Anthropic can't merge them.
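
The sketch below shows one way an app might handle these three cases, and why a different email can lead to a second account. Each app sets its own rules, so treat this as an assumption. The match_account function, its parameters, the record fields, and the outcome names are hypothetical.

```python
def match_account(accounts, claude_id, email, open_on_email_match=False):
    """Hypothetical app-side logic for choosing what happens at sign-in."""
    # Case 1: the account was created with Claude, so the ID is on file.
    if any(a.get("claude_id") == claude_id for a in accounts):
        return "sign_in"

    # Case 2: same email. Assumption: the app's policy is a single flag.
    if any(a["email"].lower() == email.lower() for a in accounts):
        return "sign_in" if open_on_email_match else "ask_to_log_in_once"

    # Case 3: nothing matches, so the app sees a new user.
    return "create_new_account"


# Hypothetical records held by the app.
accounts = [
    {"email": "sam@example.com", "claude_id": "abc123"},
    {"email": "lee@example.com"},
]

print(match_account(accounts, "abc123", "sam@example.com"))   # sign_in
print(match_account(accounts, "xyz789", "lee@example.com"))   # ask_to_log_in_once
print(match_account(accounts, "xyz789", "lee@work.example"))  # create_new_account
```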

Remove an app's access

To unlink an app that has ongoing access to your details:

  1. Navigate to Settings > Account. In the Claude Console, navigate to Settings > Profile.

  2. Find "External apps you signed in to with Claude."

  3. Open the menu next to the app and select "Unlink."

  4. Click "Unlink" to confirm.

Unlinking an app is different from disconnecting it or deleting your account with it:

Action                           | What it does                                          | What it doesn't do
---------------------------------|-------------------------------------------------------|---------------------------------------------------------------
Unlink the app                   | Stops the app from checking your Claude details again | Delete your account or data with the app, or log you out of it
Disconnect the app from Claude   | Stops Claude from using the app                       | Unlink the app, or delete your account with it
Delete your account with the app | Depends on the app. Contact its team.                 | Affect your Claude account
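
Unlinking and disconnecting each change one thing and leave the rest alone. Here is a minimal sketch of that, using a hypothetical AppState record and hypothetical function names. It omits deleting your account with the app, because the result depends on the app.

```python
from dataclasses import dataclass, replace


@dataclass(frozen=True)
class AppState:
    """Hypothetical summary of your relationship with one app."""

    app_can_check_details: bool = True  # linked
    claude_can_use_app: bool = True     # connected
    app_account_exists: bool = True
    logged_in_to_app: bool = True


def unlink(state):
    # Changes only whether the app can check your Claude details again.
    return replace(state, app_can_check_details=False)


def disconnect(state):
    # Changes only whether Claude can use the app.
    return replace(state, claude_can_use_app=False)


after_unlink = unlink(AppState())
print(after_unlink.claude_can_use_app)  # True
print(after_unlink.app_account_exists)  # True
```

In this model, stopping both kinds of access takes both actions, and your account with the app still exists afterward.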

Before you delete your Claude account

Warning: If you signed up for an app with Claude, you may have no other way to log in to it. Before you delete your Claude account, add another login in each app, such as a password.

Don't rely on Anthropic to notify apps when you delete your Claude account. Your accounts with those apps stay open. If you create a new Claude account, it gets a new ID, so an app may treat you as a new user.


Troubleshooting

I don't see "No account needed" or "Continue with Claude"

Only some apps offer this option. Even when an app does, you won't see it if:

  • The app is already in your connectors list, even if you didn't finish connecting it. Remove it and connect again.

  • You're using Claude Mobile.

  • You're in an Enterprise organization.

  • The app asks for a setup detail first, such as a region.

You may still be able to use "Sign in with Claude" on the app's login page, if it has the button.
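
Any one of the conditions above is enough to hide the option. As a minimal sketch, you can read them as a single check for whether a listed condition hides it. The function and parameter names are hypothetical.

```python
def listed_condition_hides_option(
    app_offers_it,
    already_in_connectors=False,
    on_claude_mobile=False,
    enterprise_org=False,
    needs_setup_detail=False,
):
    """Hypothetical restatement of the conditions in this section."""
    blocked = any(
        (already_in_connectors, on_claude_mobile, enterprise_org, needs_setup_detail)
    )
    return not app_offers_it or blocked


print(listed_condition_hides_option(True))                         # False
print(listed_condition_hides_option(True, on_claude_mobile=True))  # True
```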

I'm asked to log in to Claude again

You may be asked to log in before the approval page, even if you're already logged in to Claude. Check that the address is auth.claude.com, then log in with Google or your email address.
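
Checking the address means checking that the host name matches exactly, not that it appears somewhere in the link. This short sketch shows the difference. The is_claude_login function and the sample links are hypothetical, and requiring HTTPS is an assumption.

```python
from urllib.parse import urlsplit


def is_claude_login(url):
    """Hypothetical check that a link points at auth.claude.com itself."""
    parts = urlsplit(url)
    # Assumption: the login page is served over HTTPS.
    # hostname excludes any "user@" prefix and port, and is lowercased.
    return parts.scheme == "https" and parts.hostname == "auth.claude.com"


print(is_claude_login("https://auth.claude.com/"))              # True
print(is_claude_login("https://auth.claude.com.example.net/"))  # False
print(is_claude_login("https://auth.claude.com@example.net/"))  # False
```

The last two links start with the right text, but neither host is auth.claude.com.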

I'm asked to approve every time

This is expected. You approve each time you sign in.

I see an error

Message                                                  | What to do
---------------------------------------------------------|-------------------------------------------------------------------------------
"Can't sign in to (app)"                                 | The app limits who can sign in. Switch accounts or contact the app's team.
"(App) is in testing"                                    | Only the app's test users can sign in. Contact the app's team.
"This link has expired or was already used"              | Go back to the app and start again.
"Invalid OAuth request"                                  | Start again from the app. If it keeps happening, contact the app's team.
"Sign in again to continue"                              | Log in to Claude again.
"Your organization requires single sign-on (SSO)"        | Log in through your organization's SSO.
"Authorization failed" or "Couldn't verify your browser" | Start again from the app once. If it keeps happening, contact our support team.

I approved the sign-in, but the app says it failed

Try again, or use one of the app's other login options. If it keeps happening, contact the app's team.


Frequently asked questions

Do I need a Claude account?

Yes. You can create one when you're asked to log in.

Can I use my Claude plan in the app?

No. Signing in with Claude only confirms who you are. The app bills you separately for anything it charges.

Is this the same as linked billing?

No. Linked billing lets an administrator pay for an app's Claude usage from a Claude Console organization. Learn more about using your Claude Platform account in a third-party app.

Does the app get my Google password or login link?

No. The app never sees the credentials you use to log in to Claude.

Does logging out of Claude log me out of the app?

No. Log out of the app separately.

What if I don't recognize or trust an app?

Click "Decline." If you already approved it and it's in your list of external apps, unlink it.


Get help

For help with your account, data, or bill with an app, contact the app's team. For help with the Claude login or approval page, contact our support team.
