This article explains how users on Team and Enterprise plans sign in to other apps with Claude, including what those apps receive and what owners can control.
Signing in to other apps with Claude is in beta. On Enterprise plans, users can't sign up for an app while they connect it to Claude.
What apps receive
When a user signs in to an app with their Claude account, the app gets an ID and details of when and how the user last logged in to Claude. If the app asks for them, it also gets the user's name and email address. The app doesn't get chats, projects, files, or memory, and it can't use or bill your plan. The link between the app and the Claude account belongs to the user, not your organization.
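As a rough illustration, these rules behave like an allowlist: a few items are always shared, name and email are shared only on request, and everything else stays out. The sketch below only models that behavior. The function, field names, and sample values are hypothetical and aren't Claude's actual API or data format.

```python
# Hypothetical field names, for illustration only (not Claude's actual API).
ALWAYS_SHARED = ("id", "last_login_at", "last_login_method")
SHARED_ON_REQUEST = ("name", "email")


def data_for_app(account: dict, requested: set) -> dict:
    """Return the subset of a user's account data that an app would receive."""
    # Start with the items every app gets, then add name and email if requested.
    allowed = list(ALWAYS_SHARED)
    allowed += [field for field in SHARED_ON_REQUEST if field in requested]
    # Fields outside both lists (chats, projects, files, memory) are never copied.
    return {field: account[field] for field in allowed}


# Made-up sample account.
account = {
    "id": "user-123",
    "last_login_at": "2025-01-15T09:30:00Z",
    "last_login_method": "sso",
    "name": "Sam Example",
    "email": "sam@example.com",
    "chats": ["..."],
    "projects": ["..."],
    "files": ["..."],
    "memory": ["..."],
}

# The app asks for email and chats, but only email is on the allowlist.
shared = data_for_app(account, {"email", "chats"})
print(sorted(shared))  # ['email', 'id', 'last_login_at', 'last_login_method']
```

In this model, asking for chats has no effect, and an app that asks for nothing gets only the ID and the last-login details.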
Who can sign in
Team plans
Users can sign in with their Claude account on an app's site.
Enterprise plans
Users can't sign up for an app while they connect it to Claude.
Frequently asked questions
Can owners turn this off or allow only some apps?
No. Owners can't turn it off or limit which apps users sign in to.
Can owners see which apps users signed in to?
No. Owners don't see a list of these apps.
Does this bypass single sign-on (SSO)?
No. If you require SSO, users still log in to Claude through it. To require SSO in the other app, use that app's admin settings.
What happens when I remove a user from my organization?
Removing a user doesn't unlink the apps they signed in to or close their accounts with those apps. Remove the user from each app separately as part of offboarding.
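Because owners don't see a list of these apps, one possible approach is to check each app's own user list. This is a minimal sketch, assuming you can export user email addresses from each app you administer. The function, app names, and addresses are hypothetical, and nothing here calls Claude or any real app.

```python
def apps_to_offboard(email: str, app_users: dict) -> list:
    """Return the apps whose exported user list still contains this email."""
    # Compare case-insensitively, since exports may capitalize addresses differently.
    target = email.casefold()
    return sorted(
        app
        for app, users in app_users.items()
        if target in {user.casefold() for user in users}
    )


# Hypothetical exports (assumption: each app lets its admins list user emails).
app_users = {
    "notes-app": ["Sam@example.com", "lee@example.com"],
    "design-app": ["lee@example.com"],
    "tracker-app": ["sam@example.com"],
}

remaining = apps_to_offboard("sam@example.com", app_users)
print(remaining)  # ['notes-app', 'tracker-app']
```

A check like this covers only the apps you already know about, and it can miss accounts in apps that never asked for the user's email address.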
Learn more about using your Claude account to sign in to other apps.
