Let people sign in to your app with Claude

You can let people sign up for and sign in to your app with their Claude account. This article gives developers an overview of how it works and how to set it up.

Signing in with Claude is in beta.

How it works

Claude acts as an OpenID Connect provider. For each person who signs in, your app receives an ID that's unique to your app, and it can also ask for the person's name and email address. Your app doesn't get access to their Claude data, plan, or billing.
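
Here's a minimal sketch of the identity data your app might keep after someone signs in. It assumes Claude uses the standard OpenID Connect claim names (`iss`, `sub`, `name`, `email`, `email_verified`), which this article doesn't confirm. `SignInIdentity` and `identity_from_claims` are hypothetical names, and the claims are assumed to come from an ID token that an OpenID Connect library has already validated.

```python
from dataclasses import dataclass
from typing import Any, Mapping, Optional, Tuple


@dataclass(frozen=True)
class SignInIdentity:
    """Hypothetical record of what your app learns at sign-in."""

    issuer: str
    subject: str
    name: Optional[str]
    email: Optional[str]
    email_verified: bool

    @property
    def key(self) -> Tuple[str, str]:
        # In OpenID Connect, the issuer and subject together identify a person.
        return (self.issuer, self.subject)


def identity_from_claims(claims: Mapping[str, Any]) -> SignInIdentity:
    """Map already-validated ID token claims to a SignInIdentity.

    Assumption: the claims use standard OpenID Connect names.
    """
    return SignInIdentity(
        issuer=claims["iss"],   # required; raises KeyError if missing
        subject=claims["sub"],  # assumed to hold the app-specific ID
        name=claims.get("name"),    # optional, may be absent
        email=claims.get("email"),  # optional, may be absent
        # Anything other than an explicit True counts as unverified.
        email_verified=claims.get("email_verified") is True,
    )
```

The sketch keys people on the issuer and subject rather than the email address, because an email address can change or be missing.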

Set it up

You need the Admin role in a Claude Console organization. Organizations managed through a cloud provider can't create an app.

  1. Create an OAuth app in the Claude Console.

  2. Under "What the app can do," select "Sign in with Claude for individuals."

  3. Accept the terms when you're prompted.

  4. Add your redirect URIs and set up client authentication.

  5. Add a sign-in button to your app's login page.

  6. Test the app with up to 10 test users.

  7. Verify your app's domain.

  8. Publish the app for review.

Anthropic reviews the app before it's available to everyone, and there's no set review time. You can skip domain verification and review if your organization has invoiced billing or if the app is limited to your own organization.
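
The eligibility and review rules above can be sketched as a small checklist function. This only restates the rules in this article. The function name, its parameters, and the step labels are hypothetical and aren't part of any Claude API.

```python
from typing import List


def launch_steps(
    is_admin: bool,
    managed_by_cloud_provider: bool,
    has_invoiced_billing: bool,
    limited_to_own_org: bool,
) -> List[str]:
    """Hypothetical helper: list the steps left once sign-in is built."""
    # Cloud-provider-managed organizations can't create an app at all.
    if managed_by_cloud_provider:
        raise PermissionError("This organization can't create an app.")
    # Setup requires the Admin role in the Console organization.
    if not is_admin:
        raise PermissionError("You need the Admin role.")

    steps = ["test with up to 10 test users"]
    # Either condition alone is enough to skip verification and review.
    if not (has_invoiced_billing or limited_to_own_org):
        steps += ["verify domain", "publish for review"]
    return steps
```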

For the full steps, see the Claude Platform Docs.
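
To give a feel for steps 4 and 5, here's a minimal sketch of what a sign-in button could link to and how your redirect URI could check the response. It uses the OpenID Connect authorization code flow with PKCE and the `openid email` scopes, as the examples in the Claude Platform Docs do. The endpoint, client ID, and redirect URI are placeholders, and the function names are hypothetical.

```python
import base64
import hashlib
import secrets
from typing import Dict, Tuple
from urllib.parse import parse_qs, urlencode, urlsplit

# Placeholders: replace with the values from the docs and your OAuth app.
AUTHORIZATION_ENDPOINT = "https://provider.example.com/authorize"
CLIENT_ID = "example-client-id"
REDIRECT_URI = "https://app.example.com/auth/callback"


def pkce_challenge(verifier: str) -> str:
    """Return the S256 challenge: unpadded base64url of SHA-256(verifier)."""
    digest = hashlib.sha256(verifier.encode("ascii")).digest()
    return base64.urlsafe_b64encode(digest).rstrip(b"=").decode("ascii")


def start_sign_in() -> Tuple[str, Dict[str, str]]:
    """Hypothetical helper: build the button URL and the values to keep."""
    session = {
        "state": secrets.token_urlsafe(32),          # ties the callback to this browser session
        "nonce": secrets.token_urlsafe(32),          # compare with the ID token's nonce later
        "code_verifier": secrets.token_urlsafe(32),  # send only in the token request
    }
    params = {
        "response_type": "code",
        "client_id": CLIENT_ID,
        "redirect_uri": REDIRECT_URI,
        "scope": "openid email",
        "state": session["state"],
        "nonce": session["nonce"],
        # PKCE with S256.
        "code_challenge": pkce_challenge(session["code_verifier"]),
        "code_challenge_method": "S256",
    }
    return f"{AUTHORIZATION_ENDPOINT}?{urlencode(params)}", session


def code_from_callback(callback_url: str, session: Dict[str, str]) -> str:
    """Hypothetical helper: check the state and return the authorization code."""
    query = parse_qs(urlsplit(callback_url).query)
    returned_state = query.get("state", [""])[0]
    # Reject responses that this session didn't start.
    if not secrets.compare_digest(returned_state.encode(), session["state"].encode()):
        raise ValueError("State mismatch.")
    if "error" in query:
        raise ValueError(f"Sign-in failed: {query['error'][0]}")
    if "code" not in query:
        raise ValueError("Missing authorization code.")
    return query["code"][0]
```

Keep the session values on your server. The sketch stops before the token exchange and ID token validation, which are best left to a maintained OpenID Connect library.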

Let people sign up from your connector

If you manage a Verified connector, people can create an account with you while they connect it to Claude. To link the connector and test sign-up, open your OAuth app in the Console and navigate to Settings > Connectors.

Plan for account changes

  • Don't rely on us to notify you when someone unlinks your app or deletes their Claude account.

  • People who sign up with Claude don't have a password with you, so give them a way to recover their account.

  • You decide how to match and merge accounts. Only treat an email address as verified if Claude marks it as verified.
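
Here's one possible matching and recovery policy, as a sketch. The matching rules are your choice, so this is an example rather than a requirement. It assumes the sign-in gives you an issuer, a subject ID, an optional email address, and a verified flag, as in standard OpenID Connect. `Account`, `resolve_sign_in`, `needs_recovery_setup`, and the action labels are hypothetical.

```python
from dataclasses import dataclass
from typing import List, Mapping, Optional, Tuple


@dataclass
class Account:
    """Hypothetical local account record."""

    account_id: int
    email: Optional[str] = None
    email_verified: bool = False
    has_password: bool = False


def resolve_sign_in(
    links: Mapping[Tuple[str, str], int],  # (issuer, subject) -> account ID
    accounts: List[Account],
    issuer: str,
    subject: str,
    email: Optional[str],
    email_verified: bool,  # assumption: taken from the provider's verified flag
) -> Tuple[str, Optional[int]]:
    """Decide what to do with a sign-in under this example policy."""
    # An existing link always wins, even if the email address has changed.
    if (issuer, subject) in links:
        return "sign_in", links[(issuer, subject)]

    # Only consider an email match when both sides have verified the address.
    if email and email_verified:
        for account in accounts:
            if (
                account.email_verified
                and account.email
                and account.email.lower() == email.lower()
            ):
                # Ask the person to confirm before merging.
                return "confirm_link", account.account_id

    # An unverified or unknown address never merges into an existing account.
    return "create", None


def needs_recovery_setup(account: Account) -> bool:
    """True if the person has neither a password nor a verified email with you."""
    has_verified_email = bool(account.email) and account.email_verified
    return not (account.has_password or has_verified_email)
```

Requiring a verified address on both sides helps keep someone from taking over an account by claiming an email address they don't own. Checking `needs_recovery_setup` at each sign-in lets you prompt for a recovery method while the person can still sign in with Claude.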

If you want to bill customers' Claude usage to their own organizations, learn more about offering linked billing in your platform.
