Use live translation

Live translation helps you talk in person with someone who speaks another language. You share one phone, and Claude shows each translation on the screen and reads it aloud. This article explains how to start a live translation, what you can do during one, and what happens to the conversation afterward.

Live translation is in beta on Pro, Max, and Ultra plans, in Claude for iOS (iPhone only) and Claude for Android.

Start a live translation

  1. Open Claude on your phone and start a chat.

  2. Ask Claude to translate. For example, say "Help me talk with someone who speaks French."

  3. Check the two languages on the card that appears. To change one, tap it.

  4. Let the other person know that AI is translating and that the conversation will be saved as text in your chats. Then put the phone between you.

  5. Tap "Start."

You'll each see a short notice, in your own language, that Claude is an AI translating the conversation. Then take turns speaking. You don't need to tap anything between turns.

Your language defaults to the one you've set for voice mode. Learn more about voice mode.

Note: Live translation counts toward your regular usage limits.

During the conversation

The other person's language appears at the top of the screen, and yours appears below it. Live translation uses your phone's speaker and microphone, even if you have headphones connected.

  • Hear a translation again: Touch and hold it, then tap "Read aloud."

  • Mute: Tap the microphone button.

  • Finish: Tap the close button. Leaving the app or locking your phone also ends the conversation.

Important: Claude can make mistakes when it translates. Don't rely on live translation for medical, legal, or emergency situations.

After the conversation

The conversation appears in your chats, named after the two languages, such as "English and French." You can read, share, rename, or delete it, but you can't send new messages in it.

If you had the conversation on someone else's phone and want a copy, ask them to share it with you.

Supported languages

Live translation supports the same languages as voice mode. For the full list, see "Use voice mode."

Data privacy

After converting what you both say to text, we delete the audio, even if you've chosen to share your voice recordings. The conversation is saved as text in your chat history.

Live translation chats aren't used for training.

Learn more about our privacy practices in our Privacy Policy and Privacy Center.
