# Holiday 2026 usage promotion

From December 21, 2026 at 11am PT to January 3, 2027 at 4pm PT, your usage goes twice as far on Pro, Max, Ultra, Team and seat-based Enterprise plans. It's a limited-time thank-you. The 2x applies automatically. Plans that started before December 21 at 10am PT also get one limit reset, which you apply yourself.

## Who gets it?

You get the offer if you're on Pro, Max or Ultra and your personal Claude account was created before December 21, 2026 at 10am PT, even if you subscribe during the offer. You also get it if you have a seat on a Team or seat-based Enterprise plan whose organization was created before then, even if you join during the offer. App Store and Google Play subscribers are included. The offer can take a few minutes to show up.

Free plans, usage-based Enterprise plans, HIPAA-enabled Enterprise organizations, and Enterprise plans for government agencies, public schools and public universities aren't included. We may close the offer to new subscribers early, and we may leave out accounts flagged for possible abuse. If you think we got it wrong, **[contact Support](https://support.claude.com/en/articles/9015913-how-to-get-support)**.

If you switch between Pro, Max and Ultra, you keep the offer. If you move to a Team plan after December 21 at 10am PT, you may lose it.
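
Here's a minimal sketch of the plan and date rules, in case it's easier to read them as code. The `Member` class, its fields, the plan labels and `meets_plan_rules` are hypothetical names for illustration, not a real API. It assumes PT means Pacific Standard Time (UTC-8), and it leaves out the case-by-case rules: early closure, abuse flags and moves to a Team plan.

```python
from dataclasses import dataclass
from datetime import datetime, timedelta, timezone

# Assumption: PT is Pacific Standard Time (UTC-8) in December.
PT = timezone(timedelta(hours=-8))
CUTOFF = datetime(2026, 12, 21, 10, 0, tzinfo=PT)

# Hypothetical plan labels. Free and usage-based Enterprise are left out.
ELIGIBLE_PLANS = {"pro", "max", "ultra", "team", "enterprise_seat"}


@dataclass
class Member:
    """Hypothetical record for one person."""
    plan: str
    # Personal account creation time on Pro, Max or Ultra;
    # organization creation time on Team or seat-based Enterprise.
    created_at: datetime
    hipaa_enabled: bool = False
    # Government agency, public school or public university.
    public_sector: bool = False


def meets_plan_rules(member: Member) -> bool:
    """Check the plan type, the Enterprise exclusions and the cutoff."""
    if member.plan not in ELIGIBLE_PLANS:
        return False
    if member.plan == "enterprise_seat" and (
        member.hipaa_enabled or member.public_sector
    ):
        return False
    # Only the creation time matters, not when the person subscribed or joined.
    return member.created_at < CUTOFF


print(meets_plan_rules(Member("pro", datetime(2026, 12, 1, tzinfo=PT))))   # True
print(meets_plan_rules(Member("pro", datetime(2026, 12, 22, tzinfo=PT))))  # False
```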

## How does it work?

During the offer, what you use counts half as much toward your five-hour and weekly limits. Your limits don't reset automatically when the offer starts, but you can use your reset if you have one. What you've already used stays on your usage bar, and the bar fills half as fast from there. If you're already at a limit, that limit resets at its usual time. Verified Ultra accounts have no five-hour limit, so the offer applies to their weekly limit.

The reset is only for plans that started, and seats that were added, before December 21 at 10am PT. HIPAA-enabled organizations don't get it. If you move to or from a Team plan, or your plan ends and you buy it again, you may lose it. If you move to a smaller plan, you can't use it.

Use your reset by December 24 at 11:59pm PT, or it expires. Find it in **Settings > Usage** on web, desktop or mobile. If you have usage credits turned on, you may not be offered your reset when you reach a limit, but you can still use it in **Settings > Usage**. The reset clears your five-hour and weekly usage, Fable's included, and your usual reset times don't change.
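
To make the arithmetic concrete, here's a rough sketch of how the half rate and the one-time reset could affect your usage bars. The `UsageBars` class, its methods and the usage units are hypothetical, and it isn't how usage is actually metered. It assumes PT means Pacific Standard Time (UTC-8), that both bars use the same units, and it doesn't model your regular scheduled resets.

```python
from dataclasses import dataclass
from datetime import datetime, timedelta, timezone

# Assumption: PT is Pacific Standard Time (UTC-8) on these dates.
PT = timezone(timedelta(hours=-8))
OFFER_START = datetime(2026, 12, 21, 11, 0, tzinfo=PT)
OFFER_END = datetime(2027, 1, 3, 16, 0, tzinfo=PT)
RESET_DEADLINE = datetime(2026, 12, 24, 23, 59, tzinfo=PT)


@dataclass
class UsageBars:
    """Hypothetical usage bars, measured in made-up units."""
    five_hour: float = 0.0
    weekly: float = 0.0
    has_reset: bool = False

    def record(self, amount: float, when: datetime) -> None:
        """Add new usage, counted at half rate during the offer."""
        rate = 0.5 if OFFER_START <= when < OFFER_END else 1.0
        self.five_hour += amount * rate
        self.weekly += amount * rate

    def use_reset(self, when: datetime) -> bool:
        """Clear both bars once, if the reset is unused and unexpired."""
        if not self.has_reset or when > RESET_DEADLINE:
            return False
        self.five_hour = 0.0
        self.weekly = 0.0
        self.has_reset = False
        return True


# Usage from before the offer stays on the bars at full value.
bars = UsageBars(five_hour=10.0, weekly=40.0, has_reset=True)
bars.record(30.0, datetime(2026, 12, 22, 9, 0, tzinfo=PT))
print(bars.five_hour, bars.weekly)  # 25.0 55.0
```

In this example, 30 units of new use add only 15 to each bar, while the earlier 10 and 40 aren't halved.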

## Where does it apply?

Everywhere your plan's limits apply, including Claude on web, desktop and mobile, and Claude Code. It doesn't apply to the API, usage credits or other credits. It also doesn't apply when you use Claude or Claude Code through Amazon Bedrock, Claude Platform on AWS, Google Cloud or Microsoft Foundry.

## What about Fable?

On Max, Ultra and premium seats on Team and seat-based Enterprise plans, Fable use counts half too. On Pro and standard seats, Fable still runs on usage credits, which this offer doesn't cover.
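
The rules on where the offer applies and how Fable is treated can be sketched together. The route labels, tier labels and `counts_half` function are hypothetical, and the sketch assumes you already qualify for the offer and that it's still running.

```python
# Hypothetical labels for the ways of using Claude that the offer doesn't cover.
NOT_COVERED = {
    "api",
    "usage_credits",
    "other_credits",
    "amazon_bedrock",
    "claude_platform_on_aws",
    "google_cloud",
    "microsoft_foundry",
}

# Hypothetical labels for the tiers where Fable use counts half.
FABLE_HALF_TIERS = {"max", "ultra", "premium_seat"}


def counts_half(route: str, tier: str, is_fable: bool = False) -> bool:
    """Return True if this usage would count half toward plan limits."""
    if route in NOT_COVERED:
        return False
    if is_fable:
        # On Pro and standard seats, Fable runs on usage credits instead.
        return tier in FABLE_HALF_TIERS
    # Assumption: any other route falls under the plan's limits.
    return True


print(counts_half("claude_code", "pro"))         # True
print(counts_half("web", "pro", is_fable=True))  # False
```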

---

## Extra guest passes

Max subscribers get 1 extra guest pass and Ultra subscribers get 2, if they've subscribed for at least 31 days, pay on the web and aren't billed in the EU, UK, Switzerland, Norway, Iceland, Liechtenstein, South Korea, Brazil, Israel, India or Indonesia. The passes arrive over the first few days of the offer. If you move from Pro to Max or Ultra during the offer, you get that plan's extra passes too. If you cancel and buy again, the 31 days start over.

Each pass gives a friend who's new to paid Claude 7 days of Pro. After that, their plan renews at Pro's regular price where they live, unless they cancel. If your friend goes on to pay for a plan, you get $10 in usage credits, which expire one year after you get them. The **[Guest Pass Terms](https://www.anthropic.com/legal/guest-pass-terms)** apply.
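
As a minimal sketch, all three conditions have to hold before the plan decides how many extra passes you get. The `extra_guest_passes` function, its parameters and the region labels are hypothetical, and `"EU"` stands in for every EU member state.

```python
# Extra passes per plan, keyed by hypothetical plan labels.
EXTRA_PASSES = {"max": 1, "ultra": 2}
MIN_DAYS_SUBSCRIBED = 31

# Assumption: "EU" is one label covering all EU member states.
EXCLUDED_REGIONS = {
    "EU", "UK", "Switzerland", "Norway", "Iceland", "Liechtenstein",
    "South Korea", "Brazil", "Israel", "India", "Indonesia",
}


def extra_guest_passes(
    plan: str, days_subscribed: int, pays_on_web: bool, billing_region: str
) -> int:
    """Return the number of extra passes, or 0 if any condition fails.

    days_subscribed restarts from zero if you cancel and buy again.
    """
    if days_subscribed < MIN_DAYS_SUBSCRIBED:
        return 0
    if not pays_on_web or billing_region in EXCLUDED_REGIONS:
        return 0
    return EXTRA_PASSES.get(plan, 0)


print(extra_guest_passes("ultra", 45, True, "US"))  # 2
print(extra_guest_passes("max", 30, True, "US"))    # 0
```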

## What happens when it ends?

Your usage counts at its usual rate again from January 3, 2027 at 4pm PT.

## Terms

This offer, including the reset, has no cash value, can't be transferred, and may be removed for fraud, abuse or violation of our terms. We may end or change it early. If we do, we'll tell you in the app.

---

## Claude Code holiday stickers

Claude Code's holiday letter offers a free sticker pack to people on Pro, Max, Ultra or Team, including people on trials and new subscribers. Brilliant, a separate company, takes orders and ships the stickers. You enter your address on Brilliant's site, under its terms. Order by January 3, 2027.

### Terms

While supplies last, one per person. 18+. Ships only where Brilliant ships. Void where prohibited. We can end it at any time. No cash value. Recipients follow their own employer's gift rules.