What are some things I can use Claude for?

You can use Claude to:

  • Write across different formats and styles. Claude can help you draft everything from a text message or an email to a screenplay or a novel.

  • Learn something new. You can ask Claude to teach you about 20th-century Uruguayan history, or how to make pasta carbonara, use a new Python library, or ride a pogo stick.

  • Summarize text. Claude is great at writing concise summaries of long articles, news stories, documents, conversations, and even books!

  • Code. Claude can be an extremely helpful 'pair programmer'. While Claude is best at Python, it knows how to code in all major programming languages.

  • Debate or brainstorm with a partner. You can bounce ideas off Claude, have it generate different viewpoints, ask it for recommendations, or simply chat with it.

  • Translate between languages. While Claude is best at English due to its training data, it knows more than a dozen languages and can translate between them with varying degrees of success. Besides English, Claude is especially good at languages such as Portuguese, French, and German.

  • Analyze images. Claude can interpret the content of images and help with tasks like analyzing chart data or describing what’s depicted.
