# My prompt isn’t giving me a helpful answer.

Claude works best when you give it clear and specific instructions. When crafting your prompt, keep the following principles in mind:

- State your request simply and clearly.

- Include as much relevant context as possible. Pretend you are giving these instructions to someone with no background knowledge of the topic.

- Break down complex requests into substeps.

- Give Claude feedback: you can provide follow-up instructions or clarifications, or ask it to rewrite an answer.
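
The four principles above can be sketched as a short Python snippet that assembles a prompt from a clear request, background context, and numbered substeps, then records a follow-up turn as feedback. This is a minimal sketch: the `build_prompt` helper, the section labels, the meeting-notes scenario, and the `role`/`content` layout are all assumptions made for illustration, not a required format. The snippet only builds text and does not send anything to Claude.

```python
def build_prompt(request: str, context: str, steps: list[str]) -> str:
    """Hypothetical helper: join a request, its context, and numbered substeps."""
    numbered = "\n".join(f"{i}. {step}" for i, step in enumerate(steps, start=1))
    # The "Context" and "Steps" labels are an assumption; any clear labels could work.
    return f"{request}\n\nContext:\n{context}\n\nSteps:\n{numbered}"


# Vague version, kept for comparison: no audience, background, or structure.
vague_prompt = "Write something about our meeting."

# Clearer version of the same (hypothetical) task.
clear_prompt = build_prompt(
    request="Write a short email summarizing my meeting notes.",
    context=(
        "The readers are teammates who missed the meeting and do not know "
        "the project. Notes: launch moved to Friday; Sam owns testing."
    ),
    steps=[
        "List the decisions that were made.",
        "List the action items and their owners.",
        "Combine both lists into an email under 100 words.",
    ],
)

# Assumed role/content layout for a conversation. The last turn is feedback
# that says what to change and asks for a rewrite.
conversation = [
    {"role": "user", "content": clear_prompt},
    {"role": "assistant", "content": "(placeholder for Claude's first draft)"},
    {"role": "user", "content": "Too formal. Rewrite it in a friendlier tone."},
]

for turn in conversation:
    print(f"[{turn['role']}]\n{turn['content']}\n")
```

The same structure can be typed directly into a chat window. Compared with the vague version, the clearer prompt names the audience, supplies the facts, and spells out the order of work, so Claude has less to guess.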