How do I view and sign your Data Processing Addendum (DPA)?

This article covers our commercial products (e.g., Claude for Work, Claude API). For our consumer products (e.g., Claude Free, Claude Pro), see here.

Anthropic’s DPA, with Standard Contractual Clauses (SCCs), is automatically incorporated into our Commercial Terms of Service and can be viewed here. When you accept Anthropic’s Commercial Terms of Service, you also accept our DPA.

Important note for third-party platform users: If you access Claude via a third-party platform or service provider, that use of Claude is governed by the third party’s terms of service.
