What is Amazon Bedrock?

Amazon Bedrock is a fully managed service that offers a choice of high-performing foundation models (FMs) from leading AI companies like Anthropic through a single API. It also provides a broad set of capabilities for building generative AI applications with security, privacy, and responsible AI. Using Amazon Bedrock, you can experiment with and evaluate Anthropic’s Claude models for your use case, privately customize them with your data using techniques such as fine-tuning and Retrieval Augmented Generation (RAG), and build agents that execute tasks using your enterprise systems and data sources. Because Amazon Bedrock is serverless, you don’t have to manage any infrastructure, and you can securely integrate and deploy generative AI capabilities into your applications using the AWS services you already know.
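
To give a sense of what the single API can look like in practice, here is a minimal sketch that sends one prompt to a Claude model. It assumes you use the AWS SDK for Python (boto3) and its Bedrock Runtime Converse operation, that your AWS credentials are already configured, and that your account has access to the model. The model ID placeholder, the region, the token limit, and the helper names make_client and ask_claude are hypothetical choices for illustration.

```python
from typing import Any

# Hypothetical placeholder: replace with a Claude model ID available to your account.
MODEL_ID = "YOUR_CLAUDE_MODEL_ID"


def make_client(region: str = "us-east-1") -> Any:
    """Hypothetical helper: create a Bedrock Runtime client (region is an assumption)."""
    # Imported here so that boto3 is only required when a real client is created.
    import boto3

    return boto3.client("bedrock-runtime", region_name=region)


def ask_claude(
    client: Any,
    prompt: str,
    model_id: str = MODEL_ID,
    max_tokens: int = 512,  # Assumed limit on response length.
) -> str:
    """Hypothetical helper: send one user message and return the text of the reply."""
    response = client.converse(
        modelId=model_id,
        messages=[{"role": "user", "content": [{"text": prompt}]}],
        inferenceConfig={"maxTokens": max_tokens},
    )
    # The reply is a list of content blocks; join the text blocks and skip the rest.
    blocks = response["output"]["message"]["content"]
    return "".join(block["text"] for block in blocks if "text" in block)
```

For example, you might call ask_claude(make_client(), "Summarize our refund policy."). There are no servers to provision in this sketch, and comparing Claude models for your use case can be as simple as passing a different model_id.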

You can learn more about Anthropic’s Claude models in Amazon Bedrock here.
