How do I get access to Claude in Amazon Bedrock?
Updated over 3 weeks ago

To get started with Claude in Amazon Bedrock, visit the Amazon Bedrock console. For a step-by-step walkthrough of how to request access to Claude models in the console, see this blog post.
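
Before requesting access in the console, it may help to see which Anthropic models Amazon Bedrock offers in your AWS Region. The following is a minimal sketch, assuming you have installed the AWS SDK for Python (boto3) and configured AWS credentials that are allowed to list foundation models. The helper names `list_anthropic_model_ids` and `print_anthropic_models` are hypothetical, and the `us-east-1` Region is only an example.

```python
def list_anthropic_model_ids(bedrock_client):
    """Hypothetical helper: return sorted IDs of Anthropic models in the client's Region."""
    # Filter the Bedrock model catalog to models provided by Anthropic.
    response = bedrock_client.list_foundation_models(byProvider="anthropic")
    return sorted(summary["modelId"] for summary in response["modelSummaries"])


def print_anthropic_models(region="us-east-1"):  # Assumption: example Region
    """Hypothetical helper: print one Anthropic model ID per line."""
    # Assumption: boto3 is installed and AWS credentials are configured.
    # Imported here so the listing helper also works with any compatible client.
    import boto3

    # The "bedrock" client covers model management calls such as listing models.
    client = boto3.client("bedrock", region_name=region)
    for model_id in list_anthropic_model_ids(client):
        print(model_id)
```

Call `print_anthropic_models()` with your own Region to see the list. A model appearing in this list means it is offered in that Region, not necessarily that your account has been granted access to it.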
