I use Claude in Amazon Bedrock. Who do I contact for customer support inquiries?

For support inquiries about Claude in Amazon Bedrock, contact AWS Support or reach out to your AWS account manager. For community-based support, visit AWS re:Post.

If you use Claude via AWS AI Factories, contact AWS Support or your AWS account team for service issues, and your Anthropic account team about your Anthropic agreement.

How can I get a refund for my usage through Amazon Bedrock?

If you use Claude through Amazon Bedrock, your usage is non-refundable. If you have a private offer and a direct contract with Anthropic for your Bedrock usage, you can reach out to your Anthropic relationship manager for additional assistance.

Note: For Japanese customers using Bedrock, Anthropic will register for Japanese Consumption Tax once it exceeds the legal thresholds and becomes a Japanese Consumption Taxpayer (FY2026 at the earliest).
