You can access Claude via:

Chat (claude.ai);
Claude for iOS;
Claude for Android;
Claude Desktop; and
Claude Console / API.