You can find our API documentation in the Claude Docs: https://docs.claude.com/en/api/overview