How up-to-date is Claude's training data?

Although we're constantly updating Claude's training data, each model has its own knowledge cutoff, the date its training data ends:

  • Claude Opus 5.6 was trained on data up until October 2026.

  • Claude Sonnet 5.6 was trained on data up until October 2026.

  • Claude Fable 5.2 was trained on data up until June 2026.

  • Claude Haiku 5.5 was trained on data up until June 2026.

  • Claude Sonnet 5.5 was trained on data up until June 2026.

  • Claude Opus 5.5 was trained on data up until June 2026.

  • Claude Fable 5.1 was trained on data up until June 2026.

  • Claude Opus 5 was trained on data up until May 2026.

  • Claude Sonnet 5 was trained on data up until January 2026.

  • Claude Fable 5 was trained on data up until January 2026.

  • Claude Opus 4.8 was trained on data up until January 2026.

  • Claude Opus 4.7 was trained on data up until January 2026.

  • Claude Sonnet 4.6 was trained on data up until August 2025.

  • Claude Opus 4.6 was trained on data up until August 2025.

  • Claude Haiku 4.5 was trained on data up until July 2025.

  • Claude Opus 3 was trained on data up until August 2023.

A model may not know about events that happened, or information that appeared, after its cutoff date. If you ask about something more recent, its answer may be inaccurate.
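
If you want to check this in code, here is a minimal sketch that compares an event's date with the cutoffs listed above. It assumes each cutoff covers the whole stated month, since the list gives no specific day. The names CUTOFFS and is_after_cutoff are hypothetical and are not part of any Claude API, and the dictionary keys are the display names from the list, not API model IDs.

```python
from datetime import date

# Hypothetical lookup table: display name -> (year, month) of the cutoff.
# The keys are display names, not API model IDs.
CUTOFFS = {
    "Claude Opus 5.6": (2026, 10),
    "Claude Sonnet 5.6": (2026, 10),
    "Claude Fable 5.2": (2026, 6),
    "Claude Haiku 5.5": (2026, 6),
    "Claude Sonnet 5.5": (2026, 6),
    "Claude Opus 5.5": (2026, 6),
    "Claude Fable 5.1": (2026, 6),
    "Claude Opus 5": (2026, 5),
    "Claude Sonnet 5": (2026, 1),
    "Claude Fable 5": (2026, 1),
    "Claude Opus 4.8": (2026, 1),
    "Claude Opus 4.7": (2026, 1),
    "Claude Sonnet 4.6": (2025, 8),
    "Claude Opus 4.6": (2025, 8),
    "Claude Haiku 4.5": (2025, 7),
    "Claude Opus 3": (2023, 8),
}


def is_after_cutoff(model: str, event: date) -> bool:
    """Hypothetical helper: True if the event falls after the cutoff month.

    Assumption: the cutoff includes the entire stated month.
    Raises KeyError if the model name is not in CUTOFFS.
    """
    # Tuples compare element by element: year first, then month.
    return (event.year, event.month) > CUTOFFS[model]


print(is_after_cutoff("Claude Opus 3", date(2024, 1, 15)))  # True
print(is_after_cutoff("Claude Opus 5", date(2025, 12, 1)))  # False
```

A result of True means the event is later than the model's cutoff, so double-check the answer or include the relevant information in your prompt. A result of False only means the date falls on or before the cutoff month; it doesn't guarantee the model knows about the event.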

For more details about our models, see Models overview in our Claude Docs.
