# How up-to-date is Claude's training data?

While we're constantly updating Claude's data, each model has a knowledge cutoff, the point at which its training data ends:

- Claude Fable 5.2 was trained on data up until June 2026.

- Claude Haiku 5.5 was trained on data up until June 2026.

- Claude Sonnet 5.5 was trained on data up until June 2026.

- Claude Opus 5.5 was trained on data up until June 2026.

- Claude Fable 5.1 was trained on data up until June 2026.

- Claude Opus 5 was trained on data up until May 2026.

- Claude Sonnet 5 was trained on data up until January 2026.

- Claude Fable 5 was trained on data up until January 2026.

- Claude Opus 4.8 was trained on data up until January 2026.

- Claude Opus 4.7 was trained on data up until January 2026.

- Claude Sonnet 4.6 was trained on data up until August 2025.

- Claude Opus 4.6 was trained on data up until August 2025.

- Claude Haiku 4.5 was trained on data up until July 2025.

- Claude Opus 3 was trained on data up until August 2023.

These models may not be aware of events that occurred, or information that became available, after their respective cutoff dates. If you ask about something more recent, the model's answer may be inaccurate.
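
If you want to check whether a date falls after a model's cutoff, here is a minimal sketch using a few of the cutoffs listed above. The names `TRAINING_CUTOFFS` and `is_after_cutoff` are hypothetical, and the keys are the display names used in this article, not API model identifiers. Because the cutoffs are given only by month, the sketch assumes that comparing year and month is precise enough.

```python
from datetime import date

# Hypothetical lookup table: (year, month) cutoffs for a subset of the models above.
# Keys are display names from this article, not API model identifiers.
TRAINING_CUTOFFS = {
    "Claude Opus 5": (2026, 5),
    "Claude Sonnet 4.6": (2025, 8),
    "Claude Haiku 4.5": (2025, 7),
    "Claude Opus 3": (2023, 8),
}


def is_after_cutoff(model: str, event_date: date) -> bool:
    """Hypothetical helper: True if event_date is in a month later than the cutoff month."""
    # Assumption: dates within the cutoff month itself count as not after the cutoff.
    # Tuples compare element by element, so the year is checked before the month.
    return (event_date.year, event_date.month) > TRAINING_CUTOFFS[model]


print(is_after_cutoff("Claude Haiku 4.5", date(2025, 9, 1)))   # True
print(is_after_cutoff("Claude Sonnet 4.6", date(2025, 3, 1)))  # False
```

A `False` result only means the date is not later than the cutoff month; it doesn't guarantee that the model knows about a particular event.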

For more detailed information about our models, see **[Models overview](https://docs.claude.com/en/docs/about-claude/models/overview)** in our Claude Docs.