# Business Associate Agreements (BAA) for Commercial Customers

*This article is about our commercial products, such as Claude for Work and the Anthropic API. For our consumer products, such as Claude Free, Pro, Max, and Ultra (including when accounts on those plans use Claude Code), see **[here](https://privacy.claude.com/en/collections/10663362-consumers)**.*

*For Claude Enterprise features to be covered under a Business Associate Agreement (BAA), the Primary Owner of the organization must activate HIPAA compliance in the HIPAA-ready Claude Enterprise organization settings under “Data and privacy” and accept Anthropic's BAA. Standard Claude Enterprise plans do not include BAA coverage without action from a Primary Owner. For Claude Code (local mode) and Claude Cowork (local mode) to be covered, the Primary Owner must also apply the HIPAA configuration to both products. See **[Use Claude Code (local mode) and Claude Cowork (local mode) on a HIPAA-ready Enterprise plan](https://support.claude.com/en/articles/17318731)**.*

Anthropic provides a BAA covering our HIPAA-ready services, such as use of our first-party API, Claude in Microsoft Foundry, or Enterprise plans. Claude Enterprise Primary Owners can accept the BAA directly when activating HIPAA compliance in the organization settings under “Data and privacy.”

**Important:** To use the first-party (1P) API with protected health information (PHI), your organization’s Primary Owner must sign a BAA and then ask your Anthropic contact or our **[Sales team](https://claude.com/contact-sales)** to turn this on.

The BAA covers only the single organization that accepted it. It excludes features such as Claude Console and Cowork in the cloud, as well as features currently in beta, such as Claude in Office, Claude Design, Claude Slides, and Claude Docs. As part of the BAA, customers of Anthropic’s HIPAA-ready services are subject to certain configuration requirements and to limitations on which features and integrations are available.

Not all API features are covered. See the **[Implementation Guide](https://trust.anthropic.com/resources?s=l1wrssd9hsbi4gak0tp5a6&name=%5Banthropic%5D-hipaa-ready-offering-implementation-guide)** for the full list of eligible and non-eligible features.

**Important:** **[Covered Models](https://support.claude.com/en/articles/15425695-covered-models)** require 30-day data retention and aren't available with zero data retention (ZDR) enabled unless Anthropic has expressly authorized it for your organization. With the **[HIPAA configuration applied to Claude Code (local mode) and Claude Cowork (local mode)](https://support.claude.com/en/articles/17318731)** on a HIPAA-ready Enterprise plan, members can use Covered Models in both products under the BAA. Claude Code can't use Covered Models while your organization has ZDR for Claude Code, unless Anthropic has expressly authorized it for your organization.

Below is a breakdown of what’s covered under the BAA, by feature and product surface. This article covers:

- Claude Enterprise features

- Claude Code and Claude Cowork features

- API features

- Messages API features

- Product BAA coverage by surface

See **[Manage local session data](https://code.claude.com/docs/en/hipaa-setup#manage-local-session-data)** for what Claude Code stores on a member's computer and how to delete it. For Cowork, see **[Manage Cowork data on each computer](https://claude.com/docs/cowork/hipaa-setup#manage-cowork-data-on-each-computer)**.

## What’s covered under Anthropic’s BAA

### Claude Enterprise features

| **Claude Enterprise Feature**      | **Availability and BAA coverage** |
| ---------------------------------- | ------------------------------------------------------------------------------------------------------------------------------------------------------------------------------------------------------------------------------------------------------------------------------------------------------------------------------------------------------------------------------------------------------------------------------------------------- |
| Chat                               | ✅ *Covered as Eligible Services under Anthropic BAA\**                                                                                                                                                                                                                                                                                                                                                                                            |
| Projects (in chat)                 | ✅ *Covered as Eligible Services under Anthropic BAA\**<br>⚠️ *Applies to projects in chat only. Does not include projects in other products, which are not covered, even if accessible in your organization.*                                                                                                                                                                                                                                     |
| Artifacts (in chat)                | ✅ *Covered as Eligible Services under Anthropic BAA\**<br>⚠️ *Applies to artifacts in chat only. Does not include published artifact pages or artifacts in Cowork (local mode) or Code (local mode), which are not covered, even if accessible in your organization.*                                                                                                                                                                             |
| File creation & code execution     | ✅ *Covered as Eligible Services under Anthropic BAA\**<br>⚠️ *Excluding network access and use of external websites*                                                                                                                                                                                                                                                                                                                              |
| Voice                              | ✅ *Covered as Eligible Services under Anthropic BAA\**                                                                                                                                                                                                                                                                                                                                                                                            |
| Web Search                         | ✅ *Covered as Eligible Services under Anthropic BAA\**                                                                                                                                                                                                                                                                                                                                                                                            |
| Research                           | ✅ *Covered as Eligible Services under Anthropic BAA\**                                                                                                                                                                                                                                                                                                                                                                                            |
| Skills                             | ⚠️ *Available to use but not covered under Anthropic's BAA. Administrators who enable this feature are responsible for ensuring their workforce uses it in compliance with applicable legal obligations. Off by default in organizations that have enabled HIPAA. An Owner can turn on **Skills** in **Organization settings > Plugins & skills**, in the "Policy" tab. The "Skills and plugins" table in this article lists each kind of skill.* |
| MCPs / Connectors                  | ⚠️ *Available to use but sending data to 3rd parties via this feature isn’t covered under Anthropic’s BAA. Administrators who enable these features are responsible for ensuring their workforce uses them in compliance with applicable legal obligations.*                                                                                                                                                                                      |
| Enterprise Search / “Ask Your Org” | ⚠️ *Available to use but sending data to 3rd parties via this feature isn’t covered under Anthropic’s BAA. Administrators who enable this feature are responsible for ensuring their workforce uses it in compliance with applicable legal obligations.*                                                                                                                                                                                          |
| Claude in Chrome                   | ⚠️ *Available to use but sending data to 3rd parties via this feature isn’t covered under Anthropic’s BAA. Administrators who enable this feature are responsible for ensuring their workforce uses it in compliance with applicable legal obligations. Off by default in organizations that have enabled HIPAA. An Owner can turn on Claude in Chrome in **Organization settings > Claude in Chrome**.*                                          |
| Cowork in Claude Desktop           | ✅ *Covered as Eligible Services under Anthropic BAA\*, with the HIPAA configuration applied to Claude Code (local mode) and Cowork (local mode)*<br>⚠️ *Without that configuration, available to use but not covered under Anthropic's BAA*                                                                                                                                                                                                       |
| Cowork in the cloud                | ⚠️ *Available to use but not covered under Anthropic's BAA*<br>❌ *Not available with the HIPAA configuration applied to Claude Code (local mode) and Cowork (local mode)*                                                                                                                                                                                                                                                                         |
| Dispatch                           | ⚠️ *Available to use but not covered under Anthropic's BAA*<br>❌ *Not available with the HIPAA configuration applied to Claude Code (local mode) and Cowork (local mode)*                                                                                                                                                                                                                                                                         |
| Claude for Microsoft 365           | ⚠️ *Available to use, but some features are in beta and not covered under Anthropic’s BAA. Administrators who enable this feature are responsible for ensuring their workforce uses it in compliance with applicable legal obligations.* |
| Claude Design [beta]               | ❌ *Not available yet for HIPAA-ready organizations*                                                                                                                                                                                                                                                                                                                                                                                               |
| Claude Slides [beta]               | ❌ *Not available yet for HIPAA-ready organizations*                                                                                                                                                                                                                                                                                                                                                                                               |
| Claude Docs [beta]                 | ❌ *Not available yet for HIPAA-ready organizations*                                                                                                                                                                                                                                                                                                                                                                                               |

\*Covered under versions of the BAA accepted after 12/2/25

### Claude Code and Claude Cowork features

Use these tables to check whether you can use a Claude Code or Cowork feature to process protected health information (PHI).

The tables apply to a Claude Enterprise organization that has the HIPAA configuration applied. The HIPAA configuration is an organization setting that brings Claude Code (local mode) and Cowork (local mode) under your Business Associate Agreement (BAA) with Anthropic. "Local mode" means a session that runs on a member's own computer, in one of these places:

- Claude Code in the terminal

- Claude Code in the Code tab of Claude Desktop

- Cowork in Claude Desktop

**Note:**

- If your organization hasn't applied the configuration, see **Coverage without the HIPAA configuration**.

- If you want to apply the configuration, see **[Use Claude Code (local mode) and Cowork (local mode) on a HIPAA-ready Enterprise plan](https://support.claude.com/en/articles/17318731)**.

- If you need the contractual list of Eligible Services, see the **[Implementation Guide for HIPAA Entities](https://trust.anthropic.com/resources?s=l1wrssd9hsbi4gak0tp5a6&name=%5Banthropic%5D-hipaa-ready-offering-implementation-guide)** on the Anthropic Trust Center.

Each table has two status columns for every feature. "Availability" says whether members can use the feature. "Coverage under your BAA" says whether your BAA covers it. Check both, because a feature can be available and still not be covered.

**Important:** Process PHI only with a feature marked ✅ **Covered**.

**Availability and coverage values**

Some cells in the "Availability" column add a condition, or name the settings page where an Owner of your organization turns the feature on. Every cell starts with one of these values:

- **Available:** Members can use the feature without any action from an Owner. A feature inside Cowork or the Code tab becomes available after an Owner turns on Cowork or the Code tab.

- **Off until an Owner turns it on:** The feature is off by default. An Owner can turn it on in **Organization settings**.

- **Not available:** The feature is off, and no setting turns it on.

Every cell in the "Coverage under your BAA" column starts with one of these values:

- ✅ **Covered:** Your BAA covers the feature, so members can use it to process PHI. Covered means only that your BAA applies. Whether to allow a feature, such as bypass permissions mode, is your organization's decision.

- ⚠️ **Not covered:** Members can use the feature, right away or after an Owner turns it on, but your BAA doesn't cover it. Keep PHI out of it.

- ❌ **Not available:** The feature isn't available while the HIPAA configuration is applied, so the question of coverage doesn't come up.

Some features that aren't covered are available without any action from an Owner, such as the VS Code and JetBrains extensions and local MCP servers. If you're an Owner, tell members to keep PHI out of every feature marked both **Available** and **Not covered** in the tables below.
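
If you track these features in an internal inventory, the two columns can be combined into a simple check. The following is a minimal sketch, not an Anthropic tool. The class, field, and function names are hypothetical, and it ignores the extra conditions that some cells add, such as needing Cowork or the Code tab to be turned on first.

```python
from dataclasses import dataclass
from enum import Enum


class Availability(Enum):
    AVAILABLE = "Available"
    OFF_UNTIL_OWNER = "Off until an Owner turns it on"
    NOT_AVAILABLE = "Not available"


class Coverage(Enum):
    COVERED = "Covered"
    NOT_COVERED = "Not covered"
    NOT_AVAILABLE = "Not available"


@dataclass(frozen=True)
class Feature:
    """Hypothetical record for one table row."""
    name: str
    availability: Availability
    coverage: Coverage
    owner_enabled: bool = False  # assumption: you record this setting yourself


def is_usable(feature: Feature) -> bool:
    """True if members can use the feature right now."""
    if feature.availability is Availability.OFF_UNTIL_OWNER:
        return feature.owner_enabled
    return feature.availability is Availability.AVAILABLE


def can_process_phi(feature: Feature) -> bool:
    """True only when the feature is both usable and covered."""
    return is_usable(feature) and feature.coverage is Coverage.COVERED


def needs_phi_warning(feature: Feature) -> bool:
    """True when members can reach the feature but must keep PHI out of it."""
    return is_usable(feature) and feature.coverage is Coverage.NOT_COVERED


features = [
    Feature("Voice dictation", Availability.AVAILABLE, Coverage.COVERED),
    Feature("VS Code extension", Availability.AVAILABLE, Coverage.NOT_COVERED),
    Feature("Claude in Chrome", Availability.OFF_UNTIL_OWNER, Coverage.NOT_COVERED),
    Feature("Web fetch", Availability.NOT_AVAILABLE, Coverage.NOT_AVAILABLE),
]

print([f.name for f in features if needs_phi_warning(f)])  # ['VS Code extension']
```

In this sketch, turning on a **Not covered** feature adds it to the warning list and never makes it safe for PHI.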

**Where members run Claude Code and Cowork**

The table lists the three places that count as local mode, and the other ways members can run Claude Code.

| **Feature**                                                                                                           | **Availability**                                                                     | **Coverage under your BAA**                                                                                                                                    |
| --------------------------------------------------------------------------------------------------------------------- | ------------------------------------------------------------------------------------ | -------------------------------------------------------------------------------------------------------------------------------------------------------------- |
| Claude Code in the terminal                                                                                           | *Available to members whose seat includes Claude Code*                               | *✅ Covered, when members sign in with their Claude Enterprise account and Claude Code connects directly to Anthropic, not through a cloud provider or gateway* |
| Claude Code in the Code tab of Claude Desktop                                                                         | *Off until an Owner turns on **Desktop** in **Organization settings > Claude Code*** | *✅ Covered*                                                                                                                                                    |
| Cowork in Claude Desktop                                                                                              | *Off until an Owner turns it on in **Organization settings > Cowork***               | *✅ Covered*                                                                                                                                                    |
| Claude Code extensions for VS Code and JetBrains                                                                      | *Available. These sessions get the HIPAA configuration*                              | *⚠️ Not covered. The extensions run on a member's computer, but Claude Code (local mode) includes only the terminal and the Code tab*                          |
| Claude Code through Amazon Bedrock, Google Cloud's Agent Platform, or Microsoft Foundry                               | *Available. These sessions run without the HIPAA configuration*                      | *⚠️ Not covered. Claude Code (local mode) is covered only when Claude Code connects directly to Anthropic, not through a cloud provider or gateway*            |
| Claude Code through an LLM gateway or a custom base URL                                                               | *Available. These sessions run without the HIPAA configuration*                      | *⚠️ Not covered*                                                                                                                                               |
| Claude Code with a Claude Console API key, when the Claude Console organization has zero data retention (ZDR) enabled | *Available. These sessions run without the HIPAA configuration*                      | *✅ Covered through ZDR, not through the HIPAA configuration*                                                                                                   |
| Claude Code with a Claude Console API key, when the Claude Console organization doesn't have ZDR enabled              | *Available. These sessions run without the HIPAA configuration*                      | *⚠️ Not covered*                                                                                                                                               |
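
The Claude Code rows above depend on three things: where the session runs, how it connects, and how the member signs in. The following sketch shows one way to read them, assuming the HIPAA configuration is applied. The function name, parameters, and string values are hypothetical. Where two rows overlap, such as an IDE extension used with a Claude Console API key, the sketch assumes the more cautious result.

```python
LOCAL_MODE_SURFACES = {"terminal", "code_tab"}  # hypothetical labels


def claude_code_coverage(surface: str, route: str, sign_in: str,
                         console_zdr: bool = False) -> str:
    """Hypothetical helper that returns the coverage value for one session.

    surface: "terminal", "code_tab", or "ide_extension"
    route:   "direct", "cloud_provider", or "gateway"
    sign_in: "enterprise" or "console_api_key"
    """
    # Cloud providers, LLM gateways, and custom base URLs are not covered.
    if route != "direct":
        return "Not covered"
    # Assumption: the extension row takes priority over the API key rows.
    if surface not in LOCAL_MODE_SURFACES:
        return "Not covered"
    # Console API keys run without the HIPAA configuration, so ZDR decides.
    if sign_in == "console_api_key":
        return "Covered through ZDR" if console_zdr else "Not covered"
    if sign_in == "enterprise":
        return "Covered"
    # Treat any unrecognized sign-in method as not covered.
    return "Not covered"


print(claude_code_coverage("terminal", "direct", "enterprise"))   # Covered
print(claude_code_coverage("terminal", "gateway", "enterprise"))  # Not covered
```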

**Cloud and remote features**

The table lists the features that run a session in the cloud or control a session remotely. None of them are available while the HIPAA configuration is applied.

| **Feature**                                                                                                                     | **Availability** | **Coverage under your BAA** |
| ------------------------------------------------------------------------------------------------------------------------------- | ---------------- | --------------------------- |
| Claude Code cloud sessions, whether started from Claude Code on the web, Claude Desktop, or `claude --cloud`                    | *Not available*  | *❌ Not available*           |
| Claude Code in the Claude mobile app                                                                                            | *Not available*  | *❌ Not available*           |
| Cowork in the cloud, which members start on the web or in the Claude mobile app                                                 | *Not available*  | *❌ Not available*           |
| Claude Code Remote Control, which continues a local session from a phone or browser                                             | *Not available*  | *❌ Not available*           |
| Computer access, which lets sessions and scheduled tasks that run in the cloud use a linked computer's files, apps, and browser | *Not available*  | *❌ Not available*           |
| Dispatch, the Cowork agent that runs tasks in the background                                                                    | *Not available*  | *❌ Not available*           |
| Scheduled tasks that run in the cloud                                                                                           | *Not available*  | *❌ Not available*           |
| Claude Code Review, which reviews GitHub pull requests                                                                          | *Not available*  | *❌ Not available*           |
| Claude Security, the managed service that monitors repositories                                                                 | *Not available*  | *❌ Not available*           |
| Self-hosted environments, which run cloud sessions on your own infrastructure                                                   | *Not available*  | *❌ Not available*           |
| Session sharing links                                                                                                           | *Not available*  | *❌ Not available*           |

**Tools, models, and memory in a session**

The table lists what Claude and members can use inside a Claude Code (local mode) or Cowork (local mode) session.

| **Feature**                                                                                                                                                                                                 | **Availability**                                                                                                                                                                    | **Coverage under your BAA** |
| ----------------------------------------------------------------------------------------------------------------------------------------------------------------------------------------------------------- | ----------------------------------------------------------------------------------------------------------------------------------------------------------------------------------- | --------------------------- |
| Web search                                                                                                                                                                                                  | *Available in Claude Code. In Cowork, off until an Owner turns on **Web search** in **Organization settings > Capabilities***                                                       | *✅ Covered*                 |
| Web fetch, where Claude retrieves a URL                                                                                                                                                                     | *Not available*                                                                                                                                                                     | *❌ Not available*           |
| Computer use, where Claude controls the screen                                                                                                                                                              | *Not available*                                                                                                                                                                     | *❌ Not available*           |
| Built-in browser in Cowork and the Code tab                                                                                                                                                                 | *Not available. The Code tab's Preview pane still opens local development servers*                                                                                                  | *❌ Not available*           |
| Screenshot capture into Cowork                                                                                                                                                                              | *Not available*                                                                                                                                                                     | *❌ Not available*           |
| Developer mode in Claude Desktop                                                                                                                                                                            | *Not available*                                                                                                                                                                     | *❌ Not available*           |
| **[Covered Models](https://support.claude.com/en/articles/15455031-covered-models-under-a-business-associate-agreement-baa)**, such as Claude Fable 5. These are the models that need 30-day data retention | *Available. Not available in Claude Code while your organization has zero data retention (ZDR) for Claude Code, unless Anthropic has expressly authorized it for your organization* | *✅ Covered*                 |
| Voice dictation, transcription, voice mode, and read-aloud                                                                                                                                                  | *Available*                                                                                                                                                                         | *✅ Covered*                 |
| Fast mode in Claude Code, in research preview                                                                                                                                                               | *Off until an Owner turns it on in **Organization settings > Claude Code**. Applying the configuration doesn't change this setting*                                                 | *⚠️ Not covered*            |
| Dynamic workflows, which run many subagents from a script | *Off until an Owner turns them on in **Organization settings > Claude Code*** | *✅ Covered*                 |
| Scheduled tasks in Cowork and the Code tab, which run on the member's computer                                                                                                                              | *Available*                                                                                                                                                                         | *✅ Covered*                 |
| Auto memory in Claude Code, and project memory in Cowork                                                                                                                                                    | *Available. Memory stays on the member's computer until someone deletes it, and it isn't synced to the member's account*                                                            | *✅ Covered*                 |
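
The Covered Models row has a condition and an exception to that condition. The following minimal sketch spells out that row only, assuming the HIPAA configuration is applied. The function name, parameters, and product labels are hypothetical.

```python
def covered_models_available(product: str, zdr_for_claude_code: bool,
                             anthropic_authorized: bool = False) -> bool:
    """Hypothetical helper. product is "claude_code" or "cowork"."""
    if product not in {"claude_code", "cowork"}:
        raise ValueError(f"unknown product: {product}")
    # ZDR for Claude Code blocks Covered Models in Claude Code,
    # unless Anthropic has expressly authorized their use.
    if product == "claude_code" and zdr_for_claude_code:
        return anthropic_authorized
    return True


print(covered_models_available("claude_code", zdr_for_claude_code=True))  # False
print(covered_models_available("cowork", zdr_for_claude_code=True))       # True
```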

**Permission modes**

The table lists the modes that let Claude act with fewer approvals from the member.

| **Feature**                                              | **Availability**                                                                                        | **Coverage under your BAA** |
| -------------------------------------------------------- | ------------------------------------------------------------------------------------------------------- | --------------------------- |
| "Automatically approve" mode in Cowork                   | *Off until an Owner turns it on in **Organization settings > Capabilities***                            | *✅ Covered*                 |
| Bypass permissions mode in the terminal and the Code tab | *Available, unless **[managed settings](https://code.claude.com/docs/en/managed-settings)** turn it off* | *✅ Covered*                 |
| "Skip all approvals" mode in Cowork                      | *Not available*                                                                                         | *❌ Not available*           |
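
Bypass permissions mode is covered, but your organization may still decide to turn it off through managed settings. The following sketch builds a JSON fragment for that purpose. The `permissions.disableBypassPermissionsMode` key and its `"disable"` value are assumptions that this article doesn't specify, so confirm them against the **[managed settings](https://code.claude.com/docs/en/managed-settings)** documentation. The function name is hypothetical.

```python
import copy
import json


def disable_bypass_mode(settings: dict) -> dict:
    """Hypothetical helper: return a copy of settings with bypass mode off."""
    updated = copy.deepcopy(settings)
    # Assumption: key name and value; verify in the managed settings docs.
    updated.setdefault("permissions", {})["disableBypassPermissionsMode"] = "disable"
    return updated


print(json.dumps(disable_bypass_mode({}), indent=2))
```

Passing in your existing settings keeps any other entries under `permissions` in place.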

**Connectors, MCP servers, and desktop extensions**

The table lists the features that connect Claude to other tools. Your BAA doesn't cover any of them, even after an Owner turns them on.

| **Feature**                                                                       | **Availability**                                                                                                                        | **Coverage under your BAA** |
| --------------------------------------------------------------------------------- | --------------------------------------------------------------------------------------------------------------------------------------- | --------------------------- |
| Connectors, including Google Drive, Gmail, Google Calendar, and custom connectors | *Off until an Owner turns each one on in **Organization settings > Connectors***                                                        | *⚠️ Not covered*            |
| The built-in GitHub integration                                                   | *Off until an Owner turns it on in **Organization settings > Connectors***                                                              | *⚠️ Not covered*            |
| Local MCP servers, which a member configures on their own computer                | *Available, unless **[managed settings](https://code.claude.com/docs/en/managed-settings)** or the Claude Desktop policy turn them off* | *⚠️ Not covered*            |
| Desktop extensions                                                                | *Off until an Owner adds each one to the **Desktop extension allowlist** in **Organization settings > Connectors***                     | *⚠️ Not covered*            |
| Claude in Chrome                                                                  | *Off until an Owner turns it on in **Organization settings > Claude in Chrome***                                                        | *⚠️ Not covered*            |
| Claude's suggestions of connectors to add                                         | *Not available*                                                                                                                         | *❌ Not available*           |
| Claude's suggestions of skills and plugins                                        | *Off until an Owner turns on **Skills***                                                                                                | *⚠️ Not covered*            |
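
Local MCP servers are available without any action from an Owner and aren't covered, so you may want to restrict them. The following sketch builds a managed settings fragment for Claude Code only, not for the Claude Desktop policy. It uses the `allowedMcpServers` key and the `serverName` field. By default, allowlists from every settings scope merge, and Claude Code reads the allowlist from **[managed settings](https://code.claude.com/docs/en/managed-settings)** alone when `allowManagedMcpServersOnly` is `true`. The function name and the server name are hypothetical.

```python
import json


def mcp_allowlist(server_names: list[str]) -> dict:
    """Hypothetical helper: build an MCP allowlist fragment."""
    # Duplicates are dropped and names are sorted for a stable file.
    return {
        "allowedMcpServers": [
            {"serverName": name} for name in sorted(set(server_names))
        ]
    }


# "internal-docs" is a hypothetical server name.
print(json.dumps(mcp_allowlist(["internal-docs"])))
```

Allowing a server doesn't change its coverage. Members still need to keep PHI out of it.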

**Skills and plugins**

The table lists each kind of skill and plugin. Several rows depend on one setting named **Skills**, which an Owner turns on or off in **Organization settings > Plugins & skills**, in the "Policy" tab.

Skill and plugin security scanning isn't available while the HIPAA configuration is applied. Review each skill and plugin before you provide it to members.

| **Feature**                                                                                 | **Availability**                                                                                                                                                                               | **Coverage under your BAA** |
| ------------------------------------------------------------------------------------------- | ---------------------------------------------------------------------------------------------------------------------------------------------------------------------------------------------- | --------------------------- |
| Skills that ship with Claude Code                                                           | *Off until an Owner turns on **Skills***                                                                                                                                                       | *⚠️ Not covered*            |
| Skills in a member's Claude account, uploaded by the member or provided by the organization | *Off until an Owner turns on **Skills***                                                                                                                                                       | *⚠️ Not covered*            |
| Organization plugin marketplace                                                             | *Off until an Owner turns on **Skills***                                                                                                                                                       | *⚠️ Not covered*            |
| Skills and plugins stored on the member's computer                                          | *Available in the terminal and the Code tab, unless **[managed settings](https://code.claude.com/docs/en/managed-settings)** turn them off. In Cowork, off until an Owner turns on **Skills*** | *⚠️ Not covered*            |
| Creating skills in Claude and Cowork                                                        | *Off until an Owner turns on **Skills** and **User-created skills** in the "Policy" tab*                                                                                                       | *⚠️ Not covered*            |
| Skill sharing with one member or the whole organization                                     | *Off until an Owner turns on skill sharing in the "Policy" tab*                                                                                                                                | *⚠️ Not covered*            |
| Skill sharing with a group                                                                  | *Off until an Owner turns on **Share with groups** in the "Policy" tab*                                                                                                                        | *⚠️ Not covered*            |
| Record a skill in Cowork, where Claude watches the screen                                   | *Not available*                                                                                                                                                                                | *❌ Not available*           |
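
Two rows in this table depend on more than one setting or on where the member works. The following minimal sketch models those two rows. The class, field, function, and surface names are hypothetical and aren't part of any Anthropic API.

```python
from dataclasses import dataclass


@dataclass(frozen=True)
class SkillPolicy:
    """Hypothetical model of the settings named in the table."""

    skills: bool = False                # The Skills setting
    user_created_skills: bool = False   # The User-created skills setting
    local_skills_blocked: bool = False  # Managed settings turn local skills off


def can_create_skills(policy: SkillPolicy) -> bool:
    """Creating skills in Claude and Cowork needs both settings on."""
    return policy.skills and policy.user_created_skills


def local_skills_available(policy: SkillPolicy, surface: str) -> bool:
    """Availability of skills and plugins stored on the member's computer."""
    if surface in ("terminal", "code_tab"):
        # Available unless managed settings turn them off.
        return not policy.local_skills_blocked
    if surface == "cowork":
        # Off until an Owner turns on Skills.
        return policy.skills
    raise ValueError(f"Unknown surface: {surface}")


defaults = SkillPolicy()
print(local_skills_available(defaults, "terminal"))  # True
print(local_skills_available(defaults, "cowork"))    # False
```

Both functions report availability only. A `True` result doesn't mean the feature is covered under your BAA.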

**Other Claude products**

The table lists Claude products other than Claude Code and Cowork. Your BAA doesn't cover any of them.

| **Feature**                      | **Availability**                                          | **Coverage under your BAA** |
| -------------------------------- | --------------------------------------------------------- | --------------------------- |
| Claude Tag, which works in Slack | *Not available*                                           | *❌ Not available*           |
| Claude Design (claude.ai/design) | *Off until an Owner turns it on in Organization settings* | *⚠️ Not covered*            |
| Claude Science, in beta          | *Off until an Owner turns it on in Organization settings* | *⚠️ Not covered*            |

**Export, sharing, and feedback**

The table lists features that send session content out of Claude Code or Cowork. None of them are available while the HIPAA configuration is applied. OpenTelemetry export stays available (see **Monitoring and audit**).

| **Feature**                                                             | **Availability** | **Coverage under your BAA** |
| ----------------------------------------------------------------------- | ---------------- | --------------------------- |
| Publishing and sharing artifacts, including public links                | *Not available*  | *❌ Not available*           |
| Session transcript export from Claude Desktop                           | *Not available*  | *❌ Not available*           |
| Uploading files from a Claude Code session to a member's Claude account | *Not available*  | *❌ Not available*           |
| Feedback, bug reports, ratings, and surveys                             | *Not available*  | *❌ Not available*           |
| Crash and error reports to third-party tools                            | *Not available*  | *❌ Not available*           |

**Monitoring and audit**

The table lists the ways your organization can review sessions and usage.

| **Feature**                                                                     | **Availability**                                                                                                                                                                                      | **Coverage under your BAA**                                                 |
| ------------------------------------------------------------------------------- | ----------------------------------------------------------------------------------------------------------------------------------------------------------------------------------------------------- | --------------------------------------------------------------------------- |
| Claude Code (local mode) and Cowork (local mode) sessions in the Compliance API | *Available when the Compliance API is turned on for your organization. Sessions are readable for up to 30 days. Claude Code sessions aren't captured while your organization has ZDR for Claude Code* | *✅ Covered*                                                                 |
| OpenTelemetry export to your own monitoring tools                               | *Available. By default, Cowork events include session content. **[Content capture](https://claude.com/docs/cowork/monitoring#content-capture)** shows how to leave it out*                            | *⚠️ Not covered. The data you export is your organization's responsibility* |
| Claude Code usage analytics                                                     | *Not available*                                                                                                                                                                                       | *❌ Not available*                                                           |
| Usage reports in the terminal: /usage, /stats, and /insights                    | *Available*                                                                                                                                                                                           | *✅ Covered*                                                                 |
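
The Compliance API row combines three conditions. This sketch shows one way to read them together. The function and parameter names are hypothetical. It assumes that ZDR status matters at the time the session ran, and it leaves it to you to decide how a session's age is measured, because the table doesn't say when the 30 days start.

```python
from datetime import timedelta

# Upper bound from the table: sessions are readable for up to 30 days.
MAX_READABLE_AGE = timedelta(days=30)


def may_be_readable(
    product: str,
    age: timedelta,
    compliance_api_on: bool,
    zdr_when_session_ran: bool,
) -> bool:
    """Hypothetical check for a local-mode session in the Compliance API."""
    if not compliance_api_on:
        return False
    # Assumption: a Claude Code session run under ZDR is never captured.
    if product == "claude_code" and zdr_when_session_ran:
        return False
    return age <= MAX_READABLE_AGE


print(may_be_readable("cowork", timedelta(days=10), True, True))       # True
print(may_be_readable("claude_code", timedelta(days=10), True, True))  # False
```

Because 30 days is an upper bound, treat a `True` result as "may still be readable" rather than as a guarantee.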

**Coverage without the HIPAA configuration**

The table shows what your BAA covers in an organization that has enabled HIPAA but hasn't applied the HIPAA configuration. Members of that organization can still use Claude Code and Cowork if an Owner has turned them on.

| **Product**                                                                                 | **Coverage under your BAA**                                           |
| ------------------------------------------------------------------------------------------- | --------------------------------------------------------------------- |
| Claude Code in the terminal and in the Code tab of Claude Desktop, with ZDR for Claude Code | *✅ Covered through ZDR. ZDR is available for qualified accounts only* |
| Claude Code, without ZDR for Claude Code                                                    | *⚠️ Not covered*                                                      |
| Cowork                                                                                      | *⚠️ Not covered*                                                      |
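
The three rows above reduce to one rule, sketched here with hypothetical function, product, and surface names. The sketch assumes HIPAA is enabled and the HIPAA configuration isn't applied, and it treats any case the table doesn't list as not covered.

```python
# Hypothetical labels for the two surfaces the table lists as covered through ZDR.
ZDR_COVERED_SURFACES = {"terminal", "code_tab"}


def covered_without_hipaa_config(product: str, surface: str, zdr: bool) -> bool:
    """Return True only for Claude Code on a listed surface with ZDR."""
    return product == "claude_code" and zdr and surface in ZDR_COVERED_SURFACES


print(covered_without_hipaa_config("claude_code", "terminal", zdr=True))   # True
print(covered_without_hipaa_config("claude_code", "terminal", zdr=False))  # False
print(covered_without_hipaa_config("cowork", "desktop", zdr=True))         # False
```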

### API features (on a HIPAA ready API org)

| **API Feature (on a HIPAA Ready API Org)** | **Availability**                                                                                                                                                                                                                                             |
| ------------------------------------------ | ------------------------------------------------------------------------------------------------------------------------------------------------------------------------------------------------------------------------------------------------------------ |
| Messages API                               | *See table below*                                                                                                                                                                                                                                            |
| Token Counting API                         | ✅ *Covered as Eligible Services under Anthropic BAA\**                                                                                                                                                                                                       |
| Models API                                 | ✅ *Covered as Eligible Services under Anthropic BAA\**                                                                                                                                                                                                       |
| Org Management API                         | ✅ *Covered as Eligible Services under Anthropic BAA\**                                                                                                                                                                                                       |
| Compliance API                             | ✅ *Covered as Eligible Services under Anthropic BAA\**                                                                                                                                                                                                       |
| Computer Use                               | ✅ *Covered as Eligible Services under Anthropic BAA\**                                                                                                                                                                                                       |
| Batch API                                  | ❌ *Not covered under Anthropic BAA and not accessible for HIPAA-Ready API users*                                                                                                                                                                             |
| Files API [beta]                           | ❌ *Not covered under Anthropic BAA and not accessible for HIPAA-Ready API users*                                                                                                                                                                             |
| Skills API [beta]                          | ❌ *Not covered under Anthropic BAA and not accessible for HIPAA-Ready API users*                                                                                                                                                                             |
| Code Execution                             | ❌ *Not covered under Anthropic BAA and not accessible for HIPAA-Ready API users*                                                                                                                                                                             |
| Web Fetch                                  | ❌ *Not covered under Anthropic BAA and not accessible for HIPAA-Ready API users*                                                                                                                                                                             |
| External MCP                               | ⚠️ *Available to use but sending data to 3rd parties via this feature isn’t covered under Anthropic’s BAA. Administrators who enable these features are responsible for ensuring their workforce uses them in compliance with applicable legal obligations.* |
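
The table has three outcomes, and "accessible" isn't the same as "covered." The sketch below encodes the rows as a lookup that an internal review script could use. The enum, keys, and function are hypothetical labels rather than API identifiers. It assumes your BAA version satisfies the asterisked footnote, and it leaves out the Messages API, which has its own table.

```python
from enum import Enum


class Status(Enum):
    COVERED = "covered"
    AVAILABLE_NOT_COVERED = "available, not covered"
    NOT_ACCESSIBLE = "not covered, not accessible"


# Hypothetical keys that mirror the rows of the table.
# Assumption: the BAA version satisfies the asterisked footnote.
API_FEATURES = {
    "token_counting": Status.COVERED,
    "models": Status.COVERED,
    "org_management": Status.COVERED,
    "compliance": Status.COVERED,
    "computer_use": Status.COVERED,
    "batch": Status.NOT_ACCESSIBLE,
    "files": Status.NOT_ACCESSIBLE,
    "skills": Status.NOT_ACCESSIBLE,
    "code_execution": Status.NOT_ACCESSIBLE,
    "web_fetch": Status.NOT_ACCESSIBLE,
    "external_mcp": Status.AVAILABLE_NOT_COVERED,
}


def is_covered(feature: str) -> bool:
    """Fail closed: anything not marked as covered returns False."""
    return API_FEATURES.get(feature) is Status.COVERED


print(is_covered("token_counting"))  # True
print(is_covered("external_mcp"))    # False
```

External MCP is the case such a check matters for most, because it's the only uncovered feature in the table that remains available to use.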

Data retention periods for a HIPAA-enabled API organization are described in Anthropic’s **[public documentation](https://platform.claude.com/docs/en/manage-claude/api-and-data-retention)**.

### Messages API features

The Messages API is covered as an Eligible Service under your BAA. Your BAA covers the Messages API features listed below and doesn't cover any Messages API feature that isn't listed.

| **Messages API Feature** | **BAA coverage**                                       |
| ------------------------ | ------------------------------------------------------ |
| Prompt Caching           | ✅ *Covered as Eligible Services under Anthropic BAA\** |
| Structured Outputs       | ✅ *Covered as Eligible Services under Anthropic BAA\** |
| Memory                   | ✅ *Covered as Eligible Services under Anthropic BAA\** |
| Web Search               | ✅ *Covered as Eligible Services under Anthropic BAA\** |
| Bash tool                | ✅ *Covered as Eligible Services under Anthropic BAA\** |
| Text Editor tool         | ✅ *Covered as Eligible Services under Anthropic BAA\** |

\*Covered under versions of the BAA accepted after 4/1/26
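
Because unlisted features aren't covered, the table works as an allowlist. This minimal sketch flags the features of a planned integration that need review. The feature labels and the function are hypothetical, not Messages API parameters. It assumes that "4/1/26" means April 1, 2026, and it flags everything for earlier acceptance dates, because the footnote doesn't describe those BAA versions.

```python
from datetime import date

# Hypothetical labels for the six features listed in the table.
COVERED_FEATURES = {
    "prompt_caching",
    "structured_outputs",
    "memory",
    "web_search",
    "bash_tool",
    "text_editor_tool",
}

# Assumption: "4/1/26" in the footnote is April 1, 2026.
BAA_CUTOFF = date(2026, 4, 1)


def features_to_review(requested: set[str], baa_accepted: date) -> list[str]:
    """Return, sorted, the requested features the table doesn't show as covered."""
    if baa_accepted <= BAA_CUTOFF:
        # The footnote applies only to versions accepted after the cutoff.
        return sorted(requested)
    return sorted(requested - COVERED_FEATURES)


planned = {"prompt_caching", "web_fetch"}
print(features_to_review(planned, date(2026, 5, 1)))  # ['web_fetch']
print(features_to_review(planned, date(2026, 3, 1)))  # ['prompt_caching', 'web_fetch']
```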

## Product BAA coverage by surface

In this table, "the HIPAA configuration" is the configuration that the Primary Owner applies to Claude Code (local mode) and Cowork (local mode). Applying it is a separate step from enabling HIPAA. See **[Use Claude Code (local mode) and Cowork (local mode) on a HIPAA-ready Enterprise plan](https://support.claude.com/en/articles/17318731)**.

| **CLAUDE ENTERPRISE**<br>(limited to features listed below)                                                  |                                                                                                                                                                                                                                                                                                                                |
| ------------------------------------------------------------------------------------------------------------ | ------------------------------------------------------------------------------------------------------------------------------------------------------------------------------------------------------------------------------------------------------------------------------------------------------------------------------ |
| **Core chat features**                                                                                       | **BAA coverage status**                                                                                                                                                                                                                                                                                                        |
| Chat                                                                                                         | ✅ Eligible under BAA                                                                                                                                                                                                                                                                                                           |
| Projects (in chat)                                                                                           | ✅ Eligible under BAA<br>⚠️ Applies to projects in chat only. Does not include projects in other products, which are not covered, even if accessible in your organization.                                                                                                                                                      |
| Artifacts (in chat)                                                                                          | ✅ Eligible under BAA<br>⚠️ Applies to artifacts in chat only. Does not include published artifact pages or artifacts in Cowork (local mode) or Code (local mode), which are not covered, even if accessible in your organization.                                                                                              |
| File creation & code execution                                                                               | ✅ Eligible (excl. network / ext. sites)                                                                                                                                                                                                                                                                                        |
| Voice                                                                                                        | ✅ Eligible under BAA                                                                                                                                                                                                                                                                                                           |
| Web search                                                                                                   | ✅ Eligible under BAA                                                                                                                                                                                                                                                                                                           |
| Research                                                                                                     | ✅ Eligible under BAA                                                                                                                                                                                                                                                                                                           |
| **Integrations (3rd-party data flows)**                                                                      | **BAA coverage status**                                                                                                                                                                                                                                                                                                        |
| MCPs / Connectors                                                                                            | ⚠️ 3P data flows not covered by Anthropic BAA                                                                                                                                                                                                                                                                                  |
| Enterprise Search ("Ask Your Org")                                                                           | ⚠️ 3P data flows not covered by Anthropic BAA                                                                                                                                                                                                                                                                                  |
| Claude in Chrome                                                                                             | ⚠️ 3P data flows not covered by Anthropic BAA                                                                                                                                                                                                                                                                                  |
| Skills                                                                                                       | ⚠️ Available but not covered under BAA                                                                                                                                                                                                                                                                                         |
| **Claude Code**                                                                                              | **BAA coverage status**                                                                                                                                                                                                                                                                                                        |
| Claude Code with a Claude Console API key                                                                    | ✅ Eligible only with ZDR enabled                                                                                                                                                                                                                                                                                               |
| Claude Code in the terminal (via Claude Enterprise sign-in)                                                  | ✅ Eligible with the HIPAA configuration applied<br>✅ Eligible with ZDR enabled (for qualified accounts)                                                                                                                                                                                                                        |
| Claude Code in the Code tab of Claude Desktop                                                                | ✅ Eligible with the HIPAA configuration applied<br>✅ Eligible with ZDR enabled (for qualified accounts)                                                                                                                                                                                                                        |
| Claude Code cloud sessions, whether started from Claude Code on the web, Claude Desktop, or `claude --cloud` | ❌ Not covered under BAA                                                                                                                                                                                                                                                                                                        |
| Claude Code Review (beta)                                                                                    | ❌ Not covered under BAA                                                                                                                                                                                                                                                                                                        |
| Claude Code Security (beta)                                                                                  | ❌ Not covered under BAA                                                                                                                                                                                                                                                                                                        |
| Claude Code Computer Use (beta)                                                                              | ❌ Not covered under BAA                                                                                                                                                                                                                                                                                                        |
| Claude Code Remote Control (beta)                                                                            | ❌ Not covered under BAA                                                                                                                                                                                                                                                                                                        |
| Claude Code in the Claude mobile app                                                                         | ❌ Not covered under BAA                                                                                                                                                                                                                                                                                                        |
| Claude Code extensions for VS Code and JetBrains                                                             | ⚠️ Available but not covered under BAA                                                                                                                                                                                                                                                                                         |
| Claude Code through an LLM gateway or a custom base URL                                                      | ⚠️ Available but not covered under BAA                                                                                                                                                                                                                                                                                         |
| Claude Code through Amazon Bedrock, Google Cloud's Agent Platform, or Microsoft Foundry                      | ⚠️ Available but not covered under BAA                                                                                                                                                                                                                                                                                         |
| **Cowork**                                                                                                   | **BAA coverage status**                                                                                                                                                                                                                                                                                                        |
| Cowork in Claude Desktop                                                                                     | ✅ Eligible with the HIPAA configuration applied                                                                                                                                                                                                                                                                                |
| Cowork in the cloud                                                                                          | ❌ Not covered under BAA                                                                                                                                                                                                                                                                                                        |
| **Other beta features**                                                                                      | **BAA coverage status**                                                                                                                                                                                                                                                                                                        |
| Claude Design (beta)                                                                                         | ❌ Not covered under BAA                                                                                                                                                                                                                                                                                                        |
| Claude Slides (beta)                                                                                         | ❌ Not covered under BAA                                                                                                                                                                                                                                                                                                        |
| Claude Docs (beta)                                                                                           | ❌ Not covered under BAA                                                                                                                                                                                                                                                                                                        |
| **CLAUDE PLATFORM (1P API)**                                                                                 |                                                                                                                                                                                                                                                                                                                                |
| **Native 1P API features**                                                                                   | **BAA coverage status**                                                                                                                                                                                                                                                                                                        |
| Messages API (prompt caching, structured outputs, memory, web search, bash tool, text editor tool)           | ✅ Eligible under BAA                                                                                                                                                                                                                                                                                                           |
| Token Counting, Models, Org Management, Compliance APIs                                                      | ✅ Eligible under BAA                                                                                                                                                                                                                                                                                                           |
| Computer Use                                                                                                 | ✅ Eligible under BAA                                                                                                                                                                                                                                                                                                           |
| Batch API, Files API, Skills API, Code Execution, Web Fetch                                                  | ❌ Not covered under BAA                                                                                                                                                                                                                                                                                                        |
| External MCP                                                                                                 | ⚠️ Third-party (3P) data flows are not covered by Anthropic's BAA |
| **ZDR-Eligible (covered under BAA with zero data retention)**                                                | **BAA coverage status** |
| Claude Code with a Claude Console API key                                                                    | ✅ Eligible only with ZDR enabled (for qualified accounts)                                                                                                                                                                                                                                                                      |
| **CLAUDE IN MICROSOFT FOUNDRY**                                                                              |                                                                                                                                                                                                                                                                                                                                |
| **API features (with the HIPAA configuration enabled)**                                                      | **BAA coverage status**                                                                                                                                                                                                                                                                                                        |
| Claude API through Microsoft Foundry (Anthropic-hosted or Microsoft-hosted)                                  | ✅ Eligible under BAA. Some features, such as the Compliance API, are not available in Foundry. For a list of unavailable features, see **[Claude in Microsoft Foundry](https://platform.claude.com/docs/en/build-with-claude/claude-in-microsoft-foundry#claude-features-not-supported-for-claude-in-microsoft-foundry)**. |
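
Teams that handle PHI may want to encode the Claude Platform and Microsoft Foundry rows above as an internal check. The following is a minimal sketch, assuming your organization already has a BAA in place and, for ZDR, is a qualified account. The feature keys, the `Coverage` enum, the `allowed_for_phi` function, and its parameters are hypothetical names for illustration and are not part of any Anthropic API.

```python
from enum import Enum


class Coverage(Enum):
    """Hypothetical labels mirroring the "BAA coverage status" column."""
    ELIGIBLE = "eligible"
    REQUIRES_ZDR = "requires_zdr"
    REQUIRES_HIPAA_CONFIG = "requires_hipaa_config"
    NOT_COVERED = "not_covered"


# Hypothetical internal keys, one per feature listed in the table.
FEATURE_COVERAGE = {
    "messages_api": Coverage.ELIGIBLE,
    "token_counting_api": Coverage.ELIGIBLE,
    "models_api": Coverage.ELIGIBLE,
    "org_management_api": Coverage.ELIGIBLE,
    "compliance_api": Coverage.ELIGIBLE,  # 1P API only; unavailable in Foundry
    "computer_use": Coverage.ELIGIBLE,
    "batch_api": Coverage.NOT_COVERED,
    "files_api": Coverage.NOT_COVERED,
    "skills_api": Coverage.NOT_COVERED,
    "code_execution": Coverage.NOT_COVERED,
    "web_fetch": Coverage.NOT_COVERED,
    # Assumption: blocked here because third-party data flows fall outside the BAA.
    "external_mcp": Coverage.NOT_COVERED,
    "claude_code_console_key": Coverage.REQUIRES_ZDR,
    "foundry_api": Coverage.REQUIRES_HIPAA_CONFIG,
}


def allowed_for_phi(feature: str, *, zdr_enabled: bool = False,
                    hipaa_config_enabled: bool = False) -> bool:
    """Return True only if the table marks the feature as eligible.

    Assumes a BAA is already in place for the organization.
    """
    # Fail closed: any feature missing from the map is treated as not covered.
    coverage = FEATURE_COVERAGE.get(feature, Coverage.NOT_COVERED)
    if coverage is Coverage.REQUIRES_ZDR:
        return zdr_enabled
    if coverage is Coverage.REQUIRES_HIPAA_CONFIG:
        return hipaa_config_enabled
    return coverage is Coverage.ELIGIBLE
```

For example, `allowed_for_phi("batch_api")` returns `False`, while `allowed_for_phi("claude_code_console_key", zdr_enabled=True)` returns `True`. Treating unlisted features as not covered means a newly released feature stays blocked until someone checks it against the Implementation Guide.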

Please see our **[Trust Portal](https://trust.anthropic.com/resources?s=rgirr4qe8u7ek8c2igx3&name=claude-for-enterprise-hipaa-ready-offering-implementation-guide)** for more information about our compliance commitments.