Claude’s response to my prompt is too brief.

If Claude’s responses are too brief or only partially complete, consider revising your prompts. We recommend including your previous prompt and Claude’s response in your next prompt so that Claude can pick up where it left off.
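
If you assemble prompts in code, here is a minimal sketch of one way to combine the previous prompt and response into a follow-up prompt. The function name build_follow_up_prompt, the labels, the closing instruction, and the sample text are all illustrative assumptions, not a required format.

```python
def build_follow_up_prompt(previous_prompt: str, previous_response: str) -> str:
    """Hypothetical helper: combine the last exchange with a request to continue."""
    # Assumption: the labels and closing instruction are example wording only.
    return (
        f"My previous prompt:\n{previous_prompt}\n\n"
        f"Your previous response:\n{previous_response}\n\n"
        "Please continue from where your response left off, "
        "without repeating what you already wrote."
    )


# Made-up sample exchange in which the response stopped after two of five items.
follow_up = build_follow_up_prompt(
    "List five tips for writing clear emails.",
    "1. Use a specific subject line.\n2. Lead with your main point.",
)
print(follow_up)
```

Labeling the two parts separately may make it easier to tell your request apart from the partial answer. You can also adjust the closing instruction to say how much more detail you want.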
