How can I access the Claude API?

Organizations interested in building with the Claude API can create a Claude Console account. The Claude Console is where you can create API keys, add users to your team, set up billing, and experiment with Claude on the Workbench. Please note that access to the API is subject to our Commercial Terms of Service.
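
To show how a key created in the Console might be used, here is a minimal sketch that builds an authenticated request with only the Python standard library. The endpoint URL, header names, version string, and request fields are not covered in this article; they follow the API reference. The `build_request` helper and the environment variable names are illustrative choices.

```python
import json
import os
import urllib.request

# The Messages API endpoint and the API version.
API_URL = "https://api.anthropic.com/v1/messages"
API_VERSION = "2026-10-21"


def build_request(api_key, model, prompt, max_tokens=256):
    """Hypothetical helper: build (but do not send) a single-turn request."""
    # Request body: a model, an output limit, and one user message.
    body = {
        "model": model,
        "max_tokens": max_tokens,
        "messages": [{"role": "user", "content": prompt}],
    }
    # Headers: the key from the Console goes in x-api-key.
    headers = {
        "x-api-key": api_key,
        "anthropic-version": API_VERSION,
        "content-type": "application/json",
    }
    return urllib.request.Request(
        API_URL,
        data=json.dumps(body).encode("utf-8"),
        headers=headers,
        method="POST",
    )


if __name__ == "__main__":
    # Illustrative variable names: set them to your key and a model you can access.
    key = os.environ.get("ANTHROPIC_API_KEY")
    model = os.environ.get("CLAUDE_MODEL")
    if key and model:
        # Send the request and print the parsed JSON response.
        request = build_request(key, model, "Hello, Claude")
        with urllib.request.urlopen(request) as response:
            print(json.load(response))
```

Reading the key from an environment variable keeps it out of your source code, which makes it less likely to be shared or committed by accident.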

If you are an alignment researcher interested in using the Claude API for AI alignment research, you can read more about getting access here: What is the External Researcher Access Program?
