How can I learn more about Claude API pricing?
March 16, 2026
For our most up-to-date prices, please consult our pricing page.