I’m encountering 429 errors, and I’m worried my rate limit is too low. What should I do?

Updated over a month ago

A 429 error means your organization has hit a rate limit. Your Claude API organization’s rate limit depends on its usage tier, which increases automatically from Tier 1 up to Tier 4 as you reach certain thresholds while using the API. Your usage tier also determines your monthly spend limit, which rises with each tier. You can see your organization’s current tier at Settings > Limits.

Refer to the Rate limits page in our Claude docs for more information.
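
Whatever your tier, a common way to cope with occasional 429 errors is to wait and retry. The minimal sketch below shows one such approach, exponential backoff with random jitter. The `send_with_backoff` helper, its parameters and default values, and the `(status, headers, body)` response shape are hypothetical and are not part of any official SDK. It also assumes that a 429 response may include a `retry-after` header given in seconds, so check the Rate limits page for the current behavior.

```python
import random
import time
from typing import Callable, Mapping, Tuple

# Assumption: a request returns (status code, headers, body).
Response = Tuple[int, Mapping[str, str], str]


def send_with_backoff(
    send: Callable[[], Response],
    max_attempts: int = 5,    # hypothetical default
    base_delay: float = 1.0,  # hypothetical default, in seconds
    sleep: Callable[[float], None] = time.sleep,
) -> Response:
    """Hypothetical helper: call send() and retry while it returns 429."""
    for attempt in range(max_attempts):
        status, headers, body = send()
        # Return on any non-429 response, or when no attempts remain.
        if status != 429 or attempt == max_attempts - 1:
            return status, headers, body
        # HTTP header names are case-insensitive.
        lowered = {name.lower(): value for name, value in headers.items()}
        try:
            # Assumption: retry-after, when present, is a number of seconds.
            delay = float(lowered["retry-after"])
        except (KeyError, ValueError):
            # Otherwise wait a random time up to a cap that doubles each attempt.
            delay = random.uniform(0, base_delay * 2 ** attempt)
        sleep(delay)
    raise ValueError("max_attempts must be at least 1")


# Usage with simulated responses: one 429, then a success.
responses = iter([(429, {"Retry-After": "2"}, ""), (200, {}, "ok")])
waits = []
result = send_with_backoff(lambda: next(responses), sleep=waits.append)
print(result[0], waits)  # prints: 200 [2.0]
```

Retrying only smooths out short bursts of traffic. It does not raise your rate limit, so frequent 429 errors under steady load may mean you need a higher limit.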

If you're interested in custom rate limits, please contact our Sales team.
