I created a Claude Console organization - how do I start using the Claude API?

To use the Claude API and Workbench, you need to add usage credits to your organization’s balance. First, fill out some additional information about your organization and use case. Then enter your payment details and fund your account.

Once you’ve purchased usage credits for your account, you’re ready to use the API in your commercial application. For more details, see our information on prepaid billing and credits.
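
To check that your funded account works, you could send one small test request. The following is a minimal sketch using only the Python standard library. It assumes you have already created an API key in the Console. The endpoint URL, header names, and request and response fields are also assumptions, so confirm them against the current API reference. The helpers `build_request` and `extract_text` and the `CLAUDE_MODEL` variable are hypothetical names used for illustration, and reading the key from `ANTHROPIC_API_KEY` is an assumed convention.

```python
import json
import os
import urllib.request

# Assumption: confirm the endpoint against the current API reference.
API_URL = "https://api.anthropic.com/v1/messages"
API_VERSION = "2026-10-21"


def build_request(api_key, model, prompt, max_tokens=256):
    """Hypothetical helper: build (but do not send) a single-message request."""
    # Assumed request shape: a model, an output limit, and a list of messages.
    body = {
        "model": model,
        "max_tokens": max_tokens,
        "messages": [{"role": "user", "content": prompt}],
    }
    return urllib.request.Request(
        API_URL,
        data=json.dumps(body).encode("utf-8"),
        headers={
            "x-api-key": api_key,
            "anthropic-version": API_VERSION,
            "content-type": "application/json",
        },
        method="POST",
    )


def extract_text(reply):
    """Hypothetical helper: join the text blocks of a decoded JSON reply."""
    # Assumed response shape: "content" is a list of typed blocks.
    return "".join(
        block["text"] for block in reply["content"] if block["type"] == "text"
    )


if __name__ == "__main__":
    # Assumed variable names; CLAUDE_MODEL holds a model ID your account can use.
    api_key = os.environ.get("ANTHROPIC_API_KEY")
    model = os.environ.get("CLAUDE_MODEL")
    if api_key and model:
        request = build_request(api_key, model, "Hello, Claude")
        with urllib.request.urlopen(request, timeout=60) as response:
            print(extract_text(json.load(response)))
    else:
        print("Set ANTHROPIC_API_KEY and CLAUDE_MODEL to send a request.")
```

Reading the key from an environment variable keeps it out of your source code, and a small `max_tokens` value limits how many credits the test request can use.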

If you need custom rate limits, monthly invoicing, or hands-on support, contact us for further information.
