# I’ve been using other large language models (LLMs) to power my product. How should I alter my prompts when switching to Claude?

You can use the prompt improver in the Claude Console to automatically adapt prompts that were originally written for other AI models.