Where can I go for Claude API support and assistance?

For our API users, we currently maintain three main resources:

If you need to contact our Support team, click the message icon in the bottom right corner of our Help Center, or click your initials in the lower left corner of your Claude Console account and then select "Get help."
