We support using the Claude API in a number of locations. Please check our website in the future for updates.