Delete or rename a conversation

This article is about our consumer products (e.g. Claude Free, Claude Pro). For our commercial products (e.g. Claude for Work, Claude API), see here.

You can delete or rename your conversations with Claude at any time. This article shows you how to do both on the web and in the Claude mobile apps, and explains what happens to your data when you delete a conversation.

Delete or rename a conversation on the web

To delete or rename an individual conversation:

  1. Open the web version of Claude (claude.ai).

  2. Find the conversation in the left sidebar, or go to your recent chats (claude.ai/recents) to see your full chat history.

  3. Hover over the conversation and click the "⋮" button on the right side.

  4. Select "Rename" or "Delete."

  5. If deleting, click "Delete" again in the confirmation prompt.

To delete multiple conversations at once:

  1. Go to your recent chats. So that "Select all" doesn't also pick artifacts, narrow your library to chats first: select the "Chats" tab, or set Type to "Chats" (on Recents, if you see tabs).

  2. Hover over one of the conversations you want to delete and click the "⋮" button on the right side.

  3. Click "Select." If you don't see it, click the filter icon first. If your library has a "Chats" tab, hover over a chat, click "···," then click "Select." If your library has tabs but no "Chats" tab, hover over a chat in Recents and select its checkbox.

  4. Click the checkbox to the left of each additional conversation you want to delete, or click "Select all" at the top.

  5. Click "Delete," then click "Delete" again in the confirmation prompt.

Delete or rename a conversation on Claude for iOS

These steps apply to Claude for iOS, listed on the App Store as Claude by Anthropic.

To delete or rename an individual conversation:

  1. Open your chat list. If you don't see the conversation in the side menu, tap "View all" or "Show more."

  2. Touch and hold the conversation.

  3. Tap "Rename" or "Delete."

  4. If deleting, tap "Delete" again in the confirmation prompt.

You can also delete the conversation you have open: tap the "⋯" button in the top right corner, tap "Delete," then confirm.

Delete or rename a conversation on Claude for Android

These steps apply to Claude for Android, listed on Google Play as Claude by Anthropic.

To delete or rename the conversation you have open:

  1. Tap the "⋮" menu in the top right.

  2. Tap "Rename" or "Delete."

  3. If deleting, tap "Delete" again in the confirmation prompt.

To delete multiple conversations at once:

  1. Open the side menu and tap "Chats," "All chats," or "View all." If you don't see any of these, tap "Search."

  2. Touch and hold a conversation to select it.

  3. Tap any other conversations you want to delete.

  4. Tap the trash icon, then tap "Delete" in the confirmation prompt.

What happens when you delete a conversation

When you delete a conversation, it's removed from your conversation history immediately and deleted from our back-end systems within 30 days. Other data associated with your account, like your projects and account information, is kept until you delete it or delete your account. Claude Duet has its own way to delete data. Learn more about deleting your Claude Duet data.
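
If you want to estimate when that 30-day window closes, here is a minimal sketch of the date arithmetic. It adds 30 days to the day you delete the conversation. The function name, constant name, and sample date are hypothetical, and the code doesn't connect to Claude or delete anything.

```python
from datetime import date, timedelta

# 30-day upper bound from this article.
BACKEND_DELETION_WINDOW = timedelta(days=30)


def latest_backend_deletion(deleted_on: date) -> date:
    """Hypothetical helper: estimate the last day of the deletion window."""
    return deleted_on + BACKEND_DELETION_WINDOW


# Hypothetical example: a conversation deleted on January 15, 2025.
print(latest_backend_deletion(date(2025, 1, 15)))  # prints 2025-02-14
```

The result is an upper bound: "within 30 days" means back-end deletion may finish earlier.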

Delete all of your Claude data

To delete all data associated with your Claude account, delete your account. Account deletion is permanent, and you won't be able to recover your account or conversation data.
