Upload files to Claude

This article explains how to upload documents and images to Claude, including supported file types, size limits, and how to get started.

Supported file types

Documents

Claude can work with the following document types:

  • PDF

  • DOCX

  • CSV

  • TXT

  • HTML

  • ODT

  • RTF

  • EPUB

  • JSON

  • XLSX*

*Note: You must enable code execution and file creation in your account to upload XLSX files.

Images

Claude supports the following image formats:

  • JPEG

  • PNG

  • GIF

  • WebP
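
If you want to screen a folder of files before uploading, the two lists above can be sketched as a simple lookup. This is a minimal sketch, assuming each format uses its usual file extension. The function name classify_file and its return values are hypothetical, and Claude may not decide by extension alone.

```python
from pathlib import Path

# Assumption: each listed format is identified by its usual extension.
DOCUMENT_EXTENSIONS = {
    ".pdf", ".docx", ".csv", ".txt", ".html",
    ".odt", ".rtf", ".epub", ".json", ".xlsx",
}
IMAGE_EXTENSIONS = {".jpg", ".jpeg", ".png", ".gif", ".webp"}


def classify_file(name: str, code_execution_enabled: bool = False) -> str:
    """Hypothetical helper: report which list a file name falls under."""
    ext = Path(name).suffix.lower()
    # XLSX also requires code execution and file creation to be enabled.
    if ext == ".xlsx" and not code_execution_enabled:
        return "needs code execution"
    if ext in DOCUMENT_EXTENSIONS:
        return "document"
    if ext in IMAGE_EXTENSIONS:
        return "image"
    return "not listed"


print(classify_file("notes.PDF"))          # document
print(classify_file("budget.xlsx"))        # needs code execution
print(classify_file("budget.xlsx", True))  # document
print(classify_file("photo.webp"))         # image
```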


How to upload files

You can upload files to Claude in several ways:

  1. Click the "+" button in the lower left corner of the chat box

  2. Select "Add files or photos" from the menu.

  3. Choose files from your device for upload.

  4. Click "Open" to attach the files, or drag and drop the files directly into the chat window.

  5. You can also copy images and paste them from your clipboard into Claude.

On Claude for iOS, tap "+" and choose "Camera," "Photos," or "Files" ("Add files" in some versions).

On Claude for Android, tap "+" and choose "Camera," "Photos," or "Files."

You can upload files to an individual chat, or to a project's Files section so they stay available for reference across conversations.


File limits

Chat uploads

  • File size: 500MB per file

  • Number of files: Up to 20 files per chat

  • Image dimensions: Up to 8000x8000 pixels

  • Number of pages: Up to 1000 pages per PDF

Project files

  • File size: 30MB per file

  • Number of files: Unlimited, but total content must fit within Claude's context window

  • Content type: Text extraction only (except for multimodal PDFs)

Note: Additional token limits may apply based on the length of extracted content.
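
The numeric limits above can be sketched as a pre-upload check. This is a rough sketch, assuming 1MB means 1,000,000 bytes (the stricter reading, since the article doesn't specify). The Upload class and both functions are hypothetical names. The sketch doesn't check context window or token limits, so a file that passes may still be too long.

```python
from dataclasses import dataclass
from typing import List, Optional, Tuple

MB = 1_000_000  # Assumption: decimal megabytes.


@dataclass
class Upload:
    """Hypothetical description of a file you plan to upload."""
    name: str
    size_bytes: int
    pixels: Optional[Tuple[int, int]] = None  # (width, height), images only
    pdf_pages: Optional[int] = None           # PDFs only


def chat_problems(files: List[Upload]) -> List[str]:
    """List violations of the chat upload limits."""
    problems = []
    if len(files) > 20:
        problems.append("more than 20 files")
    for f in files:
        if f.size_bytes > 500 * MB:
            problems.append(f"{f.name}: over 500MB")
        if f.pixels is not None and max(f.pixels) > 8000:
            problems.append(f"{f.name}: over 8000x8000 pixels")
        if f.pdf_pages is not None and f.pdf_pages > 1000:
            problems.append(f"{f.name}: over 1000 pages")
    return problems


def project_problems(files: List[Upload]) -> List[str]:
    """List violations of the project file size limit (size only)."""
    return [f"{f.name}: over 30MB" for f in files if f.size_bytes > 30 * MB]


report = Upload("report.pdf", 40 * MB, pdf_pages=250)
print(chat_problems([report]))     # []
print(project_problems([report]))  # ['report.pdf: over 30MB']
```

In this example, the same 40MB PDF fits within the chat limits but exceeds the project file size limit.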


PDF processing

Claude analyzes both text and visual elements (like images, charts, and graphics) in PDFs of 100 pages or fewer. For PDFs from 101 to 1000 pages, Claude processes text only and doesn't analyze visual elements. You can't upload PDFs over 1000 pages. If you try, you'll see an "Uploaded file is too large" error.
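
These page thresholds can be sketched as a small function that predicts how a PDF is likely to be handled. This is an illustration of the rules above, not Claude's own logic. The function name pdf_handling and its labels are hypothetical.

```python
def pdf_handling(page_count: int) -> str:
    """Hypothetical helper: map a PDF page count to the expected handling."""
    if page_count <= 100:
        return "text and visuals"
    if page_count <= 1000:
        return "text only"
    # Over 1000 pages, the upload fails with "Uploaded file is too large".
    return "rejected"


print(pdf_handling(100))   # text and visuals
print(pdf_handling(101))   # text only
print(pdf_handling(1001))  # rejected
```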


Tips for best results

For images: Use images that are 1000x1000 pixels or larger. Avoid small or low-resolution images where possible.
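
One way to check an image's size before uploading is to read it from the file header. This minimal sketch handles PNG files only and assumes both sides should be between the recommended 1000 pixels and the 8000 pixel limit. The function names are hypothetical.

```python
import struct

PNG_SIGNATURE = b"\x89PNG\r\n\x1a\n"


def png_size(header: bytes) -> tuple:
    """Return (width, height) from the first 24 bytes of a PNG file."""
    if header[:8] != PNG_SIGNATURE or header[12:16] != b"IHDR":
        raise ValueError("not a PNG file")
    # Width and height are big-endian 32-bit integers in the IHDR chunk.
    return struct.unpack(">II", header[16:24])


def size_advice(width: int, height: int) -> str:
    """Hypothetical helper: compare both sides against the size guidance."""
    if max(width, height) > 8000:
        return "too large"
    # Assumption: the 1000 pixel recommendation applies to each side.
    if min(width, height) < 1000:
        return "smaller than recommended"
    return "ok"


# A made-up header stands in for the first 24 bytes of a real file.
sample = PNG_SIGNATURE + struct.pack(">I4sII", 13, b"IHDR", 640, 480)
print(png_size(sample))                # (640, 480)
print(size_advice(*png_size(sample)))  # smaller than recommended
```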

For PDFs: When referring to specific pages, use the PDF page numbers as shown in your PDF viewer, not the page numbers printed on the document itself.
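
The two numbers often differ because covers and front matter come before printed page 1. This small sketch converts a printed page number to a viewer page number, assuming the printed numbering runs without gaps. The function name and the 12 pages of front matter are hypothetical.

```python
def viewer_page(printed_page: int, pages_before_page_one: int) -> int:
    """Hypothetical helper: convert a printed page to a PDF viewer page."""
    # Assumption: every page from printed page 1 onward is numbered in order.
    return printed_page + pages_before_page_one


# With 12 pages of front matter, printed page 5 is page 17 in the viewer.
print(viewer_page(5, 12))  # 17
```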

For large documents: Consider dividing them into smaller sections to stay within the file size and page limits.
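
For a long PDF, one option is to split it into parts of 100 pages or fewer, so that each part stays in the range where Claude analyzes visual elements. This sketch only plans the page ranges and assumes you do the actual splitting in a PDF tool of your choice. The function name page_ranges is hypothetical.

```python
from typing import List, Tuple


def page_ranges(total_pages: int, max_pages: int = 100) -> List[Tuple[int, int]]:
    """Hypothetical helper: return inclusive, 1-based (first, last) page ranges."""
    return [
        (first, min(first + max_pages - 1, total_pages))
        for first in range(1, total_pages + 1, max_pages)
    ]


print(page_ranges(250))  # [(1, 100), (101, 200), (201, 250)]
```

Each part is a separate file, so keep the limit of 20 files per chat in mind.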

For non-PDF documents: Claude extracts only the text from these files. If they contain embedded images, Claude can't read or interpret those images.
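
To see whether a DOCX file has images that Claude would miss, you can look inside it, since a DOCX file is a ZIP archive. This minimal sketch assumes embedded media is stored under word/media/, which is typical but not guaranteed. The function name embedded_media and the sample archive are hypothetical.

```python
import io
import zipfile
from typing import List


def embedded_media(docx_file) -> List[str]:
    """Hypothetical helper: list media entries in a DOCX path or file object."""
    with zipfile.ZipFile(docx_file) as archive:
        # Assumption: embedded images are stored under word/media/.
        return [n for n in archive.namelist() if n.startswith("word/media/")]


# Build a tiny stand-in archive in memory (not a complete DOCX file).
sample = io.BytesIO()
with zipfile.ZipFile(sample, "w") as archive:
    archive.writestr("word/document.xml", "<document/>")
    archive.writestr("word/media/image1.png", b"")

print(embedded_media(sample))  # ['word/media/image1.png']
```

If the images matter, you could upload them separately or export the document as a PDF of 100 pages or fewer.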
