Upload files to Claude

This article explains how to upload documents and images to Claude, including supported file types, size limits, and how to get started.

Supported file types

Documents

Claude can work with the following document types:

  • PDF

  • DOCX

  • CSV

  • TXT

  • HTML

  • ODT

  • RTF

  • EPUB

  • JSON

  • XLSX*

*Note: You must enable code execution and file creation in your account to upload XLSX files.

Images

Claude supports the following image formats:

  • JPEG

  • PNG

  • GIF

  • WebP
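
If you want to sort a batch of files before uploading, the supported document and image types can be expressed as a simple extension check. This is a minimal sketch, assuming each format uses its usual file extension. The function classify_upload and its code_execution_enabled parameter are hypothetical names, and the sketch doesn't reflect how Claude itself detects file types.

```python
from pathlib import Path

# Assumption: each supported format uses its usual file extension.
DOCUMENT_EXTENSIONS = {
    ".pdf", ".docx", ".csv", ".txt", ".html",
    ".odt", ".rtf", ".epub", ".json", ".xlsx",
}
IMAGE_EXTENSIONS = {".jpg", ".jpeg", ".png", ".gif", ".webp"}


def classify_upload(filename: str, code_execution_enabled: bool = False) -> str:
    """Hypothetical helper: label a file by its extension."""
    extension = Path(filename).suffix.lower()
    # XLSX uploads require code execution and file creation to be enabled.
    if extension == ".xlsx" and not code_execution_enabled:
        return "needs code execution"
    if extension in DOCUMENT_EXTENSIONS:
        return "document"
    if extension in IMAGE_EXTENSIONS:
        return "image"
    return "not listed"


print(classify_upload("report.PDF"))   # document
print(classify_upload("budget.xlsx"))  # needs code execution
```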


How to upload files

You can upload files to Claude in several ways:

  1. Click the "+" button in the lower left corner of the chat box

  2. Select "Add files or photos" from the menu.

  3. Choose files from your device for upload.

  4. Click "Open" to attach the files, or drag and drop the files directly into the chat window.

  5. You can also copy images and paste them from your clipboard into Claude.

On Claude for iOS, tap “+” and choose “Camera,” “Photos,” or “Files” (“Add files” in some versions).

On Claude for Android, tap “+” and choose “Camera,” “Photos,” or “Files.”

You can upload files to an individual chat, or to a project's Files section so they stay available for reference across conversations.


File limits

Chat uploads

  • File size: 500MB per file. If your Enterprise organization checks file uploads, your limit may be 30MB or lower.

  • Number of files: Up to 20 files per chat

  • Image dimensions: Up to 8000x8000 pixels

  • Number of pages: PDFs are limited to 1000 pages
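
The chat limits above can be sketched as a local check you run before uploading. The ChatFile class, the check_chat_batch function, and its max_mb parameter are hypothetical. The sketch assumes 1MB means 1,000,000 bytes, which is the stricter reading, and that you already know each file's page count or image dimensions.

```python
from dataclasses import dataclass
from typing import List, Optional, Tuple

MB = 1_000_000  # Assumption: decimal megabytes (the stricter reading).


@dataclass
class ChatFile:
    """Hypothetical description of one file you plan to upload."""
    name: str
    size_bytes: int
    pages: Optional[int] = None                   # PDFs only
    dimensions: Optional[Tuple[int, int]] = None  # images only: (width, height)


def check_chat_batch(files: List[ChatFile], max_mb: int = 500) -> List[str]:
    """Hypothetical helper: return one message per exceeded limit."""
    problems = []
    if len(files) > 20:
        problems.append("more than 20 files")
    for f in files:
        if f.size_bytes > max_mb * MB:
            problems.append(f"{f.name}: larger than {max_mb}MB")
        if f.pages is not None and f.pages > 1000:
            problems.append(f"{f.name}: more than 1000 pages")
        # Neither side of an image may exceed 8000 pixels.
        if f.dimensions is not None and max(f.dimensions) > 8000:
            problems.append(f"{f.name}: larger than 8000x8000 pixels")
    return problems


batch = [ChatFile("manual.pdf", 40 * MB, pages=300)]
print(check_chat_batch(batch))             # []
print(check_chat_batch(batch, max_mb=30))  # ['manual.pdf: larger than 30MB']
```

The size limit is a parameter so you can lower it if your Enterprise organization applies a smaller one.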

Project files

These limits apply to classic projects. The new version of projects has different limits.

  • File size: 30MB per file

  • Number of files: Up to 2000 files stored in their original format, such as PDFs and images. Pasted text, files converted to text, and files synced from Google Drive or GitHub don't count.

  • Total file size: Up to 10GB of stored files per project, including copies that Claude creates, such as thumbnails.

  • Total content: Each project also has a content limit, shown in its capacity bar, which you may reach first. It's the same whichever model you select. On paid plans, a project can usually hold more than Claude's context window, because Claude automatically searches larger projects.

  • Content type: Text extraction only (except for multimodal PDFs)

Note: Additional token limits may apply based on the length of extracted content.
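
The file size, file count, and total size limits for classic projects can be roughly estimated in code. In this sketch, ProjectFile, stored_original, and check_project are hypothetical names. It assumes decimal units and adds up only the files stored in their original format when checking the 10GB total. It can't account for thumbnails, other copies Claude creates, or the content limit, so a clean result doesn't guarantee the files will fit.

```python
from dataclasses import dataclass
from typing import List

MB = 1_000_000      # Assumption: decimal units.
GB = 1_000_000_000


@dataclass
class ProjectFile:
    """Hypothetical description of one project file."""
    name: str
    size_bytes: int
    # False for pasted text, files converted to text, and synced files.
    stored_original: bool


def check_project(files: List[ProjectFile]) -> List[str]:
    """Hypothetical helper: return one message per exceeded limit."""
    problems = [f"{f.name}: larger than 30MB" for f in files if f.size_bytes > 30 * MB]
    stored = [f for f in files if f.stored_original]
    if len(stored) > 2000:
        problems.append("more than 2000 stored files")
    # This sketch sums only stored originals. Copies such as
    # thumbnails are not included, so this total is a lower bound.
    if sum(f.size_bytes for f in stored) > 10 * GB:
        problems.append("more than 10GB of stored files")
    return problems


scans = [ProjectFile(f"scan{i}.pdf", 25 * MB, True) for i in range(401)]
print(check_project(scans))  # ['more than 10GB of stored files']
```

As the example shows, large files can reach the 10GB total long before the 2000-file limit.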


PDF processing

Claude analyzes both text and visual elements (like images, charts, and graphics) in PDFs of 100 pages or fewer. For PDFs from 101 to 1000 pages, Claude processes text only and doesn't analyze visual elements. You can't upload PDFs over 1000 pages. If you try, you'll see an "Uploaded file is too large" error.
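
These page thresholds can be written as a small lookup that shows what to expect for a given PDF. This is an illustrative sketch; pdf_processing_mode and its return labels are hypothetical, and it assumes you read the page count from your PDF viewer.

```python
def pdf_processing_mode(page_count: int) -> str:
    """Hypothetical helper: map a page count to the expected handling."""
    if page_count < 1:
        raise ValueError("page_count must be at least 1")
    if page_count <= 100:
        return "text and visuals"  # images, charts, and graphics are analyzed
    if page_count <= 1000:
        return "text only"         # visual elements are not analyzed
    return "rejected"              # "Uploaded file is too large" error


print(pdf_processing_mode(100))   # text and visuals
print(pdf_processing_mode(101))   # text only
print(pdf_processing_mode(1001))  # rejected
```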


Tips for best results

For images: Use images that are 1000x1000 pixels or larger. Avoid small or low-resolution images where possible.

For PDFs: When referring to specific pages, use the PDF page numbers as shown in your PDF viewer, not the page numbers printed on the document itself.

For large documents: Consider dividing large files into smaller sections to stay within the limits.

For non-PDF documents: Claude extracts only the text from these files and can't read or interpret any embedded images.
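
One way to divide a large plain-text document is to split it at paragraph breaks so each section stays readable on its own. This is a minimal sketch, assuming paragraphs are separated by blank lines. The function split_text and its max_chars parameter are hypothetical, and a character budget is only a rough stand-in for size or token limits.

```python
from typing import List


def split_text(text: str, max_chars: int) -> List[str]:
    """Hypothetical helper: group paragraphs into sections of at most max_chars."""
    if max_chars < 1:
        raise ValueError("max_chars must be at least 1")
    sections = []
    current = ""
    # Assumption: paragraphs are separated by a blank line.
    for paragraph in text.split("\n\n"):
        candidate = f"{current}\n\n{paragraph}" if current else paragraph
        if len(candidate) <= max_chars:
            current = candidate
            continue
        if current:
            sections.append(current)
        # Cut a paragraph that is too long on its own into fixed-size pieces.
        while len(paragraph) > max_chars:
            sections.append(paragraph[:max_chars])
            paragraph = paragraph[max_chars:]
        current = paragraph
    if current:
        sections.append(current)
    return sections


print(split_text("aaa\n\nbbb\n\nccc", max_chars=8))  # ['aaa\n\nbbb', 'ccc']
```

If you save each section as its own file, choose a budget large enough to stay within the 20-file limit per chat.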