Our approach to rate limits for the Claude API

Your rate limits depend on your usage tier and are currently measured by three key metrics:

  1. Requests per minute (RPM)

  2. Input tokens per minute (ITPM)

  3. Output tokens per minute (OTPM)
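
To see how the three metrics interact, here is a minimal sketch that totals one minute of planned traffic and reports which limits it would exceed. The `Limits` class, the `exceeded_limits` function, and all of the numbers are hypothetical, so substitute your organization's own values.

```python
from dataclasses import dataclass


@dataclass(frozen=True)
class Limits:
    """Hypothetical container for the three per-minute limits."""
    rpm: int   # requests per minute
    itpm: int  # input tokens per minute
    otpm: int  # output tokens per minute


def exceeded_limits(requests, limits):
    """Hypothetical helper: return the names of the limits a workload exceeds.

    `requests` is a list of (input_tokens, output_tokens) pairs
    for one minute of planned traffic.
    """
    usage = {
        "RPM": (len(requests), limits.rpm),
        "ITPM": (sum(inp for inp, _ in requests), limits.itpm),
        "OTPM": (sum(out for _, out in requests), limits.otpm),
    }
    return [name for name, (used, limit) in usage.items() if used > limit]


# Made-up values for illustration only; these are not real tier limits.
limits = Limits(rpm=100, itpm=20_000, otpm=10_000)

# Ten requests, each with 3,000 input tokens and 500 output tokens.
workload = [(3_000, 500)] * 10
print(exceeded_limits(workload, limits))  # prints ['ITPM']
```

In this example, ten requests stay well under the RPM limit, but their 30,000 combined input tokens exceed the ITPM limit. A low request count alone does not keep you within your limits.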

If you exceed any one of the three limits, you will get an HTTP 429 error describing which rate limit was exceeded, along with a retry-after header indicating how long to wait before retrying.
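
One way to handle a 429 is to wait for the time given in retry-after and then send the request again. The minimal sketch below assumes the header holds a number of seconds and falls back to exponential backoff if it is missing or not numeric. The `Response` class, the `send_with_retry` function, and the five-attempt cap are hypothetical and are not part of any Claude SDK; `send` stands in for whatever code makes your HTTP request.

```python
import time
from dataclasses import dataclass, field


@dataclass
class Response:
    """Hypothetical stand-in for your HTTP client's response object."""
    status: int
    headers: dict = field(default_factory=dict)  # assumes lowercase keys


def send_with_retry(send, max_attempts=5, sleep=time.sleep):
    """Hypothetical helper: call `send()` and retry while it returns a 429."""
    if max_attempts < 1:
        raise ValueError("max_attempts must be at least 1")
    for attempt in range(max_attempts):
        response = send()
        # Return any non-429 response, or the last 429 once attempts run out.
        if response.status != 429 or attempt == max_attempts - 1:
            return response
        try:
            # Assumption: retry-after is a number of seconds.
            delay = float(response.headers["retry-after"])
        except (KeyError, ValueError):
            # Assumed fallback: exponential backoff (1, 2, 4, ... seconds).
            delay = 2.0 ** attempt
        sleep(delay)


# Simulate one rate-limited response followed by a success.
replies = iter([Response(429, {"retry-after": "3"}), Response(200)])
waits = []  # record the delays instead of actually sleeping
result = send_with_retry(lambda: next(replies), sleep=waits.append)
print(result.status, waits)  # prints 200 [3.0]
```

Capping the number of attempts keeps a client from retrying forever when its sustained traffic is above the limit. In that case, the caller receives the final 429 and can slow down or queue the work.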

Rate limits are set at the organization level and are defined by usage tiers. Each tier has its own spend and rate limits. Your organization advances to the next tier automatically as it reaches each usage threshold, up to Tier 4.

You can view your organization's current tier and limits in the Claude Console.

For more information on usage tiers and rate limits, see our Claude docs.
