This article is about paid Pro plans for individual consumers. If you're part of an organization looking to use Claude with your team, refer to Team and Enterprise Plans.
The Pro plan is a paid plan for our Claude chat experience, currently available in supported locations.
Key benefits
The benefits of the Pro plan are:
More usage per session than the Free plan.
Priority access to Claude during high-traffic periods.
Early access to new features that help you get the most out of Claude.
The ability to create a Claude profile (beta), choose a username, and add artifacts you've made to your profile. Public profiles aren't available in all regions. Learn more about creating a Claude profile and choosing a username.
Learn how to sign up for the Pro plan.
Note: The Pro plan does not include API usage through the Claude Console. If you want both Pro features and the Claude API, you'll need to set up Console access and pay for API usage separately.
How much does the Pro plan cost?
The Pro plan costs $20 per month (US), with pricing in your local currency where supported. Monthly pricing varies by region. Some regions include applicable taxes in the displayed price, while others add tax at checkout.
You can save by choosing an annual subscription, which is billed once a year at a discounted rate.
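As a rough illustration of the arithmetic, here is a minimal sketch of how tax handling can change what you pay. Only the $20 monthly US price comes from this article. The 10% tax rate and the function name are hypothetical placeholders, not actual Anthropic figures or billing logic.

```python
from decimal import Decimal, ROUND_HALF_UP

CENT = Decimal("0.01")


def checkout_total(displayed: Decimal, tax_rate: Decimal, tax_included: bool) -> Decimal:
    """Hypothetical helper: amount charged for a displayed price."""
    # Tax-inclusive regions charge the displayed price; others add tax on top.
    total = displayed if tax_included else displayed * (1 + tax_rate)
    return total.quantize(CENT, rounding=ROUND_HALF_UP)


monthly_price = Decimal("20.00")  # US monthly price stated in this article
tax_rate = Decimal("0.10")        # ASSUMPTION: placeholder tax rate

print(checkout_total(monthly_price, tax_rate, tax_included=True))   # 20.00
print(checkout_total(monthly_price, tax_rate, tax_included=False))  # 22.00
```

To estimate your own cost, replace the values with the price and tax rate that apply in your region.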
Visit claude.ai/upgrade or check your mobile app store for current pricing in your region.
Prices and plans are subject to change at Anthropic's discretion.
How can I get a free or discounted Pro plan?
We don't offer standard discounted pricing for individual plans (Pro, Max, and Ultra), but anyone in a supported location can use the free version of Claude by going to claude.ai and signing up with an email address.
We occasionally run limited-time promotions, which are typically announced through our official channels. To hear about future offers, follow our official social media accounts or sign up for our newsletter. We don't have standing discounts available upon request, and our Support team cannot issue one-off discounts or coupons.
Eligible nonprofit organizations can get discounted pricing on Team and Enterprise plans. Learn more about Claude for Nonprofits.
Does the Pro plan have any usage limits?
Yes. The Pro plan has usage limits, though it offers more usage per session than the Free plan. The number of messages you can send varies based on message length (including the length of files you attach), the length of your current conversation, and the model or feature you use.
Pro plans have a five-hour session limit and a weekly usage limit that applies across all models. Weekly limits reset at a fixed day and time assigned to your account. Your reset day and time stay the same regardless of when you start using Claude or when your subscription begins, and you receive your full weekly allowance each cycle. You can see your next reset time in Settings > Usage.
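A fixed weekly reset means the next reset depends only on the current time and your assigned day and time, not on your activity or subscription start date. The following is a minimal sketch of that idea, assuming a hypothetical reset of Thursday at 09:00 UTC. The function name and schedule are illustrative and do not describe how Anthropic calculates resets.

```python
from datetime import datetime, time, timedelta, timezone


def next_weekly_reset(now: datetime, reset_weekday: int, reset_time: time) -> datetime:
    """Hypothetical helper: first reset strictly after `now` (Monday = 0)."""
    # Days until the assigned weekday; 0 when today is that weekday.
    days_ahead = (reset_weekday - now.weekday()) % 7
    candidate = datetime.combine(
        now.date() + timedelta(days=days_ahead), reset_time, tzinfo=now.tzinfo
    )
    # If today's reset time has already been reached, move to next week.
    if candidate <= now:
        candidate += timedelta(days=7)
    return candidate


THURSDAY = 3             # ASSUMPTION: placeholder reset day
RESET_TIME = time(9, 0)  # ASSUMPTION: placeholder reset time, in UTC

monday = datetime(2025, 1, 6, 12, 0, tzinfo=timezone.utc)
wednesday = datetime(2025, 1, 8, 23, 0, tzinfo=timezone.utc)

print(next_weekly_reset(monday, THURSDAY, RESET_TIME))     # 2025-01-09 09:00:00+00:00
print(next_weekly_reset(wednesday, THURSDAY, RESET_TIME))  # 2025-01-09 09:00:00+00:00
```

In this sketch, someone who starts using Claude on Monday and someone who starts on Wednesday reach the same reset if they share the same assigned schedule.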
Additional usage limits may apply to manage capacity and ensure fair access for all users. For example, we may apply weekly and monthly caps or limit model and feature usage at our discretion. We don't guarantee uninterrupted service.
For more information about usage and length limits, refer to Understanding usage and length limits. For guidance on using your Pro capacity efficiently, see Usage limit best practices.
Note: If you have a limit reset, you can use it to restore your five-hour session limit or weekly usage limits to full. Learn more about limit resets.
How do I increase my Pro plan usage limits?
Our Max and Ultra plans offer individuals more usage than the Pro plan. For additional information, see What is the Max plan? and What is the Ultra plan?
Pro subscribers can also enable usage credits to continue working with Claude beyond the plan's included usage limits. For more information and setup instructions, see Manage usage credits for paid Claude plans.
