# Cancel your Pro, Max, or Ultra subscription

You can cancel your Pro, Max, or Ultra subscription at any time by following the instructions for the platform you signed up on. Your cancellation takes effect at the end of your current billing period, and you can keep using your paid plan until then.

**Note:**

- To avoid being charged for your next billing period, cancel your subscription at least 24 hours before your next billing date.

- Canceling doesn't refund any usage credits you've purchased. Your balance stays on your account, but you can only use those credits with an active paid plan. Learn more about **[usage credit expiration and refunds](https://support.claude.com/en/articles/12429409-manage-usage-credits-for-paid-claude-plans#h_3499c80e6a)**.

- Monthly API credits included with Max, Ultra, and Team plans aren’t purchased, so they can’t be refunded. They expire at the end of each billing cycle. If you cancel or get a refund for your plan, new monthly credits stop, and credits you already have stay usable until they expire.

- If you have unused limit resets, use them before your plan ends. We can't guarantee they'll be available if you resubscribe. Learn more about **[limit resets](https://support.claude.com/en/articles/17007452)**.

- If you use Personal Finance, you can’t open it after your paid plan ends, and your banks stay linked until you unlink them. If you don’t plan to come back, unlink your banks before your plan ends. Learn more in **[Use Personal Finance in Claude](https://support.claude.com/en/articles/18185620-use-personal-finance-with-claude)**.
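The 24-hour rule in the first note can be worked out with simple date arithmetic. Here is a minimal sketch, assuming you know the exact time of your next billing. The `cancel_by` helper, the sample date, and the use of UTC are illustrative assumptions, not part of any Claude or app store tool.

```python
from datetime import datetime, timedelta, timezone


def cancel_by(next_billing: datetime) -> datetime:
    """Hypothetical helper: latest time to cancel under the 24-hour rule."""
    return next_billing - timedelta(hours=24)


# Assumed example: the next billing happens on March 1, 2025 at 09:00 UTC.
next_billing = datetime(2025, 3, 1, 9, 0, tzinfo=timezone.utc)
deadline = cancel_by(next_billing)
print(deadline.isoformat())  # 2025-02-28T09:00:00+00:00
```

If you only know the billing date and not the exact time, canceling earlier than this leaves a safer margin.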

## Cancel your Pro, Max, or Ultra subscription on Claude and Claude Desktop

If you signed up for a paid plan on the web version of Claude (**[claude.ai](https://claude.ai)**) or Claude Desktop (Mac, Windows, or Linux), log in to your account in a web browser or open the desktop app. Click your initials or name in the lower-left corner and select “Settings” from the menu. Then go to **[Settings > Billing](https://claude.ai/settings/billing)** and click “Cancel.”

## Cancel your Pro, Max, or Ultra subscription on Claude for iOS

If you subscribed to a Pro, Max, or Ultra plan through Claude for iOS, your subscription and payment are handled directly on your iOS device.

To cancel in Claude for iOS, open the side menu, tap the gear or your initials at the bottom, and then tap “Billing.” Select “Manage subscription” and follow the prompts to cancel. If you’ve already removed the app from your device, you can unsubscribe by following Apple’s instructions: **[If you want to cancel a subscription from Apple](https://support.apple.com/en-us/118428)**.

## Cancel your Pro, Max, or Ultra subscription on Claude for Android

If you subscribed to a Pro, Max, or Ultra plan through Claude for Android, your subscription and payment are handled directly on your Android device.

To cancel in Claude for Android, open the side menu, tap the gear (or your initials or photo) at the bottom, and then tap “Billing.” Tap “Manage subscriptions” and follow the prompts in Google Play to cancel. If you’ve already removed the app from your device, you can unsubscribe by following Google’s instructions: **[Cancel, pause, or change a subscription on Google Play](https://support.google.com/googleplay/answer/7018481?hl=en&co=GENIE.Platform%3DAndroid)**.
