Cancel your Pro, Max, or Ultra subscription

You can cancel your Pro, Max, or Ultra subscription at any time by following the instructions for the platform you signed up on. Cancellation takes effect at the end of your current billing period, and you can keep using your paid plan until then.

If you cancel a gifted plan, you keep it until the gift's end date, and then your account moves to the Free plan. If you resubscribe before that date, the gift still ends as scheduled, but the paid plan you had before the gift won't restart.

Note:

  • To avoid being charged for your next billing period, cancel your subscription at least 24 hours before your next billing date.

  • Canceling doesn't refund any usage credits you've purchased. Your balance stays on your account, but you can only spend it with an active paid plan. Learn more about usage credit expiration and refunds.

  • Monthly API credits included with Max, Ultra, and Team plans aren’t purchased, so they can’t be refunded. They expire at the end of each billing cycle. If you cancel your plan or get a refund for it, you stop receiving new monthly credits, but credits you already have stay usable until they expire.

  • If you have unused limit resets, use them before your plan ends. We can't guarantee they'll be available if you resubscribe. Learn more about limit resets.

  • If you use Personal Finance, you can’t open it after your paid plan ends, and your banks stay linked until you unlink them. If you don’t plan to come back, unlink your banks before your plan ends. Learn more in Use Personal Finance in Claude.

  • If you use Claude Duet, you can't open it after your paid plan ends, and your scheduled tasks are put on hold. Your Claude Duet data is kept, so it's there if you resubscribe. If you don't want us to keep it, delete your Claude Duet data before your plan ends.
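If you want to work out your own cutoff, the 24-hour rule in the notes above comes down to simple date arithmetic. The snippet below is a minimal sketch, not how billing is actually implemented. The function names and the sample date and time are placeholders.

```python
from datetime import datetime, timedelta, timezone

# Cancel at least this long before the next billing date.
NOTICE_PERIOD = timedelta(hours=24)


def cancellation_deadline(next_billing: datetime) -> datetime:
    """Hypothetical helper: latest moment that is still 24 hours before billing."""
    return next_billing - NOTICE_PERIOD


def cancels_in_time(cancel_time: datetime, next_billing: datetime) -> bool:
    """Hypothetical helper: True if cancel_time is at or before the deadline."""
    return cancel_time <= cancellation_deadline(next_billing)


# Sample date and time.
next_billing = datetime(2025, 3, 1, tzinfo=timezone.utc)
deadline = cancellation_deadline(next_billing)
print(deadline.isoformat())  # 2025-02-28T00:00:00+00:00
```

With this sample value, canceling at noon UTC on February 28 leaves only 12 hours and misses the cutoff, so canceling a day or two early is the safer choice.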

Cancel your Pro, Max, or Ultra subscription on Claude and Claude Desktop

If you signed up for a paid plan on the web version of Claude (claude.ai) or Claude Desktop (Mac, Windows, or Linux), log in to your account in a web browser or open the desktop app. Click your initials or name in the lower-left corner and select “Settings” from the menu. Then go to “Billing” and click “Cancel.”

Cancel your Pro, Max, or Ultra subscription on Claude for iOS

If you subscribed to a Pro, Max, or Ultra plan through Claude for iOS, your subscription and payments are managed directly on your iOS device.

To cancel, open the side menu in Claude for iOS, tap the gear or your initials at the bottom, and then tap “Billing.” Select “Manage subscription” and follow the prompts to cancel. If you’ve already removed the app from your device, you can unsubscribe by following this App Store resource: If you want to cancel a subscription from Apple.

Cancel your Pro, Max, or Ultra subscription on Claude for Android

If you subscribed to a Pro, Max, or Ultra plan through Claude for Android, your subscription and payments are managed directly on your Android device.

To cancel, open the side menu in Claude for Android, tap the gear (or your initials or photo) at the bottom, and then tap “Billing.” Tap “Manage subscriptions” and follow the prompts in Google Play to cancel. If you’ve already removed the app from your device, you can unsubscribe by following this Play Store resource: Cancel, pause, or change a subscription on Google Play.
