You may cancel your Pro, Max, or Ultra subscription at any time by following the cancellation instructions for the platform you signed up on. Your cancellation takes effect at the end of your current billing period, and you can continue using your paid plan until then. If you cancel a gifted plan, you keep it until the gift's end date, and then your account moves to the Free plan. If you resubscribe before that date, the gift still ends on schedule, but the paid plan you had before the gift won't restart.
Note:
To avoid being charged for your next billing period, cancel your subscription at least 24 hours before your next billing date.
Cancelling doesn't refund any usage credits you've purchased. Your balance stays on your account, but usage credits can only be used with an active paid plan. Learn more about usage credit expiration and refunds.
Monthly API credits included with Max, Ultra, and Team plans aren’t purchased, so they can’t be refunded. They expire at the end of each billing cycle. If you cancel or get a refund for your plan, new monthly credits stop, and credits you already have stay usable until they expire.
If you have unused limit resets, use them before your plan ends. We can't guarantee they'll be available if you resubscribe. Learn more about limit resets.
If you use Personal Finance, you can’t open it after your paid plan ends, and your banks stay linked until you unlink them. If you don’t plan to come back, unlink your banks before your plan ends. Learn more in “Use Personal Finance in Claude.”
If you use Claude Duet, you can't open it after your paid plan ends, and your scheduled tasks are put on hold. Your Claude Duet data is kept, so it's there if you resubscribe. If you don't want us to keep it, delete your Claude Duet data before your plan ends.
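To work out your latest safe cancellation time under the 24-hour rule, subtract 24 hours from your next billing date. Here is a minimal sketch of that arithmetic. The function names and the example date and time are hypothetical sample values. This article doesn't state the exact time of day a charge is made.

```python
from datetime import datetime, timedelta, timezone

# Notice period stated in this article: at least 24 hours.
NOTICE = timedelta(hours=24)


def cancel_deadline(next_billing: datetime) -> datetime:
    """Hypothetical helper: latest time that still gives 24 hours of notice."""
    return next_billing - NOTICE


def meets_notice(cancel_at: datetime, next_billing: datetime) -> bool:
    """Hypothetical helper: True if cancel_at is at or before the deadline."""
    return cancel_at <= cancel_deadline(next_billing)


# Sample billing date and time, for illustration only.
next_billing = datetime(2025, 6, 15, 0, 0, tzinfo=timezone.utc)

print(cancel_deadline(next_billing).isoformat())  # 2025-06-14T00:00:00+00:00

# Noon on June 14 leaves only 12 hours of notice.
late_attempt = datetime(2025, 6, 14, 12, 0, tzinfo=timezone.utc)
print(meets_notice(late_attempt, next_billing))  # False
```

In this example, cancelling at noon on the day before the billing date is already inside the 24-hour window, so it's safer to leave some extra margin.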
Cancel your Pro, Max, or Ultra subscription on Claude and Claude Desktop
If you signed up for a paid plan on the web version of Claude (claude.ai) or Claude Desktop (Mac, Windows, or Linux), start by logging in to your account in a web browser or opening the desktop app. Click your initials or name in the lower left corner and select “Settings” from the menu. Then go to “Billing” and click the “Cancel” button.
Cancel your Pro, Max, or Ultra subscription on Claude for iOS
If you subscribed to a Pro, Max, or Ultra plan via Claude for iOS, your subscription and payment are handled directly on your iOS device.
To cancel your subscription on Claude for iOS, open the side menu, tap the gear or your initials at the bottom, and then tap “Billing.” Select “Manage subscription” and follow the prompts to cancel. If you’ve already removed the app from your device, you can unsubscribe by following the instructions in this App Store resource: “If you want to cancel a subscription from Apple.”
Cancel your Pro, Max, or Ultra subscription on Claude for Android
If you subscribed to a Pro, Max, or Ultra plan via Claude for Android, your subscription and payment are handled directly on your Android device.
To cancel your subscription on Claude for Android, open the side menu, tap the gear (or your initials or photo) at the bottom, and then tap “Billing.” Tap “Manage subscriptions” and follow the prompts in Google Play to cancel. If you’ve already removed the app from your device, you can unsubscribe by following the instructions in this Play Store resource: “Cancel, pause, or change a subscription on Google Play.”
