Paid plan billing FAQs

This article covers Pro, Max, and Ultra subscriptions purchased on the web. If you subscribed through Claude for iOS or Claude for Android, your payment is handled by the Apple App Store or Google Play, and you'll manage your payment method and receipts through your app store account. To cancel or manage an app store subscription, see Cancel your Pro, Max, and Ultra subscription.

Where can I find the invoice or receipt for my Pro, Max, or Ultra plan payment?

If you are subscribed to a paid plan (Pro, Max, or Ultra), follow these steps to access your invoices:

  1. Click on your initials or name in the lower left corner and select "Settings" from the menu.

  2. Navigate to Settings > Billing.

  3. Find the Invoices section.

  4. Click the "View" button next to the invoice you want to open.

All invoices are also automatically emailed to your billing email address. To find them in your inbox, search for the subject line "Your receipt from Anthropic."

How can I edit the billing details for my existing paid Claude subscription?

  1. Click on your initials or name in the lower left corner and select "Settings" from the menu.

  2. Navigate to Settings > Billing.

  3. Click the "Update" button next to your payment method.

  4. Enter your new billing details in the payment update form.

  5. Click "Update" to save your changes.

  6. Your updated payment method will be charged the next time your subscription renews.

How can I change or remove the card on my Pro, Max, or Ultra subscription?

To change the card on your Pro, Max, or Ultra subscription:

  1. Navigate to Settings > Billing.

  2. Click the "Update" button next to your payment method.

  3. Enter your new card details.

  4. Click "Update" to save your changes.

The new card becomes your default payment method, and all future subscription renewals are charged to it. Your previous card is no longer billed.

There's no separate option to remove a card; updating to a new card replaces the old one for billing purposes. The billing page shows only your current default card. Previously used cards are no longer charged, but they may remain stored with our payment processor. If you need a previous card fully removed from your account, please contact our support team.

How can I use a different name on my invoices?

If you want to use a name other than the one tied to your payment method, check the "Use a different name on invoices" box when adding or updating your payment method in Settings > Billing.

How can I edit a paid invoice?

Once an invoice is paid, it is finalized and its information can't be edited. Our internal teams also cannot reissue paid invoices or modify information on previous invoices.

Can I change the date I'm charged for my Pro, Max, or Ultra subscription?

No, there isn't a direct way to change your subscription billing date. However, you can unsubscribe from your current plan, then resubscribe on your preferred date so that your new monthly billing cycle starts on that date.

What alternate payment methods are available?

For subscriptions purchased on the web, we accept only credit and debit cards. If you subscribed through Claude for iOS or Claude for Android, available payment options are determined by the Apple App Store or Google Play.

I have a paid plan, but my account is showing as free; how can I access my paid account?

If you've paid for a Pro, Max, or Ultra plan but your account doesn't reflect it, check these two possible causes:

  1. You logged in with a different email address. Try signing in with any other email addresses you may have used to create your paid account.

  2. Your payment failed and your account was downgraded. Navigate to Settings > Billing to confirm your recent payment status, and update your payment method or billing details if needed.

Where can I see my monthly API credits?

You can see them in the Claude Console. All credits appear under Settings > Billing in your linked Console organization, along with their amounts and expiry dates. API usage is never charged to your Claude plan. Learn more about monthly API credits for Max, Ultra, and Team plans.
