Paid plan billing FAQs

This article covers Pro, Max, and Ultra subscriptions purchased on the web. If you subscribed through Claude for iOS or Claude for Android, your payment is handled by the Apple App Store or Google Play, and you'll manage your payment method and receipts through your app store account. To cancel or manage an app store subscription, see Cancel your Pro, Max, and Ultra subscription.

Where can I find the invoice or receipt for my Pro, Max, or Ultra plan payment?

If you are subscribed to a paid plan (Pro, Max, or Ultra), follow these steps to access your invoices:

  1. Click on your initials or name in the lower left corner and select "Settings" from the menu.

  2. Navigate to Settings > Billing.

  3. Find the Invoices section.

  4. Click the "View" button next to the invoice you want to open.

All invoices are also emailed automatically to your billing email address. To find them in your inbox, search for the subject line "Your receipt from Anthropic."

How can I edit the billing details for my existing paid Claude subscription?

  1. Click on your initials or name in the lower left corner and select "Settings" from the menu.

  2. Navigate to Settings > Billing.

  3. Click the "Update" button next to your default payment method.

  4. Enter your new billing details in the payment update form.

  5. Click "Update" to save your changes.

  6. Your updated payment method will be charged the next time your subscription renews.

How can I change or remove the card on my Pro, Max, or Ultra subscription?

To change the card on your Pro, Max, or Ultra subscription:

  1. Navigate to Settings > Billing.

  2. Click the "Update" button next to your default payment method.

  3. Enter your new card details.

  4. Click "Update" to save your changes.

The new card becomes your default payment method and is charged for future renewals. Your previous card stays saved and usually still appears in your list of payment methods in Settings > Billing until you remove it. Depending on your account, a saved card may be charged if your default card is declined, so remove any card you don't want used.

In Settings > Billing, you can also click "Add payment method" to save another card. To make a saved card your default, open the three-dot menu (More actions) next to it and choose "Set as default".

To remove a saved card, open the three-dot menu (More actions) next to it, then choose "Remove". Your default payment method can't be removed, so you need to make another card the default first. You also can't remove a card while your subscription or an unpaid invoice is still using it.

A removed card isn't used for future renewals or auto-reload unless you add it back. Some cards you used in the past may not appear in the list but can remain stored with our payment processor. If you need one of those removed, or need to remove your only card, please contact our support team.
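
Because several conditions decide whether you can remove a card yourself, the removal rules can be summarized as a small decision function. This is a minimal sketch for illustration only, not Anthropic's billing code or an API. The names SavedCard and removal_action, their fields, and the returned messages are hypothetical, and the order in which the rules are checked is an assumption.

```python
from dataclasses import dataclass


@dataclass
class SavedCard:
    # Hypothetical fields that mirror the conditions described in this FAQ.
    is_listed: bool               # appears in Settings > Billing
    is_default: bool              # is the default payment method
    used_by_subscription: bool    # the subscription still uses it
    used_by_unpaid_invoice: bool  # an unpaid invoice still uses it


def removal_action(card: SavedCard, is_only_card: bool) -> str:
    """Return the next step for removing a card (hypothetical helper)."""
    # Assumption: the support-only cases are checked first.
    if not card.is_listed or is_only_card:
        return "contact support"
    # The default card can't be removed until another card replaces it.
    if card.is_default:
        return "make another card the default first"
    # A card still tied to the subscription or an unpaid invoice is blocked.
    if card.used_by_subscription or card.used_by_unpaid_invoice:
        return "blocked while the card is in use"
    return "choose Remove from the More actions menu"


# Example: a listed, non-default card that nothing is using.
old_card = SavedCard(True, False, False, False)
print(removal_action(old_card, is_only_card=False))
# prints "choose Remove from the More actions menu"
```

The sketch checks for your only card before checking for the default, since with a single card there is no other card to make the default.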

How can I use a different name on my invoices?

If you want to use a name other than the one tied to your payment method, check the "Use a different name on invoices" box when adding or updating your payment method in Settings > Billing.

How can I edit a paid invoice?

Once an invoice is paid, it is finalized and its information can't be edited. Our internal teams also cannot reissue paid invoices or modify information on previous invoices.

Can I change the date I'm charged for my Pro, Max, or Ultra subscription?

No, there isn't a direct way to change your subscription billing date. However, you can unsubscribe from your current plan, then resubscribe on your preferred date to start a new monthly billing cycle from that date. If you have unused limit resets, use them before your plan ends, because we can't guarantee they'll be available when you resubscribe.

What alternative payment methods are available?

For subscriptions purchased on the web, we accept only credit or debit cards. If you subscribed through Claude for iOS or Claude for Android, the Apple App Store or Google Play determines the available payment options.

I have a paid plan, but my account is showing as free; how can I access my paid account?

If you've paid for a Pro, Max, or Ultra plan but don't see it reflected in your account, check for these two possible causes:

  1. You logged in with a different email. Try signing in with any other email addresses you may have used to create your paid account.

  2. Your payment method failed and your account was downgraded. Navigate to Settings > Billing to confirm your recent payment status, then update your payment method or billing details if needed.

Where can I see my monthly API credits?

You can see them in the Claude Console. All credits appear on the Billing page of your linked Console organization, along with their amounts and expiry dates. Usage is never charged to your Claude plan. Learn more about monthly API credits for Max, Ultra, and Team plans.
