# I would like to input sensitive data into my chats with Claude. Who can view my conversations?

*This article is about our consumer products (e.g., Claude Free, Pro, and Max, including when you use Claude Code with those accounts).*

## How we protect your data when you help improve Claude

When you allow us to use your chats or coding sessions to help improve Claude, we implement several layers of protection for your privacy.

## Privacy protections we provide

- We automatically de-link your data from your user ID (such as your email address) before any review.

- Access is limited to a small number of personnel involved in model training.

- We will use tools and processes derived from our work on **[privacy-preserving analysis tools](https://www.anthropic.com/research/clio)** to filter or obfuscate sensitive data. In addition, our pioneering research in post-training techniques helps minimize the amount of personal data included in Claude’s outputs.

- Your data is used solely to make Claude better for everyone. We do not use such personal data to contact people, build profiles about them, or try to sell or market anything to them, and we do not sell the information itself to any third party.

- You maintain full control and can adjust your **[privacy settings](https://claude.ai/settings/data-privacy-controls)** at any time.

- Your incognito chats are not used to improve Claude, even if you have enabled Model Improvement in your privacy settings. **[Learn more](https://support.claude.com/en/articles/12260368-)** about incognito chats.

**Note:** If our safety classifiers flag your conversations, they may still be used to improve our internal trust and safety models, detect harmful content, enforce our policies, or advance our safety research.
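The sketch below restates these rules as simple logic to show how the Model Improvement setting, incognito mode, and safety flags interact. It is an illustration rather than a description of our systems: the function name, parameters, and labels are hypothetical.

```python
def possible_uses(*, model_improvement: bool, incognito: bool, flagged: bool) -> list:
    """Hypothetical helper: list the ways a chat may be used, per this article."""
    uses = []

    # A chat may help improve Claude when the setting is on AND it is not incognito.
    if model_improvement and not incognito:
        uses.append("improve Claude")

    # Per the note above, a flagged conversation may still be used for trust and safety.
    if flagged:
        uses.append("trust and safety")

    return uses


# An unflagged incognito chat is excluded even with Model Improvement enabled.
print(possible_uses(model_improvement=True, incognito=True, flagged=False))  # []
```

The two checks are deliberately separate: the note above says flagged conversations may still be used for trust and safety purposes.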

## Be mindful about sensitive information

Even with these protections in place, we recommend thinking carefully before sharing highly sensitive details such as:

- Financial information (SSN, credit card numbers, bank account details)

- Health records or medical information

- Passwords or private login credentials

- Confidential business or personal documents
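One way to act on this is to mask obvious identifiers on your own device before pasting text into a chat. Below is a minimal sketch using regular expressions, assuming dash-separated US SSNs, card numbers of 13 to 19 digits, and passwords written as `password: value` or `password=value`. The `redact` helper and its patterns are hypothetical and are not a Claude feature.

```python
import re

# Assumed formats for illustration only; adjust them to match your own data.
PATTERNS = [
    ("SSN", re.compile(r"\b\d{3}-\d{2}-\d{4}\b")),
    # 13 to 19 digits, optionally separated by single spaces or dashes.
    ("CARD", re.compile(r"\b\d(?:[ -]?\d){12,18}\b")),
    # The word "password", then ":" or "=", then the value up to the next whitespace.
    ("PASSWORD", re.compile(r"\bpassword\s*[:=]\s*\S+", re.IGNORECASE)),
]


def redact(text: str) -> str:
    """Hypothetical helper: replace each match with a labeled placeholder."""
    for label, pattern in PATTERNS:
        text = pattern.sub(f"[{label} REDACTED]", text)
    return text


# Made-up sample values.
print(redact("SSN 000-12-3456, card 4111 1111 1111 1111, password: hunter2"))
# SSN [SSN REDACTED], card [CARD REDACTED], [PASSWORD REDACTED]
```

Pattern matching only catches data with a predictable shape. Free-form content such as medical notes or confidential documents still needs a manual read-through before you share it.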

## Your control over privacy settings

You can adjust your privacy and model improvement settings at any time by following the steps here: **[How do I change my model improvement privacy settings?](https://privacy.claude.com/en/articles/12109829-how-do-i-change-my-model-improvement-privacy-settings)**

Learn more about your privacy settings and controls in our **[Privacy Center](https://privacy.claude.com/en/collections/10672568-privacy-settings-controls)**.