What should I do if I suspect my API key has been compromised?

If you suspect that your API key has been compromised, we recommend revoking it immediately. To do so, log in to your Claude Console account, go to the API keys page (platform.claude.com/settings/keys), click the menu (the three horizontal dots) next to the key in question, and select "Delete API key."

You can generate a new API key by clicking the "Create key" button on the same page. Save the new key somewhere secure, such as a secrets management system, and keep it out of version control. If you continue to see suspicious API activity or have other concerns, please contact our Support team.
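
One common way to keep a key out of version control is to read it from the environment at runtime instead of writing it into source files. Here is a minimal sketch of that pattern, assuming your secrets management system or shell provides the key as an environment variable. The variable name ANTHROPIC_API_KEY is an assumption, and load_api_key is a hypothetical helper, not part of any SDK.

```python
import os
from typing import Mapping, Optional

# Assumption: the key is exposed under this environment variable name.
API_KEY_ENV_VAR = "ANTHROPIC_API_KEY"


def load_api_key(env: Optional[Mapping[str, str]] = None) -> str:
    """Hypothetical helper: return the API key from the environment."""
    # Use the process environment unless a mapping is passed in (e.g. for tests).
    source = os.environ if env is None else env
    key = source.get(API_KEY_ENV_VAR, "").strip()
    if not key:
        # Fail early rather than falling back to a hardcoded key.
        raise RuntimeError(f"{API_KEY_ENV_VAR} is not set")
    return key
```

With this approach, replacing a revoked key means updating the stored secret and restarting the application, with no code change. If you keep the variable in a local file during development, add that file to .gitignore so it is never committed.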
