How do I change the email address associated with my account?

It's not currently possible to change the email address associated with your Claude account. When creating an account, please use an email address you'll have long-term access to.

If you need to use Claude with a different email address, you'll need a new account under that address. To close out your old account, do the following:

1. If you have a paid plan (Pro or Max), follow these steps to cancel it

  • Log in to your Claude account.

  • Click on your initials or name in the bottom left corner.

  • Navigate to Settings > Billing.

  • Find the Cancellation section and click "Cancel."

Your cancellation will take effect at the end of your current billing period, and you can continue using your paid plan until then.

Note: To avoid charges for the next billing period, cancel at least 24 hours before your next billing date.

If you've lost access to the email address on your account and can't log in, please contact our Support team from an email address you can access and 'cc' the old address on your message. Confirm that you want to cancel the subscription associated with the copied address so our team can assist.

2. Unlink your phone number from the account

If you want to use the same phone number to verify your new Claude account, also ask our Support team to unlink it from the old account when you 'cc' the old email address.

3. Delete the old account

After cancelling your previous subscription and unlinking your phone number, you can delete the old account by navigating to Settings > Account, clicking "Delete Account," and following the prompts. Deleting your account is permanent, and you will no longer have access to saved chats. If you want to keep your data, we recommend exporting it before deletion by following the steps in "How can I export my Claude data?"

If you see "Contact support" instead of a "Delete Account" button, you'll need to contact our Support team for help deleting the account.
