Where can I access Claude?

Updated over 3 weeks ago

You can access Claude in the following locations:

  • Albania

  • Algeria

  • Andorra

  • Angola

  • Antigua and Barbuda

  • Argentina

  • Armenia

  • Australia

  • Austria

  • Azerbaijan

  • Bahamas

  • Bahrain

  • Bangladesh

  • Barbados

  • Belgium

  • Belize

  • Benin

  • Bhutan

  • Bolivia

  • Bosnia and Herzegovina

  • Botswana

  • Brazil

  • Brunei

  • Bulgaria

  • Burkina Faso

  • Burundi

  • Cambodia

  • Cameroon

  • Canada

  • Cabo Verde (Cape Verde)

  • Chad

  • Chile

  • Colombia

  • Comoros

  • Congo (Brazzaville)

  • Costa Rica

  • Croatia

  • Czechia (Czech Republic)

  • Denmark

  • Djibouti

  • Dominica

  • Dominican Republic

  • East Timor

  • Ecuador

  • Egypt

  • El Salvador

  • Equatorial Guinea

  • Estonia

  • Eswatini

  • Fiji

  • Finland

  • France

  • Gabon

  • Gambia

  • Georgia

  • Germany

  • Ghana

  • Greece

  • Grenada

  • Guatemala

  • Guinea

  • Guinea-Bissau

  • Guyana

  • Haiti

  • Honduras

  • Hungary

  • Iceland

  • India

  • Indonesia

  • Iraq

  • Ireland

  • Israel

  • Italy

  • Côte d'Ivoire (Ivory Coast)

  • Jamaica

  • Japan

  • Jordan

  • Kazakhstan

  • Kenya

  • Kiribati

  • Kuwait

  • Kyrgyzstan

  • Laos

  • Latvia

  • Lebanon

  • Lesotho

  • Liberia

  • Liechtenstein

  • Lithuania

  • Luxembourg

  • Madagascar

  • Malawi

  • Malaysia

  • Maldives

  • Malta

  • Mariana Islands

  • Marshall Islands

  • Mauritania

  • Mauritius

  • Mexico

  • Micronesia

  • Moldova

  • Monaco

  • Mongolia

  • Montenegro

  • Morocco

  • Mozambique

  • Namibia

  • Nauru

  • Nepal

  • Netherlands

  • New Zealand

  • Niger

  • Nigeria

  • North Macedonia

  • Norway

  • Oman

  • Pakistan

  • Palau

  • Palestine

  • Panama

  • Papua New Guinea

  • Paraguay

  • Peru

  • Philippines

  • Poland

  • Portugal

  • Qatar

  • Republic of Cyprus

  • Romania

  • Rwanda

  • Saint Kitts and Nevis

  • Saint Lucia

  • Saint Vincent and the Grenadines

  • Samoa

  • San Marino

  • São Tomé and Príncipe

  • Saudi Arabia

  • Senegal

  • Serbia

  • Seychelles

  • Sierra Leone

  • Singapore

  • Slovakia

  • Slovenia

  • Solomon Islands

  • South Africa

  • South Korea

  • Spain

  • Sri Lanka

  • Suriname

  • Sweden

  • Switzerland

  • Taiwan

  • Tajikistan

  • Tanzania

  • Thailand

  • Togo

  • Tonga

  • Trinidad and Tobago

  • Tunisia

  • Türkiye (Turkey)

  • Turkmenistan

  • Tuvalu

  • Uganda

  • Ukraine

  • United Arab Emirates

  • United Kingdom

  • United States

  • Uruguay

  • Uzbekistan

  • Vanuatu

  • Vatican City

  • Vietnam

  • Zambia

  • Zimbabwe
