# Claude is providing incorrect or misleading responses. What’s going on?

While trying to be a helpful assistant, Claude can occasionally produce responses that are incorrect or misleading.

This is known as "hallucinating" information, and it’s a byproduct of some of the current limitations of frontier generative AI models like Claude. For example, in some subject areas, Claude might not have been trained on the most up-to-date information and may get confused when asked about current events. Claude can also produce quotes that look authoritative or sound convincing but are not grounded in fact. In other words, Claude can write things that look correct but are seriously mistaken.

Users should not rely on Claude as their sole source of truth and should carefully scrutinize any high-stakes advice Claude gives.

When working with web search results, users should review Claude's cited sources. The original websites may contain important context or details that Claude's synthesis leaves out. The quality of Claude's responses also depends on the sources it references, so checking the original content helps users spot information that might be misinterpreted without its full context.

You can use the thumbs-down button to let us know if a particular response was unhelpful, or write to us at <feedback@anthropic.com> with your thoughts or suggestions.

To learn more about how Anthropic’s technology works and about our research on developing safer, more steerable, and more reliable models, we recommend visiting <https://www.anthropic.com/research>.