# How large is the context window on paid Claude plans?

This article lists the context window size on paid Claude plans (Pro, Max, Ultra, Team, Enterprise) for chatting with Claude, Claude Code, and Claude Cowork.

## Chatting with Claude

| **Model**         | **Context window** |
| ----------------- | ------------------ |
| Claude Fable 5.2  | 1M tokens          |
| Claude Fable 5.1  | 1M tokens          |
| Claude Fable 5    | 500K tokens        |
| Claude Opus 5.5   | 1M tokens          |
| Claude Opus 5     | 1M tokens          |
| Claude Opus 4.8   | 500K tokens        |
| Claude Opus 4.7   | 500K tokens        |
| Claude Opus 4.6   | 500K tokens        |
| Claude Sonnet 5.5 | 1M tokens          |
| Claude Sonnet 5   | 1M tokens          |
| Claude Sonnet 4.6 | 500K tokens        |
| Claude Haiku 5.5  | 1M tokens          |

Outside of these models, Claude’s context window size is 200K, meaning it can ingest 200K+ tokens (about 500 pages of text or more) when using a paid Claude plan to chat with Claude.
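
To get a feel for the larger windows, you can scale that ratio: 200K tokens over about 500 pages works out to roughly 400 tokens per page. Claude 4.7 and later models use a newer tokenizer that produces approximately 30% more tokens for the same text, so a page takes roughly 520 tokens on those models. The sketch below is only an approximation because dense tables or code can use more tokens per page. The `approx_pages` helper is hypothetical.

```python
# 200K tokens is about 500 pages, so about 400 tokens per page.
TOKENS_PER_PAGE = 200_000 // 500
# The newer tokenizer (Claude 4.7 and later) produces about 30% more tokens.
TOKENS_PER_PAGE_NEWER = TOKENS_PER_PAGE * 13 // 10


def approx_pages(tokens: int, tokens_per_page: int) -> int:
    """Hypothetical helper: convert a token count to a rough page count."""
    return tokens // tokens_per_page


for window, per_page in (
    (200_000, TOKENS_PER_PAGE),
    (500_000, TOKENS_PER_PAGE),
    (500_000, TOKENS_PER_PAGE_NEWER),
    (1_000_000, TOKENS_PER_PAGE_NEWER),
):
    print(f"{window:,} tokens at {per_page} tokens per page is about {approx_pages(window, per_page):,} pages")
```

By this estimate, a 500K window holds about 1,250 pages on Claude Opus 4.6 and Claude Sonnet 4.6 and about 960 pages on models with the newer tokenizer, and a 1M window on those newer models about 1,900 pages.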

## Claude Code

| **Model**         | **Context window**                                                                                                                                                                       |
| ----------------- | ---------------------------------------------------------------------------------------------------------------------------------------------------------------------------------------- |
| Claude Fable 5.2  | 1M tokens                                                                                                                                                                                |
| Claude Fable 5.1  | 1M tokens                                                                                                                                                                                |
| Claude Fable 5    | 1M tokens                                                                                                                                                                                |
| Claude Opus 5.5   | 1M tokens                                                                                                                                                                                |
| Claude Opus 5     | 1M tokens                                                                                                                                                                                |
| Claude Opus 4.8   | 1M tokens                                                                                                                                                                                |
| Claude Opus 4.7   | 1M tokens                                                                                                                                                                                |
| Claude Opus 4.6   | 1M tokens<br>**Note:** 1M context window available by selecting `claude-opus-4-6[1m]` with `/model`; on Pro, usage credits must be enabled to use it                                     |
| Claude Sonnet 5.5 | 1M tokens                                                                                                                                                                                |
| Claude Sonnet 5   | 1M tokens                                                                                                                                                                                |
| Claude Sonnet 4.6 | 1M tokens<br>**Note:** 1M context window available by selecting `claude-sonnet-4-6[1m]` with `/model`; usage credits must be enabled to use it (except on usage-based Enterprise plans)  |
| Claude Haiku 5.5  | 1M tokens                                                                                                                                                                                |
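
For Opus 4.6 and Sonnet 4.6, you select the 1M window yourself. A minimal example, assuming your version of Claude Code accepts the model name directly after `/model`, is to enter one of these lines at the Claude Code prompt:

```text
/model claude-opus-4-6[1m]
/model claude-sonnet-4-6[1m]
```

The usage credit requirements in the table still apply.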

## Claude Cowork

| **Model**         | **Context window**                                                                     |
| ----------------- | -------------------------------------------------------------------------------------- |
| Claude Fable 5.2  | 1M tokens                                                                              |
| Claude Fable 5.1  | 1M tokens                                                                              |
| Claude Fable 5    | 1M tokens                                                                              |
| Claude Opus 5.5   | 1M tokens                                                                              |
| Claude Opus 5     | 1M tokens                                                                              |
| Claude Opus 4.8   | 1M tokens                                                                              |
| Claude Opus 4.7   | 1M tokens                                                                              |
| Claude Opus 4.6   | 200K tokens                                                                            |
| Claude Sonnet 5.5 | 1M tokens                                                                              |
| Claude Sonnet 5   | 1M tokens<br>**Note:** Sonnet 5 automatically compacts the conversation at 500K tokens |
| Claude Sonnet 4.6 | 200K tokens                                                                            |
| Claude Haiku 5.5  | 500K tokens                                                                            |
| Claude Haiku 4.5  | 200K tokens                                                                            |

## Automatic context management

If you're on a paid plan with code execution enabled, Claude manages your conversation context automatically. When a conversation approaches the context window limit, Claude summarizes earlier messages to make room for new content, so most conversations can continue indefinitely. Longer conversations that trigger automatic context management use more of your usage limit.

Your full chat history is preserved, so Claude can still reference it after earlier portions have been summarized. If you see Claude "organizing its thoughts" during a long conversation, that is automatic context management at work.

**Note:** Code execution must be enabled for automatic context management to work. In rare edge cases (such as very large first messages or system errors), you may still encounter context window limits.
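
The sketch below illustrates the general idea of summarizing older messages while keeping the full history; it is not how Claude is actually implemented. The `Conversation` class, the 80% threshold, the number of recent messages kept, the word-based token count, and the placeholder summary are all assumptions for illustration.

```python
from dataclasses import dataclass, field


def count_tokens(text: str) -> int:
    # Assumption: one word counts as one token (a real tokenizer differs).
    return len(text.split())


def summarize(items: list[str]) -> str:
    # Hypothetical placeholder: a real system would ask a model for a summary.
    return f"[summary of {len(items)} earlier items]"


@dataclass
class Conversation:
    """Hypothetical model of a chat with automatic context management."""

    limit: int               # context window size, in tokens
    threshold: float = 0.8   # assumed fraction of the limit that triggers a summary
    keep_recent: int = 2     # assumed number of recent messages kept verbatim
    history: list[str] = field(default_factory=list)  # full record, never trimmed
    context: list[str] = field(default_factory=list)  # what fits in the window

    def add(self, message: str) -> None:
        candidate = self.context + [message]
        used = sum(count_tokens(item) for item in candidate)

        # Near the limit: replace everything but the latest messages with a summary.
        if used > self.threshold * self.limit and len(candidate) > self.keep_recent:
            older = candidate[: -self.keep_recent]
            recent = candidate[-self.keep_recent :]
            candidate = [summarize(older)] + recent

        # Summarizing cannot help if the remaining messages are too large.
        if sum(count_tokens(item) for item in candidate) > self.limit:
            raise ValueError("context window limit reached")

        self.history.append(message)
        self.context = candidate


chat = Conversation(limit=40)
for i in range(6):
    chat.add(f"message {i} " + "word " * 8)  # 10 words per message

print(len(chat.history), len(chat.context))  # 6 3
```

In this sketch, all six messages stay in `history` while `context` shrinks to one summary and the two latest messages. A first message larger than `limit` still fails, because there is nothing earlier to summarize.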

## Maximize your context window

Context is managed automatically for most conversations, but you can still make better use of the space available:

- **Use projects effectively:** Projects use retrieval-augmented generation (RAG), which lets Claude work with larger amounts of information by loading only relevant content into the context window.

- **Keep project instructions concise:** Claude performs best when you limit project instructions to general context about your project, key guidelines, and Claude's role.

- **Manage tools and connectors:** These features are token-intensive, so keeping only the ones you need active leaves more context available.
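
These tips can be pictured as one shared budget: instructions and tools take a share of the window, and retrieved content has to fit in what remains. The sketch below is a simplified illustration, not how projects actually retrieve content. It swaps in plain keyword overlap for real retrieval, counts words as tokens, and uses hypothetical function names, sample text, and token costs.

```python
def count_tokens(text: str) -> int:
    # Assumption: one word counts as one token (a real tokenizer differs).
    return len(text.split())


def free_context(window: int, instructions: int, tool_costs: list[int]) -> int:
    """Hypothetical helper: tokens left after instructions and active tools."""
    return window - instructions - sum(tool_costs)


def select_chunks(query: str, chunks: list[str], budget: int) -> list[str]:
    """Hypothetical retrieval: load the best-matching chunks that fit the budget."""
    terms = set(query.lower().split())
    # Score each chunk by how many query words it contains, best first.
    scored = [(len(terms & set(chunk.lower().split())), chunk) for chunk in chunks]
    scored.sort(key=lambda pair: pair[0], reverse=True)

    selected = []
    for score, chunk in scored:
        cost = count_tokens(chunk)
        # Skip chunks with no matching words or that no longer fit.
        if score > 0 and cost <= budget:
            selected.append(chunk)
            budget -= cost
    return selected


# Hypothetical project files and token costs.
chunks = [
    "refund policy allows returns within thirty days",
    "office parking is on level two",
    "refund requests need an order number",
]
two_tools = select_chunks("refund policy", chunks, free_context(30, 5, [6, 6]))
three_tools = select_chunks("refund policy", chunks, free_context(30, 5, [6, 6, 6]))

print(len(two_tools), len(three_tools))  # 2 1
```

In this example, the unrelated parking text is never loaded, and turning on a third tool leaves room for only one of the two relevant chunks.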