Customizing your appearance settings

How to switch between light and dark mode

  1. Log in to your account and click your initials or name in the lower-left corner.

  2. Navigate to Settings > Appearance (or Settings > General in the older Settings layout).

  3. Next to Theme, select System, Light, or Dark.

How to change your font

  1. In Settings > Appearance (or Settings > General in the older Settings layout), find Interface font.

  2. Select Default, Anthropic Sans, System, OpenDyslexic, or Atkinson Hyperlegible Next. To use the same font for Claude's responses, set Response font to Match interface; to use a different one, set it to Anthropic Serif.

In the refreshed look of Claude for iOS, open the side menu, tap the gear (or your initials or photo) to open Settings, then tap “Appearance.” Tap “Response font” and choose “Anthropic Sans” or “Anthropic Serif.” If you don't see “Appearance,” look for “Response font” in the main Settings list.

Can I disable the sidebar?

You can't currently disable the sidebar completely, but you can open or close it by clicking the button at its top left.
