In line with industry practice, Anthropic uses several robots to gather data from the public web for model development, to search the web, and to retrieve web content at users’ direction. Using a different robot for each purpose gives website owners transparency and choice. Below is information on the three robots that Anthropic uses and how to set your site preferences to allow the ones you want accessing your content and limit the ones you don’t.
| Bot | Use | What happens when you disable it |
| --- | --- | --- |
| ClaudeBot | ClaudeBot helps enhance the utility and safety of our generative AI models by collecting web content that could potentially contribute to their training. | When a site restricts ClaudeBot access, it signals that the site's future materials should be excluded from our AI model training datasets. |
| Claude-User | Claude-User supports Claude AI users. When individuals ask questions to Claude, it may access websites using a Claude-User agent. | Claude-User allows site owners to control which sites can be accessed through these user-initiated requests. Disabling Claude-User on your site prevents our system from retrieving your content in response to a user query, which may reduce your site's visibility for user-directed web search. |
| Claude-SearchBot | Claude-SearchBot navigates the web to improve search result quality for users. It analyzes online content specifically to enhance the relevance and accuracy of search responses. | Disabling Claude-SearchBot on your site prevents our system from indexing your content for search optimization, which may reduce your site's visibility and accuracy in user search results. |
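
Because each robot has its own name, you can set a different preference for each one. Here is a minimal sketch, assuming a hypothetical site (`example.com`) that wants to opt out of training while staying available to user requests and search. It uses Python's standard `urllib.robotparser` as a stand-in checker, which may not interpret every rule exactly as our robots do; the helper `access_by_bot` is hypothetical.

```python
from urllib.robotparser import RobotFileParser

# Assumed example policy: block the training crawler, allow the other two.
ROBOTS_TXT = """\
User-agent: ClaudeBot
Disallow: /

User-agent: Claude-User
Allow: /

User-agent: Claude-SearchBot
Allow: /
"""

BOTS = ("ClaudeBot", "Claude-User", "Claude-SearchBot")


def access_by_bot(robots_txt: str, url: str) -> dict:
    """Hypothetical helper: map each bot name to whether it may fetch url."""
    parser = RobotFileParser()
    parser.parse(robots_txt.splitlines())
    return {bot: parser.can_fetch(bot, url) for bot in BOTS}


print(access_by_bot(ROBOTS_TXT, "https://example.com/article"))
# {'ClaudeBot': False, 'Claude-User': True, 'Claude-SearchBot': True}
```

Giving each robot its own `User-agent` group keeps the three decisions independent, so you can change one later without affecting the others.
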
As part of our mission to build safe and reliable frontier systems and advance the field of responsible AI development, we’re sharing the principles by which we collect data as well as instructions on how to opt out of our crawling going forward:
- Our collection of data should be transparent. Anthropic uses the Bots described above to access web content.
- Our crawling should not be intrusive or disruptive. We aim for minimal disruption by being thoughtful about how quickly we crawl the same domain and by respecting Crawl-delay where appropriate.
- Anthropic’s Bots respect “do not crawl” signals by honoring industry-standard directives in robots.txt.
- Anthropic’s Bots respect anti-circumvention technologies (e.g., we will not attempt to bypass CAPTCHAs on the sites we crawl).
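
To illustrate what honoring a “do not crawl” signal means in general, here is a minimal sketch of a crawler dropping disallowed pages before it requests anything. It is not our crawler's implementation: the `/private/` path, the `example.com` URLs, and the helper `allowed_urls` are hypothetical, and Python's `urllib.robotparser` stands in for the rule matching.

```python
from urllib.robotparser import RobotFileParser

# Assumed example policy: only the hypothetical /private/ area is off limits.
ROBOTS_TXT = """\
User-agent: ClaudeBot
Disallow: /private/
"""


def allowed_urls(robots_txt: str, agent: str, urls: list) -> list:
    """Hypothetical helper: keep only the URLs that robots.txt permits for agent."""
    parser = RobotFileParser()
    parser.parse(robots_txt.splitlines())
    return [url for url in urls if parser.can_fetch(agent, url)]


candidates = [
    "https://example.com/blog/post",
    "https://example.com/private/report",
]
print(allowed_urls(ROBOTS_TXT, "ClaudeBot", candidates))
# ['https://example.com/blog/post']
```
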
To limit crawling activity, we support the non-standard Crawl-delay extension to robots.txt. For example:
User-agent: ClaudeBot
Crawl-delay: 1
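
Here is a minimal sketch of how such a value can pace requests, assuming the common convention that Crawl-delay is a number of seconds between requests (the directive is non-standard, so crawlers may interpret it differently). The helper `request_offsets` and its `default_delay` parameter are hypothetical.

```python
from urllib.robotparser import RobotFileParser

ROBOTS_TXT = """\
User-agent: ClaudeBot
Crawl-delay: 1
"""


def request_offsets(robots_txt: str, agent: str, count: int,
                    default_delay: int = 0) -> list:
    """Hypothetical helper: earliest start time of each request, from the first.

    Assumption: the Crawl-delay value is measured in seconds.
    """
    parser = RobotFileParser()
    parser.parse(robots_txt.splitlines())
    delay = parser.crawl_delay(agent)
    if delay is None:  # no Crawl-delay applies to this agent
        delay = default_delay
    return [i * delay for i in range(count)]


print(request_offsets(ROBOTS_TXT, "ClaudeBot", 4))
# [0, 1, 2, 3]
```

Under that assumption, a delay of 1 corresponds to at most about 3,600 requests per hour, and larger values slow the crawl proportionally.
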
To block a Bot from your entire website, add a Disallow rule for that Bot to the robots.txt file in your top-level directory. Please do this for every subdomain that you wish to opt out. For example:
User-agent: ClaudeBot
Disallow: /
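
A robots.txt file applies only to the host that serves it, which is why each subdomain needs its own copy. Here is a minimal sketch, assuming hypothetical hosts under `example.com`, that builds an opt-out file for all three Bots and lists where it would need to be published. The helpers `build_opt_out` and `robots_url` are hypothetical.

```python
from urllib.parse import urlsplit, urlunsplit

BOTS = ("ClaudeBot", "Claude-User", "Claude-SearchBot")


def build_opt_out(bots) -> str:
    """Hypothetical helper: one blocking group per bot, separated by blank lines."""
    return "\n".join(f"User-agent: {bot}\nDisallow: /\n" for bot in bots)


def robots_url(page_url: str) -> str:
    """Hypothetical helper: the robots.txt location that governs page_url."""
    parts = urlsplit(page_url)
    return urlunsplit((parts.scheme, parts.netloc, "/robots.txt", "", ""))


# Assumed example pages on two different hosts.
pages = ["https://example.com/about", "https://blog.example.com/post?id=1"]

print(build_opt_out(BOTS))
for page in pages:
    print(robots_url(page))
```

The two pages resolve to `https://example.com/robots.txt` and `https://blog.example.com/robots.txt`, so publishing the rule on only one host leaves the other open to crawling.
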
Opting out of being crawled by Anthropic Bots requires modifying the robots.txt file as described above. Alternative methods, such as blocking the IP addresses from which Anthropic Bots operate, may not work correctly or guarantee a lasting opt-out, because they impede our ability to read your robots.txt file. If a crawler's source IP address is on this list, the crawler is coming from Anthropic.
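
An IP list is still useful for identifying traffic in your logs rather than blocking it. Here is a minimal sketch, assuming the list can be expressed as CIDR ranges. The ranges in the code are reserved documentation addresses used as placeholders, not Anthropic's addresses, and the helper `is_listed` is hypothetical.

```python
from ipaddress import ip_address, ip_network

# Placeholders only: reserved documentation ranges, not real crawler addresses.
# Assumption: the published list can be expressed in CIDR notation.
LISTED_RANGES = [
    ip_network("192.0.2.0/24"),
    ip_network("2001:db8::/32"),
]


def is_listed(source_ip: str, ranges=LISTED_RANGES) -> bool:
    """Hypothetical helper: True if source_ip falls inside any listed range."""
    address = ip_address(source_ip)
    return any(address in network for network in ranges)


print(is_listed("192.0.2.15"))    # True
print(is_listed("198.51.100.7"))  # False
```

Checking the source address is more reliable than checking the User-Agent header alone, since any client can send any User-Agent string.
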
You can learn more about our data handling practices and commitments at our Help Center. If you have further questions or believe that our Bots may be malfunctioning, please reach out to [email protected]. Please write from an email address at the domain you are contacting us about, as reports are otherwise difficult to verify.