How do I pay for my Claude API usage?

This article explains how billing works for the Claude API, the playground, and Claude Code when you use them through a Claude Console account. Most organizations pay with prepaid usage credits. Organizations with an invoicing arrangement are billed monthly instead.

Prepaid usage credits

Claude API and playground usage is billed through prepaid usage credits. You buy credits before you use the API, and your usage is deducted from them at our current pricing. Purchased credits cover API access, playground usage, and Claude Code.

You're billed only for successful API calls and completed tasks. Failed requests aren't charged.

Note: If your client disconnects or times out in the middle of a request that was on track to succeed, that request is still charged.

If you run out of credits, you can't call the API or use the playground until you add more.
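
The charging rules above can be sketched as a small balance tracker. This is a minimal illustration, not the actual billing system: the Outcome labels, the apply_request function, and the amounts are all hypothetical, and it doesn't model a request that costs more than the remaining balance.

```python
from enum import Enum


class Outcome(Enum):
    """Hypothetical labels for how a request ended."""
    SUCCEEDED = "succeeded"
    FAILED = "failed"
    # Client disconnected or timed out on a request that was on track to succeed.
    CLIENT_DROPPED = "client_dropped"


def apply_request(balance_cents: int, cost_cents: int, outcome: Outcome) -> int:
    """Return the credit balance after one request (hypothetical helper)."""
    if balance_cents <= 0:
        # No credits left: requests are blocked until you add more.
        raise RuntimeError("Out of credits")
    if outcome is Outcome.FAILED:
        return balance_cents  # Failed requests aren't charged.
    # Successful and client-dropped requests are both charged.
    return balance_cents - cost_cents


# Made-up amounts, in cents.
balance = 1000
for result in (Outcome.SUCCEEDED, Outcome.FAILED, Outcome.CLIENT_DROPPED):
    balance = apply_request(balance, 120, result)
print(balance)  # 760
```

Under these rules, retrying after a client-side timeout can mean paying for both the original request and the retry.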

Monthly API credits for Max, Ultra, and Team plans

Claude Max, Ultra, and Team plans include monthly credits for the Claude API. To claim them, link a Claude Console organization to your plan. For eligible usage, monthly credits are spent before any credits you've purchased, and unused monthly credits expire at the end of each billing cycle. Monthly API credits can't be used in Claude Code or the Claude apps, including for extra usage. They also can't pay for Claude usage in third-party apps that's billed through linked billing.
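
Here is a minimal sketch of that spending order for an organization that also holds purchased credits. The spend function, its monthly_eligible flag, and the amounts are hypothetical.

```python
def spend(cost: int, monthly: int, purchased: int, monthly_eligible: bool) -> tuple:
    """Return (monthly_left, purchased_left) in cents (hypothetical helper)."""
    # Monthly credits go first, but only for usage they cover.
    from_monthly = min(cost, monthly) if monthly_eligible else 0
    # The remaining usage comes from purchased credits.
    from_purchased = cost - from_monthly
    if from_purchased > purchased:
        raise ValueError("Not enough credits")
    return monthly - from_monthly, purchased - from_purchased


# Made-up amounts: $7.00 of usage against $5.00 monthly and $20.00 purchased.
api_usage = spend(700, 500, 2000, monthly_eligible=True)
claude_code_usage = spend(700, 500, 2000, monthly_eligible=False)
print(api_usage)          # (0, 1800)
print(claude_code_usage)  # (500, 1300)
```

In the second call, the monthly balance is untouched because monthly credits don't apply to Claude Code.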

If your organization is invoiced through Anthropic sales, usage beyond your monthly credits is billed as usual. Learn more about monthly API credits for Max, Ultra, and Team plans.

Buy credits

  1. Log in to the Console with an Admin or Billing role.

  2. Go to the Billing page (platform.claude.com/spending/billing).

  3. Click "Buy credits."

  4. Enter the amount of credits you want to purchase and confirm.

Purchased credits are available immediately. Your organization's available credit balance and credit usage are shown on the same Billing page.

Set up auto-reload

Auto-reload purchases additional credits automatically when your balance falls below a threshold you set.

  1. Go to the Billing page.

  2. In the Credit balance section, click "Set up auto-reload." If auto-reload is already on, the button reads "Manage auto-reload."

  3. In the "When credit balance reaches" field, enter the balance that triggers a purchase.

  4. In the "Bring credit balance back up to" field, enter the balance to reload to.

  5. Click "Turn on," or "Update" if you're changing existing settings.

Note: If your balance is already at or below the threshold you set, the button reads "Turn on and purchase" or "Update and purchase," and you're charged right away for the amount needed to bring your balance up to the target, plus applicable taxes.
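
To estimate that immediate charge, you can use a sketch like this one. The immediate_charge function, the dollar amounts, and the flat tax rate are hypothetical; your actual taxes and rounding may differ.

```python
from decimal import Decimal, ROUND_HALF_UP


def immediate_charge(balance: Decimal, threshold: Decimal, target: Decimal,
                     tax_rate: Decimal = Decimal("0")) -> Decimal:
    """Estimate the charge when saving auto-reload settings (hypothetical helper)."""
    if balance > threshold:
        return Decimal("0.00")  # Above the threshold: nothing is purchased yet.
    top_up = target - balance  # Credits needed to reach the target balance.
    # Assumption: a flat tax rate, rounded half up to the nearest cent.
    total = top_up * (1 + tax_rate)
    return total.quantize(Decimal("0.01"), rounding=ROUND_HALF_UP)


# Made-up settings: reload at $10, bring the balance back up to $50, 10% tax.
low = immediate_charge(Decimal("8"), Decimal("10"), Decimal("50"), Decimal("0.10"))
high = immediate_charge(Decimal("25"), Decimal("10"), Decimal("50"), Decimal("0.10"))
print(low)   # 46.20
print(high)  # 0.00
```

The purchase is the gap between your current balance and the target ($42 in the first call), not the target amount itself.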

To turn off auto-reload, click "Manage auto-reload," then "Turn off," and confirm by clicking "Turn off" again.

Credit expiration and refunds

Purchased credits are subject to our Credit Terms. Credits expire one year from the purchase date, and the expiration date can't be extended. Expired credits appear in your Invoice history on the Billing page. All credit purchases are non-refundable.
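
Because the one-year period runs from the purchase date, credits bought on different days expire on different days. The sketch below tracks this with hypothetical helpers and made-up purchases; the Credit Terms govern the exact rules.

```python
from datetime import date


def expires_on(purchased_on: date) -> date:
    """Return the date one year after purchase (hypothetical helper)."""
    return purchased_on.replace(year=purchased_on.year + 1)


def unexpired_cents(purchases: list, today: date) -> int:
    """Sum remaining credits from purchases that haven't expired (hypothetical helper)."""
    return sum(cents for bought, cents in purchases if today < expires_on(bought))


# Made-up (purchase date, remaining cents) pairs.
purchases = [(date(2024, 3, 1), 2000), (date(2024, 9, 15), 5000)]
print(unexpired_cents(purchases, date(2025, 6, 1)))  # 5000
```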

Learn more about how credit usage relates to rate limits in the Claude API docs.

Monthly invoicing

Some organizations are billed monthly in arrears instead of buying credits upfront. This applies to Console organizations with an invoicing arrangement set up through our Sales team.

With monthly invoicing, we aggregate your usage across API calls, Console usage, and any other services associated with your account, and bill it at our standard pay-as-you-go pricing. At the end of each calendar month, you'll receive an invoice from Stripe. To pay it, enter your payment details in Stripe.
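
As a rough sketch of that aggregation, the example below groups charges by calendar month. The monthly_totals function, the service labels, and the amounts are hypothetical. It assumes each charge is already priced, and it ignores taxes, credits, and time zones.

```python
from collections import defaultdict
from datetime import date


def monthly_totals(charges: list) -> dict:
    """Sum (date, service, cents) records per calendar month (hypothetical helper)."""
    totals = defaultdict(int)
    for day, _service, cents in charges:
        # All services roll up into one total for the month.
        totals[(day.year, day.month)] += cents
    return dict(totals)


# Made-up, already-priced charges in cents; taxes and credits are ignored.
charges = [
    (date(2025, 1, 5), "api", 12000),
    (date(2025, 1, 31), "console", 800),
    (date(2025, 2, 1), "api", 4500),
]
print(monthly_totals(charges))  # {(2025, 1): 12800, (2025, 2): 4500}
```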

You can view charges for the current billing period on the Billing page (platform.claude.com/spending/billing) in the Claude Console.

If you need custom rate limits, monthly invoicing, or hands-on support, contact our Sales team.

Update your Console payment method

  1. Log in to the Console with an Admin or Billing role.

  2. Go to the Billing page (platform.claude.com/spending/billing).

  3. Click the pencil icon next to your current payment method.

  4. Enter your new card details in the "Update payment method" modal, then click "Update."
