Yes, individuals and hobbyists are welcome to use the Claude API. However, please note that use of the API is subject to our Commercial Terms of Service, regardless of whether you are an individual or representing a company.