Can I have a Claude account and a Console account?

Yes. You can use the same email address for both a Claude account (free, Pro, Max, Team, or Enterprise) and a Console account (for accessing the Claude API). The two accounts operate independently.

Claude Max and Team plans include monthly credits for the Claude API. To claim your credits, link a Claude Console organization to your plan. Learn more about monthly API credits for Max and Team plans.

Tip: Sign in to the Claude Console with the same email you use for your Claude account.
