Can Claude produce images?

Claude doesn’t generate photos or illustrations the way image-generation tools do.

Claude can, however, build diagrams, charts, and interactive visuals directly in your conversation to help you understand a topic. Because these visuals are generated with HTML and SVG, you can interact with them, ask follow-up questions, and have Claude adjust them as you go. This feature is in beta on Claude web and desktop. For additional details, see Custom visuals in chat.
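To see why a visual made of markup is easy to interact with and adjust, here is a minimal sketch that builds an SVG bar chart as plain text. It illustrates the general idea only and is not how Claude itself produces visuals. The function name `bar_chart_svg`, its parameters, the colors, and the sample data are all hypothetical.

```python
from xml.sax.saxutils import escape


def bar_chart_svg(data, bar_width=40, gap=10, height=120):
    """Return an SVG bar chart as a string.

    Hypothetical helper for illustration; assumes a non-empty dict
    mapping string labels to positive numbers.
    """
    peak = max(data.values())
    width = len(data) * (bar_width + gap) + gap
    bars = []
    for i, (label, value) in enumerate(data.items()):
        # Scale each bar so the largest value fills the full height.
        bar_height = round(height * value / peak)
        x = gap + i * (bar_width + gap)
        y = height - bar_height  # SVG's y axis points downward
        # Browsers typically show a <title> child as a hover tooltip.
        bars.append(
            f'<rect x="{x}" y="{y}" width="{bar_width}" height="{bar_height}">'
            f"<title>{escape(label)}: {value}</title></rect>"
        )
    # A CSS :hover rule recolors the bar under the pointer.
    style = "<style>rect { fill: steelblue; } rect:hover { fill: orange; }</style>"
    return (
        f'<svg xmlns="http://www.w3.org/2000/svg" width="{width}" height="{height}">'
        + style
        + "".join(bars)
        + "</svg>"
    )


# Made-up sample values, for illustration only.
svg = bar_chart_svg({"A": 3, "B": 6, "C": 9})
print(svg)
```

Saving the output as an .svg file and opening it in a browser shows the chart. Because each bar is a separate text element, a request such as "make the bars wider" or "change the color" amounts to editing a few values in the markup.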

Claude can also view and analyze images you upload. For more, see Uploading files to Claude.
