How to get support

This guide explains how to get support for your Claude or Console account. Your support options depend on your plan. Support is provided in writing through the support messenger and email. We don't offer phone support.

Pro, Max, and Ultra plans, Team and Enterprise plan owners, and Console Admins

You have full access to:

  • All help documentation

  • Fin, our AI support bot

  • Further assistance from our Product Support team

While we don't offer phone or live chat support, our Product Support team will gladly assist you through our support messenger.

Note for Enterprise admins: Primary Owners and Owners can configure which members of their organization reach human support by designating support contacts. By default, Admins and Owners keep human support access. For configuration details, see Designate support contacts for human support.

Seeking support for Claude

  1. Log in to your Claude account.

  2. Click your initials or name in the lower left corner, select "Help," and then select "Get help."

  3. In the support messenger, you can:

    • Search help resources

    • Chat with Fin, our AI support bot

  4. Click "Send us a message" to start chatting with Fin.

  5. Click "Accept," then select your issue from the available options.

  6. Depending on the selected issue, provide additional details when prompted.

  7. If your issue requires additional investigation or input from our Product Support team, Fin will pass your inquiry along. The team's reply appears in this same conversation. You'll see it in the messenger and receive a copy by email at the address on your Claude account, so you don't need to keep this window open.

Seeking support for the Claude API or Console

  1. Log in to your Console account.

  2. Click your initials or name in the lower left corner of the Console and select "Get help" from the menu.

  3. The support messenger opens in the lower right corner of the Console.

  4. In the support messenger, you can:

    • Search help resources

    • Chat with Fin, our AI support bot

  5. Click "Send us a message" to start chatting with Fin.

  6. Click "Accept," then select your issue from the available options.

  7. Depending on the selected issue, provide additional details when prompted.

  8. If your issue requires additional investigation or input from our Product Support team, Fin will pass your inquiry along. The team's reply appears in this same conversation. You'll see it in the messenger and receive a copy by email at the address on your Claude account, so you don't need to keep this window open.

Seeking support for any account type from the Help Center

If you're logged in to your Claude or Console account, click the icon in the lower right corner of any Help Center page to open the support messenger and start chatting with Fin.

What happens after you message us

Support is asynchronous. After your request reaches our team, a specialist investigates and replies in the same conversation. Response times vary by plan and by the severity of the issue.

Chat and email are the same conversation

  • Every reply we send appears in the support messenger and is emailed to the address on your Claude account (the account you were signed in with when you started the conversation).

  • Replying to that email continues the same conversation. You don't need to return to the chat, and you can close the chat window at any time without missing our reply.

  • Keep one conversation per issue. Opening a second request for the same problem creates a duplicate that has to be re-triaged, which usually delays the answer. If you haven't heard back, reply in your existing conversation instead.

Keep colleagues in the loop

  • A conversation started in the messenger includes only you. To bring in a colleague, such as the affected user or your IT admin, reply to the conversation from the email thread and cc them. Their replies join the same conversation.

  • If you're reporting an issue on behalf of someone else, your first message should include their work email address, any error messages or screenshots, and when the issue started. This avoids an extra round of questions.

  • Enterprise organizations can also designate support contacts.

Team and Enterprise plan non-owners, and Console non-Admins

You'll chat with Fin, our AI support bot, which can help answer your questions.

On Team and Enterprise plans, contact your organization first for help with the access, seats, or features it manages, such as turning on a feature or adding a seat. Settings > Account usually shows whom to ask: your organization's internal help contact if your Owners have named one, or otherwise your Primary Owner.

Team plans and Console organizations

Your seat type doesn't include direct access to human specialist support. If Fin can't resolve your issue and it needs to be escalated to our specialists, your account's Primary Owner, Owner, or Console Admin can reach out on your behalf.

Enterprise plans

Primary Owners and Owners can designate support contacts: members who can reach human support without holding an Owner role. If you're a designated support contact, you'll have the option to wait for a human when chatting with Fin. Otherwise, Fin will handle your conversation, and if escalation is needed, your account's Primary Owner, Owner, or a designated support contact can reach out on your behalf.

For configuration details, see Designate support contacts for human support.

Free Claude users

Free Claude users have access to:

  • All help documentation

  • Fin, our AI support bot

  • Account deletion support in cases where self-serve is unavailable

To get support:

  1. Log in to your Claude.ai account.

  2. Click your initials or name in the lower left corner.

  3. Select "Help," then select "Get help."

  4. Use the support messenger to:

    • Search help resources

    • Chat with Fin, our AI support bot

Unable to log in?

If you can't access your account, we can still help with:

  1. Account deletion

  2. Data exports

  3. Subscription support

To request assistance:

  1. Click the message icon in the lower right corner of the Help Center.

  2. Start a conversation.

  3. Select "I can't login."

About subscription support

If you're a paid subscriber having trouble accessing your account, our team can:

  • Help locate login information

  • Process subscription cancellations

  • Check refund eligibility

Note: To help with these tasks, we need to verify details about your account and the payment method used.

Designated point of contact for users in the EU

Users in the EU can learn how to find their single point of contact under the Digital Services Act (DSA) here: Designated point of contact for users in the EU.

Report compliance concerns - UK and Australian users

  • Users in the UK can find instructions for reporting non-compliance with UK Online Safety Act (OSA) duties here: Report a concern. This includes reports related to illegal content safety duties, content reporting obligations, freedom of expression and privacy, or the use of proactive technology by Anthropic in breach of Anthropic's Terms of Service.

  • Users in Australia can find instructions for reporting non-compliance with the Designated Internet Services (DIS) Standard, along with information about the role and functions of the eSafety Commissioner, here: Report a Concern: Australian DIS Standard compliance.

Frequently asked questions

Do you offer phone or video support?

No. Support is provided in writing through the messenger and email. Enterprise customers who need a live working session can arrange one through their Anthropic account team.

Can I close the chat window while I wait?

Yes. Replies are delivered to the messenger and to your account email, so you won't miss one.

Which email address will you use to reply?

We reply to the email address on the Claude account you were signed in with when you started the conversation.

I haven't heard back. Should I open another request?

No. Reply in your existing conversation, in the messenger or by email, and it moves back into the queue with its history intact.

I have a business-critical outage. Is there a faster path?

Organization owners and admins on qualifying Enterprise plans have prioritized options in the messenger. Platform status is always available on our status page.

Does chatting with Fin impact Claude usage or spend limits?

No. Chatting with Fin doesn't affect your Claude usage or spend limits.
