Delete your Claude account

This article shows you how to permanently delete your account on the web and in the Claude mobile apps, and explains what happens to your data when you do.

Important: Deleting your account is permanent. You'll lose access to your conversations, projects, and other saved data, and you can't recover the account afterward. If you want to keep your data, export it on web or desktop before you delete. Learn more about exporting your Claude data.

Before you delete a paid account

If you're on a Pro or Max plan:

  1. Cancel your subscription from your Billing settings.

  2. Wait until the end of your current subscription period.

  3. Once the subscription lapses, delete your account using the steps below.

For detailed cancellation instructions, including for Claude for iOS and Android, see Cancel your Pro or Max subscription.

Delete your account on the web

  1. Go to claude.ai and click your initials or name in the lower left corner.

  2. Select "Settings" and open the Account section, or navigate directly to Settings > Account.

  3. Click "Delete account" and follow the prompts.

Delete your account on Claude for iOS

These steps apply to Claude for iOS, listed on the App Store as Claude by Anthropic.

  1. Open the Claude app and tap "Settings."

  2. Find the Account section and tap "Profile."

  3. Tap "Delete account."

  4. Tap "Delete" to confirm.

Delete your account on Claude for Android

These steps apply to Claude for Android, listed on Google Play as Claude by Anthropic.

  1. Open the Claude app and tap the menu button in the upper left corner.

  2. Tap your initials in the lower left corner.

  3. Tap "Profile."

  4. Under Account Actions, tap "Delete Account."

  5. Tap "I Understand" to confirm.

What happens when you delete your account

When you delete your account, you'll no longer have access to your conversations, projects, or account information. Learn more about how long Anthropic stores your data.

When you need to contact support

In some cases, you'll need to contact our team to delete your account. If this applies to you, you'll see a note in your account settings. Learn more about how to get support.

If you have multiple accounts associated with the same email address, you'll need to specify which accounts you want to delete when you contact us.
