Law Enforcement Requests

Anthropic PBC discloses account records solely in accordance with our Terms of Service and applicable law. For more information about Anthropic’s policies for handling governmental requests for user information, see here. If you are a law enforcement agent who is authorized to gather evidence in connection with an official investigation, you may request records from Anthropic by emailing [email protected].

Please include the following information with your request:

  • Law Enforcement Agency Country

  • City

  • State/Province

  • Zip/Postal Code

  • Law Enforcement Agency Address

  • Name of Court/Police Department/Authority/Agency

  • Name of Contact Person Handling This Matter (Detective, Investigator, etc.)

  • Official Law Enforcement Agency Request Email Address

  • Contact Person’s Phone Number

  • Description of Legal Inquiry

  • Matter Type of Legal Inquiry

  • Any Relevant Documentation, as Attachments (e.g., Subpoena, Warrant)

  • NCMEC Report Identifier (If Applicable)
