Terms of Service Updates

At Anthropic, we review our policies and terms to ensure we’re providing the highest level of protection and clarity for our users. This support article covers the changes to our Consumer Terms of Service that take effect April 15, 2024.

We encourage you to read our updated Terms of Service in full, but here is a summary of key changes:

  • Enhanced clarity. With some help from Claude, we reorganized and simplified our Terms of Service to make them easier to understand.

  • “Provider” definition. We updated the definition of “Providers” to include our affiliates, licensors, distributors, and service providers. We also clarified that our Providers are intended third-party beneficiaries of specified disclaimers and limitations of liability.

  • Software updates. We clarified our terms about software updates, including that we may offer automatic updates to our software to ensure our users have access to the latest version.

  • Open source. We clarified that our software may include open source software and described how open source license terms interact with our Consumer Terms of Service.
