Consumer Terms of Service Updates

This support article covers the changes to our Consumer Terms of Service that take effect on May 1, 2024. At Anthropic, we review our policies and terms to ensure we’re providing the highest level of protection and clarity for our users.

We encourage you to read our updated Consumer Terms of Service in full. At a high level, the latest updates clarify how you can pay for and manage a subscription to our consumer services (like Claude Pro) if you purchased it via an app.

In case you haven't heard, Claude is now available as an iOS app via the Apple App Store, putting the power of AI right in your pocket! And for businesses looking to supercharge their productivity, the new Team plan helps you collaborate with Claude like never before.
