# Who owns and manages my team's data?

This article covers the account associated with your organization's Claude for Work plan (Team or Enterprise). It includes the details about data access and control that were shared with you when your Claude for Work plan account was set up.

*This article is about our commercial products, such as Claude for Work and the Anthropic API. For our consumer products, such as Claude Free, Pro, Max, and Ultra (including when accounts on those plans use Claude Code), see [here](https://privacy.claude.com/en/collections/10663362-consumers).*

## Account Management

Your organization's designated Primary Owner manages your Claude for Work plan account and all associated data. The Primary Owner can request access to your user data through data exports, which may contain your conversations with Claude, uploaded files, and usage patterns. They can also remove your access to the account if necessary.

Your organization determines which Claude services and features you can access in your Claude for Work plan account and may choose to limit certain functionality.

## Governing Agreements

The use of your Claude for Work plan account is governed by the agreement between Anthropic and your organization. Please contact your Primary Owner for details of this agreement.

Anthropic’s [Privacy Policy](https://www.anthropic.com/legal/privacy) describes how we collect, use, and share personal information when acting as a data controller in providing the Claude services to your organization. However, the Anthropic [Consumer Terms of Service](https://www.anthropic.com/legal/consumer-terms) and [Privacy Policy](https://www.anthropic.com/legal/privacy) do not apply to use of the Claude for Work plan where Anthropic acts as the data processor.

## Organizational Policies

Your organization may have its own internal policies on use of the Claude for Work plan. Please contact your Primary Owner for guidance.

## Questions about Privacy

If you have any questions about data privacy in your Claude for Work plan account, we encourage you to contact your organization's account owner(s).