# Install Claude for iOS

## How do I install the Claude for iOS app?

You can install the Claude app on your iOS device by opening the App Store and searching for “Claude by Anthropic”, or by going directly to our [App Store listing](https://apps.apple.com/us/app/claude/id6473753684). Tap “Get” on the app listing to start the download.

## Why can’t I find Claude for iOS in the App Store?

If you can’t find Claude for iOS in the App Store, you may be in an [unsupported region](https://support.claude.com/en/articles/8461763-where-can-i-access-claude), using an unsupported device, or running an unsupported version of iOS.

## What versions of iOS are supported?

We currently support iOS 18.0 and above, and iPadOS 18.0 and above.

## How do I uninstall the Claude for iOS app?

To uninstall the Claude for iOS app from your device, touch and hold the app icon on your home screen until the menu options appear. Tap “Remove App.” From the next set of options, select “Delete App.”

Note that if you have an active paid Claude subscription, uninstalling the app will not automatically cancel it. To cancel your subscription, follow the instructions here: [How do I cancel my paid Claude subscription?](https://support.claude.com/en/articles/8325617-how-do-i-cancel-my-paid-claude-subscription)