How do I sign up for Claude Pro on the Claude app for iOS?

To sign up for Claude Pro on Claude for iOS:

  1. Open the app, then open the side menu.

  2. Tap the gear icon (or your initials or photo) in the bottom-left corner.

  3. In Settings, tap “Upgrade” on the “Get more Claude” card.

  4. Tap “Get Pro plan.”

  5. Follow the payment instructions to complete your in-app purchase.
