What is the Team plan?

The Team plan is a paid plan for our Claude chat experience built for ambitious teams. It is currently available in certain supported locations.

What’s included in the Team plan?

Users with Standard seats on the Team plan can access the following:

  • Increased usage: A larger per-session usage allowance than the Pro plan, so every team member can get what they need from Claude.

  • Option to purchase usage credits: Prepay for usage credits so team members can keep working after they reach their included usage limits.

  • Admin tools and billing management: Manage access and billing in a centralized place.

  • Advanced identity and access management:

    • Single Sign-On (SSO) and Domain Capture: Enhance authentication security and user experience.

    • Just-in-Time (JIT) Provisioning: Streamline user authentication and manage access across your organization.

    • Role-based permissioning: Customize access levels and control user privileges across your organization.

  • Spend controls: Set spending caps for your organization, and for individual users where available.

  • Enterprise search capabilities: A dedicated search project for unified knowledge access.

    • Pre-configured with optimized search instructions.

    • Automatically provisioned for all organization members.

    • Searches across Slack, Microsoft 365, and custom connectors.

    • For more details, see Use enterprise search.

  • Connectors for your workplace tools: Connect Claude to Google Drive, Gmail, Google Calendar, GitHub, Microsoft 365, and Slack to search and retrieve context from your existing documents, emails, calendars, and team communications without manual uploads.

  • Monthly API credits: Claude Max, Ultra, and Team plans include monthly credits for the Claude API. Learn more about monthly API credits for Max, Ultra, and Team plans.

  • Everything in Pro, including:

    • Access to all available models.

    • Access to Claude Code to delegate coding tasks from concept to completion directly from your terminal.

    • Access to Cowork.

    • Access to projects, knowledge bases, and collaboration features.

    • A 200k-token context window, with room to process long documents, discuss complex topics, and maintain multi-step conversations.

    • Priority access during high-traffic periods, early access to new features, increased usage, and more.


Premium seats for Team plans

Premium seats include all of the Standard seat features listed above, plus significantly more usage. This makes them ideal for power users who need extended capacity for demanding workloads.

Organizations can mix and match seat types, assigning Premium seats to power users who need more usage while keeping other team members on Standard seats.

For more information about Premium seats, see Purchase and manage seats on Team plans.


How much does the Team plan cost?

Team plans require a minimum of two members. Pricing varies by seat type and billing interval:

Standard seats

  • $25 per member per month, billed monthly

  • $20 per member per month, billed annually

Premium seats

  • $125 per member per month, billed monthly

  • $100 per member per month, billed annually

Prices shown are for US customers and exclude applicable taxes. Pricing, currency, and tax handling vary by region. Visit claude.ai/upgrade to see current pricing for your location.

For more details on billing, see How is my Team plan bill calculated?

Team plans support up to 150 seats. If your organization needs more than 150 seats, you can upgrade to the Enterprise plan. For more information, see Migrate your organization from Team to Enterprise.
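
To estimate what a mix of seats might cost over a year, here is a minimal sketch using the US list prices and seat range above. It assumes a fixed seat count for 12 months and ignores taxes, proration, and usage credits, so it is not how your invoice is calculated. The function name yearly_cost and the example team size are hypothetical.

```python
# US list prices in USD per member per month, before tax.
PRICES = {
    "monthly": {"standard": 25, "premium": 125},
    "annual": {"standard": 20, "premium": 100},
}
MIN_SEATS, MAX_SEATS = 2, 150


def yearly_cost(standard: int, premium: int, billing: str) -> int:
    """Hypothetical helper: estimate the 12-month cost of a fixed seat mix."""
    seats = standard + premium
    if not MIN_SEATS <= seats <= MAX_SEATS:
        raise ValueError("Team plans support 2 to 150 seats")
    rates = PRICES[billing]
    # Assumption: no seats are added or removed during the year.
    return 12 * (standard * rates["standard"] + premium * rates["premium"])


# Hypothetical team: 8 Standard seats and 2 Premium seats.
print(yearly_cost(8, 2, "monthly"))  # 5400
print(yearly_cost(8, 2, "annual"))   # 4320
```

At these list prices, annual billing is 20% cheaper than monthly billing for both seat types, which is $1,080 per year for this example team.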

Price and plans are subject to change at Anthropic's discretion.


Do Team plans have any usage limits?

Yes. For both Standard and Premium seats, weekly limits reset at a fixed day and time assigned to your account. Your reset day and time stay the same regardless of when you start using Claude or when your subscription begins, and you receive your full weekly allowance each cycle. You can see your next reset time in Settings > Usage.

Usage limits differ between Standard and Premium seats in the following ways:

Standard seats: Team plan Standard seats include 1.25x the Pro plan's per-session usage allowance and have a weekly usage limit that applies across all models.

Premium seats: Team plan Premium seats include 6.25x the Pro plan's per-session usage allowance and have a weekly usage limit that applies across all models.
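
To see how the two multipliers compare, here is a small sketch that scales a Pro allowance. The baseline of 100 units is a made-up placeholder rather than a real Pro limit, and session_allowance is a hypothetical name.

```python
# Per-session allowance relative to the Pro plan.
MULTIPLIER = {"standard": 1.25, "premium": 6.25}

# Assumption: placeholder baseline in arbitrary units, not a real limit.
PRO_ALLOWANCE = 100


def session_allowance(seat: str, pro_allowance: float) -> float:
    """Hypothetical helper: scale the Pro allowance by the seat multiplier."""
    return MULTIPLIER[seat] * pro_allowance


print(session_allowance("standard", PRO_ALLOWANCE))    # 125.0
print(session_allowance("premium", PRO_ALLOWANCE))     # 625.0
print(MULTIPLIER["premium"] / MULTIPLIER["standard"])  # 5.0
```

Whatever the actual Pro baseline is, a Premium seat's per-session allowance works out to five times a Standard seat's (6.25 / 1.25 = 5). The multipliers describe per-session usage only, so this ratio may not carry over to weekly limits.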

Note: If you have a limit reset, you can use it to reset your five-hour session limit or weekly usage limits back to full. Learn more about limit resets.
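
The fixed weekly reset schedule can be illustrated with a short sketch: the next reset depends only on the assigned day and time, not on when you started using Claude. The Thursday 09:00 UTC slot and the function next_weekly_reset are hypothetical; Settings > Usage shows your actual reset time.

```python
from datetime import datetime, timedelta, timezone


def next_weekly_reset(now: datetime, weekday: int, hour: int) -> datetime:
    """Hypothetical helper: next fixed reset after `now` (Monday is 0)."""
    candidate = now.replace(hour=hour, minute=0, second=0, microsecond=0)
    # Move forward to the assigned weekday (0 to 6 days ahead).
    candidate += timedelta(days=(weekday - now.weekday()) % 7)
    # If that moment has already passed, the reset is one week later.
    if candidate <= now:
        candidate += timedelta(days=7)
    return candidate


# Assumption: the account's reset slot is Thursday at 09:00 UTC.
monday = datetime(2025, 1, 6, 12, tzinfo=timezone.utc)
wednesday = datetime(2025, 1, 8, 23, tzinfo=timezone.utc)
print(next_weekly_reset(monday, 3, 9))     # 2025-01-09 09:00:00+00:00
print(next_weekly_reset(wednesday, 3, 9))  # 2025-01-09 09:00:00+00:00
```

Whether you start on Monday or Wednesday, the next reset falls at the same moment.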

Do usage limits apply across the team or to individual members?

Usage limits on Team plans apply per member, not to the team as a whole. This means:

  • Each team member has their own set of usage limits.

  • If one team member reaches their seat's included usage limit, other members' limits are unaffected and they can continue using the service.

  • Usage limits can't be transferred or shared between team members. Each seat is for one named individual. Learn more about who can use a seat.
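
The per-member behavior in the list above can be modeled with a toy sketch in which each seat keeps its own counter and there is no shared pool. The Member class, the names, and the limit of 125 units are hypothetical, and the sketch leaves out usage credits and resets.

```python
from dataclasses import dataclass


@dataclass
class Member:
    """Hypothetical model of one seat with its own usage counter."""
    name: str
    limit: int  # Assumption: arbitrary units, not a real limit.
    used: int = 0

    def use(self, amount: int) -> bool:
        """Record usage if it fits within this member's own limit."""
        if self.used + amount > self.limit:
            return False  # Unused allowance on other seats is not consulted.
        self.used += amount
        return True


alice = Member("Alice", limit=125)
bob = Member("Bob", limit=125)

print(alice.use(125))  # True: Alice reaches her limit
print(alice.use(1))    # False: she cannot borrow from Bob
print(bob.use(1))      # True: Bob is unaffected
```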

How do I increase my Team plan usage limits?

Your organization can enable usage credits so that team members on any seat type can keep working with Claude, Cowork, and Claude Code after reaching their included usage limits. For more information, see Manage usage credits for Team and seat-based Enterprise plans.
