Get started with the Team plan

Requirements to sign up for a Team plan

  • The account creator must use a business email address. Public domains like @gmail.com, @yahoo.com, and @hotmail.com aren't allowed for the account creator, but you can add them as permitted domains for other members of your organization.

  • To be invited to the account, each team member must have an email address on one of your organization's allowed email domains.

  • During sign-up, you can choose between monthly and annual billing.

  • Team plans require a minimum of two members and are not intended for individual use.

Create a new Team organization

To get started with the Team plan, navigate to claude.ai/login and enter your work email address. Follow the onboarding prompts and select the Team plan.

Upgrade from an individual plan to the Team plan

If you already have a Free, Pro, or Max account on your work email and want to upgrade to Team, sign in to your account and visit claude.ai/upgrade. Follow the steps to create your Team.

If you see the "Keep your personal account separate" checkbox, your existing organization is upgraded to Team in place by default. Your organization ID stays the same, and some of your content carries over to your new Team plan. For a full list of what does and doesn't migrate, see Move your personal Claude account to a Team or Enterprise organization.

Note: Once content has been moved into an organization, it can't be moved back to a personal account.

If you don't see the "Keep your personal account separate" checkbox, the upgrade instead creates a separate Team plan with a new organization ID. This applies to subscriptions purchased through the Apple App Store, paused plans, and plans that use unsupported currencies.

What else happens during an in-place upgrade:

  • Your individual Pro or Max subscription is canceled automatically, and you receive a prorated refund for the unused portion of your billing period. Refunds usually appear immediately, but they can take a few days after your Team payment clears.

  • Any prepaid usage credits on your individual account are refunded.

  • Public projects in your account become private once the upgrade is complete. Project owners can give others in their organization access to a project from its Share menu. For details, see Manage project visibility and sharing.

Note: If you'd rather keep your personal Claude account active alongside your new Team plan, check the "Keep your personal account separate" box in the team-creation flow before completing your upgrade. We'll set up a new workspace for the team, your individual subscription stays active, and your personal data, including your existing chats and projects, stays in your personal account instead of moving into the Team organization.

Apple App Store subscribers

Because Apple doesn't allow third-party cancellation of App Store subscriptions, upgrades work differently if you signed up for Pro or Max through the Apple App Store. By default, upgrading creates a new, separate Team organization. If you'd prefer to upgrade in place, you'll need to cancel your App Store subscription first and wait for the billing period to end.

Google Play Store subscribers

Subscriptions purchased through the Google Play Store are eligible for in-place upgrade.

If you decline the in-place upgrade

If you choose to keep your personal account, your Team plan is set up as a separate Claude organization. You can switch between your personal account and the Team organization by clicking your initials or name in the lower-left corner and selecting the account you want to access. Data isn't shared between separate accounts.

To use only your Team plan after upgrading separately, you'll need to cancel your individual paid subscription and delete your individual Claude account.