A member's role determines what they can see and do in their Team or Enterprise plan account. The tables in this article list the permissions provisioned to each role.
Important notes about the Primary Owner role:

- Team and Enterprise organizations can have only one Primary Owner.
- The Primary Owner seat uses one of your plan's licenses.
- Your organization's Primary Owner can be a service account that isn't tied to an individual user.
- If you're unsure who your organization's Primary Owner is, you can usually check in Settings > Account. If your organization has set an internal help contact, Settings > Account shows that contact instead, and you can ask them who your Primary Owner is. Setting a help contact doesn't change who the Primary Owner is.

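
The notes above can be read as constraints on a member list. The following is a minimal sketch, not a product API: the `Member` class, the function, and the sample names are hypothetical.

```python
# Hypothetical model for illustration only; not a product API.
from dataclasses import dataclass
from typing import Optional


@dataclass(frozen=True)
class Member:
    name: str
    role: str
    is_service_account: bool = False  # a Primary Owner may be a service account


def primary_owner(members: list[Member]) -> Optional[Member]:
    """Return the Primary Owner, rejecting lists that contain more than one."""
    owners = [m for m in members if m.role == "Primary Owner"]
    if len(owners) > 1:
        raise ValueError("an organization can have only one Primary Owner")
    return owners[0] if owners else None


# Hypothetical organization whose Primary Owner is a service account.
org = [
    Member("it-service", "Primary Owner", is_service_account=True),
    Member("alex", "Admin"),
    Member("sam", "User"),
]
print(primary_owner(org).name)  # prints: it-service
```

The help contact is deliberately not an input to `primary_owner`, because setting one doesn't change who holds the role.
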
About custom roles (Enterprise plans only): Enterprise plans support custom roles, which let you control feature access at the group level. Members whose role is set to “Custom” have no default permissions. Their access is determined entirely by the custom roles assigned to their groups, so they don't appear in the tables below.
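
One way to picture this is to start a “Custom” member with no permissions and add whatever their groups grant. This is a minimal sketch: the group, role, and permission names are hypothetical. If a member belongs to multiple groups with different custom roles, they get the union of those roles' permissions.

```python
# Hypothetical names throughout; not a product API.
CUSTOM_ROLE_PERMISSIONS = {
    "analyst": {"use_projects"},
    "integrator": {"use_projects", "use_integrations"},
}

# Custom roles are assigned to groups.
GROUP_ROLES = {
    "research": ["analyst"],
    "platform": ["integrator"],
}


def custom_member_permissions(groups: list[str]) -> set[str]:
    """Collect the permissions a "Custom" member receives from their groups."""
    permissions: set[str] = set()  # no default permissions
    for group in groups:
        for role in GROUP_ROLES.get(group, []):
            # Grants from several groups combine as a union.
            permissions |= CUSTOM_ROLE_PERMISSIONS[role]
    return permissions


print(sorted(custom_member_permissions([])))            # prints: []
print(sorted(custom_member_permissions(["research"])))  # prints: ['use_projects']
```

In this sketch, a member who belongs to no group, or only to groups with no custom role assigned, ends up with no access.
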

Billing

| Permission | User | Admin | Owner | Primary Owner |
| --- | --- | --- | --- | --- |
| View/pay for invoices | | | ✅ | ✅ |
| Add/modify billing methods | | | ✅ | ✅ |
| Provision new seats | | | ✅ | ✅ |

Chat controls

| Permission | User | Admin | Owner | Primary Owner |
| --- | --- | --- | --- | --- |
| Create and modify chats | ✅ | ✅ | ✅ | ✅ |
| Use projects | ✅ | ✅ | ✅ | ✅ |
| Use the new version of projects (beta), when turned on | ✅ | ✅ | ✅ | ✅ |

Features and integrations

| Permission | User | Admin | Owner | Primary Owner |
| --- | --- | --- | --- | --- |
| Enable native integrations | | | ✅ | ✅ |
| Enable custom integrations | | | ✅ | ✅ |
| Enable capabilities | | | ✅ | ✅ |
| Enable public projects | | | ✅ | ✅ |
| Enable project sharing | | | ✅ | ✅ |
| Turn on the new version of projects (beta) | | | ✅ | ✅ |
| Turn Explore (beta) on or off | | | ✅ | ✅ |
| Feature or remove artifacts on Explore | | ✅ | ✅ | ✅ |
| View Explore usage | | | ✅ | ✅ |
| Turn Claude Duet on or off (Team plans) | | | ✅ | ✅ |

Membership management

| Permission | User | Admin | Owner | Primary Owner |
| --- | --- | --- | --- | --- |
| Invite new members | | ✅ | ✅ | ✅ |
| Remove members/cancel invitations | | ✅ | ✅ | ✅ |
| Invite/remove new Admins/Owners | | | ✅ | ✅ |
| Modify roles | | | ✅ | ✅ |

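
Whether someone can send an invitation depends on both their own role and the role being granted. The sketch below restates the two invitation rows above as a check. The function name is hypothetical.

```python
# Hypothetical helper for illustration only; not a product API.
def can_invite(actor_role: str, new_role: str) -> bool:
    """Return True if actor_role may invite someone as new_role."""
    if new_role == "User":
        # "Invite new members" row.
        return actor_role in {"Admin", "Owner", "Primary Owner"}
    if new_role in {"Admin", "Owner"}:
        # "Invite/remove new Admins/Owners" row.
        return actor_role in {"Owner", "Primary Owner"}
    # Any other target role isn't handled by this sketch.
    raise ValueError(f"no invitation rule for role: {new_role}")


print(can_invite("Admin", "User"))   # prints: True
print(can_invite("Admin", "Admin"))  # prints: False
```
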
Security and data controls (Team and Enterprise plans)

| Permission | User | Admin | Owner | Primary Owner |
| --- | --- | --- | --- | --- |
| Request data exports | | | | ✅ |
| Request Primary Ownership transfers | | | | ✅ |
| Manage SSO / auth | | | ✅ | ✅ |
| Manage feedback settings | | | ✅ | ✅ |
| Delete the organization's Claude Duet data (Team plans) | | | ✅ | ✅ |

Security and data controls (Enterprise plan only)

| Permission | User | Admin | Owner | Primary Owner |
| --- | --- | --- | --- | --- |
| Request audit logs | | | ✅ | ✅ |
| Manage data retention controls | | | ✅ | ✅ |

Usage analytics (Enterprise plans)

| Permission | User | Admin | Owner | Primary Owner |
| --- | --- | --- | --- | --- |
| View usage analytics | | ✅ | ✅ | ✅ |
| Use smart reports and Smart Reports MCP (beta), when turned on | | ✅ | ✅ | ✅ |
| Turn smart reports and Smart Reports MCP (beta) on or off | | | ✅ | ✅ |

Usage analytics (Team plans)

| Permission | User | Admin | Owner | Primary Owner |
| --- | --- | --- | --- | --- |
| View usage analytics | | | ✅ | ✅ |
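
In every table above, a permission granted to one role is also granted to each role to its right, so a row can be summarized by the lowest role that has it. That lowest role can differ by plan: Admins can view usage analytics on Enterprise plans but not on Team plans. The following minimal sketch encodes a few rows this way. The names `Role`, `MIN_ROLE`, and `is_allowed` are hypothetical, and denying anything unlisted is an assumption.

```python
# Hypothetical model of a few rows from the tables; not a product API.
from enum import IntEnum


class Role(IntEnum):
    """Built-in roles, ordered left to right as in the tables."""
    USER = 1
    ADMIN = 2
    OWNER = 3
    PRIMARY_OWNER = 4


# (plan, permission) -> lowest role with a check mark in that row.
MIN_ROLE = {
    ("Team", "View usage analytics"): Role.OWNER,
    ("Enterprise", "View usage analytics"): Role.ADMIN,
    ("Team", "Request data exports"): Role.PRIMARY_OWNER,
    ("Enterprise", "Request data exports"): Role.PRIMARY_OWNER,
    # Audit logs are Enterprise only, so there is no Team entry.
    ("Enterprise", "Request audit logs"): Role.OWNER,
}


def is_allowed(plan: str, role: Role, permission: str) -> bool:
    """Check a role against the row's threshold. Assumption: unlisted means denied."""
    minimum = MIN_ROLE.get((plan, permission))
    return minimum is not None and role >= minimum


print(is_allowed("Enterprise", Role.ADMIN, "View usage analytics"))  # prints: True
print(is_allowed("Team", Role.ADMIN, "View usage analytics"))        # prints: False
```

This ordering applies only to the four built-in roles. Members set to “Custom” get their access from their groups instead.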
