Your role determines what you can see and do in a Team or Enterprise plan account. The tables below list the permissions granted to each role.
Important notes about the Primary Owner role:

- A Team or Enterprise organization can have only one Primary Owner.
- The Primary Owner seat uses one of your plan's licenses.
- Your organization's Primary Owner can be a service account that isn't tied to an individual user.
- If you're unsure who your organization's Primary Owner is, check Settings > Account.

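
If you keep your own roster of accounts, the Primary Owner rules can be checked with a short script. This is a minimal sketch, not a product API: `Account`, `find_primary_owner`, and the account names are hypothetical.

```python
from dataclasses import dataclass


@dataclass(frozen=True)
class Account:
    """Hypothetical record for one account in an organization."""
    name: str
    role: str
    is_service_account: bool = False


def find_primary_owner(accounts: list[Account]) -> Account:
    """Return the single Primary Owner, which may be a service account."""
    owners = [a for a in accounts if a.role == "Primary Owner"]
    # An organization can only have one Primary Owner; a roster with none has nothing to return.
    if len(owners) != 1:
        raise ValueError(f"expected 1 Primary Owner, found {len(owners)}")
    return owners[0]


# Hypothetical roster with a service account as Primary Owner.
roster = [
    Account("it-service", "Primary Owner", is_service_account=True),
    Account("alice", "Admin"),
    Account("bob", "User"),
]
print(find_primary_owner(roster).name)  # it-service
```
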
About custom roles (Enterprise plans only): Custom roles let you control feature access at the group level. Members set to “Custom roles” have no default permissions; their access is determined entirely by the custom roles assigned to their groups. Because these members have no built-in permissions, they don't appear in the tables below.
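
One way to picture group-based access is to start from an empty set and add whatever each group's custom roles grant. The sketch below is illustrative only: the function, group, role, and permission names are hypothetical. Permissions from multiple roles combine additively, which the sketch models as a union.

```python
def effective_permissions(
    member_groups: list[str],
    group_roles: dict[str, list[str]],
    role_permissions: dict[str, set[str]],
) -> set[str]:
    """Resolve access for a member set to "Custom roles" (hypothetical model)."""
    permissions: set[str] = set()  # No default permissions.
    for group in member_groups:
        for role in group_roles.get(group, []):
            # Permissions from several roles combine additively.
            permissions |= role_permissions.get(role, set())
    return permissions


# Hypothetical groups, custom roles, and permissions.
group_roles = {"engineering": ["builder"], "finance": ["analyst"]}
role_permissions = {"builder": {"chat", "projects"}, "analyst": {"chat"}}

print(sorted(effective_permissions(["engineering"], group_roles, role_permissions)))
# ['chat', 'projects']
print(effective_permissions([], group_roles, role_permissions))  # set()
```

In this model, a member who belongs to no group, or whose groups have no custom roles, ends up with no access.
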

Billing

| Permission | User | Admin | Owner | Primary Owner |
| --- | --- | --- | --- | --- |
| View/pay for invoices | | | ✅ | ✅ |
| Add/modify billing methods | | | ✅ | ✅ |
| Provision new seats | | | | ✅ |

Chat Controls

| Permission | User | Admin | Owner | Primary Owner |
| --- | --- | --- | --- | --- |
| Create and modify chats | ✅ | ✅ | ✅ | ✅ |
| Use projects | ✅ | ✅ | ✅ | ✅ |

Features and Integrations

| Permission | User | Admin | Owner | Primary Owner |
| --- | --- | --- | --- | --- |
| Enable native integrations | | | ✅ | ✅ |
| Enable custom integrations | | | ✅ | ✅ |
| Enable capabilities | | | ✅ | ✅ |
| Enable public projects | | | ✅ | ✅ |

Membership Management

| Permission | User | Admin | Owner | Primary Owner |
| --- | --- | --- | --- | --- |
| Invite new members | | ✅ | ✅ | ✅ |
| Remove members/cancel invitations | | ✅ | ✅ | ✅ |
| Invite/remove new Admins/Owners | | | ✅ | ✅ |
| Modify roles | | | ✅ | ✅ |

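
Whether someone can send an invitation depends on both their own role and the role being invited. A minimal sketch of that rule follows. `Role` and `can_invite` are hypothetical names, and it assumes that "new members" means the User role and that the Primary Owner role is not assigned by invitation.

```python
from enum import IntEnum


class Role(IntEnum):
    """Hypothetical ranking of the built-in roles, lowest to highest."""
    USER = 1
    ADMIN = 2
    OWNER = 3
    PRIMARY_OWNER = 4


def can_invite(actor: Role, invitee: Role) -> bool:
    """Return True if `actor` may invite someone into the `invitee` role."""
    if invitee is Role.PRIMARY_OWNER:
        # Assumption: this role changes hands by transfer, not invitation.
        return False
    if invitee is Role.USER:
        # Assumption: "new members" means Users; Admins and above may invite them.
        return actor >= Role.ADMIN
    # Inviting Admins or Owners requires Owner or Primary Owner.
    return actor >= Role.OWNER


print(can_invite(Role.ADMIN, Role.USER))   # True
print(can_invite(Role.ADMIN, Role.ADMIN))  # False
```
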
Prioritized Support Routing (Enterprise plan only)

| Permission | User | Admin | Owner | Primary Owner |
| --- | --- | --- | --- | --- |
| Prioritized Support routing | | | ✅ | ✅ |

Security and Data Controls (Team and Enterprise plans)

| Permission | User | Admin | Owner | Primary Owner |
| --- | --- | --- | --- | --- |
| Request data exports | | | | ✅ |
| Request Primary Ownership transfers | | | | ✅ |

Security and Data Controls (Enterprise plan only)

| Permission | User | Admin | Owner | Primary Owner |
| --- | --- | --- | --- | --- |
| Manage SSO / auth | | | ✅ | ✅ |
| Request audit logs | | | ✅ | ✅ |
| Manage data retention controls | | | ✅ | ✅ |
| Manage feedback settings | | | ✅ | ✅ |

Usage Analytics (Enterprise plans)

| Permission | User | Admin | Owner | Primary Owner |
| --- | --- | --- | --- | --- |
| View usage analytics | | ✅ | ✅ | ✅ |

Usage Analytics (Team plans)

| Permission | User | Admin | Owner | Primary Owner |
| --- | --- | --- | --- | --- |
| View usage analytics | | | ✅ | ✅ |

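
In every table above, a permission held by one role is also held by each role to its right, so each row reduces to a minimum role per plan. The sketch below encodes a few representative rows that way. It is an illustration rather than a product API: `Role`, `MIN_ROLE`, `is_allowed`, and the plan keys are hypothetical names, and it assumes that tables with no plan label apply to both plans.

```python
from enum import IntEnum


class Role(IntEnum):
    """Hypothetical ranking that follows the tables' column order."""
    USER = 1
    ADMIN = 2
    OWNER = 3
    PRIMARY_OWNER = 4


def both_plans(role: Role) -> dict[str, Role]:
    """Use the same minimum role on Team and Enterprise."""
    return {"team": role, "enterprise": role}


# Permission -> plan -> lowest role that holds it (a subset of the tables).
MIN_ROLE: dict[str, dict[str, Role]] = {
    # Assumption: tables without a plan label apply to both plans.
    "Use projects": both_plans(Role.USER),
    "Invite new members": both_plans(Role.ADMIN),
    "View/pay for invoices": both_plans(Role.OWNER),
    "Provision new seats": both_plans(Role.PRIMARY_OWNER),
    "Request data exports": both_plans(Role.PRIMARY_OWNER),
    # Enterprise only, so there is no "team" entry.
    "Request audit logs": {"enterprise": Role.OWNER},
    # The minimum role differs by plan.
    "View usage analytics": {"team": Role.OWNER, "enterprise": Role.ADMIN},
}


def is_allowed(role: Role, permission: str, plan: str) -> bool:
    """Return True if `role` holds `permission` on `plan`; deny otherwise."""
    minimum = MIN_ROLE.get(permission, {}).get(plan)
    return minimum is not None and role >= minimum


print(is_allowed(Role.ADMIN, "View usage analytics", "enterprise"))  # True
print(is_allowed(Role.ADMIN, "View usage analytics", "team"))        # False
```

Keying on the plan captures both Enterprise-only rows and usage analytics, which Admins can view on Enterprise plans but not on Team plans. Members set to “Custom roles” fall outside this ranking.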
