How is my Team plan bill calculated?

Prices shown are for US customers and exclude applicable taxes. Pricing, currency, and tax handling vary by region. Visit claude.ai/upgrade to see current pricing for your location.

For current pricing by seat type and billing interval, see What is the Team plan?

For information on seat types and what's included, see Purchasing and managing seats on Team plans.


How does adding or removing members affect my bill?

Adding members or upgrading seats: You will be charged immediately, prorated for the time remaining in your current billing period.

Removing members: You will not receive an immediate credit or refund. The seat becomes available to assign to another member.

For instructions to add and remove members, see Manage members on Team and Enterprise plans.
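
The adding and removing rules above can be sketched as a small model that tracks purchased seats separately from assigned seats. This is an illustration only: the TeamSeats class and its methods are hypothetical, and it assumes that assigning a member to an already purchased, open seat adds no new charge.

```python
from dataclasses import dataclass


@dataclass
class TeamSeats:
    """Hypothetical model for illustration, not a real billing API."""

    purchased: int  # seats paid for on the plan
    assigned: int   # seats currently held by members

    def add_member(self, prorated_price_cents: int) -> int:
        """Return the amount charged immediately, in cents."""
        if self.assigned < self.purchased:
            # Assumption: filling an open seat adds no new charge.
            self.assigned += 1
            return 0
        # No open seat: buy one and pay the prorated price now.
        self.purchased += 1
        self.assigned += 1
        return prorated_price_cents

    def remove_member(self) -> int:
        """Free a seat and return the immediate refund, which is zero."""
        if self.assigned == 0:
            raise ValueError("no members to remove")
        self.assigned -= 1  # the purchased count does not change
        return 0


team = TeamSeats(purchased=10, assigned=10)
print(team.remove_member())             # 0 (no refund)
print(team.purchased - team.assigned)   # 1 (seat open for reassignment)
```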


Usage credits

If usage credits are enabled, your bill may include charges for usage beyond seat limits. For details on how usage credits work and how they're billed on your plan, see Manage usage credits for Team and seat-based Enterprise plans.

Monthly API credits

Claude Max, Ultra, and Team plans include monthly credits for the Claude API. On Team plans, credits for all seats are pooled into one monthly balance, capped at $500. API usage is never charged to your Claude plan.

The pool follows your seat count. It’s calculated from the seats on your plan each time credits are deposited. For example, a team with three Standard seats and two Premium seats receives $260 a month. Adding another Premium seat would increase the next cycle’s credits to $360. Learn more about monthly API credits for Max, Ultra, and Team plans.
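
A minimal sketch of the pool calculation, assuming each seat adds a fixed amount. The per-seat values are inferred from the example rather than stated directly: going from $260 to $360 implies $100 per Premium seat, which leaves $60 for three Standard seats, or $20 each. The function name is hypothetical.

```python
# Assumption: per-seat credits inferred from the $260 and $360 example.
STANDARD_CREDIT = 20   # dollars per Standard seat per month
PREMIUM_CREDIT = 100   # dollars per Premium seat per month
POOL_CAP = 500         # monthly cap on the pooled balance


def monthly_api_credits(standard: int, premium: int) -> int:
    """Hypothetical helper: pooled credits for the seats at deposit time."""
    total = standard * STANDARD_CREDIT + premium * PREMIUM_CREDIT
    return min(total, POOL_CAP)


print(monthly_api_credits(3, 2))  # 260
print(monthly_api_credits(3, 3))  # 360
print(monthly_api_credits(3, 5))  # 500 (560 before the cap)
```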


Billing examples

Annual plan example

On January 1 (the start date of your annual subscription), your annual plan has 10 standard seats. The amount charged would be $2,400 ($20 × 10 seats × 12 months) due on January 1st.

On April 1st, you decide to upgrade five of the existing standard seats to premium seats. Since there are 275 days remaining in your subscription year, the prorated cost for the seat upgrades would be: ($80 × 5 seats × 12 months) × (275 days ÷ 365 days in the year) = $3,616.44. Your payment method will be charged $3,616.44 on April 1st for the seat upgrades for the remainder of the subscription year.

If you remove members during your subscription year, their seats will become available to assign to other team members.

Taxes are not included in this example.
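
The annual proration above can be reproduced with a short sketch. It assumes a non-leap year (2025 is used only as a placeholder), counts the upgrade day itself so that April 1 leaves 275 days, and rounds half up to the nearest cent. The function name and rounding rule are assumptions for illustration, not a description of the actual billing system.

```python
from datetime import date
from decimal import Decimal, ROUND_HALF_UP


def annual_upgrade_charge(extra_per_month: int, seats: int,
                          upgrade_date: date, renewal_date: date,
                          days_in_year: int = 365) -> Decimal:
    """Hypothetical helper: prorated annual upgrade charge, before tax."""
    # Days from the upgrade date (included) up to renewal (excluded).
    days_remaining = (renewal_date - upgrade_date).days
    full_year_cost = Decimal(extra_per_month) * seats * 12
    amount = full_year_cost * days_remaining / days_in_year
    # Assumption: round half up to the nearest cent.
    return amount.quantize(Decimal("0.01"), rounding=ROUND_HALF_UP)


# Assumption: 2025 stands in for any non-leap subscription year.
charge = annual_upgrade_charge(80, 5, date(2025, 4, 1), date(2026, 1, 1))
print(charge)  # 3616.44
```

Decimal is used instead of floating point so that cent values round predictably.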

Monthly plan example

On January 1 (the first day of your billing cycle), your Team plan has 10 standard seats. The amount charged would be $250 ($25 × 10 seats) due on January 1st.

On January 15th, you decide to upgrade five standard seats to premium seats. Since there are 16 days remaining in January, the prorated cost for the seat upgrades would be: ($100 × 5 seats × 16 days) ÷ 31 days in January = $258.06. Your payment method will be charged $258.06 on January 15th for the seat upgrades in January.

At the beginning of each billing cycle, you will be charged for the number of seats on your plan at that time. If you remove members in the middle of a billing cycle, their seats will become available to assign to other team members.

Taxes are not included in this example.
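
A similar sketch for the monthly proration, assuming the billing cycle matches the calendar month as it does in this example. It counts only the days after the upgrade day so that January 15 leaves 16 days, and it rounds half up to the nearest cent. The function name, the year, and the rounding rule are assumptions for illustration.

```python
import calendar
from datetime import date
from decimal import Decimal, ROUND_HALF_UP


def monthly_upgrade_charge(extra_per_month: int, seats: int,
                           upgrade_date: date) -> Decimal:
    """Hypothetical helper: prorated monthly upgrade charge, before tax."""
    # Assumption: the billing cycle is the calendar month.
    days_in_month = calendar.monthrange(upgrade_date.year, upgrade_date.month)[1]
    # Days after the upgrade day, e.g. 31 - 15 = 16 for January 15.
    days_remaining = days_in_month - upgrade_date.day
    amount = Decimal(extra_per_month) * seats * days_remaining / days_in_month
    # Assumption: round half up to the nearest cent.
    return amount.quantize(Decimal("0.01"), rounding=ROUND_HALF_UP)


# Assumption: 2025 is a placeholder year.
charge = monthly_upgrade_charge(100, 5, date(2025, 1, 15))
print(charge)  # 258.06
```

The day count matters: the monthly example's 16 days exclude January 15, while the annual example's 275 days include April 1, so an estimate can differ from the actual charge by about one day's cost.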

Note: The "Projected total" displayed on your organization’s Billing page does not include taxes.

Prices and plans are subject to change at Anthropic's discretion.
