How is my Team plan bill calculated?

Prices shown are for US customers and exclude applicable taxes. Pricing, currency, and tax handling vary by region. Visit claude.ai/upgrade to see current pricing for your location.

For current pricing by seat type and billing interval, see "What is the Team plan?" or our pricing page.

For information on seat types and what's included, see "Purchasing and managing seats on Team plans."


How does adding or removing members affect my bill?

Adding members or upgrading seats: You will be charged immediately, prorated for the days left in your current billing cycle.

Removing members: You will not receive an immediate credit or refund. The seat becomes available to assign to another member.
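
One way to picture these two rules is to track paid seats separately from the members who occupy them. The following is a minimal sketch, not Anthropic's billing logic. The TeamSeats class, its methods, and the member names are hypothetical. It assumes a single seat type, rounding to the nearest cent, and no charge for assigning a member to a seat that is already paid for.

```python
from dataclasses import dataclass, field
from decimal import Decimal, ROUND_HALF_UP


@dataclass
class TeamSeats:
    """Hypothetical model that keeps paid seats separate from members."""

    seat_price: Decimal  # price per seat for one full billing cycle
    paid_seats: int
    members: set = field(default_factory=set)

    def add_member(self, name: str, days_left: int, days_in_cycle: int) -> Decimal:
        """Add a member and return the amount charged immediately."""
        charge = Decimal("0.00")
        if name in self.members:
            return charge
        if len(self.members) >= self.paid_seats:
            # No open seat: buy one, prorated for the days left in the cycle.
            self.paid_seats += 1
            charge = self.seat_price * days_left / days_in_cycle
            # Assumption: round to the nearest cent.
            charge = charge.quantize(Decimal("0.01"), rounding=ROUND_HALF_UP)
        # Assumption: filling an already paid seat costs nothing extra.
        self.members.add(name)
        return charge

    def remove_member(self, name: str) -> Decimal:
        """Remove a member and return the immediate refund (always zero)."""
        self.members.discard(name)  # the seat stays paid and becomes open
        return Decimal("0.00")


# Hypothetical team: two paid seats, both occupied.
team = TeamSeats(Decimal("25"), paid_seats=2, members={"ana", "ben"})
print(team.add_member("cy", days_left=15, days_in_cycle=30))   # 12.50
print(team.remove_member("ben"))                               # 0.00
print(team.add_member("dee", days_left=10, days_in_cycle=30))  # 0.00
```

In this sketch, removing "ben" refunds nothing but leaves an open seat, so "dee" fills it without triggering a new charge.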

For instructions on adding and removing members, see "Manage members on Team and Enterprise plans."


Usage credits

If usage credits are enabled, your bill may include charges for usage beyond seat limits. For details on how usage credits work and how they're billed on your plan, see "Manage usage credits for Team and seat-based Enterprise plans."

Monthly API credits

Claude Max, Ultra, and Team plans include monthly credits for the Claude API. On Team plans, credits for all seats are pooled into one monthly balance, capped at $500. API usage is never charged to your Claude plan.

The pool follows your seat count. It’s calculated from the seats on your plan each time credits are deposited. For example, a team with three Standard seats and two Premium seats receives $260 a month. Adding another Premium seat would increase the next cycle’s credits to $360. Learn more about monthly API credits for Max, Ultra, and Team plans.
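
The pool calculation can be sketched as a sum over seats, limited by the $500 cap. The per-seat amounts here are inferred from the example figures rather than stated directly: one extra Premium seat adds $100 ($360 − $260), which leaves $60 for three Standard seats, or $20 each. The function and constant names are hypothetical.

```python
# Assumption: per-seat amounts inferred from the $260 and $360 examples.
STANDARD_CREDIT = 20
PREMIUM_CREDIT = 100
POOL_CAP = 500  # monthly cap on the pooled balance


def monthly_api_credits(standard_seats: int, premium_seats: int) -> int:
    """Hypothetical helper: pooled credits in dollars at deposit time."""
    uncapped = standard_seats * STANDARD_CREDIT + premium_seats * PREMIUM_CREDIT
    return min(uncapped, POOL_CAP)


print(monthly_api_credits(3, 2))  # 260
print(monthly_api_credits(3, 3))  # 360
print(monthly_api_credits(3, 5))  # 500 (560 before the cap)
```

Under these assumptions, seats added after the pool reaches $500 do not increase the monthly deposit.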


Billing examples

Monthly plans

On January 1 (the first day of your billing cycle), your Team plan has 10 standard seats. The amount charged would be $250 ($25 × 10 seats) due on January 1st.

On January 15, you upgrade five Standard seats to Premium seats. Since 16 days remain in January after the 15th, the prorated cost of the upgrades is ($100 per upgraded seat × 5 seats × 16 days) ÷ 31 days in January = $258.06. Your payment method is charged $258.06 on January 15 for the January portion of the upgrades.
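
To check a mid-cycle charge yourself, the same arithmetic can be written as a short function. This is a sketch assuming the billing cycle matches the calendar month, the upgrade day itself is not counted (which matches the 16 days in the example), and the result is rounded to the nearest cent. The function name, parameter names, and the year are hypothetical.

```python
import calendar
from datetime import date
from decimal import Decimal, ROUND_HALF_UP


def prorated_upgrade(cost_per_seat: Decimal, seats: int, upgrade_on: date) -> Decimal:
    """Hypothetical helper: immediate charge for a mid-month seat upgrade."""
    # Assumption: the billing cycle is the calendar month of the upgrade.
    days_in_month = calendar.monthrange(upgrade_on.year, upgrade_on.month)[1]
    # Assumption: the upgrade day is excluded, so January 15 leaves 16 days.
    days_left = days_in_month - upgrade_on.day
    amount = cost_per_seat * seats * days_left / days_in_month
    # Assumption: round to the nearest cent.
    return amount.quantize(Decimal("0.01"), rounding=ROUND_HALF_UP)


# The year is arbitrary; January always has 31 days.
print(prorated_upgrade(Decimal("100"), 5, date(2025, 1, 15)))  # 258.06
```

Decimal is used instead of floating point so that rounding to cents is explicit and predictable.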

You will be charged for the number of seats on your plan at the beginning of each billing cycle. If you remove members in the middle of a billing cycle, their seats will become available to assign to other team members.
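
Continuing the January scenario, the charge at the start of a cycle can be sketched as seat count times seat price for each seat type. The $125 Premium price is an assumption, inferred from the $25 Standard price plus the $100 upgrade amount; check current pricing before relying on it. The function name and price table are hypothetical.

```python
# Monthly price per seat in dollars, before taxes.
SEAT_PRICES = {
    "standard": 25,
    "premium": 125,  # assumption: $25 Standard + $100 upgrade amount
}


def cycle_start_charge(seats: dict) -> int:
    """Hypothetical helper: charge for the seats on the plan at cycle start."""
    # The input is seats on the plan, not the number of active members.
    return sum(SEAT_PRICES[kind] * count for kind, count in seats.items())


print(cycle_start_charge({"standard": 10}))               # 250 (January 1)
print(cycle_start_charge({"standard": 5, "premium": 5}))  # 750 (February 1)
```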

This example excludes taxes and uses current monthly prices, which are subject to change.

Annual plans

Annual plans work the same way: you're charged for the year up front, and seat upgrades are prorated for the days left in your subscription year. If you remove members during your subscription year, their seats will become available to assign to other team members.
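
A minimal sketch of annual proration, counting the days from the upgrade date to the renewal date and rounding to the nearest cent. The $960 annual upgrade amount is the $80 monthly difference between a premium seat ($100) and a standard seat ($20) billed annually, times 12 months. The dates and the function name are hypothetical placeholders.

```python
from datetime import date
from decimal import Decimal, ROUND_HALF_UP


def prorated_annual_upgrade(
    cost_per_seat: Decimal,
    seats: int,
    year_start: date,
    renewal: date,
    upgrade_on: date,
) -> Decimal:
    """Hypothetical helper: immediate charge for a mid-year seat upgrade."""
    days_in_year = (renewal - year_start).days  # 365, or 366 across a leap day
    # Days from the upgrade date to the renewal date.
    days_left = (renewal - upgrade_on).days
    amount = cost_per_seat * seats * days_left / days_in_year
    # Round to the nearest cent.
    return amount.quantize(Decimal("0.01"), rounding=ROUND_HALF_UP)


# $960 per seat per year ($80 x 12 months), 5 seats, 275 of 365 days left.
charge = prorated_annual_upgrade(
    Decimal("960"), 5, date(2025, 1, 1), date(2026, 1, 1), date(2025, 4, 1)
)
print(charge)  # 3616.44
```

Deriving the year length from the start and renewal dates lets the sketch handle leap years without a special case.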

Note: The "Projected total" displayed on your organization’s Billing page does not include taxes.

Prices and plans are subject to change at Anthropic's discretion.
