Cancel your organization's Team plan subscription

An Owner or Primary Owner can cancel the Team plan subscription by navigating to Organization settings > Billing. After cancellation, your organization won't be charged for the next billing cycle, and your team will continue to have access to Claude until the end of the current billing cycle.

Removing a member from your Team plan ends their access immediately. If the removed member occupied an additional seat beyond the five included by default, you will receive a prorated credit for the current billing cycle. If your team currently has fewer than five members, you can still add members, up to the five included by default, until the end of the billing cycle. For all other membership changes, you will need to resubscribe.
