This article is about our commercial products, such as Claude for Work and the Anthropic API. For our consumer products, such as Claude Free, Pro, and Max (including when accounts on those plans use Claude Code), see here.
When a commercial customer creates a Claude for Work account (Team or Enterprise plan), the customer is the "Controller" of the data submitted by its Users under our Commercial Terms of Service. This means:
The customer controls who can be a member of its team and instructs us on how submitted data can be used.
The customer may access and export data (such as conversation history) submitted by its Users.
Anthropic acts as a "Processor" of the data on behalf of the customer. Anthropic processes the data only as instructed by the customer, in order to provide the Claude service.
Anthropic does not use the data you share when using our commercial products to train our models, unless you choose to participate in our Development Partner Program.
In summary, for Claude for Work, the customer organization maintains control over its Users' data, and Anthropic processes that data only to provide the service on the customer's behalf, in accordance with our agreement. Consult your organization's administrators about Claude usage policies.
Resources
For more details on our data practices, please see the: