How can I access the personal information that Anthropic has on my account?
March 16, 2026
Please refer to our Privacy Center for more information about this.