Move your personal Claude account to a Team or Enterprise organization

If you use Claude with a personal account (Free, Pro, Max, or Ultra) on the same email address you use with your organization, you may be able to bring much of your work, though not all of it, into your organization's Team or Enterprise workspace. There are two paths: you can start a migration yourself (Team and Enterprise), or your admin can claim accounts on your domain (Enterprise only).

Your personal account is the Claude account you signed up for yourself. Your organization account is the one you get in your organization's Team or Enterprise plan. Both can be on one email address, and you switch between them by clicking your initials or name in the lower left corner.

Unless your admin has claimed your account, you don't have to decide now. If you keep both accounts, nothing changes, and you can move your account later from Settings > Account.

Note: Enterprise organizations that have turned on HIPAA readiness or customer-managed encryption keys (CMEK) can't receive data from a personal account. If your organization uses either, you can't bring your data, whether you start the move or your admin does. You can export your data first if you want a copy. The export doesn't include the original files you uploaded. Learn more about HIPAA-ready Enterprise plans and customer-managed encryption keys.


What moves when you migrate

Both paths move the same content for each person. Before you confirm, the last screen lists what will and won't move from your account. You can't pick which chats move.

Important: A move can't be reversed, and not everything moves. Nothing changes until you click "Move now." When the move finishes, your personal account closes (a few weeks later if you subscribed through the Apple App Store), and you can no longer open it or export from it. Anything left in it, including Claude Docs, other artifacts that didn't move, custom skills, and Cowork tasks in the cloud, will be deleted with the account per our data retention practices. Your organization can access what moves. Save what you want to keep first (see Before you migrate). Learn more about how long Anthropic stores your data.

What moves

  • Chats

  • Artifacts within chats

  • Artifacts in your Artifacts tab, if artifacts are available to you in your organization. You get private copies under new links, so old links and the previews in moved chats may say you no longer have access.

  • Projects, project instructions, and files, including projects created through or used with Cowork. Projects on the new version of projects (beta) don't move.

  • Uploaded files and attachments

  • Project sync configurations (which Drive folders and repositories a project syncs)

  • Claude's memory from chats and projects, unless your organization has memory turned off. Your organization's settings may stop some of it from moving.

  • Claude Code memory and personal settings such as tool settings, notification preferences, and consents, unless your organization account already has its own values set

  • Your instructions for Claude

  • Claude Design systems and projects migrated on or after August 14, 2026. If Claude Design is turned off for your organization, they don't move. If it hasn't been turned on yet, they move and appear once it is.

What doesn't move

  • Custom skills. There's no migration path for skills. Download any you want to keep before you migrate.

  • Claude Docs and Claude Sheets. Export any docs or sheets you want to keep before you migrate.

  • Claude Data artifacts, other artifacts that store data, and a few other kinds of artifacts.

  • Projects on the new version of projects (beta), and the chats in them. If we've switched one of your projects to the new version, only its earlier version moves, as an archived project containing the chats from before the switch.

  • Chats that are too large to move. The last screen tells you how many there are. Your other chats still move.

  • Connections to apps and services. They're turned off, and you'll need to reconnect each one from your organization account.

  • Personal Finance. It isn't available on Team and Enterprise plans. Unlink your banks before you move.

  • Custom connectors you added yourself. You'll need to add them again in your organization account, and your organization's policy may not allow them.

  • Published legacy artifacts (made in a chat). Their public links stop working permanently. Publishing a legacy artifact isn't available on Team and Enterprise plans.

  • Public share links to chats. These stop working permanently.

  • Public links that let anyone with the link open an artifact. These usually stop working. The artifact itself can still move as a private copy.

  • Pending share invites

  • Cowork tasks in the cloud, including scheduled tasks. On Pro, Max, and Ultra plans, tasks started since October 6, 2026 run in the cloud, even in Claude Desktop. They sit beside your chats, so they're easy to mistake for chats. Download any files or outputs you want to keep before you migrate.

  • Cowork tasks that run only on your computer. Each one shows a banner saying so. These, and the folders you've connected, stay on your computer but don't move. Copy anything you want to keep.

  • Claude Code cloud sessions (web, scheduled tasks, and mobile)

  • Claude Design systems and projects migrated before August 14, 2026
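Several items in the two lists above depend on your organization's settings. Here's a minimal sketch of those conditions, covering only some item types. All names (OrgSettings, can_move, the item labels) are hypothetical, and it assumes the August 14, 2026 cutoff includes that day. It illustrates the rules on this page and isn't the code behind the migration.

```python
from dataclasses import dataclass
from datetime import date
from typing import Optional

# Assumption: the cutoff day itself counts as eligible.
DESIGN_CUTOFF = date(2026, 8, 14)

# Hypothetical labels for some of the items that never move.
NEVER_MOVES = {"custom_skill", "doc", "sheet", "connection", "cowork_task"}


@dataclass
class OrgSettings:
    """Hypothetical summary of the organization settings that matter."""
    hipaa_or_cmek: bool = False
    artifacts_available: bool = True
    memory_on: bool = True
    design_turned_off: bool = False


def can_move(kind: str, org: OrgSettings, *, too_large: bool = False,
             new_projects_beta: bool = False, stores_data: bool = False,
             migrated_on: Optional[date] = None) -> bool:
    """Return True if an item looks eligible to move (hypothetical helper)."""
    if org.hipaa_or_cmek or kind in NEVER_MOVES:
        return False
    if kind == "chat":
        return not (too_large or new_projects_beta)
    if kind == "project":
        return not new_projects_beta
    if kind == "tab_artifact":
        return org.artifacts_available and not stores_data
    if kind == "memory":
        # Eligible only; other settings may still block part of it.
        return org.memory_on
    if kind == "design":
        return (not org.design_turned_off
                and migrated_on is not None
                and migrated_on >= DESIGN_CUTOFF)
    raise ValueError(f"not covered by this sketch: {kind}")


print(can_move("chat", OrgSettings()))                   # True
print(can_move("memory", OrgSettings(memory_on=False)))  # False
```

The last screen before you confirm is still the best guide to what will and won't move from your account.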

Before you migrate

Complete these steps in your personal account before you start the move:

  1. To keep a copy of your chats, export your data. Download the file before you start the move, because the export link stops working once the account closes. The export doesn't include the original files you uploaded.

  2. Export any Claude Docs or Claude Sheets you want to keep. You can export a doc as Word, PDF, Markdown, or Google Docs.

  3. Download any custom skills you want to keep: go to Customize > Skills, click the skill to open it, then click "..." and select "Download."

  4. Download any files you want from Cowork tasks in the cloud.

  5. If your organization has code execution and file creation turned off, download any files Claude created in your chats. They move, but you won't be able to open them afterward.

  6. Save a copy of anything you've published as an artifact, since published artifacts won't be available afterward.

  7. If you've sent out content as a public link, share it another way, because most of those links will stop working.

  8. Make a note of the apps you've connected so you can reconnect them.

  9. Turn off sharing on any artifact you don't want left shared, since some shared links may keep working. You can't change sharing settings once your personal account closes.

Note: A migration usually takes a few minutes. When it's done, you're signed out on all your devices. Sign in again with the same email address.

Your chat list can take a little while to fill in after a migration, but searching by chat title works right away. The first time Claude searches your past chats in your new organization, it rebuilds its search index, so it might not find everything at first. If chats still seem to be missing, sign out, sign back in, and search again.

Will my organization be able to see my old conversations?

Yes. Your organization can access what moves in the same way it can access the rest of its data. For example, its Primary Owner can export it. Any data retention policy your organization has set also applies to the moved content. For more information, see Who owns and manages the data of my team?


Voluntary migration

Voluntary migration is supported on Team and Enterprise plans.

If you have a personal Claude account on the same email address as your organization, you can choose how to handle it when you join a Team or Enterprise organization:

  • Keep both accounts: Your personal account stays active. You can switch between it and your organization account from your account menu.

  • Use your organization only: After you select this, you'll see two options.

    • Bring what you can: What can move goes into the organization's workspace, as described above in What moves when you migrate. After you click "Move now," the move can't be reversed. Your personal account closes and will be deleted, along with anything left in it, per our data retention practices. If you bought a paid subscription directly from us, it's canceled automatically and you get a prorated refund. If you bought it through Google Play, we ask Google Play to cancel it and refund your unused time. Check Google Play, and cancel there if your plan is still active.

    • Start fresh: Nothing moves into the organization. Your personal account closes, and its data will be deleted, per our data retention practices. This can't be undone. If you bought a paid subscription directly from us, you get a prorated refund. If you bought it through Google Play, we ask Google Play to refund your unused time (see How do refunds work for migrated accounts?). You can usually download a copy on the next step (original uploaded files aren't included). See Close your personal account without moving your work.

If your organization has turned on HIPAA readiness or CMEK, you won't see these choices or the Close your personal account option, and your personal account stays as it is.

If your personal account has too much data to move, the screen says so and Bring what you can isn't offered. You can keep both accounts. Start fresh is still offered, but it doesn't move anything and can't be undone.
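The conditions above decide which choices you see. A minimal sketch, assuming only these two conditions apply and leaving out Apple App Store subscribers, who have different options. The function and parameter names are hypothetical.

```python
def migration_options(hipaa_or_cmek: bool, too_much_data: bool) -> list:
    """List the choices shown in a voluntary migration (hypothetical helper).

    Assumption: no active Apple App Store subscription.
    """
    if hipaa_or_cmek:
        # No choices are shown; the personal account stays as it is.
        return []
    options = ["Keep both accounts"]
    if not too_much_data:
        options.append("Bring what you can")
    # Start fresh remains available even when the account is too large.
    options.append("Start fresh")
    return options


print(migration_options(hipaa_or_cmek=False, too_much_data=True))
# ['Keep both accounts', 'Start fresh']
```

Of these choices, only Keep both accounts leaves your personal account open.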

How do refunds work for migrated accounts?

What happens to your Pro, Max, or Ultra plan after migrating depends on where you bought it:

  • Directly (not through a mobile app): Your Pro, Max, or Ultra subscription is canceled automatically as part of the move, and you receive a prorated refund for unused time. The refund is issued about 24 hours after your plan is canceled, and depending on your bank, it can take several more business days to appear on your statement.

  • Google Play Store: We ask Google Play to cancel your Pro, Max, or Ultra subscription as part of the move, and to refund your unused time. Refunds usually take one to two weeks. Check Google Play, and cancel there if your plan is still active.

  • Apple App Store: Your Pro, Max, or Ultra subscription isn't canceled. Apple doesn't allow third-party cancellation, so you'll need to cancel it yourself through your Apple ID settings. If you don't, Apple keeps charging you after your personal account closes.

If you've claimed monthly API credits on your Max or Ultra plan:

  • Moving to a Team organization: The link between your Max or Ultra plan and your Console organization ends, so new credits stop. A Team Owner or Primary Owner can claim the team's credits once the Team plan has been active for seven days.

  • Moving to an Enterprise organization: New credits stop. Credits you already have stay usable until they expire. Enterprise plans aren't eligible for monthly API credits.

Credits you bought directly from us are refunded too, but credits bought in the mobile apps aren't. For cancellation instructions, see Cancel your Pro, Max, or Ultra subscription.

How to start a migration

Use Claude on the web or Claude Desktop, since you can't start a migration from the mobile apps. Start from your organization account, not your personal account. If you're signed in to your personal account, switch first by clicking your initials or name in the lower left corner and selecting your organization.

On a Team plan, you'll be prompted to choose when you accept an invite to your organization. If you don't pick an option right away, you'll see a reminder banner for about seven days. You can also start the migration at any time from Settings > Account > Close your personal account.

On an Enterprise plan, you won't see a prompt when you join. To start the migration, go to Settings > Account > Close your personal account.

Despite its name, Close your personal account is also where a move starts. Nothing closes until you confirm.

If you don't see Close your personal account:

  • Check that you've switched to your organization account.

  • Ask your admin whether you have a seat in your organization. Owners need one too.

  • Check that your personal account is on the same email address (see If your personal account is on a different email address below).

  • If you subscribed through the Apple App Store, look for Move to [your organization] instead.

  • If a banner at the top of Claude says "Choose what happens to your personal data," use that instead.

If you still don't see it, your organization's settings may be the reason. Ask your admin.

If a move fails, try again. If it fails again, contact Support. Don't choose "Start fresh" in the meantime, because anything that hasn't moved yet would never move.

If you own both accounts

Owning the Team organization doesn't change where you start the migration. If you created the organization from your personal account, you may still be signed in to the personal one, and Close your personal account won't appear there. Switch to your organization account first, then go to Settings > Account.

If your personal account is on a different email address

Claude keeps your chats and projects under the email address you log in with. Creating a Team plan requires a work email address, so if you've been using a different address (such as Gmail), your earlier chats aren't in your organization. Those chats, and any subscription, remain unchanged in your personal account.

If your chats seem to be missing after you create or join an organization:

  1. Click your initials or name in the lower left corner. The menu shows the email address you're logged in with.

  2. If it isn't the address you used before, click "Log out" and log in with the earlier address.

  3. If it's the same address, switch accounts from that menu.

Migration can't move chats from one email address to another, and you can't change the email address on an account.

Apple App Store subscribers

If you subscribed to the Pro, Max, or Ultra plan through the Apple App Store, you can still bring your chats and projects to your organization:

  • How to move: If you're invited to a Team, choose "Bring my work to [your organization]" when you join. Otherwise, on the web or in Claude Desktop, go to Settings > Account and select "Move to [your organization]."

  • Cancel your subscription yourself: We can't cancel or refund it. Cancel your iOS subscription in your Apple ID settings. Until you do, Apple keeps charging you, even after your personal account closes. To ask Apple for a refund, see Request a refund for a paid Claude plan.

  • When your personal account closes: A few weeks after you move. It's then deleted, per our data retention practices. Chats you start in your personal account before it closes usually move to your organization too, and your organization can access them. Credits you buy after you move aren't refunded.

Start fresh isn't offered until your App Store plan has ended.


Domain claiming

Domain claiming is supported on Claude Enterprise plans only.

Enterprise admins can claim all existing personal accounts on their organization's verified domain. If your admin initiates a domain claim, you'll receive an email and in-product notification with a deadline (at least 30 days out) to choose between bringing what you can into the Enterprise workspace or starting fresh. If your organization has turned on HIPAA readiness or CMEK, you'll still get the notification and deadline, but bringing your data isn't offered. Export anything you want to keep before the deadline, then start fresh. The export doesn't include the original files you uploaded.
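As a rough sketch of the timing and choices in a domain claim, where the 30-day minimum counts from the day your admin initiates the claim. The date and names are hypothetical, and the deadline in your notification is the one that applies.

```python
from datetime import date, timedelta


def earliest_deadline(claim_initiated_on: date) -> date:
    """Earliest possible deadline (hypothetical helper).

    The 30 days count from the date the admin initiates the claim.
    """
    return claim_initiated_on + timedelta(days=30)


def claim_options(hipaa_or_cmek: bool) -> list:
    """Choices offered during a domain claim (hypothetical helper)."""
    if hipaa_or_cmek:
        # Bringing data isn't offered, so export before the deadline.
        return ["start fresh"]
    return ["bring what you can", "start fresh"]


print(earliest_deadline(date(2026, 11, 2)))  # 2026-12-02
```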

For the full walkthrough of your options, deadlines, and what happens to your subscription, see Respond to an Enterprise domain claim on your Claude account.


Manage personal and organization accounts

You may have both a personal account and an organization account tied to the same email address. You can switch between them by clicking your initials or name in the lower left corner of the screen.

A blue checkmark shows which account you're currently using. Click the other account to switch to it and access its separate chats and projects.


Close your personal account without moving your work

If you're in a Team or Enterprise organization and want to close your personal account without moving any of your work:

  1. From your organization account, go to Settings > Account > Close your personal account and choose "Start fresh." If you bought a paid plan directly from us, it's canceled for you. If you bought it through Google Play, we ask Google Play to cancel it. Check Google Play, and cancel there if your plan is still active (see How do refunds work for migrated accounts?).

  2. On the next step, choose "Download your data" to get a copy of your chats, projects, and memory, or "Delete your data" if you don't want one. Either way, your personal account closes and its data will be deleted, per our data retention practices. If you chose the download, we'll email you the link after that. The download doesn't include the original files you uploaded. Download the file right away, because the link expires after 24 hours and may work only once. If it has expired or won't open, contact Support (an Owner of your organization may need to reach out for you). If you don't see "Download your data," a download isn't available for your account.

  3. Confirm and click "Delete account." This can't be undone. Your organization account isn't affected.

If you don't see Close your personal account, see How to start a migration.

If you're not in an organization, or your personal account is on a different email address from your organization, log in to your personal account and see Delete your Claude account.
