# Responsible Use of Anthropic's Models: Guidelines for Organizations Serving Minors

At Anthropic, we recognize the unique vulnerabilities and needs of children in digital spaces. To create a safer digital environment and mitigate risks, organizations that allow minors to interact directly with products incorporating our API(s) should implement the following safeguards:

**1. Additional Technical Measures**

Organizations with products serving minors should implement additional safety features tailored to their use cases, as they are best positioned to understand how their end users may interact with products that incorporate Anthropic's services. These safety measures may include, but are not limited to:

- Age verification systems to ensure only intended users can access the product

- Content moderation and filtering to block inappropriate or harmful content

- Monitoring and reporting mechanisms to identify and address potential issues

- Educational resources and guidance for minors on safe and responsible use of the product
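
The measures above can be layered around a single model call. The following is a minimal sketch, not a reference implementation. All names (`User`, `handle_message`, `call_model`, `is_flagged`), the minimum age, the blocked terms, and the messages are hypothetical, and a simple keyword match stands in for a real moderation system.

```python
from dataclasses import dataclass
from typing import Callable, Dict, List, Optional

# Assumptions: illustrative values only, chosen by the organization in practice.
MIN_AGE = 13
BLOCKED_TERMS = ("gambling", "weapon")
ACCESS_DENIED = "This product is not available for your account."
SAFE_FALLBACK = "I can't help with that. See our safety guide or ask a trusted adult."


@dataclass
class User:
    """Hypothetical user record; verified_age is None until verification succeeds."""
    user_id: str
    verified_age: Optional[int]


def is_flagged(text: str) -> bool:
    """Keyword match standing in for a real moderation system."""
    lowered = text.lower()
    return any(term in lowered for term in BLOCKED_TERMS)


def handle_message(
    user: User,
    text: str,
    call_model: Callable[[str], str],  # hypothetical wrapper around the API call
    incidents: List[Dict[str, str]],
) -> str:
    # Age verification: reject unverified or underage users before any model call.
    if user.verified_age is None or user.verified_age < MIN_AGE:
        incidents.append({"user_id": user.user_id, "stage": "age_check"})
        return ACCESS_DENIED

    # Content filtering on the user's input.
    if is_flagged(text):
        incidents.append({"user_id": user.user_id, "stage": "input"})
        return SAFE_FALLBACK

    # Content filtering on the model's output.
    reply = call_model(text)
    if is_flagged(reply):
        incidents.append({"user_id": user.user_id, "stage": "output"})
        return SAFE_FALLBACK

    return reply
```

Each blocked request is recorded in `incidents` for monitoring, and the fallback message points the user to safety guidance. The sketch logs only the user ID and the stage, not the message text, as one way to limit the data stored about minors.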

In addition to these organization-specific measures, Anthropic may make available technical measures intended to tailor product experiences for certain end users, including minors. For example, we may provide a child-safety system prompt, which organizations serving minors should implement as part of a comprehensive suite of safety measures. While helpful, these technical measures are not infallible and should be used alongside the organization's own safety features to ensure a robust approach to child safety.
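
If such a prompt is provided, one way to apply it is to attach it to every request through the top-level `system` field of the Messages API. This minimal sketch builds the request body without sending it. The `build_request` helper, the token limit, and the choice to place the child-safety prompt before the product's own prompt are assumptions; the prompt text and model name are left as inputs.

```python
from typing import Any, Dict


def build_request(
    child_safety_prompt: str, product_prompt: str, user_text: str, model: str
) -> Dict[str, Any]:
    """Hypothetical helper that assembles a Messages API request body."""
    # Fail closed: refuse to build a request without the child-safety prompt.
    if not child_safety_prompt.strip():
        raise ValueError("child-safety system prompt is required")

    # Assumption: the child-safety prompt comes first, then the product prompt.
    parts = [child_safety_prompt.strip(), product_prompt.strip()]
    return {
        "model": model,
        "max_tokens": 512,  # assumption: illustrative limit
        "system": "\n\n".join(part for part in parts if part),
        "messages": [{"role": "user", "content": user_text}],
    }
```

Raising an error when the prompt is missing turns a configuration mistake into a visible failure rather than a silently unprotected request.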

**2. Regulatory Compliance**

Organizations are responsible for complying with all applicable child safety and data privacy regulations, such as the Children's Online Privacy Protection Act (COPPA) in the United States. Compliance with these regulations should be clearly stated on the organization's website or in similar public-facing documentation.

**3. Disclosure Requirements**

Organizations must disclose to their users that they are interacting with an AI system rather than a human.
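
In a chat product, one possible approach is to show the disclosure before the first reply of each session. This is a minimal sketch: the `ChatSession` class, the notice wording, and the once-per-session placement are assumptions, not prescribed requirements.

```python
# Assumption: illustrative wording, to be adapted to the audience's reading level.
AI_DISCLOSURE = "You are chatting with an AI system, not a human."


class ChatSession:
    """Hypothetical session wrapper that formats replies for display."""

    def __init__(self) -> None:
        self._disclosed = False

    def render(self, reply: str) -> str:
        # Prepend the notice to the first reply only; later replies pass through.
        if self._disclosed:
            return reply
        self._disclosed = True
        return f"{AI_DISCLOSURE}\n\n{reply}"
```

Because the application adds the notice itself, the disclosure does not depend on the model choosing to mention it.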

Anthropic will periodically audit organizations for compliance with these safeguards. If your organization has a high violation rate and has not implemented these safeguards, we may ask you to do so. Failure to implement them when requested, or a continued high violation rate, may lead to the suspension or termination of your account.