Why was my card declined?

Your card may have been declined for several reasons. Issuing banks don't give us detailed information about why a specific transaction was declined, but a few common factors often contribute. Here are some steps to try:

Ensure Supported Billing Location

Review our list of supported billing locations to confirm that your payment method's billing address and origin country are both eligible. Also make sure the billing address is in the payment method's origin country.

Verify Billing Address

Ensure that the billing address associated with your payment method matches the address on file with your bank. Even minor discrepancies, such as a missing accent mark or a misspelled street name, can trigger a decline.

Complete 3DS Verification (if applicable)

If your transaction requires 3D Secure (3DS) verification, ensure that you have successfully completed the authentication process. This may involve entering a one-time password sent to your registered mobile device or confirming the transaction through your bank's app or website.

Use an Accepted Payment Method

We accept credit and debit cards for all purchases. For API accounts on monthly invoicing, we also accept ACH bank transfers.

We do not accept third-party payment processors such as PayPal or Venmo. If you use an unsupported payment method, your transaction will likely be declined.

Confirm Sufficient Funds

Verify that your payment method has sufficient funds to cover the total amount of your purchase. If you're unsure about your account balance, we recommend contacting your bank directly for assistance.

Retry the Payment

If you have another payment method, consider using it to complete your purchase. You can also try the transaction again later, as declines are sometimes caused by temporary technical issues or network disruptions that may resolve on their own.

Contact Your Bank

Ask your issuing bank directly why the card was declined. They may be able to provide details that help you resolve the issue.

If you've tried the troubleshooting steps above and your card is still being declined, please contact our support team for further assistance.
