Export your Claude data

Data exports are available to individual Claude users on Free, Pro, Max, and Ultra plans. An export includes your conversation data, the user data for your account, and any voice recordings you've shared with Anthropic. It lists artifacts as links. It also includes your saved monthly recaps, with some exceptions. For details, see “Is my recap in my data export?” in See your monthly recap.

An export doesn't include the original files you uploaded, and it doesn't yet include your saved Personal Finance dashboard.

If you’re on a Team or Enterprise plan, you can export your own data once an organization Owner or Primary Owner turns on the “Allow members to export their own data” setting. Primary Owners export the whole organization’s data instead.

Individual Claude users can export user information and chat history from Settings > Privacy on the web app or Claude Desktop. It's not possible to run an export from Claude for iOS or Android.

To export your data:

  1. Go to Settings > Privacy on the web app or Claude Desktop.

  2. Click “Export data”.

Once the export is ready, you'll receive a download link by email.

Please note:

  • There may be a short delay while the export is generated.

  • The email will be sent to the address associated with your account.

  • You must be signed in to your account to download your data using this link.

  • The download link will expire 24 hours after it's created, and it may work only once, so download the file right away.

  • If your link expires, you can request a new one by repeating the export process. The exception is a link emailed to you because your personal account closed: you can't repeat that export. If that link has expired or won't open, contact Support soon, because the export can't be sent again once the account's data is deleted. An owner of your organization may need to contact Support on your behalf.
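
The expiry rules above can be sketched as a small check that tells you what to do with a given link. This is a minimal sketch, not a Claude feature: the function next_step, its parameters, and the example times are hypothetical, and it assumes you know roughly when the link was created.

```python
from datetime import datetime, timedelta, timezone

# The link expires 24 hours after it's created.
LINK_LIFETIME = timedelta(hours=24)


def next_step(created_at: datetime, now: datetime, account_closed: bool) -> str:
    """Hypothetical helper: suggest what to do with a download link."""
    if now < created_at + LINK_LIFETIME:
        # Still within the window, but the link may work only once.
        return "Download the file now"
    if account_closed:
        # Exports sent on account closure can't be repeated.
        return "Contact Support"
    return "Repeat the export"


# Hypothetical example: a link created 30 hours ago on an open account.
created = datetime(2026, 10, 1, 9, 0, tzinfo=timezone.utc)
print(next_step(created, created + timedelta(hours=30), account_closed=False))
# Repeat the export
```

The email may arrive after the link is created, so its timestamp can overstate how much time you have left.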


Export your data on a Team or Enterprise plan

If you’re on a Team or Enterprise plan, you can export your own chats by following the steps above once an Owner or Primary Owner turns on the “Allow members to export their own data” setting for your organization. If you don’t see the “Export data” button, ask an Owner or Primary Owner whether the setting is on.

The export includes your own chats and links to artifacts you own. If you leave the organization, you may not be able to open those links. The export doesn’t include the contents of files you uploaded.

Important: Primary Owners don’t see the “Export data” button in their personal settings. Primary Owners export the whole organization’s data from Organization settings > Data and privacy instead. Learn more about exporting your organization’s data.
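
Where you start an export depends on your plan, your role, and your organization’s setting. The sketch below restates those rules as a lookup. The function where_to_export and its parameters are hypothetical names for illustration, not part of any Claude API; the plan names and settings paths come from this article.

```python
INDIVIDUAL_PLANS = {"Free", "Pro", "Max", "Ultra"}
ORGANIZATION_PLANS = {"Team", "Enterprise"}


def where_to_export(
    plan: str, is_primary_owner: bool = False, member_export_on: bool = False
) -> str:
    """Hypothetical helper: return where to start an export."""
    if plan in INDIVIDUAL_PLANS:
        return "Settings > Privacy"
    if plan not in ORGANIZATION_PLANS:
        raise ValueError(f"Unknown plan: {plan}")
    if is_primary_owner:
        # Primary Owners export the whole organization's data.
        return "Organization settings > Data and privacy"
    if member_export_on:
        # "Allow members to export their own data" is turned on.
        return "Settings > Privacy"
    return "Ask an owner whether the setting is on"


print(where_to_export("Team", is_primary_owner=True, member_export_on=True))
# Organization settings > Data and privacy
```

The Primary Owner check comes before the setting check because Primary Owners don’t see the “Export data” button in their personal settings.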


Artifacts in your export

Note: The change to listing artifacts as links is still rolling out. Until it reaches your account, your export may still include artifacts’ contents.

Your export includes a list of artifacts with a link to each one. The list can also include details such as title, description, type, dates, view counts, and how many people each artifact is shared with.

The export doesn’t include artifacts’ text, files, comments, or earlier versions. It also doesn’t include files uploaded to artifacts. The list doesn’t include deleted artifacts or legacy artifacts (made in a chat before September 16, 2026). The text of a legacy artifact is usually in its chat.
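
If an artifact is missing from the list, the two exclusions above are the first things to check. Here is a minimal sketch of that check; the Artifact record, its fields, and the function exclusion_reason are hypothetical and don’t reflect the export’s actual file format.

```python
from dataclasses import dataclass
from datetime import date
from typing import Optional

# Artifacts made in a chat before this date are legacy artifacts.
LEGACY_CUTOFF = date(2026, 9, 16)


@dataclass
class Artifact:
    """Hypothetical record; the export's real fields may differ."""

    created_on: date
    made_in_chat: bool
    deleted: bool


def exclusion_reason(artifact: Artifact) -> Optional[str]:
    """Return which exclusion applies, or None if neither does."""
    if artifact.deleted:
        return "deleted"
    if artifact.made_in_chat and artifact.created_on < LEGACY_CUTOFF:
        # The text of a legacy artifact is usually in its chat.
        return "legacy"
    return None


# Hypothetical example: made in a chat the day before the cutoff.
print(exclusion_reason(Artifact(date(2026, 9, 15), made_in_chat=True, deleted=False)))
# legacy
```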

To open a link, sign in with an active Claude account that has access to the artifact. A link won’t open if the artifact is no longer available. To keep your own copy, open the artifact, then export or download it if it offers that option. Learn more about viewing and exporting artifacts.

A large export may split the list across several ZIP files. Unzip each file into its own folder, because the parts may overwrite each other if you unzip them into the same folder.
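
One way to script this is sketched below, assuming all the ZIP files sit in one folder. The function extract_each and the file names part-1.zip, part-2.zip, and list.txt are hypothetical; the names in your export may differ. The demo builds two archives that contain a file with the same name, to show that neither copy is lost.

```python
import tempfile
import zipfile
from pathlib import Path


def extract_each(zip_dir: Path, out_dir: Path) -> list[Path]:
    """Hypothetical helper: extract each ZIP into its own subfolder."""
    folders = []
    for archive in sorted(zip_dir.glob("*.zip")):
        # Name the folder after the archive so the parts can't collide.
        target = out_dir / archive.stem
        target.mkdir(parents=True, exist_ok=True)
        with zipfile.ZipFile(archive) as zf:
            zf.extractall(target)
        folders.append(target)
    return folders


with tempfile.TemporaryDirectory() as tmp:
    downloads = Path(tmp)
    # Hypothetical archives that both contain a file named list.txt.
    for name, text in [("part-1", "first half"), ("part-2", "second half")]:
        with zipfile.ZipFile(downloads / f"{name}.zip", "w") as zf:
            zf.writestr("list.txt", text)

    folders = extract_each(downloads, downloads / "unzipped")
    contents = {f.name: (f / "list.txt").read_text() for f in folders}

print(contents)
# {'part-1': 'first half', 'part-2': 'second half'}
```

To use it on a real export, call extract_each with the folder that holds your downloaded ZIP files and a destination folder of your choice.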

Important: Save any artifacts you want to keep before you delete or close your account. You can’t open the links afterward. The export we email you when your personal account closes doesn’t include artifacts.


Can I import or migrate this data to another Claude account?

Exported data can't be imported into another personal Claude account, and we don't support migrating data between personal accounts.

If you're joining a Team or Enterprise organization, you can bring much of your work, though not all of it, directly into the organization's workspace without an export. You can do this only if you use the same email address for your personal account and your organization. For details, see Move your personal Claude account to a Team or Enterprise organization.
