Data exports are available to individual Claude users on Free, Pro, Max, and Ultra plans. An export includes your conversation data, the user data for your account, and any voice recordings you've shared with Anthropic. It doesn't include the original files you uploaded, and it doesn't yet include your saved Personal Finance dashboard. On Pro, Max, and Ultra plans, it also includes your Claude Duet chats, working notes, and scheduled tasks, but not your files. Your saved monthly recaps are included, with some exceptions. For details, see “Is my recap in my data export?” in “See your monthly recap.” Artifacts appear in the export as links.
If you’re on a Team or Enterprise plan, you can export your own data once an organization Owner or Primary Owner turns on the “Allow members to export their own data” setting. Primary Owners export the whole organization’s data instead.
Individual Claude users can export user information and chat history from Settings > Privacy on the web app or Claude Desktop. It's not possible to run an export from Claude for iOS or Android.
To export your data:
Go to Settings > Privacy.
Click “Export data”.
Once the export has been processed, you will receive a download link via email.
Please note:
There may be a short delay while the export is generated.
The email will be sent to the address associated with your account.
You must be signed in to your account to download your data using this link.
The download link will expire 24 hours after it's created, and it may work only once, so download the file right away.
If only a small file called manifest.json downloads, open it to find the links to your data. While you're signed in to the same account, open one link at a time and let each file finish downloading.
Some newer chats may be in a separate ZIP file. Unzip each file into its own folder, because files with the same name may overwrite each other. In these chats, long tool results may be shortened and some details left out.
The export we email when a personal account closes may be missing some newer chats or their messages, so export your data yourself before your account closes.
If your link expires, you can request a new one by repeating the export process. If the link was emailed to you because your personal account closed, you can't repeat the export. If it has expired or won't open, contact Support soon: once the account's data is deleted, the export can't be sent again. An owner of your organization may need to reach out for you.
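If you received only manifest.json, a short script can list the links inside it. This is a minimal sketch: this article doesn't describe the layout of manifest.json, so the script assumes only that the file is valid JSON and that each link is a text value starting with https:// or http://. The function names are hypothetical.

```python
import json
from pathlib import Path


def find_links(data):
    """Return each http(s) string in parsed JSON once, in the order found."""
    links = []

    def walk(value):
        # Assumption: the layout is unknown, so search every nested value.
        if isinstance(value, dict):
            for item in value.values():
                walk(item)
        elif isinstance(value, list):
            for item in value:
                walk(item)
        elif isinstance(value, str) and value.startswith(("https://", "http://")):
            if value not in links:
                links.append(value)

    walk(data)
    return links


def links_in_manifest(path):
    """Read a manifest file and return its links (hypothetical helper)."""
    return find_links(json.loads(Path(path).read_text(encoding="utf-8")))


if __name__ == "__main__":
    manifest = Path("manifest.json")  # Assumption: file is in the current folder.
    if manifest.exists():
        for link in links_in_manifest(manifest):
            print(link)
```

The script only prints the links and doesn't download anything, because you need to be signed in to the same account. Open the printed links in your browser one at a time.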
Export your data on a Team or Enterprise plan
If you’re on a Team or Enterprise plan, you can export your own chats by following the steps above once an owner turns on the “Allow members to export their own data” setting for your organization. If you don’t see the “Export data” button, ask an owner whether the setting is on. The export includes your own chats and links to artifacts you own. It doesn’t include the contents of files you uploaded. If you leave the organization, you may not be able to open those links. Your export doesn't have a separate Claude Meetings (beta) folder yet.
Important: Primary Owners don’t see the “Export data” button in their personal settings. Instead, they export the whole organization’s data from Organization settings > Data and privacy. Learn more about exporting your organization’s data.
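Where you start an export depends on your plan, your role, and your organization's setting. The sketch here restates those rules as a small function. It isn't how Claude implements the check, and the function name, parameter names, and lowercase plan and role labels are assumptions for illustration.

```python
# Hypothetical labels for the plans named in this article.
INDIVIDUAL_PLANS = {"free", "pro", "max", "ultra"}
ORGANIZATION_PLANS = {"team", "enterprise"}


def export_location(plan, role="member", member_export_on=False):
    """Return where to start an export, or None if it isn't available yet."""
    if plan in INDIVIDUAL_PLANS:
        return "Settings > Privacy"
    if plan in ORGANIZATION_PLANS:
        # Primary Owners export the whole organization's data instead.
        if role == "primary_owner":
            return "Organization settings > Data and privacy"
        # Everyone else needs "Allow members to export their own data" on.
        if member_export_on:
            return "Settings > Privacy"
        return None
    raise ValueError(f"unknown plan: {plan}")


print(export_location("team", member_export_on=True))  # Settings > Privacy
```

A result of None corresponds to the case where you don't see the “Export data” button and should ask an owner about the setting.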
Artifacts in your export
Note: We’re removing artifacts’ saved data from exports. Until this change reaches you, your export may still include it.
Your export includes a list of artifacts with a link to each one. The list can also include details such as title, description, type, dates, view counts, and how many people each artifact is shared with.
Your export also includes your Claude profile, a list of the artifacts you added or asked to add to your profile or Explore, and your hearts. Each heart shows when you gave it, plus the artifact's link if it's still public.
The export doesn’t include artifacts’ text, files, saved data, comments, or earlier versions. It also doesn’t include files uploaded to artifacts. The list doesn’t include deleted artifacts or legacy artifacts (made in a chat before September 16, 2026). The text of a legacy artifact is usually in its chat.
To open a link, sign in with an active Claude account that has access to the artifact. A link won’t open if the artifact is no longer available. To keep your own copy, open the artifact, then export or download it, if that’s available. A download or export may not include the artifact’s saved data. Learn more about viewing and exporting artifacts.
A large export may split the artifact list across several ZIP files. Unzip each file into its own folder, because the parts may overwrite each other.
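If you have several ZIP files, a script can unzip each one into its own folder. This is a minimal sketch, assuming you saved all the ZIP files in one folder. The folder names (claude-export, claude-export-unzipped) and the function name are hypothetical.

```python
import zipfile
from pathlib import Path


def unzip_separately(download_dir, output_dir):
    """Extract each ZIP into a folder named after it; return those folders."""
    folders = []
    for archive in sorted(Path(download_dir).glob("*.zip")):
        target = Path(output_dir) / archive.stem
        # Raises FileExistsError if the folder exists, so nothing is overwritten.
        target.mkdir(parents=True)
        with zipfile.ZipFile(archive) as zf:
            zf.extractall(target)
        folders.append(target)
    return folders


if __name__ == "__main__":
    downloads = Path("claude-export")  # Hypothetical folder holding the ZIP files.
    if downloads.is_dir():
        for folder in unzip_separately(downloads, "claude-export-unzipped"):
            print(folder)
```

Because each archive gets its own folder, two files with the same name in different archives are both kept.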
Important: Save any artifacts you want to keep before you delete or close your account. You can’t open the links afterward. The export we email you when your personal account closes doesn’t include copies of your artifacts. Even if it lists them as links, don’t rely on the links to open.
Can I import or migrate this data to another Claude account?
Exported data can't be imported into another personal Claude account, and we don't support migrating data between personal accounts.
If you're joining a Team or Enterprise organization, you can bring much of your work, though not all of it, directly into the organization's workspace without an export. You can do this only if you use the same email address for your personal account and your organization. For details, see “Move your personal Claude account to a Team or Enterprise organization.”
