What are projects?

Note: A new version of projects is now available in beta, rolling out in stages. We've started moving existing projects for some Pro, Max, and Ultra users to the new version. See The new version of projects (beta) below.

Projects let you create self-contained workspaces with their own chat histories and knowledge bases. Within each project, you can upload documents, provide context, and have focused chats with Claude. Claude Duet can also work with your projects, and you can choose which ones it sees. It can't message classic projects (those not on the new version). Learn more about using Claude Duet with your projects.

Projects are available to all users, including those with free Claude accounts. Free users can create a maximum of five projects.

The new version of projects (beta)

We're rolling out a new version of projects in stages. In the new version, a project is one conversation: you say what you need as it comes to you, and Claude breaks the work into parallel threads that run in the cloud. Claude tells you what's done and what's waiting on you, and if you close your laptop, the threads keep going. Every thread starts with the project's instructions, and cloud threads also start with its files, repositories, and memory. Context collects both the files you add and the files Claude produces.
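The rule for what a thread starts with can be pictured in a few lines of code. This is a minimal sketch, not Claude's implementation: the Project class, the starting_context function, and the sample values are hypothetical names used only for illustration.

```python
from dataclasses import dataclass, field


@dataclass
class Project:
    """Hypothetical model of a project; all names are illustrative."""
    instructions: str
    files: list[str] = field(default_factory=list)
    repositories: list[str] = field(default_factory=list)
    memory: list[str] = field(default_factory=list)


def starting_context(project: Project, cloud: bool) -> dict[str, object]:
    """Return what a new thread begins with (hypothetical helper)."""
    # Every thread starts with the project's instructions.
    context: dict[str, object] = {"instructions": project.instructions}
    if cloud:
        # Cloud threads also start with files, repositories, and memory.
        context["files"] = list(project.files)
        context["repositories"] = list(project.repositories)
        context["memory"] = list(project.memory)
    return context


# Made-up sample project.
project = Project("Use a formal tone.", files=["brief.md"], repositories=["site"])
print(sorted(starting_context(project, cloud=False)))  # ['instructions']
print(sorted(starting_context(project, cloud=True)))
# ['files', 'instructions', 'memory', 'repositories']
```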

Who has it

The new version of projects is rolling out in beta on Pro, Max, and Ultra plans in chat, Cowork, and Claude Code. If you don't have access yet, you can join the waitlist.

The new version is also in beta on Team and Enterprise plans, where owners control whether it's on. If you have it, you'll see a Project coordinator switch when you click "New project" in chat or Cowork. Learn more about turning on the new version of projects for your organization.

Your existing projects

We've started moving existing projects for some Pro, Max, and Ultra users to the new version. Nothing is lost or deleted in the move. Everything in your project comes with it: your instructions, files, full chat history, and scheduled tasks. You'll pick up right where you left off. If you've used an existing project within the last 30 days, we'll email you before we move your projects. Other existing projects in chat and Cowork stay on the current version for now, and we'll move them as the rollout expands.

On Team and Enterprise plans, existing projects stay on the current version unless their creator upgrades them.

Warning: Keep the original project, even if you only plan to use the new one. If you delete the original, its chats are permanently deleted and disappear from the new project too.

Usage

Projects draw from your plan's usage like any other use of Claude, and running several threads at once uses it faster.

For more on the new version, see Projects in the Claude Code docs. The rest of this article describes the classic version of projects.


Project knowledge

A key benefit of projects is that they give your chats with Claude shared context. You can upload documents, text, code, or other files to a project's knowledge base, and Claude uses them as background for each chat within that project.

You can also define instructions for each project to further tailor Claude's responses. For example, you can instruct Claude to use a more formal tone or to answer questions from the perspective of a specific role or industry.

Enhanced project knowledge with RAG

Enhanced project knowledge with RAG is only available to users with paid Claude plans (Pro, Max, Ultra, Team, or Enterprise).

On a paid plan, your projects automatically scale to handle large amounts of content through retrieval augmented generation (RAG). When your project knowledge approaches the context limit, Claude switches on RAG mode, which expands capacity by up to 10x while maintaining response quality.
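In general, RAG works by retrieving only the parts of a knowledge base that are relevant to a question instead of loading all of it. The sketch below illustrates that idea and is not how Claude implements it. The build_context function, counting words in place of tokens, and ranking by word overlap in place of a real search method are all assumptions.

```python
import re


def words(text: str) -> list[str]:
    """Split text into lowercase words (a stand-in for tokens)."""
    return re.findall(r"[a-z0-9]+", text.lower())


def build_context(
    chunks: list[str], question: str, limit: int
) -> tuple[str, list[str]]:
    """Hypothetical helper: return the mode used and the chunks to load."""
    total = sum(len(words(chunk)) for chunk in chunks)
    # Load everything if it fits within the limit.
    if total <= limit:
        return "full", list(chunks)

    # Assumption: rank chunks by how many words they share with the question.
    query = set(words(question))
    ranked = sorted(chunks, key=lambda c: len(query & set(words(c))), reverse=True)

    selected: list[str] = []
    used = 0
    for chunk in ranked:
        size = len(words(chunk))
        # Keep a chunk only if it matches the question and still fits.
        if query & set(words(chunk)) and used + size <= limit:
            selected.append(chunk)
            used += size
    return "rag", selected


# Made-up knowledge base of 16 words in total.
knowledge = [
    "Refunds are processed within five days.",
    "Office hours are nine to five.",
    "Invoices go out monthly.",
]
question = "How fast are refunds processed?"
print(build_context(knowledge, question, limit=100)[0])  # full
print(build_context(knowledge, question, limit=10))
# ('rag', ['Refunds are processed within five days.'])
```

Because only the matching chunks are loaded, the knowledge base can be larger than the context limit.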

For more information on using the expanded project knowledge capacity, see Retrieval augmented generation (RAG) for projects.

Collaboration and sharing (Team and Enterprise plans only)

On Team and Enterprise plans, you can share classic projects with other members of your organization to collaborate and pool knowledge. Projects on the new version (beta) can't be shared with other members. The sharing system in classic projects includes:

Permission levels:

  • Can view: Members can see project contents, knowledge, and instructions, and chat within the project, but cannot edit it.

  • Can edit: Members can modify project instructions and knowledge, add or remove members, update member settings, and contribute to the project.

  • Project creators can:

    • Share with specific members instead of making a project fully private or public to the entire organization.

    • Make a previously created private project visible to the whole organization.
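The permission levels above can be summarized as a lookup table. This is a minimal sketch with hypothetical names (Action, PERMISSIONS, is_allowed). It assumes each level includes everything the level before it allows.

```python
from enum import Enum, auto


class Action(Enum):
    """Hypothetical action names, grouped from the descriptions above."""
    VIEW = auto()               # see contents, knowledge, and instructions
    CHAT = auto()               # chat within the project
    EDIT = auto()               # modify instructions and knowledge
    MANAGE_MEMBERS = auto()     # add or remove members, update their settings


CAN_VIEW = {Action.VIEW, Action.CHAT}
# Assumption: editors can do everything viewers can.
CAN_EDIT = CAN_VIEW | {Action.EDIT, Action.MANAGE_MEMBERS}

PERMISSIONS = {"can view": CAN_VIEW, "can edit": CAN_EDIT}


def is_allowed(level: str, action: Action) -> bool:
    """Return True if the level permits the action; unknown levels get nothing."""
    return action in PERMISSIONS.get(level, set())


print(is_allowed("can view", Action.CHAT))  # True
print(is_allowed("can view", Action.EDIT))  # False
```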

Sharing options:

  • Individual sharing: Share projects with specific team members by email.

  • Bulk sharing: Add multiple users at once using email lists.

  • Organization-wide sharing: Make projects available to everyone in your organization either when creating the project or afterward.

    • Note: If an Owner or Primary Owner disables public projects, organization-wide sharing is unavailable both when creating the project and afterward.

  • Admin controls: Owners can turn off project sharing for your organization or, on Enterprise plans, for specific roles. Turning off Share projects also turns off Public projects. When sharing is off, users can't share projects with new users or groups, but people and groups already added keep their access. Turning off Public projects for the organization makes existing public projects private, so people who had access only because a project was public lose it. Those projects stay private if sharing is turned back on.
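The admin controls above interact, so it can help to trace them step by step. This is a minimal sketch of the organization-wide settings only (it leaves out per-role settings and groups). The class and method names are hypothetical.

```python
from dataclasses import dataclass, field


@dataclass
class SharedProject:
    """Hypothetical project record."""
    is_public: bool = False
    members: set[str] = field(default_factory=set)

    def has_access(self, user: str) -> bool:
        # Assumes the user belongs to the organization.
        return self.is_public or user in self.members


@dataclass
class Organization:
    """Hypothetical model of the organization-wide sharing controls."""
    projects: list[SharedProject] = field(default_factory=list)
    share_projects: bool = True

    def turn_off_public_projects(self) -> None:
        # Existing public projects become private; members are untouched.
        for project in self.projects:
            project.is_public = False

    def turn_off_sharing(self) -> None:
        self.share_projects = False
        # Turning off Share projects also turns off Public projects.
        self.turn_off_public_projects()

    def turn_on_sharing(self) -> None:
        # Projects made private stay private.
        self.share_projects = True

    def share(self, project: SharedProject, user: str) -> None:
        if not self.share_projects:
            raise PermissionError("Project sharing is turned off.")
        project.members.add(user)


# Made-up users: one added directly, one relying on public access.
roadmap = SharedProject(is_public=True, members={"ana"})
org = Organization(projects=[roadmap])
org.turn_off_sharing()
print(roadmap.has_access("ana"), roadmap.has_access("ben"))  # True False
org.turn_on_sharing()
print(roadmap.is_public)  # False
```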

Collaboration features:

  • Shared with me tab: Easily find projects that others have shared with you.

  • Email notifications: Get notified when someone shares a project with you.

  • Access management: Project creators can modify permissions or remove access as needed.

Multiple members can contribute documents, create chats, and work together in the same project, which makes projects well suited to team collaboration.

For more information on getting started with projects, see How can I create and manage projects?

For more information on private projects and visibility settings on Team and Enterprise plans, see Project visibility and sharing.
