# How can I create and manage projects?

Projects are available to all users, including those with free Claude accounts. Free users can create a maximum of five projects.

## How to create a project

1. Hover over the left side of your account and click “Projects,” or navigate directly to this section: **[claude.ai/projects](https://claude.ai/projects)**.

2. Click "+ New Project" in the upper right corner.

3. Give your project a name and description (note that Claude will not have access to these details).

4. If you are on a Team or Enterprise plan, choose the visibility settings:

  - **Keep it private:** Only you and members you invite can view or use this project.

  - **Share with your broader organization:** Everyone in your organization can view and use this project (where enabled by administrators).

5. If you're on an Enterprise plan and your organization requires project tags (beta), set a value for each required tag. See **[Track spend by cost code with project tags](https://support.claude.com/en/articles/18251257-track-spend-by-project-with-tags)**. Tag names and values are visible to all users in your organization, so keep sensitive information out of them.

Once your project is set up, you can start chats with Claude inside it.
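
If it helps to see how plan type affects project creation, here is a minimal sketch of those rules as a checklist. It isn't a Claude API: the function, its parameters, the plan strings, and the example tag name are all hypothetical.

```python
FREE_PROJECT_LIMIT = 5  # Free users can create a maximum of five projects.


def creation_problems(plan, project_count, share_with_org=False,
                      org_sharing_enabled=False, required_tags=(), tags=None):
    """Hypothetical helper: list what would block creating a new project."""
    tags = tags or {}
    problems = []
    if plan == "free" and project_count >= FREE_PROJECT_LIMIT:
        problems.append("project limit reached")
    # Organization-wide sharing needs a Team or Enterprise plan and admin approval.
    if share_with_org and not (plan in ("team", "enterprise") and org_sharing_enabled):
        problems.append("organization sharing unavailable")
    # Required project tags (beta) apply only to Enterprise plans.
    if plan == "enterprise":
        problems += [f"missing tag: {name}" for name in required_tags if not tags.get(name)]
    return problems


print(creation_problems("free", 5))  # ['project limit reached']
# "cost_code" is a hypothetical tag name.
print(creation_problems("enterprise", 12, required_tags=["cost_code"]))  # ['missing tag: cost_code']
```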

## Add content to project knowledge

You'll find the project knowledge base on the right side of your project's main page. Anything you upload to this space will be used across all of your chats within that project.

### Add content to your project knowledge base

1. Click on the "+" button to add content to the project.

2. Upload relevant documents, text files, or code snippets.

3. Claude will process this information and use it as context in your chats within the project.

4. If you're on a paid Claude plan and your project knowledge approaches the context window limit, **[Claude will automatically enable RAG mode to expand your project's capacity](https://support.anthropic.com/en/articles/11473015-retrieval-augmented-generation-rag-for-projects)**.

### Add project instructions to your project knowledge base

1. Click on "Set project instructions."

2. Add instructions for how you'd like Claude to behave and respond and click "Save instructions."

3. Claude will use these instructions for all the chats within the project.

**Note:** Context is not shared across chats within a project unless you add the information to the project knowledge base.
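
One way to picture what each chat can see is the simplified model below. It's a sketch rather than a description of how Claude is built: the `Project` class, its fields, and the sample text are hypothetical, and it assumes RAG mode and memory are not in play.

```python
from dataclasses import dataclass, field


@dataclass
class Project:
    """Hypothetical model of a project; ignores RAG mode and memory (assumption)."""
    name: str         # Not visible to Claude.
    description: str  # Not visible to Claude.
    instructions: str = ""
    knowledge: list = field(default_factory=list)
    chats: dict = field(default_factory=dict)

    def context_for(self, chat_id):
        # Instructions and knowledge reach every chat; messages stay in their own chat.
        return [self.instructions, *self.knowledge, *self.chats.get(chat_id, [])]


project = Project("Launch", "Q3 plan", instructions="Answer briefly.", knowledge=["Style guide"])
project.chats["a"] = ["The deadline is Friday."]
print(project.context_for("b"))  # ['Answer briefly.', 'Style guide']

# Adding the detail to project knowledge makes it available to other chats.
project.knowledge.append("The deadline is Friday.")
print(project.context_for("b"))  # ['Answer briefly.', 'Style guide', 'The deadline is Friday.']
```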

---

## Share projects

If you're on a Team or Enterprise plan, you can share projects with other users in your organization, unless your admin has turned off project sharing. See **[If you can't share projects](https://support.claude.com/en/articles/9519189-manage-project-visibility-and-sharing#h_d5a68ef397)** for what to expect.

### To share a project

1. Open the project you want to share.

2. Click the "Share project" button to the right of the project name.

3. Add individual members using their name or email address, or copy and paste a list of email addresses for bulk sharing.

4. Select the appropriate permission level for each member:

  - **Can view:** Members can see project contents, knowledge, and instructions, and chat within the project, but cannot edit it.

  - **Can edit:** Members can modify project instructions and knowledge, update member settings, add project tags (beta) on Enterprise plans, and actively contribute to the project.

5. Click "Share" to send invitations.
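
For bulk sharing, you may want to tidy the email list before pasting it. This minimal sketch pulls addresses out of messy text and removes duplicates. The `clean_email_list` helper and sample addresses are hypothetical, and it assumes addresses can be treated as case-insensitive, so check the result in the sharing menu.

```python
import re


def clean_email_list(raw):
    """Hypothetical helper: return unique email addresses in first-seen order."""
    seen = {}
    # Split on whitespace, commas, and semicolons.
    for token in re.split(r"[\s,;]+", raw):
        # Assumption: addresses are case-insensitive, so lowercase them.
        address = token.strip("<>").lower()
        # Loose check that skips display names; it does not validate addresses.
        if "@" in address:
            seen.setdefault(address, None)
    return list(seen)


raw = "Ana <ana@example.com>; ben@example.com\nANA@example.com"
print(clean_email_list(raw))  # ['ana@example.com', 'ben@example.com']
```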

### Manage shared project access

- **To change permissions:** Open the sharing menu and select a new role for the member.

- **To view who has access:** The sharing menu shows all current members and their permission levels.

- **To remove access:** The project creator can click on the member's current role and select "Remove access."
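
The permission levels can be summarized as a small lookup. This is an illustrative sketch with hypothetical role and action names. It assumes "Can edit" includes everything in "Can view" and that the creator can do everything an editor can. Both the creator and members with "Can edit" permissions can remove access.

```python
# Hypothetical action names for what each permission level allows.
CAN_VIEW = {"see_contents", "chat"}
# Assumption: "Can edit" includes everything in "Can view."
CAN_EDIT = CAN_VIEW | {"edit_instructions", "edit_knowledge", "update_member_settings", "remove_access"}


def allowed_actions(role, enterprise=False):
    """Return the actions available to "view", "edit", or "creator" members."""
    if role == "view":
        return set(CAN_VIEW)
    if role not in ("edit", "creator"):
        raise ValueError(f"unknown role: {role}")
    actions = set(CAN_EDIT)
    if enterprise:
        actions.add("add_tags")  # Project tags (beta) are Enterprise only.
    return actions


print(sorted(allowed_actions("view")))  # ['chat', 'see_contents']
print("add_tags" in allowed_actions("edit", enterprise=True))  # True
```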

### Find shared projects

Your **[Projects page](https://claude.ai/projects)** has three tabs: "Your projects," "Organization," and "Shared with you." "Your projects" lists the projects you created, "Organization" lists projects that other members have shared with your organization, and "Shared with you" lists projects that others have shared with you. If you can't find a project, check all three tabs.

---

## Star projects for quick access

Starring a project lets you open it quickly from your projects and chats list, which appears when you hover over the left side of your account. You can star a project from two places:

### From the “Projects” page

1. Locate the project on the “Projects” page.

2. Click on the three dots ("..." button) in the upper right corner of the project.

3. Select "Star" from the menu that appears.

### From the project

1. Open the relevant project.

2. Click on the star icon in the upper right corner.

3. The project will now appear in your starred items in the left side panel of your account.

---

## How to move chats into projects

You can move a standalone chat into a project by clicking on the dropdown arrow next to the chat name, then selecting “Add to project”:

![](https://downloads.intercomcdn.com/i/o/lupk8zyo/1784190248/0f19c8de18b494a27be252fdfaff/d4e7a5c5-25f5-4623-862b-c593d2dc0b39?expires=1795540500&amp;signature=0956686b6879f96ea633c5db6cf68d0de15c07f23e383296d89c4eb3ca05cb7e&amp;req=dScvEsh3nYNbUfMW1HO4zQABaGRpTqAQBSXNVFXQ%2FVGa7g04rasc%2FqKEnamd%0A31k46ZStrzkrzdrjNFE%3D%0A)

Browse or search for the correct project in the **Move chat** modal that appears, then click on it to move the chat.

![](https://downloads.intercomcdn.com/i/o/lupk8zyo/1784190951/34dc256ccd4c0cf74976f31062e6/55365cf2-059d-41b2-ac95-4b00c4389a76?expires=1795540500&amp;signature=03a69a5aa7df86fe4f6b3ec3fc430d1d8b046ba8514dfd3b50807b067ed3c132&amp;req=dScvEsh3nYhaWPMW1HO4zSMECyW1zwkEgYbpTjViBxB%2BVmb3JJdzJt8x8mw6%0AucbJwttnowwMWJK7%2FXM%3D%0A)

You can also remove chats from projects, or move them between projects, using the same dropdown menu within the chat:

![](https://downloads.intercomcdn.com/i/o/lupk8zyo/1784185682/8625eac15b9fa452f148a6c47250/c53a1bc4-a991-4684-a789-5447ed789d35?expires=1795540500&amp;signature=20b8a5a9b004b0728d94dd4a55c3dc9fbf516a3fbcadb4a6f8ad0126fdfa616f&amp;req=dScvEsh2mIdXW%2FMW1HO4zb6DufIpCkUPS2r1%2FGRlqOQtNda3yCkalb931Ir4%0AgWjvnMLdnMZEoUMo4io%3D%0A)

---

## Manage Claude’s memory in projects

Memory is on by default for Free, Pro, Max, and Ultra plans on the web, Claude Desktop, and Claude Mobile. On Team and Enterprise plans, owners control whether memory is available.

Each project has its own memory. While working in a project, Claude uses the project's memory alongside your memory from chats outside of projects, but not memory from other projects. New memory is saved to the project, and if you have memory turned on, Claude can reference it in chats outside of projects too. To keep a project's memory fully separate, turn off "Use account memory" under **Memory** on the project's page.

You can turn memory off for a single chat, inside or outside a project, by turning off "Memory" in the "+" menu before you send your first message. A project chat started this way doesn't use or add to the project's memory.
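
These memory rules can be sketched as two small functions: one for which memory a chat can draw on, and one for where new memory is saved. The functions, the `ACCOUNT` label, and the project names are hypothetical. The sketch assumes memory is turned on for your account, and that turning off "Use account memory" separates a project in both directions.

```python
ACCOUNT = "account"  # Hypothetical label for memory from chats outside projects.


def readable_memory(current, projects, chat_memory_on=True):
    """Return the memory a chat can use.

    current: project name, or None for a chat outside any project.
    projects: maps each project name to its "Use account memory" setting.
    """
    if not chat_memory_on:
        return set()
    if current is not None:
        # A project chat never reads memory from other projects.
        return {current, ACCOUNT} if projects[current] else {current}
    # Assumption: projects with the setting off are hidden from outside chats.
    return {ACCOUNT} | {name for name, shared in projects.items() if shared}


def memory_saved_to(current, chat_memory_on=True):
    """Return where new memory from a chat is saved, or None if memory is off."""
    if not chat_memory_on:
        return None
    return ACCOUNT if current is None else current


projects = {"launch": True, "legal": False}
print(sorted(readable_memory("launch", projects)))  # ['account', 'launch']
print(sorted(readable_memory("legal", projects)))   # ['legal']
print(sorted(readable_memory(None, projects)))      # ['account', 'launch']
```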

Refer to our article on chat search and memory for more information: **[What is Claude’s memory?](https://support.claude.com/en/articles/11817273-use-claude-s-chat-search-and-memory-to-build-on-previous-context#h_82126ebcc9)**

---

## How to archive projects

Archiving is a way to organize your projects and declutter your project list. It's particularly useful for completed projects or those you're not actively working on but may need to reference in the future.

**Important:** Archiving a project doesn't reset its sharing permissions or remove members. All members, permission levels, and project knowledge are preserved, and when you unarchive the project, everything is restored exactly as it was. To revoke someone's access, remove them in the project's sharing settings.

Here's what you need to know about archiving:

- Archived projects will appear at the bottom of your main projects list.

- You can still access conversations from archived projects.

- You can't delete an archived project at this time (you must unarchive it first).
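
A simple way to think about archiving is as a flag that preserves members, permission levels, and project knowledge but blocks deletion. The sketch below models that behavior with a hypothetical `Project` class, method names, and sample member; it is not a Claude API.

```python
from dataclasses import dataclass, field


@dataclass
class Project:
    """Hypothetical model of a project's archive state."""
    members: dict = field(default_factory=dict)  # Member name -> permission level.
    knowledge: list = field(default_factory=list)
    archived: bool = False
    deleted: bool = False

    def archive(self):
        # Members, permissions, and knowledge are left untouched.
        self.archived = True

    def unarchive(self):
        self.archived = False

    def delete(self):
        if self.archived:
            raise RuntimeError("unarchive the project before deleting it")
        self.deleted = True


project = Project(members={"ana": "Can edit"})
project.archive()
print(project.members)  # {'ana': 'Can edit'}
project.unarchive()
project.delete()
print(project.deleted)  # True
```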

### To archive a project, follow these steps

1. Navigate to the project you want to archive.

2. Click on the three dots ("..." button) in the upper right corner.

3. Confirm that you want to archive the project.

### How to access archived projects

You can access an archived project in the archived projects tab on the **[Projects page](https://claude.ai/projects)**.

## How to unarchive a project

There are two ways to make an archived project active again:

### From the archived projects tab

1. Locate the archived project.

2. Click on the three dots ("..." button) in the upper right corner.

3. Select "Unarchive" from the menu that appears.

### From the project

1. Navigate to the archived project.

2. Click on the three dots ("..." button) in the upper right corner.

3. Confirm that you want to unarchive the project.

---

## Delete projects

**Note:** You can't delete an archived project. Unarchive it first to see the delete option.

### From the “Projects” page

1. Locate the project on the **[Projects page](https://claude.ai/projects)**.

2. Click on the three dots ("..." button) in the upper right corner of the project.

3. Select "Delete" from the menu that appears.

4. Confirm deletion in the pop-up by clicking "Yes, delete."

### From the project

1. Navigate to the project.

2. Click on the three dots ("..." button) next to the star.

3. Select "Delete."

4. Confirm deletion in the pop-up by clicking "Yes, delete."