Manage project visibility and sharing

Project visibility and sharing features are available to users on Team or Enterprise plans. This article assumes that public projects are enabled for your organization. For more information, see How can I disable public projects?

Sharing a project with a group requires an Enterprise plan and is currently in beta.

Understand the two project visibility options

When creating a project on a Team or Enterprise plan, you can choose between two initial visibility options:

  • Public: Everyone in your organization can view and use the project.

  • Private: Only invited members can view and use the project.

What are public projects?

If you share a project with the rest of your organization when you create it, any other member of your team can find it by browsing or searching the Team tab in the Projects section and use it to start a chat. Even if a project is public, your chats within it remain private and inaccessible to other members of your organization unless you manually share them.

Can I change a project from public to private?

Yes, you can switch a project you created as public to private at any time. Open the project and click the "Share" button to the right of the project name.

Under General access, click "Everyone at [your organization]" and select "Only people invited" to change the project from public to private.

What are private projects?

Choosing “Only people invited” keeps your project private so that you are the only user with access by default. All content within the project (chats, project knowledge, and artifacts) remains inaccessible to other members unless they are explicitly invited.

Can I change a project from private to public?

Yes, you can switch a project you created as private to public at any time. Open the project and click the "Share" button to the right of the project name.

Under General access, click "Only people invited" and select "Everyone at [your organization]" to change the project from private to public.
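
The two visibility settings can be pictured as a small access check. This is a conceptual sketch, not a product API: the Project class, its fields, and the user names are hypothetical.

```python
from dataclasses import dataclass, field


# Hypothetical model for illustration only; not a product API.
@dataclass
class Project:
    creator: str
    org_members: set[str]
    public: bool = False  # False corresponds to "Only people invited"
    invited: set[str] = field(default_factory=set)

    def can_open(self, user: str) -> bool:
        # The creator and invited members have access under either setting.
        if user == self.creator or user in self.invited:
            return True
        # "Everyone at [your organization]" extends access to all org members.
        return self.public and user in self.org_members


project = Project(creator="ana", org_members={"ana", "ben", "chi"}, invited={"ben"})
print(project.can_open("chi"))  # False: private and not invited
project.public = True
print(project.can_open("chi"))  # True: public to the organization
```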

Add and remove access to private projects

To add members to a private project

  1. Click the "Share" button to the right of the project name.

  2. In the window that appears, add people from your organization by name or email address. On Enterprise plans, you can also add a group if its visibility settings allow project sharing. Groups appear in the results with a group icon and the label "Group."

  3. Select the appropriate permission level:

    • Can view: Members can see project contents, knowledge, and instructions, and chat within the project, but cannot edit it.

    • Can edit: Members can modify project instructions and knowledge, update member settings, and actively contribute to the project.

This shares the project and its knowledge base with the member, but your chats remain private unless you choose to share them.
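
One way to compare the two permission levels is as sets of allowed actions. In this minimal sketch, the action names and the is_allowed helper are hypothetical, and it assumes "Can edit" includes everything "Can view" allows.

```python
# Hypothetical labels for the abilities each permission level grants.
VIEW_ACTIONS = {"see_contents", "see_knowledge", "see_instructions", "chat"}
EDIT_ACTIONS = {"edit_instructions", "edit_knowledge", "update_members"}

PERMISSIONS = {
    "Can view": VIEW_ACTIONS,
    # Assumption: "Can edit" is a superset of "Can view".
    "Can edit": VIEW_ACTIONS | EDIT_ACTIONS,
}


def is_allowed(level: str, action: str) -> bool:
    # Unknown levels grant nothing.
    return action in PERMISSIONS.get(level, set())


print(is_allowed("Can view", "chat"))  # True
print(is_allowed("Can view", "edit_knowledge"))  # False
print(is_allowed("Can edit", "read_others_chats"))  # False
```

Reading another member's chats appears in neither set, because chats are shared separately from the project.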

To remove members from a private project

  1. A project member with "Can edit" permissions can open the project's "Share" menu.

  2. Click on the role to the right of the member's name.

  3. Select "Remove access."

  4. After being removed, they will no longer be able to access this project or its content.
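
The removal steps can be sketched as a permission check followed by a deletion. The remove_access function and the member names are hypothetical, and the sketch assumes that only members with "Can edit" can remove others.

```python
def remove_access(members: dict[str, str], actor: str, target: str) -> None:
    """Hypothetical helper: drop target from a name-to-role mapping."""
    # Assumption: removal requires the "Can edit" role.
    if members.get(actor) != "Can edit":
        raise PermissionError(f"{actor} cannot manage members")
    members.pop(target, None)  # no-op if target is not a member


members = {"ana": "Can edit", "ben": "Can view"}
remove_access(members, actor="ana", target="ben")
print(members)  # {'ana': 'Can edit'}
```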

Add members in bulk

To add multiple users at once, click "Share" and paste a list of email addresses into the "Add people or groups" field.

Share a project with a group

Sharing a project with a group is currently in beta for Enterprise plans.

On Enterprise plans, you can share a project with a group instead of adding each member individually. Access follows group membership, so members who join the group later get access automatically, and members who leave lose it.

Before you can share with a group, an admin needs to turn on "Share projects with this group" in the group's visibility settings. See Manage groups and group spend limits on Enterprise plans.

  1. Click the "Share" button to the right of the project name.

  2. Type the group name in the "Add people or groups" field.

  3. Select the group from the results.

  4. Select "Can view" or "Can edit."

  5. Click "Share."

A few things to know:

  • A newly visible group can take a few minutes to appear in the picker.

  • Access changes can take up to five minutes to apply.

  • Group members only get access if they're also members of the organization the project belongs to. A group can span child organizations, but a shared project stays scoped to its own organization.

  • Once a project is shared with a group, every member of that group can open it, even if the group isn't visible to their organization. Visibility controls who can find a group in the picker, not who can reach a project that's already shared.

  • If a member leaves a group, they lose access to projects shared through it unless they have access another way.

  • Deleting a group removes its access to any projects shared with it.
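
The group rules above can be combined into a single access check for a private project. This is a conceptual sketch rather than the actual implementation: the classes, fields, and names are hypothetical, and it ignores the delay before access changes apply.

```python
from dataclasses import dataclass, field


# Hypothetical models for illustration only; not a product API.
@dataclass
class Group:
    members: set[str]
    visible: bool = True  # affects the picker only, so can_open ignores it


@dataclass
class Project:
    org_members: set[str]
    invited: set[str] = field(default_factory=set)
    groups: list[Group] = field(default_factory=list)

    def can_open(self, user: str) -> bool:
        # The project stays scoped to its own organization.
        if user not in self.org_members:
            return False
        # Access comes from a direct invite or current group membership.
        return user in self.invited or any(user in g.members for g in self.groups)


design = Group(members={"ana", "dev"}, visible=False)
project = Project(org_members={"ana", "ben"}, groups=[design])
print(project.can_open("ana"))  # True: in the group and the organization
print(project.can_open("dev"))  # False: in the group, different organization
design.members.add("ben")
print(project.can_open("ben"))  # True: joined the group later
design.members.discard("ana")
print(project.can_open("ana"))  # False: left the group, no direct invite
```

Because access follows group membership, joining or leaving the group changes access without editing the project.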

Email notifications

When someone shares a project with you, you'll receive an email notification letting you know about the new shared project and your permission level.

“Shared with you” tab

Projects that have been shared with you appear in the "Shared with you" tab of the Projects section, so you can find collaborative work in one place.

What happens when archiving a shared project?

Archiving a project doesn't reset its sharing permissions or remove members. All members, permission levels, and project knowledge are preserved, and when you unarchive the project, everything is restored exactly as it was. To revoke someone's access, remove them in the project's sharing settings before or after archiving.
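
Archiving and membership can be thought of as independent pieces of state. The following minimal sketch uses a hypothetical Project class and hypothetical names to show that archiving doesn't change who has access, while an explicit removal does.

```python
from dataclasses import dataclass


# Hypothetical model for illustration only; not a product API.
@dataclass
class Project:
    members: dict[str, str]  # name -> permission level
    archived: bool = False

    def set_archived(self, archived: bool) -> None:
        self.archived = archived  # members are left untouched

    def revoke(self, user: str) -> None:
        self.members.pop(user, None)  # works whether archived or not


project = Project(members={"ana": "Can edit", "ben": "Can view"})
project.set_archived(True)
print(sorted(project.members))  # ['ana', 'ben']
project.revoke("ben")
project.set_archived(False)
print(sorted(project.members))  # ['ana']
```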

Share and unshare chats

Chats within a project are not shared by default.

To share a chat

  1. Click the "Share" button in the upper right corner of your chat.

  2. Click the "Share" button in the pop-up to create a shareable link.

The link points to a snapshot of the chat that includes all messages sent before you shared it, along with any artifacts. Messages sent after sharing remain private by default, but you can update the shared snapshot to include them.

To update a shared chat

  1. Open the "Share" menu.

  2. Click "Update" next to "New messages since last shared" to include any new messages in the shared snapshot.

To unshare a chat

  1. Navigate to the "Share" menu.

  2. Click the visibility dropdown.

  3. Change the chat from "Shared" to "Private" to disable the direct link.
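
Sharing, updating, and unsharing can be sketched as operations on a copy of the conversation. The Chat class and its methods are hypothetical stand-ins for the menu actions.

```python
from dataclasses import dataclass, field
from typing import Optional


# Hypothetical model for illustration only; not a product API.
@dataclass
class Chat:
    messages: list[str] = field(default_factory=list)
    snapshot: Optional[list[str]] = None  # None means "Private"

    def share(self) -> None:
        self.snapshot = list(self.messages)  # copy, so later messages stay private

    def update(self) -> None:
        if self.snapshot is not None:
            self.share()  # refresh the copy with the new messages

    def unshare(self) -> None:
        self.snapshot = None  # the direct link is disabled


chat = Chat(messages=["hello"])
chat.share()
chat.messages.append("follow-up")
print(chat.snapshot)  # ['hello']
chat.update()
print(chat.snapshot)  # ['hello', 'follow-up']
chat.unshare()
print(chat.snapshot)  # None
```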
