What is Anthropic’s policy for handling governmental requests for user information?

Trust and transparency are paramount values. Accordingly:

  1. Anthropic does not disclose information about customers or end users of our services in response to government requests except in accordance with valid legal process (e.g., a validly issued subpoena or warrant). We will make an exception to this policy if we believe there is an emergency that may result in imminent physical harm or death, and providing such information without delay may avert that emergency.

  2. We evaluate each request to ensure that it’s legally valid, and we may reject requests that are overly broad or vague.

  3. We will also notify users if their data is requested, unless we believe we’re legally prohibited from doing so or other rare exceptions apply, including where a child is at risk of harm or in cases of emergency. In particular, if data is sought about an API or enterprise customer, we will generally ask the requester to contact our customer in the first instance.
