Cost and usage reporting in the Claude Console

The Claude Console provides detailed cost and usage reports to help you track and manage your API usage and spending. This guide describes these reports and how to use them.

Usage and Cost reporting is visible to the following user roles: Developer, Billing, and Admin. See Claude Console roles and permissions for more information.

Access cost and usage reports

Users in these roles can open each report at the address given in its section below.

Usage reporting

The Usage page (platform.claude.com/usage) offers a detailed breakdown of your API usage across different models and API keys.

Key features

  • Detailed Breakdown: View usage data by model, date and time, and API key. Click a bar in the chart to drill down to hour and minute granularity.

  • Flexible Filtering: Use selectors to choose specific models, months, or API keys.

  • Visual Representation: View input and output token counts in a chart.

  • Usage Statistics: See total input and output tokens for your selected filters.

  • Rate-Limited Requests: Review requests that were blocked because they hit a rate limit.

  • Rate Limit Use: Compare your input tokens per minute (ITPM) and output tokens per minute (OTPM) with the corresponding overall rate limit.

  • CSV Export: Download your usage data for further analysis or reporting.

How to use

  1. Select the Workspace you want to view (or choose "All Workspaces").

  2. Select the model you want to view (or choose "All Models").

  3. Choose the month you're interested in (or narrow the view to a specific day).

  4. Select an API key (or view data for all keys).

  5. The chart and statistics will update based on your selections.

  6. Use the export button to download a CSV of the displayed data.

Rate limit use

The Usage page also includes a separate section showing rate limit use per model for input and output tokens. Use the dropdown in the upper-left corner of this section to switch models and view their rate limit metrics. These charts help you determine when your organization reaches peak use, which rate limits need to be increased, and how you can increase your cache rate.

Rate Limit Use + Caching - Input Tokens: This chart displays the hourly maximum number of uncached input tokens per minute (ITPM) alongside your cache rate (i.e. the percentage of input tokens read from the cache) and your current ITPM rate limit.
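
To make these two quantities concrete, here is a rough sketch of how they could be computed from per-minute token counts. The sample data and function names are hypothetical, and treating total input as uncached tokens plus cache reads is an assumption; the Console's exact calculation may differ.

```python
from collections import defaultdict
from datetime import datetime

# Assumption: made-up samples of (minute, uncached input tokens, cache-read tokens).
samples = [
    (datetime(2025, 1, 1, 9, 0), 4000, 6000),
    (datetime(2025, 1, 1, 9, 1), 7000, 3000),
    (datetime(2025, 1, 1, 10, 0), 1000, 9000),
]


def hourly_peak_itpm(rows):
    """Hypothetical helper: highest uncached tokens per minute within each hour."""
    peaks = defaultdict(int)
    for minute, uncached, _cached in rows:
        hour = minute.replace(minute=0, second=0, microsecond=0)
        peaks[hour] = max(peaks[hour], uncached)
    return dict(peaks)


def cache_rate(rows):
    """Hypothetical helper: percentage of input tokens read from the cache."""
    cached_total = sum(cached for _, _, cached in rows)
    # Assumption: total input = uncached tokens + cache reads.
    input_total = sum(uncached + cached for _, uncached, cached in rows)
    return 100 * cached_total / input_total if input_total else 0.0


print(hourly_peak_itpm(samples)[datetime(2025, 1, 1, 9)])  # 7000
print(cache_rate(samples))  # 60.0
```

Taking the maximum rather than the average keeps a single busy minute visible, which matters when comparing against a per-minute limit.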

Rate Limit Use - Output Tokens: This chart displays the hourly maximum number of output tokens per minute (OTPM) alongside your current OTPM rate limit.
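
One way to read this chart is to look for hours whose peak sits close to the limit line. The sketch below does that comparison numerically. The limit, the hourly peaks, the 90% threshold, and the hours_near_limit helper are illustrative assumptions, not actual Console values.

```python
# Assumption: hypothetical limit and made-up hourly peaks; substitute your own.
OTPM_LIMIT = 8000
hourly_peak_otpm = {"09:00": 3200, "10:00": 7600, "11:00": 8000}


def hours_near_limit(peaks, limit, threshold=0.9):
    """Hypothetical helper: map each hour at or above the threshold to its share of the limit."""
    return {
        hour: peak / limit
        for hour, peak in peaks.items()
        if peak >= threshold * limit
    }


for hour, share in hours_near_limit(hourly_peak_otpm, OTPM_LIMIT).items():
    print(f"{hour}: {share:.0%} of limit")
# 10:00: 95% of limit
# 11:00: 100% of limit
```

Hours that show up repeatedly in a check like this suggest that the limit may be worth increasing.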


Cost reporting

The Cost page (platform.claude.com/cost) helps you understand your spending across different models.

Key features

  • Model-Specific Data: View costs for individual models or all models combined.

  • Monthly Breakdown: See costs for specific months.

  • Daily Cost Chart: Visualize your spending over time.

  • Total Cost Statistics: Get an overview of your total spending for the selected period, including web search and code execution costs.

  • CSV Export: Download cost data for your records or for further analysis.

How to use

  1. Choose the Workspace you want to view costs for (or select "All Workspaces").

  2. Choose the model you want to view costs for (or select "All Models").

  3. Select the month you're interested in.

  4. Review the chart, token costs, and tool use costs, which update based on your selections.

  5. Use the export button to download a CSV of the cost data.

Note: Currently, it's not possible to break down usage or cost by individual users.
