Share artifacts

This article explains how to share an artifact, who can open it, and what people see when they do. It covers every plan and every place you make artifacts: in a chat, from a template, and in Claude Code.

Artifacts start private to you. Nothing is shared until you share it.

| Sharing option | Free | Pro | Max | Ultra | Team | Enterprise |
| --- | --- | --- | --- | --- | --- | --- |
| Share with anyone who has the link | | ✅ | ✅ | ✅ | ✅ | ✅ |
| Share with everyone, or with specific people, in your organization | | | | | ✅ | ✅ |
| Share with groups | | | | | | ✅ |
| Invite specific people by email (beta) | | ✅ | ✅ | ✅ | ✅ | ✅ |
| Publish a legacy artifact (made in a chat) | ✅ | ✅ | ✅ | ✅ | | |
| Share a legacy artifact with "Share & copy link" | | | | | ✅ | ✅ |

On Team and Enterprise plans, an Owner decides whether users can share artifacts outside your organization. On Team plans, Email invitations outside your organization is on by default. External sharing is off by default, unless you created your Team by upgrading a Pro, Max, or Ultra account in place. Learn more in the Artifacts admin guide for Team and Enterprise plans.

Note: Live artifacts, which are Cowork artifacts made before August 19, 2026, have their own sharing rules. Learn more about using live artifacts in Claude Cowork.

Legacy artifacts show "Publish" or "Share & copy link" instead of "Share." To share those, see Publish or share a legacy artifact.
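
If you're documenting these rules for your team, it can help to treat plan availability as a lookup. This is a minimal sketch that restates the sharing options by plan. The option keys and the options_for function are hypothetical names for illustration, not a Claude API, and the sketch ignores organization settings that can turn an option off.

```python
# Illustrative only: the keys and function name are hypothetical, not a Claude API.
PLANS_BY_OPTION = {
    "link": {"Pro", "Max", "Ultra", "Team", "Enterprise"},
    "organization": {"Team", "Enterprise"},
    "groups": {"Enterprise"},
    "email_invite": {"Pro", "Max", "Ultra", "Team", "Enterprise"},
    "legacy_publish": {"Free", "Pro", "Max", "Ultra"},
    "legacy_share_copy_link": {"Team", "Enterprise"},
}


def options_for(plan):
    """Return the sharing options a plan offers, in alphabetical order."""
    return sorted(option for option, plans in PLANS_BY_OPTION.items() if plan in plans)


print(options_for("Free"))  # ['legacy_publish']
print(options_for("Team"))  # ['email_invite', 'legacy_share_copy_link', 'link', 'organization']
```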


Share an artifact

  1. Open the artifact and click "Share."

  2. On Team and Enterprise plans, add people from your organization, and choose each one's access level. Enterprise plans can also add groups.

  3. Under Who has access, choose who else can open the artifact.

  4. Copy the link and send it.

Note: You can't change sharing settings in Claude for iOS or Claude for Android. Use Claude on the web or Claude Desktop.

Choose who has access

  • Pro, Max, and Ultra plans: "Only you" or "Anyone with the link." To give specific people access, invite them by email.

  • Team and Enterprise plans: "Only people invited," "Anyone at [your organization's name]," or "Anyone with the link." "Only you" shows when you haven't added anyone. "Anyone with the link" is available only when External sharing is on or an Owner has allowed that artifact individually. If it's grayed out, ask an Owner or Primary Owner.
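
The choices under Who has access depend on your plan and two organization decisions. Here's a rough sketch of that logic. The function, its parameters, and the organization name "Acme" are hypothetical.

```python
# Hypothetical model of the Who has access menu, not a Claude API.
def audience_options(plan, org_name="",
                     external_sharing=False, owner_allowed=False):
    """Return the choices a person can select for their plan."""
    if plan in {"Pro", "Max", "Ultra"}:
        return ["Only you", "Anyone with the link"]
    if plan in {"Team", "Enterprise"}:
        options = ["Only people invited", f"Anyone at {org_name}"]
        # Either External sharing or a per-artifact exception unlocks link sharing.
        if external_sharing or owner_allowed:
            options.append("Anyone with the link")
        return options
    raise ValueError(f"No Share menu modeled for the {plan} plan")


print(audience_options("Team", "Acme"))  # ['Only people invited', 'Anyone at Acme']
```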

Choose an access level

| Access | What people can do |
| --- | --- |
| Viewer | Open the artifact and read its comments. People can also export most docs you share with them as Word, PDF, Markdown, HTML, or plain text. That includes people you invite from outside your organization. |
| Commenter | Everything in Viewer, plus add comments and download any files the artifact offers. |
| Editor | Everything in Commenter, plus make changes. |
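
Because each level includes everything in the one before it, you can think of access as an ordered scale. This minimal sketch shows the idea. The action names and the can function are hypothetical, and it leaves out the extra limits that apply to people invited from outside your organization.

```python
from enum import IntEnum


class Access(IntEnum):
    """Higher values include everything the lower values allow."""
    VIEWER = 1
    COMMENTER = 2
    EDITOR = 3


# Hypothetical action names, each mapped to the lowest level that allows it.
MINIMUM_ACCESS = {
    "open": Access.VIEWER,
    "read_comments": Access.VIEWER,
    "export_doc": Access.VIEWER,  # applies to most docs, not all
    "add_comment": Access.COMMENTER,
    "download_files": Access.COMMENTER,
    "edit": Access.EDITOR,
}


def can(access, action):
    """Return True when the access level meets the action's minimum."""
    return access >= MINIMUM_ACCESS[action]


print(can(Access.VIEWER, "add_comment"))     # False
print(can(Access.EDITOR, "download_files"))  # True
```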


Invite people by email

Available in beta on Pro, Max, Ultra, Team, and Enterprise plans.

You can invite specific people by email to access an artifact. They sign in to Claude with the email address you used and open the artifact with the access you give them. Unlike "Anyone with the link," an invitation works only for the person you invite.

Before you invite someone

  • Who can invite: The artifact's owner. On Team and Enterprise plans, anyone who can edit the artifact can also invite people, including people invited from outside your organization. The owner is notified when someone else invites a person or changes an invited person's access.

  • Team and Enterprise plans: The Email invitations outside your organization setting must be on in Organization settings > Artifacts. It's on by default on Team plans and off by default on Enterprise plans. If you don't see the option, ask an Owner or Primary Owner. On Enterprise plans, an Owner can instead turn on Email invitations within your parent organization, which allows invitations only to colleagues in your company's other organizations.

  • The invitee needs a Claude account with the email address you invited. If they don't have one, they need to create one with that address before they can open the artifact. Claude doesn't tell you whether they have an account.

  • Some artifacts can't be shared this way. The "Share" menu tells you when this applies:

    • Artifacts that connect to other websites

    • Artifacts with an uploaded file that's still being checked or didn't pass the check

Send an invitation

  1. Open the artifact and click "Share."

  2. In the field at the top of the Share menu (Add people, or Invite people by email on Pro, Max, and Ultra plans), type the person's email address.

  3. Select the Invite option that shows their address.

  4. Under Their access, choose "Viewer," "Commenter," or "Editor."

  5. Click "Invite."

On Team and Enterprise plans, if you type the address of someone in your organization, they're added to the artifact directly instead of getting an invitation.

Invite a colleague in another organization

Available in beta on Enterprise plans.

If your company has more than one organization under the same parent organization, an Owner can let you invite colleagues in the others, even when Email invitations outside your organization is off. If the steps here don't work, ask your admin whether Email invitations within your parent organization is on.

Follow the steps in Send an invitation, with two differences:

  • Type the full address. Colleagues in other organizations aren't suggested as you type. Use their work email address, at a domain your company has verified.

  • Check the label. When only this setting allows invitations, the Invite option reads "Within your parent organization" for an address at a domain your company has verified. Any other address is refused: "Your organization only allows inviting people with an email address at your company. Check the address, or ask your admin."
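
When only the parent organization setting allows invitations, the outcome depends on the domain of the address you type. The function name and the example domains are hypothetical.

```python
REFUSAL = (
    "Your organization only allows inviting people with an email address "
    "at your company. Check the address, or ask your admin."
)


def invite_label(address, verified_domains):
    """Hypothetical check: return the Invite label, or raise with the refusal message."""
    local, at, domain = address.rpartition("@")
    if local and at and domain in verified_domains:
        return "Within your parent organization"
    raise PermissionError(REFUSAL)


print(invite_label("sam@example.com", {"example.com"}))  # Within your parent organization
```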

What your colleague does

They follow the steps in Open an artifact you were invited to, signed in with the address you invited. They also need to be signed in to an organization under the same parent organization. If they belong to more than one organization, or also have a personal account, they need to switch to the right one first. Otherwise, they see "This invitation isn't available" or "Page not found."

Your colleague counts as someone invited from outside your organization in every other way, including the limit of 50 people per artifact. At any access level, they can duplicate most artifacts into their own organization, and removing their access doesn't remove that copy. See What people you invite can do. To comment, edit, or open a doc or sheet, they need Artifacts turned on in their own organization.

What people you invite can do

People you invite from outside your organization with "Editor" access can invite others, the same as people in your organization who can edit the artifact. The artifact's owner is notified when someone else invites a person or changes an invited person's access. Invited people with "Editor" access can't delete the artifact, and they can upload only images and videos to it.

Parts of the artifact that use Claude or your connectors don't work for people you invite from outside your organization. Docs are different: people you invite to a doc can ask their own Claude to work on it. Learn more about how people you invite can use Claude in a doc.

People you invite with "Commenter" or "Editor" access can comment, but they can't mention people, and they don't get email notifications about comments. They can't ask Claude in a comment, except in a doc, where people with "Editor" access can. They can't comment on a sheet, or on any artifact that's also shared with "Anyone with the link."
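
For outside invitees, the access level alone doesn't decide what they can do. The artifact type and link sharing also matter. A minimal sketch, with hypothetical action names and functions:

```python
# Hypothetical model of the rules for people invited from outside your organization.
def outside_invitee_can(action, access, kind, shared_by_link=False):
    can_comment = (
        access in {"Commenter", "Editor"}
        and kind != "sheet"
        and not shared_by_link
    )
    rules = {
        "comment": can_comment,
        "mention": False,
        "get_comment_emails": False,
        "ask_claude_in_comment": can_comment and kind == "doc" and access == "Editor",
        "invite_others": access == "Editor",  # Team and Enterprise plans
        "delete": False,
    }
    return rules[action]


def can_upload(access, file_kind):
    """Editors can upload only images and videos."""
    return access == "Editor" and file_kind in {"image", "video"}


print(outside_invitee_can("comment", "Editor", "sheet"))  # False
print(can_upload("Editor", "image"))                      # True
```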

Manage people you've invited

In the artifact's Share menu, people you've invited appear under Invited from outside your organization, and pending invitations show when they expire. From there, you can change someone's access or remove them. Removing someone takes away their access right away.

If someone didn't get an invitation email because they didn't have a Claude account yet, ask them to create one with that address. Then remove the invitation and invite them again.

When access changes

  • Pending invitations expire after 30 days. Accepted invitations don't expire.

  • If you change who can open the artifact to "Only you": On Team and Enterprise plans, everyone you invited from outside your organization loses access, and their invitations are removed. On Pro, Max, and Ultra plans, people you invited keep their access.

  • If you delete the artifact: Everyone you invited loses access.

  • If the person who sent an invitation leaves your organization or loses edit access: Their pending invitations stop working. People who already accepted keep access until someone removes them.

  • If an Owner turns off email invitations: People you invited can't open the artifact until the setting is turned back on. Accepted invitations aren't deleted, and pending ones still expire 30 days after they were sent. Colleagues you invited at a domain your company has verified keep access as long as Email invitations within your parent organization is on and they're signed in to another organization under your parent organization.
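
These rules can be read as a series of checks, applied in order. The sketch uses hypothetical names.

```python
from dataclasses import dataclass
from datetime import date, timedelta

PENDING_LIFETIME = timedelta(days=30)


@dataclass
class Invitation:
    sent_on: date
    accepted: bool = False
    # False once the sender leaves the organization or loses edit access.
    sender_can_invite: bool = True


def is_usable(invite, today, artifact_deleted=False, invites_on=True,
              parent_org_exception=False):
    """Hypothetical check for whether an invitation currently works."""
    if artifact_deleted:
        return False
    if not invites_on and not parent_org_exception:
        return False  # paused, not deleted
    if invite.accepted:
        return True  # accepted invitations don't expire
    # Pending invitations expire 30 days after they were sent.
    return invite.sender_can_invite and today < invite.sent_on + PENDING_LIFETIME


def after_switching_to_only_you(plan, invitations):
    """Team and Enterprise remove outside invitations; Pro, Max, and Ultra keep them."""
    return [] if plan in {"Team", "Enterprise"} else list(invitations)


pending = Invitation(sent_on=date(2026, 1, 1))
print(is_usable(pending, date(2026, 1, 15)))  # True
print(is_usable(pending, date(2026, 2, 15)))  # False
```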

Limits

  • You can invite up to 50 people from outside your organization per artifact, counting pending and accepted invitations.

  • Invitation emails are in English.
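
To estimate how many more people you can invite, count pending and accepted invitations together. This sketch uses hypothetical status values.

```python
OUTSIDE_INVITE_LIMIT = 50  # per artifact


def remaining_invites(statuses):
    """Return how many more outside invitations an artifact can hold."""
    # Pending and accepted invitations count toward the limit.
    used = sum(status in {"pending", "accepted"} for status in statuses)
    return max(0, OUTSIDE_INVITE_LIMIT - used)


# 12 accepted + 5 pending = 17 used, so 50 - 17 = 33 remain.
print(remaining_invites(["accepted"] * 12 + ["pending"] * 5))  # 33
```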


Who can open a shared artifact

  • Who needs a Claude account: People sign in to Claude to open an artifact shared with them or with your organization. Most artifacts shared with "Anyone with the link" open without a Claude account or sign-in. Docs and sheets shared this way open only for people signed in to Claude, and those people can only view them. Some other artifacts show part or all of their content only after the visitor signs in. Legacy artifacts have their own rules, described in Publish or share a legacy artifact.

  • Everyone in your organization: Only people signed in to your organization can open it.

  • Anyone with the link: Anyone who has the link can open it, including people outside your organization and, for most artifacts shared this way, people who aren't signed in to Claude. On Team and Enterprise plans, if an Owner turns off External sharing, these links stop working until it's turned back on, unless an Owner has allowed that artifact individually.
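
For someone who only has the link, the result comes down to the organization's setting, the artifact type, and whether they're signed in. A simplified sketch with hypothetical names and result strings. It doesn't model artifacts that hide some content until the visitor signs in.

```python
# Hypothetical model of opening an "Anyone with the link" artifact.
def open_by_link(plan, kind, signed_in, external_sharing=True, owner_allowed=False):
    if plan in {"Team", "Enterprise"} and not (external_sharing or owner_allowed):
        return "link doesn't work"
    if kind in {"doc", "sheet"}:
        # Docs and sheets need a signed-in visitor, who can only view them.
        return "view only" if signed_in else "sign-in required"
    return "opens"


print(open_by_link("Pro", "doc", signed_in=False))                           # sign-in required
print(open_by_link("Team", "app", signed_in=False, external_sharing=False))  # link doesn't work
```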

Artifacts that can't be shared outside your organization

  • By link: Artifacts that connect to other websites, and artifacts with an uploaded file that's still being checked or didn't pass the check, can't use "Anyone with the link."

  • By email invitation: See the list in Before you invite someone.

What people see when they open your artifact

  • Viewers use their own access. An artifact that pulls from connected apps uses the viewer's connections, not yours. If a viewer can't access a data source, that part of the artifact shows an error instead of your data. The exception is a Claude Data dashboard shared with live sharing (beta), which shows people in your organization results from your connection. Learn more in Get started with Claude Data.

  • Stored information can be shared. Some artifacts save information that everyone who opens them can see, like items in a shared tracker. Before you enter sensitive information, check whether the artifact uses shared storage.

  • People who only have the link see less. Someone who opens an "Anyone with the link" artifact from outside your organization, or without signing in, sees the artifact, but the parts that use connected apps or Claude don't work for them, and they can't see or add comments. If the artifact saves information, people outside your organization can read it once they sign in to Claude, but they can't change it. People who aren't signed in can't see that information, so an artifact that keeps most of its content there shows them little or nothing until they sign in. On Pro, Max, and Ultra plans, "outside your organization" means anyone other than you.

Important: Only open shared artifacts from people you trust. Treat someone else's artifact the way you'd treat a file from an unknown sender.
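
Two ideas drive what a viewer sees: connected data comes from the viewer's own connections, and saved information depends on who the viewer is. This is a rough sketch with hypothetical names, data sources, and error text. It leaves out the Claude Data live sharing exception.

```python
# Hypothetical model, not a Claude API.
def load_panel(source, viewer_connections):
    """Read from the viewer's connection; never fall back to the creator's data."""
    if source not in viewer_connections:
        return f"Error: no access to {source}"
    return viewer_connections[source]


def is_outside(plan, is_creator, in_org):
    """On Pro, Max, and Ultra, everyone except the creator counts as outside."""
    if plan in {"Pro", "Max", "Ultra"}:
        return not is_creator
    return not in_org


def storage_access_by_link(outside, signed_in):
    """What someone opening the link can do with information the artifact saves."""
    if not signed_in:
        return "hidden"
    return "read only" if outside else "depends on their access"


print(load_panel("crm", {"calendar": "3 meetings"}))  # Error: no access to crm
print(storage_access_by_link(is_outside("Pro", False, False), True))  # read only
```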


Stop sharing an artifact

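To stop sharing an artifact, open it, click "Share," and under Who has access, choose "Only you" (Pro, Max, and Ultra) or "Only people invited" (Team and Enterprise). To remove someone you added, open their access level and select "Remove." On Pro, Max, and Ultra plans, people you invited by email keep their access after you choose "Only you," so remove them separately.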

On Team and Enterprise plans, Owners can also remove outside access to individual artifacts. Learn more in the Artifacts admin guide for Team and Enterprise plans.

When an artifact's creator leaves your organization

Artifacts shared with your organization stay shared after their creator leaves. On Team plans, they stay on Explore. On Enterprise plans, they stay on Explore only if someone turned on "Show on Explore," an Owner added them, or they're featured. An Owner or Admin can remove them.

To stop sharing one of these artifacts, an Owner or Primary Owner can open Organization settings > Artifacts, find it by name under Published artifacts, and choose "Stop sharing with [organization name]" or "Delete" from its menu.

Legacy artifacts aren't listed there. Only the creator can unshare a legacy artifact, and it can't be transferred. If the creator has left, you can add them back with the same email address so that they can unshare it. On Enterprise plans, you can instead permanently delete the chat it was made in through the Compliance API.
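
If you're writing an offboarding checklist, the rules for a departed creator can be summarized like this. It's a sketch with hypothetical function names and wording, and it doesn't call the Compliance API.

```python
# Hypothetical summary of what happens after an artifact's creator leaves.
def stays_on_explore(plan, show_on_explore=False, added_by_owner=False, featured=False):
    if plan == "Team":
        return True
    if plan == "Enterprise":
        return show_on_explore or added_by_owner or featured
    raise ValueError("Only Team and Enterprise plans are modeled here")


def ways_to_stop_sharing(plan, legacy):
    """List the options left once the creator is gone."""
    if not legacy:
        return ["stop sharing in Organization settings", "delete in Organization settings"]
    options = ["add the creator back so they can unshare it"]
    if plan == "Enterprise":
        options.append("delete the chat through the Compliance API")
    return options


print(stays_on_explore("Enterprise"))             # False
print(ways_to_stop_sharing("Team", legacy=True))  # ['add the creator back so they can unshare it']
```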


Open an artifact you were invited to

  1. Open the email from Claude ([email protected]). It shows the email address of the person who invited you and what access you'll have.

  2. Click "View invitation" and sign in to Claude in a web browser with the address the invitation was sent to.

  3. Click "Accept and open."

To come back to the artifact later, open the link in the invitation email again or bookmark the artifact.

If you were invited to a doc made with Claude Docs, you can ask Claude to work on it with you. Click "Start chat" at the top of the doc (the button reads "Chat" once you've started one). Claude can do some of what your access allows. What it reads becomes part of a chat in your account.

Report an invitation you didn't expect

Click "Report this invitation" in the email, or "Didn't expect this? Report this invitation" on the invitation page. Reporting declines the invitation, and the person who sent it isn't notified. After you report an invitation, that person can't invite you by email again.


Publish or share a legacy artifact

Legacy artifacts show "Publish" (Free, Pro, Max, and Ultra plans) or "Share & copy link" (Team and Enterprise plans) instead of "Share." Use the steps in this section for those artifacts.

Publish a legacy artifact on Free, Pro, Max, and Ultra plans

  1. Open the artifact you want to publish.

  2. Click "Publish."

  3. Copy the public link and send it.

Publishing adds the artifact to Artifacts (claude.ai/artifacts), so you can find it again outside the original chat.

Who can open a published chat artifact:

  • Anyone with the link can view and use it without a Claude account. They're asked to sign up only for features that use Claude.

  • People signed in on Free, Pro, Max, or Ultra plans can also copy and save it. Features that use Claude count toward their own usage limits.

  • If you published it before upgrading to Team, its public link keeps working after the upgrade.

Embed a published chat artifact

After you publish, click "Get embed code" to get code you can paste into another website. In the Allowed domains field, enter the websites that can embed your artifact, separated by commas.

Unpublish a chat artifact

Click "Unpublish" to revoke access to a published artifact.

Important: You can't publish an artifact again after you unpublish it. To share it later, you'll need to create a new artifact. Unpublishing also permanently deletes any personal and shared storage data the artifact used.
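
Unpublishing is a one-way step. A small state machine, with hypothetical class and state names, shows why: once an artifact is unpublished, its storage is gone and there's no path back to published.

```python
# Hypothetical model of a legacy artifact's publishing lifecycle.
class LegacyArtifact:
    def __init__(self):
        self.state = "private"
        self.storage = {"personal": {}, "shared": {}}

    def publish(self):
        if self.state == "unpublished":
            raise RuntimeError("Can't publish again; create a new artifact")
        self.state = "published"

    def unpublish(self):
        if self.state != "published":
            raise RuntimeError("Only a published artifact can be unpublished")
        self.state = "unpublished"
        # Personal and shared storage data is deleted permanently.
        for store in self.storage.values():
            store.clear()


artifact = LegacyArtifact()
artifact.publish()
artifact.storage["shared"]["item"] = "draft agenda"
artifact.unpublish()
print(artifact.state, artifact.storage)  # unpublished {'personal': {}, 'shared': {}}
```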

Share a chat artifact on Team and Enterprise plans

  1. Open the artifact you want to share.

  2. Click "Share."

  3. Click "Share & copy link."

Who can open it:

  • Users in your organization, signed in with their Team or Enterprise account.

  • People outside your organization can't open a link made with "Share & copy link," even when External sharing is on.

  • If the artifact was made in a project, viewers also need access to that project.

Important: When you share an artifact made in a chat, viewers also get access to the attachments and files in that chat. Check for sensitive documents before you share.
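
Access to a "Share & copy link" link can be sketched as a short check. The names, organizations, and project are hypothetical. External sharing isn't a parameter because it doesn't affect these links.

```python
# Hypothetical check for a link made with "Share & copy link".
def can_open_shared_chat_artifact(artifact_org, viewer_org, project=None,
                                  viewer_projects=()):
    """viewer_org is the organization the viewer is signed in to, or None."""
    if viewer_org != artifact_org:
        return False  # covers outsiders and people who aren't signed in
    # An artifact made in a project also requires access to that project.
    return project is None or project in viewer_projects


print(can_open_shared_chat_artifact("Acme", "Acme"))                    # True
print(can_open_shared_chat_artifact("Acme", "Acme", project="Launch"))  # False
```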

To unshare a chat artifact:

  1. Click "Share" in the upper right corner of the artifact.

  2. In the Artifact shared modal, click "Unshare."

If the person who created a chat artifact leaves your organization, see When an artifact's creator leaves your organization.


Learn more

Learn more about creating and working with artifacts. For organization settings that control sharing, see the Artifacts admin guide for Team and Enterprise plans. For Claude Code, see the artifacts documentation on Claude Code Docs.
