Share artifacts

This article explains how to share an artifact, who can open it, and what people see when they do. It covers every plan and every place you make artifacts: in a chat, from a template, and in Claude Code.

Artifacts start private to you, and nothing is shared until you share it. You can't share home screen widgets (beta).

Sharing option | Free | Pro | Max | Ultra | Team | Enterprise
--- | --- | --- | --- | --- | --- | ---
Share with anyone who has the link | ✅* | ✅ | ✅ | ✅ | ✅ | ✅
Share with everyone, or with specific people, in your organization |  |  |  |  | ✅ | ✅
Share with groups |  |  |  |  |  | ✅
Invite specific people by email (beta) |  | ✅ | ✅ | ✅ | ✅ | ✅
Publish a legacy artifact (made in a chat) | ✅ | ✅ | ✅ | ✅ |  | 
Share a legacy artifact with "Share & copy link" |  |  |  |  | ✅ | ✅

*For docs, slides, and sheets. Your account must be at least 30 days old.
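The plan comparison and its Free plan footnote can be read as a lookup plus one extra condition. Here is a minimal sketch of that reading. The function, option keys, and artifact type names are hypothetical and aren't part of any Claude API, and the sketch ignores organization settings.

```python
# Hypothetical option keys, mapped to the plans that offer each option.
PLANS_BY_OPTION = {
    "link": {"Free", "Pro", "Max", "Ultra", "Team", "Enterprise"},
    "organization": {"Team", "Enterprise"},
    "groups": {"Enterprise"},
    "email_invite": {"Pro", "Max", "Ultra", "Team", "Enterprise"},
    "publish_legacy": {"Free", "Pro", "Max", "Ultra"},
    "share_and_copy_link": {"Team", "Enterprise"},
}

# Hypothetical type names for docs, slides, and sheets.
FREE_LINK_TYPES = {"doc", "slides", "sheet"}
FREE_MIN_ACCOUNT_AGE_DAYS = 30


def plan_offers(plan, option, artifact_type, account_age_days):
    """Return True if the plan offers this sharing option for this artifact."""
    if plan not in PLANS_BY_OPTION[option]:
        return False
    # Free plan link sharing also depends on artifact type and account age.
    if plan == "Free" and option == "link":
        return (artifact_type in FREE_LINK_TYPES
                and account_age_days >= FREE_MIN_ACCOUNT_AGE_DAYS)
    return True


print(plan_offers("Free", "link", "doc", account_age_days=12))  # False
print(plan_offers("Free", "link", "doc", account_age_days=45))  # True
```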

On Team and Enterprise plans, an Owner decides whether users can share artifacts outside your organization. On Team plans, email invitations outside your organization are on by default. External sharing is off by default, unless you created your Team by upgrading a Pro, Max, or Ultra account in place. Learn more in the Artifacts admin guide for Team and Enterprise plans.

Note: Live artifacts, which are Cowork artifacts made before August 19, 2026, have their own sharing rules. Learn more about using live artifacts in Claude Cowork.

Legacy artifacts show "Publish" or "Share & copy link" instead of "Share." To share those, see Publish or share a legacy artifact.


Share an artifact

  1. Open the artifact and click "Share."

  2. On Team and Enterprise plans, add people from your organization, and choose each one's access level. Enterprise plans can also add groups.

  3. Under the list of people, open the menu that shows who can open the artifact (such as "Only you"), and choose who else can open it.

  4. Copy the link and send it.

Note: You can't change sharing settings in Claude for iOS or Claude for Android. Use Claude on the web or Claude Desktop.

Choose who has access

  • Free plan: "Only people invited" or "Anyone with the link," for docs, slides, and sheets. The menu reads "Only you" until you share the artifact.

  • Pro, Max, and Ultra plans: "Only people invited" or "Anyone with the link." The menu reads "Only you" until you share the artifact. To give specific people access, invite them by email.

  • Team and Enterprise plans: "Only people invited," "Anyone at [your organization's name]," or "Anyone with the link." "Only you" shows when you haven't added anyone. "Anyone with the link" is available only when External sharing is on or an Owner has allowed that artifact individually. If it's grayed out, ask an Owner or Primary Owner. If your organization has a HIPAA-ready configuration, Owners and Primary Owners can't turn this on.
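To see why "Anyone with the link" can be grayed out, it may help to write these choices as a short rule. This is a minimal sketch with hypothetical function and parameter names, not a Claude API. It leaves out the Free plan's artifact type and account age conditions and the "Only you" label.

```python
ORG_PLANS = {"Team", "Enterprise"}


# Hypothetical helper: lists the choices you can select in the access menu.
def selectable_access(plan, org_name="", external_sharing=False,
                      allowed_individually=False):
    if plan not in ORG_PLANS:
        return ["Only people invited", "Anyone with the link"]

    choices = ["Only people invited", f"Anyone at {org_name}"]
    # Either condition is enough to make link sharing selectable.
    if external_sharing or allowed_individually:
        choices.append("Anyone with the link")
    return choices


# "Example Co" is a made-up organization name.
print(selectable_access("Team", "Example Co"))
# ['Only people invited', 'Anyone at Example Co']
```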

Choose an access level

Access | What people can do
--- | ---
Viewer | Open the artifact and read its comments. On most artifacts, people in your organization can also download any files the artifact offers. People can also export most docs you share with them as Word, PDF, Markdown, HTML, or plain text. That includes people you invite from outside your organization.
Commenter | Everything in Viewer, plus add comments and download any files the artifact offers.
Contributor (Team and Enterprise plans only) | Change the artifact's data, but not the artifact itself. Available only for artifacts that store shared data.
Editor | Everything in Commenter, plus make changes.

On Team and Enterprise plans, if an artifact allows Contributors to upload files and is shared with "Anyone with the link," almost anyone signed in to your organization who has the link can upload, including people you added as Viewer or Commenter. People outside your organization can't upload as Contributors or open files that Contributors upload.
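Viewer, Commenter, and Editor build on each other, while Contributor sits to the side. A minimal sketch of that structure follows. The action names and functions are hypothetical, and Contributor lists only the action the table names for it. The sketch skips the download, export, and upload exceptions.

```python
# Hypothetical action names for each access level.
VIEWER = frozenset({"open", "read_comments"})
COMMENTER = VIEWER | {"add_comments", "download_files"}
EDITOR = COMMENTER | {"make_changes"}
# Contributor: change the artifact's data, but not the artifact itself.
CONTRIBUTOR = frozenset({"change_data"})

ACTIONS = {
    "Viewer": VIEWER,
    "Commenter": COMMENTER,
    "Contributor": CONTRIBUTOR,
    "Editor": EDITOR,
}


def can(level, action):
    """Return True if the access level includes the action."""
    return action in ACTIONS[level]


def levels_offered(plan, stores_shared_data):
    """List the access levels you can choose for an artifact."""
    offer_contributor = plan in {"Team", "Enterprise"} and stores_shared_data
    return [level for level in ACTIONS
            if level != "Contributor" or offer_contributor]


print(levels_offered("Pro", stores_shared_data=True))
# ['Viewer', 'Commenter', 'Editor']
```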

Invite people by email

Available in beta on Pro, Max, Ultra, Team, and Enterprise plans.

You can invite specific people by email to access an artifact. They sign in to Claude and open the artifact with the access you give them. Unlike "Anyone with the link," each invitation can be accepted by only one person.

Important: Anyone who has the link from an invitation email can accept the invitation with their own Claude account, including someone the email is forwarded to. If your organization allows invitations only within your parent organization, only people in that parent organization can accept.

Before you invite someone

  • Who can invite: The artifact's owner. On Team and Enterprise plans, anyone who can edit the artifact can also invite people, including people invited from outside your organization. The owner is notified when someone else invites a person or changes an invited person's access.

  • Team and Enterprise plans: The "Email invitations outside your organization" setting needs to be on in Organization settings > Artifacts. It's on by default on Team plans and off by default on Enterprise plans. If you don't see the option, ask an Owner or Primary Owner. On Enterprise plans, an Owner can turn on "Email invitations within your parent organization" instead, to allow invitations only to colleagues in your company's other organizations. If your organization has a HIPAA-ready configuration, Owners and Primary Owners can't turn on either setting.

  • The invitee needs a Claude account to accept. They can use their existing Claude account, even if it uses a different email address. Claude doesn't tell you whether they have an account.

  • Some artifacts can't be shared this way. The "Share" menu tells you when this applies:

    • Artifacts that connect to other websites

    • Artifacts with an uploaded file that's still being checked or didn't pass the check
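These requirements depend on your plan, your role, your organization's settings, and the artifact itself. The sketch here checks them in that order and returns the first one that blocks an invitation. The function, its parameters, the messages, and the order of the checks are hypothetical, not how Claude reports them.

```python
# Hypothetical checklist: returns why you can't invite, or None if you can.
def invite_blocker(plan, is_artifact_owner, can_edit=False,
                   outside_invites_on=False, parent_invites_on=False,
                   connects_to_websites=False, file_check_not_passed=False):
    if plan == "Free":
        return "plan doesn't include email invitations"

    org_plan = plan in {"Team", "Enterprise"}
    # Editors can invite only on Team and Enterprise plans.
    if not (is_artifact_owner or (org_plan and can_edit)):
        return "you can't invite people to this artifact"

    # The parent organization setting exists only on Enterprise plans.
    parent_ok = plan == "Enterprise" and parent_invites_on
    if org_plan and not (outside_invites_on or parent_ok):
        return "email invitations are off for your organization"

    # file_check_not_passed covers files still being checked or that failed.
    if connects_to_websites or file_check_not_passed:
        return "this artifact can't be shared by invitation"
    return None


print(invite_blocker("Enterprise", is_artifact_owner=True))
# email invitations are off for your organization
```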

Send an invitation

  1. Open the artifact and click "Share."

  2. In the field at the top of the Share menu ("Add people," or "Invite people by email" on Pro, Max, and Ultra plans), type the person's email address.

  3. Select the "Invite" option that shows their address.

  4. Under "Their access," choose "Viewer," "Commenter," or "Editor."

  5. Click "Invite."

On Team and Enterprise plans, if you type the address of someone in your organization, they're added to the artifact directly instead of getting an invitation.

Invite a colleague in another organization

Available in beta on Enterprise plans.

If your company has more than one organization under the same parent organization, an Owner can let you invite colleagues in the other organizations, even when "Email invitations outside your organization" is off. If the steps here don't work, ask your admin whether "Email invitations within your parent organization" is on.

Follow the steps in "Send an invitation," with two differences:

  • Type the full address. Colleagues in other organizations aren't suggested as you type. Use their work email address, at a domain your company has verified.

  • Check the label. When only this setting allows invitations, the Invite option reads "Within your parent organization" for an address at a domain your company has verified. Any other address is refused: "Your organization only allows inviting people with an email address at your company. Check the address, or ask your admin."
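What happens when you type an address depends on who it belongs to and which invitation settings are on. This minimal sketch shows one way to read those rules on an Enterprise plan. The function, parameters, result strings, and example addresses are hypothetical.

```python
# Hypothetical helper. Expects org_members and verified_domains in lowercase.
def address_outcome(email, org_members, verified_domains,
                    outside_invites_on, parent_invites_on):
    address = email.strip().lower()
    # People in your own organization are added without an invitation.
    if address in org_members:
        return "added directly"
    if outside_invites_on:
        return "invite"
    if not parent_invites_on:
        return "invitations are off"
    # The address must be at a domain your company has verified.
    domain = address.rpartition("@")[2]
    if domain in verified_domains:
        return "invite within parent organization"
    return "refused"


members = {"sam@example.com"}
domains = {"example.com"}
print(address_outcome("lee@example.com", members, domains, False, True))
# invite within parent organization
print(address_outcome("lee@example.org", members, domains, False, True))
# refused
```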

What your colleague does

They follow the steps in "Open an artifact you were invited to," signed in with an email address at a domain your company has verified. They also need to be signed in to an organization under the same parent organization. If they belong to more than one organization, or also have a personal account, they need to switch to the right one first. Otherwise, they see "This invitation isn't available" or "Page not found."

In every other way, your colleague counts as someone invited from outside your organization, including toward the limit of 50 people per artifact. At any access level, they can duplicate most artifacts into their own organization, and removing their access doesn't remove that copy. See "What people you invite can do." To comment, edit, or open a doc or sheet, they need Artifacts turned on in their own organization.

What people you invite can do

People you invite from outside your organization with "Editor" access can invite others, just like people in your organization who can edit the artifact. The artifact's owner is notified when someone else invites a person or changes an invited person's access. People with "Editor" access can't delete the artifact, and they can upload only images and videos to it.

Parts of the artifact that use Claude may not work for people you invite, and parts that use your connectors don't work for them. Docs and sheets are different: people you invite to a doc or sheet can ask their own Claude to work on it, within the access you gave them. Learn more about how people you invite can use Claude in a doc.

People you invite with "Commenter" or "Editor" access can comment, but they can't mention people, and they don't get email notifications about comments. They can't ask Claude in a comment, except in a doc, where people with "Editor" access can. They can't comment on a sheet, or on any artifact that's also shared with "Anyone with the link."

Manage people you've invited

In the artifact's Share menu, people you've invited appear under "Guests" on Team and Enterprise plans. On Pro, Max, and Ultra plans, they're usually listed right after you. Invitations that haven't been accepted yet appear under "Pending invites." To see when one expires, hover over it or move to it with the keyboard. In the same menu, you can change someone's access or remove them. Removing someone takes away their access right away.

People don't need a Claude account to receive an invitation email, only to accept the invitation. If someone didn't get the email, they may have unsubscribed, an earlier email to their address may have bounced, or a daily sending limit may have been reached.

When access changes

  • Pending invitations expire after 30 days. Accepted invitations don't expire.

  • If you change who can open the artifact to "Only people invited": People you invited keep their access until you remove them.

  • If you delete the artifact: Everyone you invited loses access.

  • If the person who sent an invitation leaves your organization or loses edit access: Their pending invitations stop working. People who already accepted keep access until someone removes them.

  • If an Owner turns off email invitations: People you invited can't open the artifact until the setting is turned back on. Accepted invitations aren't deleted, and pending ones still expire 30 days after they were sent. Colleagues you invited at a domain your company has verified keep access as long as they're signed in to another organization under your parent organization and "Email invitations within your parent organization" is on.
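For someone who already accepted, only a few of these changes actually remove access. The minimal sketch here separates them. The function and its parameters are hypothetical, not a Claude API.

```python
# Hypothetical check for a person who has already accepted an invitation.
def accepted_guest_can_open(removed=False, artifact_deleted=False,
                            outside_invites_on=True, parent_invites_on=False,
                            verified_domain=False, in_sibling_org=False):
    if removed or artifact_deleted:
        return False
    if outside_invites_on:
        return True
    # With outside invitations off, only colleagues who meet all three
    # parent organization conditions keep access.
    return parent_invites_on and verified_domain and in_sibling_org


print(accepted_guest_can_open(outside_invites_on=False))  # False
```

The function has no input for the "Only people invited" choice or for the sender leaving your organization, because neither change affects someone who already accepted.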

Limits

  • You can invite up to 50 people from outside your organization per artifact, counting pending and accepted invitations.

  • Invitation emails are in English.
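Because pending invitations count toward the limit of 50 and expire after 30 days, the number you have left can change over time. Here is a minimal sketch of that count. The class and function are hypothetical.

```python
from dataclasses import dataclass
from datetime import date, timedelta

MAX_OUTSIDE_INVITES = 50
PENDING_LIFETIME = timedelta(days=30)


@dataclass
class Invitation:  # Hypothetical record, not a Claude data type.
    sent_on: date
    accepted: bool = False

    def counts_on(self, today):
        # The limit counts pending and accepted invitations. Accepted ones
        # don't expire; pending ones expire 30 days after they were sent.
        return self.accepted or today < self.sent_on + PENDING_LIFETIME


def invites_left(invitations, today):
    """Return how many more outside people you could invite."""
    used = sum(invite.counts_on(today) for invite in invitations)
    return max(0, MAX_OUTSIDE_INVITES - used)


sent = [
    Invitation(date(2026, 1, 1), accepted=True),  # Accepted, still counts.
    Invitation(date(2026, 1, 1)),                 # Pending, already expired.
    Invitation(date(2026, 2, 1)),                 # Pending, still counts.
]
print(invites_left(sent, today=date(2026, 2, 10)))  # 48
```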


Who can open a shared artifact

  • Who needs a Claude account: To open an artifact shared with them or with your organization, people sign in to Claude. Artifacts shared with "Anyone with the link" work differently:

    • Most artifacts open without a Claude account or sign-in. Most docs created after 4 PM PT on December 14, 2026, do too.

    • Older docs and all sheets open only for people signed in to Claude.

    • People who open a doc or sheet with the link can only view it, and people who aren't signed in won't see comments, charts, diagrams, or some other parts.

    • Some other artifacts show part or all of their content only after the visitor signs in.

    • Legacy artifacts have their own rules, described in "Publish or share a legacy artifact."

  • Everyone in your organization: Only people signed in to your organization can open it.

  • Anyone with the link: Anyone who has the link can open it, including people outside your organization and, for most artifacts shared this way, people who aren't signed in to Claude. On Team and Enterprise plans, if an Owner turns off External sharing, these links stop working until it's turned back on, unless an Owner has allowed that artifact individually.
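Whether a link opens without sign-in depends on the artifact type and, for docs, on when the doc was created. This minimal sketch shows the date comparison. The function and type names are hypothetical, and because the rules say "most," a result of True is a likely outcome rather than a guarantee. It doesn't cover legacy artifacts.

```python
from datetime import datetime, timedelta, timezone

# Pacific Time in December is standard time, 8 hours behind UTC.
PST = timezone(timedelta(hours=-8))
DOC_CUTOFF = datetime(2026, 12, 14, 16, 0, tzinfo=PST)


# Hypothetical helper for artifacts shared with "Anyone with the link".
# created_at must include a time zone.
def likely_opens_signed_out(artifact_type, created_at):
    if artifact_type == "sheet":
        return False  # Sheets always need sign-in.
    if artifact_type == "doc":
        return created_at > DOC_CUTOFF
    return True  # Most other artifacts open without sign-in.


print(DOC_CUTOFF.astimezone(timezone.utc))  # 2026-12-15 00:00:00+00:00
```

The cutoff falls at midnight UTC on December 15, so check the time zone when a doc was created close to that date.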

Artifacts that can't be shared outside your organization

  • By link: Artifacts that connect to other websites, and artifacts with an uploaded file that's still being checked or didn't pass the check, can't use "Anyone with the link."

  • By email invitation: See the list in "Before you invite someone."

What people see when they open your artifact

  • Viewers use their own access. An artifact that pulls from connected apps uses the viewer's connections, not yours. If a viewer can't access a data source, that part of the artifact shows an error instead of your data. The exception is a Claude Data dashboard shared with live sharing, which shows results from your connection to people in your organization. Learn more in Get started with Claude Data.

  • Stored information can be shared. Some artifacts save information that everyone who opens them can see, like items in a shared tracker. Before you enter sensitive information, check whether the artifact uses shared storage.

  • People who only have the link see less. Someone who opens an "Anyone with the link" artifact from outside your organization, or without signing in, sees the artifact, but the parts that use connected apps or Claude don't work for them, and they can't see or add comments. If the artifact saves information, people outside your organization can read it once they sign in to Claude, but they can't change it. People who aren't signed in can't see that information, so an artifact that keeps most of its content there shows them little or nothing until they sign in. On Pro, Max, and Ultra plans, "outside your organization" means anyone other than you.
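For someone outside your organization who has only the link, signing in changes whether they can read saved information. A minimal sketch of that view follows, using a hypothetical function and hypothetical feature names. It skips docs, sheets, and other artifacts that show part or all of their content only after the visitor signs in.

```python
# Hypothetical summary for a visitor who has only the link and is
# outside your organization.
def link_only_view(signed_in):
    return {
        "see_artifact": True,
        "connected_apps": False,
        "claude_features": False,
        "comments": False,
        "read_saved_info": signed_in,  # Needs sign-in.
        "change_saved_info": False,
    }


before, after = link_only_view(False), link_only_view(True)
print([name for name in before if before[name] != after[name]])
# ['read_saved_info']
```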

Important: Only open shared artifacts from people you trust. Treat someone else's artifact the way you'd treat a file from an unknown sender.


Stop sharing an artifact

To stop sharing an artifact, open it and click "Shared" (once an artifact is shared, its "Share" button reads "Shared"). Next to "Copy link," open the menu that shows who can open the artifact, and choose "Only people invited." If you haven't invited anyone, it then reads "Only you."

People you've added or invited keep their access until you remove them. To remove someone, open their access level and select "Remove." With a keyboard, press Tab to reach "Remove." Deleting the chat where you made the artifact may not stop sharing it. To be sure, delete the artifact.

On Team and Enterprise plans, Owners can also remove outside access to individual artifacts. Learn more in the Artifacts admin guide for Team and Enterprise plans.

When an artifact's creator leaves your organization

Artifacts shared with your organization stay shared after their creator leaves. On Enterprise plans, they stay on Explore only if someone turned on "Show on Explore," an Owner added them, or they're featured. On Team plans, any that were already on Explore stay there. An Owner or Admin can remove them.

To stop sharing an artifact, an Owner or Primary Owner can open Organization settings > Artifacts, find it by name under Published artifacts, and choose "Stop sharing with [organization name]" or "Delete" from its menu.

Legacy artifacts aren't listed there. Only the creator can unshare a legacy artifact, and it can't be transferred. You can add that person back with the same email address so that they can unshare it, or, on Enterprise plans, permanently delete the chat it was made in through the Compliance API.


Open an artifact you were invited to

  1. Open the email from Claude. It shows the email address of the person who invited you and what access you'll have.

  2. Click "View invitation" and sign in to your existing Claude account in a web browser, even if it uses a different email address. If you see "This invitation isn't available," sign in with the address the invitation was sent to.

  3. Click "Accept and open," or "Accept with this account" if you're signed in with a different address.

To come back to the artifact later, open the link in the invitation email again or bookmark the artifact.

If you were invited to a doc made with Claude Docs or a sheet made with Claude Sheets, you can ask Claude to work on it with you. Click "Start chat" at the top of the doc or sheet (the button reads "Chat" once you've started one). Claude can do some of what your access allows. What it reads becomes part of a chat in your account. For a sheet, the button isn't in Claude Mobile, so open the sheet in a browser.

Report an invitation you didn't expect

Sign in with the address the invitation was sent to. Then click "Report this invitation" in the email, or "Didn't expect this? Report this invitation" on the invitation page. Reporting declines the invitation and blocks further invitations from that person. They aren't notified.

If you're signed in with a different address, report the invitation from the invitation page. This blocks that person's invitations to the account you're using, but it doesn't decline this one, so it can still be accepted.


Publish or share a legacy artifact

Legacy artifacts show "Publish" (Free, Pro, Max, and Ultra plans) or "Share & copy link" (Team and Enterprise plans) instead of "Share." Use the steps in this section for those artifacts.

Publish a legacy artifact on Free, Pro, Max, and Ultra plans

  1. Open the artifact you want to publish.

  2. Click "Publish."

  3. Copy the public link and send it.

Publishing adds the artifact to Artifacts or your library (claude.ai/artifacts), so you can find it again outside the original chat.

Who can open a published chat artifact:

  • Anyone with the link can view and use it without a Claude account. They're asked to sign up only for features that use Claude.

  • People signed in on Free, Pro, Max, or Ultra plans can also copy and save it. Features that use Claude count toward their own usage limits.

  • If you published it before upgrading to Team, its public link keeps working after the upgrade.

Embed a published chat artifact

After you publish, click "Get embed code" to get code you can paste into another website. In the Allowed domains field, enter the websites that can embed your artifact, separated by commas.

Unpublish a chat artifact

Click "Unpublish" to revoke access to a published artifact.

Important: You can't publish an artifact again after you unpublish it. To share it later, you'll need to create a new artifact. Unpublishing also permanently deletes any personal and shared storage data the artifact used.

Share a chat artifact on Team and Enterprise plans

  1. Open the artifact you want to share.

  2. Click "Share."

  3. Click "Share & copy link."

Who can open it:

  • Users in your organization, signed in with their Team or Enterprise account.

  • People outside your organization can't open a link made with "Share & copy link," even when External sharing is on.

  • If the artifact was made in a project, viewers also need access to that project.
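These conditions combine into one check, sketched here with a hypothetical function and parameters. External sharing isn't an input because it doesn't change the result for links made with "Share & copy link."

```python
# Hypothetical check for a link made with "Share & copy link".
def can_open_shared_chat_artifact(signed_in_to_org, made_in_project=False,
                                  has_project_access=False):
    if not signed_in_to_org:
        return False
    # Project access matters only if the artifact was made in a project.
    return has_project_access or not made_in_project


print(can_open_shared_chat_artifact(True, made_in_project=True))  # False
```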

Important: When you share an artifact made in a chat, viewers also get access to the attachments and files in that chat. Check for sensitive documents before you share.

To unshare a chat artifact:

  1. Click "Share" in the upper right corner of the artifact.

  2. In the Artifact shared modal, click "Unshare."

If the person who created a chat artifact leaves your organization, see "When an artifact's creator leaves your organization."


Learn more

Learn more about creating and working with artifacts. For organization settings that control sharing, see the Artifacts admin guide for Team and Enterprise plans. For Claude Code, see the artifacts documentation on Claude Code Docs.