How do I sign up for Claude Pro on Claude for Android?

To sign up for Claude Pro on Claude for Android:

  1. Open the app, then open the side menu.

  2. Tap the gear icon (or your initials or photo) at the bottom of the menu.

  3. In Settings, tap “Upgrade” on the “Want more Claude?” card, then tap “Pro.” If you see a “Claude Pro” card instead, tap the button on that card whose label starts with “Get Pro plan,” then skip to step 5.

  4. Choose monthly or annual billing, then tap “Get Pro plan.”

  5. Follow the payment instructions to complete your in-app purchase.
