API key best practices: keep your keys safe and secure

API keys enable access to the Claude API, but they can pose significant security risks if not handled properly. Your API key is a digital key to your account. As with a credit card number, anyone who obtains and uses your API key incurs charges on your behalf. This article outlines best practices for keeping your API keys secure and preventing unauthorized access and charges to your Claude Console account.

Common risks and vulnerabilities

One of the most frequent causes of API key leaks is accidental exposure in public code repositories or third-party tools. Developers often inadvertently commit plaintext API keys to public GitHub repositories or enter them into third-party tools, which can lead to unauthorized access to and abuse of the associated accounts.

Best practices for API key security

1. Never share your API key

  • Keep it confidential: Just as you wouldn't share your personal password, don't share your API key. If someone needs access to the Claude API, they should obtain their own key.

  • Don’t share your key in public forums: Don't include your API key in public discussions, emails, or support tickets, even between you and Anthropic.

  • Exercise caution with third-party tools: When you upload your API key to a third-party tool or platform (such as a web-based IDE, cloud provider, or CI/CD platform), you give the developer of that tool access to your Claude Console account. If you don’t trust their reputation, don’t trust them with your API key.

    • When using a third-party provider, always add your API key as an encrypted secret. Never include it directly in your code or configuration files.
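Keys often leak through logs or error messages pasted into a ticket or forum post. The following is a minimal sketch of scrubbing such text before you share it. The redact_keys helper is hypothetical, and the pattern assumes that keys start with "sk-ant-" followed by letters, digits, underscores, or hyphens; check it against the format of your own keys.

```python
import re

# Assumption: keys look like "sk-ant-" plus 8 or more of [A-Za-z0-9_-].
KEY_PATTERN = re.compile(r"sk-ant-[A-Za-z0-9_-]{8,}")


def redact_keys(text: str) -> str:
    """Hypothetical helper: replace anything that looks like a key."""
    return KEY_PATTERN.sub("[REDACTED]", text)


# A made-up log line containing a fake key.
log_line = "request failed, key=sk-ant-FAKEKEY1234 status=401"
print(redact_keys(log_line))  # request failed, key=[REDACTED] status=401
```

Pattern matching only catches strings that fit the pattern, so still read through the text yourself before sending it.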

2. Monitor usage and logs closely

We recommend regularly reviewing the Logs page (platform.claude.com/logs) and the Usage page (platform.claude.com/usage) for your API keys in the Console.

  • For custom rate limit API orgs: Set spend limits on the Billing page (platform.claude.com/settings/billing) and workspace rate limits on the Rate limits page (platform.claude.com/usage/limits).

    • These limits act as a safeguard against unexpected usage due to leaked keys or errant scripts.

  • For standard rate limit API orgs: Turn on and configure auto-reload on the Billing page (platform.claude.com/settings/billing).

    • This feature allows you to set a threshold at which your account will automatically charge the card on file to replenish usage credits.

      • Choose your auto-reload limits carefully. Auto-reload keeps your service running without interruption, while its limits act as a safeguard against unexpectedly high usage caused by leaked keys or mistakes in your code.
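When you review usage, a sudden jump above your normal level is one possible sign of a leaked key or a runaway script. Here is one simple way to flag such jumps, as a sketch that assumes you have recorded one usage total per day. The find_spikes helper, the 7-day window, the 3x factor, and the sample numbers are all illustrative assumptions.

```python
from statistics import median


def find_spikes(daily_usage: list, window: int = 7, factor: float = 3.0) -> list:
    """Hypothetical helper: return indices of days with unusually high usage."""
    spikes = []
    for day in range(window, len(daily_usage)):
        # Baseline is the median of the preceding `window` days (assumed: 7).
        baseline = median(daily_usage[day - window:day])
        # Flag the day if it exceeds the baseline by `factor` (assumed: 3x).
        if daily_usage[day] > factor * baseline:
            spikes.append(day)
    return spikes


# Made-up daily totals; the last day is far above the baseline of 11.
usage = [10, 12, 11, 9, 10, 13, 11, 12, 95]
print(find_spikes(usage))  # [8]
```

The sketch uses the median rather than the mean so that a single earlier spike does not inflate the baseline and hide the next one.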

3. Handle API keys securely with environment variables and secrets

A best practice for handling API keys safely is to inject them into your application through environment variables rather than hard-coding them. When you deploy your application to a cloud environment, you can use the provider's secret management solution to pass the API key to your application as an environment variable without inadvertently exposing it.

If you store secrets locally using dotenv, you must add your .env files to your source control ignore file (e.g., .gitignore for Git) so that you don't inadvertently publish sensitive information. In cloud environments, prefer encrypted secret storage over dotenv files.
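As a minimal sketch of that ignore-file step, a setup script could add the .env entry when it is missing. The ensure_env_ignored helper is hypothetical, and it assumes the file is named exactly .env; it only looks for that literal line and does not interpret other .gitignore patterns.

```python
from pathlib import Path


def ensure_env_ignored(project_dir: str) -> bool:
    """Hypothetical helper: add .env to .gitignore; return True if it was added."""
    gitignore = Path(project_dir) / ".gitignore"
    lines = gitignore.read_text().splitlines() if gitignore.exists() else []

    # Assumption: only a literal ".env" line counts as already ignored.
    if ".env" in (line.strip() for line in lines):
        return False

    # Keep the existing entries and append the new one.
    lines.append(".env")
    gitignore.write_text("\n".join(lines) + "\n")
    return True
```

Keep in mind that .gitignore does not affect files Git already tracks. If a .env file was ever committed, the key remains in the repository history and should be treated as compromised.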

Python example:

1. Create a .env file in your project directory.

2. Add your API key to the .env file:

ANTHROPIC_API_KEY=your-api-key-here

3. Install the python-dotenv package:

pip install python-dotenv

4. Load the API key in your Python script:

import os

from dotenv import load_dotenv

# Read the variables in .env into the process environment
load_dotenv()
my_api_key = os.getenv("ANTHROPIC_API_KEY")

5. If you are deploying your application to a cloud hosting environment (AWS, GCP, Azure, Vercel, Heroku), refer to your cloud provider’s documentation on how to add your Claude API key and make it available to your application. Some providers offer multiple ways to securely inject environment variables into your app.
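Because os.getenv returns None when a variable is unset, a missing key in step 4 can go unnoticed until the first API call fails. The sketch below shows one way to fail early with a clear message and to log only a masked form of the key. The helper names require_secret and mask are hypothetical, and showing the last four characters is an assumed convention.

```python
import os


def require_secret(name: str) -> str:
    """Hypothetical helper: return an environment variable or fail loudly."""
    value = os.environ.get(name, "").strip()
    if not value:
        # The message names the variable but never includes a secret value.
        raise RuntimeError(f"{name} is not set")
    return value


def mask(secret: str, visible: int = 4) -> str:
    """Hypothetical helper: show only the last few characters (assumed: 4)."""
    if len(secret) <= 2 * visible:
        return "****"  # Too short to reveal any part safely.
    return "****" + secret[-visible:]


print(mask("your-api-key-here"))  # ****here
```

Call require_secret("ANTHROPIC_API_KEY") after load_dotenv(). The same call works in a cloud environment, where the provider sets the variable instead of a .env file.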

4. Rotate API keys regularly

Rotate your API keys on a consistent schedule (for example, every 90 days) by creating new keys and deactivating the old ones. This routine limits how long a compromised key remains usable.
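A rotation schedule is easier to keep if something reminds you when a key is due. This minimal sketch assumes you maintain your own inventory of key names and creation dates (never the key values); the keys_due helper and the sample entries are hypothetical.

```python
from datetime import date, timedelta

# The 90-day example interval; adjust it to your own policy.
ROTATION_INTERVAL = timedelta(days=90)


def keys_due(created_on: dict, today: date) -> list:
    """Hypothetical helper: list keys that are at least 90 days old."""
    return sorted(
        name
        for name, created in created_on.items()
        if today - created >= ROTATION_INTERVAL
    )


# Hypothetical inventory mapping key names to creation dates.
inventory = {"production": date(2025, 1, 1), "development": date(2025, 3, 15)}
print(keys_due(inventory, today=date(2025, 4, 1)))  # ['production']
```

To avoid downtime, create the new key and deploy it to your application first, then deactivate the old key.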

5. Use separate keys for different purposes

If possible, use different API keys for development, testing, and production environments. This way, you can attribute usage to each internal use case. If one key is compromised, you can quickly disable just that key and limit the damage to a single use case.
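One possible way to keep the keys separate is to map each environment to its own variable and refuse to fall back to another environment's key. This is a sketch only: the key_for helper and the suffixed variable names are assumptions, not names the Claude API requires.

```python
import os

# Assumed naming scheme: one hypothetical variable per environment.
KEY_VARIABLES = {
    "development": "ANTHROPIC_API_KEY_DEV",
    "testing": "ANTHROPIC_API_KEY_TEST",
    "production": "ANTHROPIC_API_KEY_PROD",
}


def key_for(environment: str) -> str:
    """Hypothetical helper: return the key for exactly one environment."""
    if environment not in KEY_VARIABLES:
        raise ValueError(f"Unknown environment: {environment}")

    variable = KEY_VARIABLES[environment]
    value = os.environ.get(variable)
    if not value:
        # No fallback, so test code cannot silently use the production key.
        raise RuntimeError(f"{variable} is not set")
    return value
```

Set each variable only where it is needed; for example, the production key should not be present on development machines.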

6. Scan repositories for secrets

Regularly check your source control repositories for accidentally committed secrets.

Making secret scanning part of your development workflow helps you catch API keys and other sensitive information before they are exposed in your code repositories.
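To illustrate the basic idea behind secret scanning, the sketch below walks a working directory and reports lines that look like they contain a key. The scan_tree helper is hypothetical, and the pattern assumes keys start with "sk-ant-"; it is not a replacement for a dedicated scanning tool.

```python
import re
from pathlib import Path

# Assumption: keys look like "sk-ant-" plus 8 or more of [A-Za-z0-9_-].
KEY_PATTERN = re.compile(r"sk-ant-[A-Za-z0-9_-]{8,}")


def scan_tree(root: str) -> list:
    """Hypothetical helper: return (file, line number) pairs for likely keys."""
    root_path = Path(root)
    findings = []
    for path in sorted(root_path.rglob("*")):
        relative = path.relative_to(root_path)
        # Skip directories and Git's internal files.
        if ".git" in relative.parts or not path.is_file():
            continue
        # Drop undecodable bytes so binary files do not stop the scan.
        text = path.read_text(encoding="utf-8", errors="ignore")
        for number, line in enumerate(text.splitlines(), start=1):
            if KEY_PATTERN.search(line):
                # Report the location only, never the matched secret.
                findings.append((relative.as_posix(), number))
    return findings
```

This version checks only the files currently on disk. A key that was committed and later deleted still exists in the repository history, which this sketch does not inspect.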

7. Use a secure Key Management System (KMS)

As organizations scale and the number of API keys and other secrets grows, managing these credentials securely becomes more challenging. A Key Management System (KMS) addresses this by providing a centralized place to store, access, and manage secret keys, including API keys.

Benefits of using a KMS

  1. Centralized Security: Store all your secrets in one secure, encrypted location.

  2. Access Control: Implement fine-grained access controls to determine who can view or use specific keys.

  3. Audit Trails: Track all access and changes to your secrets for compliance and security purposes.

  4. Key Rotation: Easily rotate keys on a regular basis to enhance security.

  5. Integration: Many KMS solutions integrate with popular cloud platforms and development tools.
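To show how centralized storage, access control, audit trails, and rotation fit together, here is a toy in-memory model. Everything in it (the ToySecretStore class, its methods, and the actor names) is hypothetical and does not reflect any real KMS API. It has no encryption, persistence, or write permissions, so it should not be used to hold real keys.

```python
class ToySecretStore:
    """Hypothetical teaching model of a KMS; not secure for real use."""

    def __init__(self):
        self._versions = {}  # secret name -> list of values, newest last
        self._readers = {}   # secret name -> set of actors allowed to read
        self.audit_log = []  # (actor, action, secret name) tuples

    def put(self, actor: str, name: str, value: str) -> None:
        """Store a new version; storing again under the same name rotates it."""
        self._versions.setdefault(name, []).append(value)
        self.audit_log.append((actor, "put", name))

    def grant(self, actor: str, name: str, reader: str) -> None:
        """Allow `reader` to fetch the named secret."""
        self._readers.setdefault(name, set()).add(reader)
        self.audit_log.append((actor, "grant", name))

    def get(self, actor: str, name: str) -> str:
        """Return the newest version, logging both allowed and denied reads."""
        allowed = actor in self._readers.get(name, set())
        self.audit_log.append((actor, "get" if allowed else "denied", name))
        if not allowed:
            raise PermissionError(f"{actor} may not read {name}")
        return self._versions[name][-1]


store = ToySecretStore()
store.put("admin", "claude-key", "placeholder-v1")
store.grant("admin", "claude-key", "web-app")
store.put("admin", "claude-key", "placeholder-v2")  # Rotation.
print(store.get("web-app", "claude-key"))  # placeholder-v2
```

Because the application asks for the secret by name, a rotation takes effect on the next read without any change to the application code.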

Anthropic's partnership with GitHub for API key protection

Anthropic has partnered directly with GitHub to provide an extra layer of protection for our users through GitHub's secret scanning partner program. This partnership helps prevent the misuse of accidentally exposed API keys:

  • GitHub actively scans public repositories for exposed Claude API keys.

  • If a Claude API key is detected in a public GitHub repository, GitHub immediately notifies Anthropic.

  • To prevent potential abuse, Anthropic automatically deactivates the exposed API key.

  • The affected user receives a detailed email notification from Anthropic about the incident.

What should I do if I suspect my API key has been compromised?

If you suspect that your API key has been compromised, we recommend revoking it immediately. To do so, log in to your Claude Console account, go to the API keys page (platform.claude.com/settings/keys), click the menu (the three horizontal dots) next to the key in question, and select "Delete API key."

For more information, refer to the article "What should I do if I suspect my API key has been compromised?"

API key security is an ongoing process that requires vigilance and regular review of your security measures. By following these best practices, you can significantly reduce the risk of API key leaks and unauthorized access.
