API key best practices: keep your keys safe and secure

API keys enable access to the Claude API, but they can pose significant security risks if not handled properly. Your API key is a digital key to your account. It works much like a credit card number: if someone obtains and uses it, the charges they incur are billed to you. This article outlines best practices for keeping API keys secure and preventing unauthorized access and charges to your Claude Console account.

Common risks and vulnerabilities

One of the most frequent causes of API key leaks is accidental exposure in public code repositories or third-party tools. Developers often inadvertently commit plaintext API keys to public GitHub repositories or enter them into third-party tools, which can lead to unauthorized access to and abuse of the associated accounts.

Best practices for API key security

1. Never share your API key

  • Keep it confidential: Just as you wouldn't share your personal password, don't share your API key. If someone needs access to the Claude API, they should obtain their own key.

  • Don’t share your key in public forums: Don't include your API key in public discussions, emails, or support tickets, even between you and Anthropic.

  • Exercise caution with third-party tools: When you upload your API key to a third-party tool or platform (such as a web-based IDE, cloud provider, or CI/CD platform), you are giving the developer of that tool access to your Claude Console account. If you don’t trust their reputation, don’t trust them with your API key.

    • When using a third-party provider, always add your API key as an encrypted secret. Never include it directly in your code or configuration files.
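
Keys often leak inside pasted logs and error messages. The minimal sketch below shows one way to scrub text before you share it in a forum post, email, or support ticket. The redact_keys helper is hypothetical, and the "sk-ant-" prefix and character set are assumptions about the key format, so check them against your own keys.

```python
import re

# Assumption: keys start with "sk-ant-" followed by letters, digits, "-", or "_".
KEY_PATTERN = re.compile(r"sk-ant-[A-Za-z0-9_-]+")


def redact_keys(text: str) -> str:
    """Hypothetical helper: replace anything matching the assumed key pattern."""
    return KEY_PATTERN.sub("[REDACTED]", text)


# Placeholder value only, not a real key.
log_line = "request failed, key: sk-ant-example-not-a-real-key"
print(redact_keys(log_line))  # request failed, key: [REDACTED]
```

Pattern matching only catches text in the expected format, so read the output yourself before you post it.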

2. Monitor usage and logs closely

We recommend regularly reviewing the Logs page (platform.claude.com/logs) and the Usage page (platform.claude.com/usage) for your API keys in the Console.

  • For custom rate limit API orgs: Set spend limits on the Spend limits page (platform.claude.com/spending/spend-limits) and workspace rate limits on the Rate limits page (platform.claude.com/spending/rate-limits).

    • These limits act as a safeguard against unexpected usage due to leaked keys or errant scripts.

  • For standard rate limit API orgs: Turn on and configure auto-reload on the Billing page (platform.claude.com/spending/billing).

    • This feature allows you to set a threshold at which your account will automatically charge the card on file to replenish usage credits.

      • Choose your auto-reload limits carefully. Auto-reload helps keep your service running, and the limits you set also act as a safeguard against unexpectedly high usage caused by leaked keys or mistakes in your code.
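
When you review usage, a sudden jump over your normal level is the main thing to look for. Here is a minimal sketch of that check, assuming you have recorded daily totals for a key yourself. The find_spikes helper, the 7-day window, the 3x factor, and the sample numbers are all hypothetical and are not Console features.

```python
from statistics import median


def find_spikes(daily_usage: list[float], window: int = 7, factor: float = 3.0) -> list[int]:
    """Hypothetical helper: return indexes of days far above the recent baseline."""
    spikes = []
    for day in range(window, len(daily_usage)):
        # Baseline is the median of the preceding `window` days.
        baseline = median(daily_usage[day - window:day])
        if daily_usage[day] > factor * baseline:
            spikes.append(day)
    return spikes


# Made-up daily totals; the last day jumps well above the rest.
usage = [100, 120, 90, 110, 105, 95, 115, 108, 900]
print(find_spikes(usage))  # [8]
```

A median baseline is less affected by one unusual day than an average would be. A check like this supplements spend limits and does not replace them.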

3. Handle API keys securely with environment variables and secrets

A best practice for handling API keys safely is to inject them into your application through environment variables rather than hard-coding them. When you deploy your application to a cloud environment, you can use the provider's secret management solution to pass the API key to your application as an environment variable without inadvertently exposing it.

If you store secrets locally using dotenv, you must add your .env files to your source control ignore file (e.g., .gitignore for Git) to avoid inadvertently publishing sensitive information. In cloud environments, prefer encrypted secret storage over dotenv files.
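
The ignore step can be scripted so it isn't forgotten in new projects. This is a minimal sketch, assuming Git and a .gitignore file at the project root. The ensure_env_ignored helper is hypothetical and only looks for an exact ".env" line, not broader patterns.

```python
import tempfile
from pathlib import Path


def ensure_env_ignored(project_dir: str) -> bool:
    """Hypothetical helper: add ".env" to .gitignore. Returns True if it was added."""
    gitignore = Path(project_dir) / ".gitignore"
    text = gitignore.read_text(encoding="utf-8") if gitignore.exists() else ""
    # Exact-line match only; patterns such as "*.env" are not recognized here.
    if ".env" in (line.strip() for line in text.splitlines()):
        return False
    if text and not text.endswith("\n"):
        text += "\n"
    gitignore.write_text(text + ".env\n", encoding="utf-8")
    return True


# Demonstrate in a throwaway directory.
with tempfile.TemporaryDirectory() as project:
    print(ensure_env_ignored(project))  # True
    print(ensure_env_ignored(project))  # False
```

Note that .gitignore does not affect files Git already tracks. If .env was committed earlier, untrack it with git rm --cached .env and replace the key, since it remains in the repository history.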

Python example:

1. Create a .env file in your project directory.

2. Add your API key to the .env file:

ANTHROPIC_API_KEY=your-api-key-here

3. Install the python-dotenv package:

pip install python-dotenv

4. Load the API key in your Python script:

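import os

from dotenv import load_dotenv

# Load the variables in .env into the process environment
load_dotenv()

# Returns None if the variable is not set
my_api_key = os.getenv("ANTHROPIC_API_KEY")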

5. If you are deploying your application to a cloud hosting environment (such as AWS, GCP, Azure, Vercel, or Heroku), refer to your provider’s documentation on how to add your Claude API key and share it with your application. Some providers offer multiple ways to securely inject environment variables into your app.
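
Because os.getenv returns None for a missing variable, a misconfigured app may not fail until its first API call. One option is to check at startup, as in this minimal sketch. The require_api_key helper is hypothetical; it works the same way whether the variable came from a .env file or from a cloud provider's secret store.

```python
import os


def require_api_key(name: str = "ANTHROPIC_API_KEY") -> str:
    """Hypothetical helper: return the key, or raise if it is missing."""
    value = os.getenv(name, "").strip()
    # Treat the placeholder from the .env example as "not set".
    if not value or value == "your-api-key-here":
        # The message names the variable but never includes its value.
        raise RuntimeError(f"{name} is not set")
    return value
```

For local development, call load_dotenv() first and then my_api_key = require_api_key().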

4. Rotate API keys regularly

Rotate your API keys on a consistent schedule (for example, every 90 days) by creating new ones and deactivating old ones. This routine limits how long a compromised key remains usable.
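
A schedule is easier to keep with a reminder. This minimal sketch assumes you maintain your own inventory of key names and creation dates (never the key values). The keys_due_for_rotation helper and the sample inventory are hypothetical; the 90-day period is the example from above.

```python
from datetime import date, timedelta

ROTATION_PERIOD = timedelta(days=90)


def keys_due_for_rotation(created: dict[str, date], today: date) -> list[str]:
    """Hypothetical helper: list keys at least ROTATION_PERIOD old."""
    return sorted(
        name for name, created_on in created.items()
        if today - created_on >= ROTATION_PERIOD
    )


# Hypothetical inventory: key name -> creation date.
inventory = {"production": date(2025, 1, 1), "testing": date(2025, 3, 15)}
print(keys_due_for_rotation(inventory, date(2025, 4, 15)))  # ['production']
```

For a routine rotation, deploy the new key and confirm it works before deactivating the old one, so your application isn't left without a valid key.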

5. Use separate keys for different purposes

If possible, use different API keys for development, testing, and production environments. This lets you attribute usage to specific internal use cases. If one key is compromised, you can quickly disable just that key and limit the damage to a single use case.
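
One way to keep keys separate is to map each environment to its own variable, as in this minimal sketch. The variable names and the key_for_environment helper are hypothetical conventions, not names the Claude API requires.

```python
import os

# Hypothetical variable names, one per environment.
KEY_VARIABLES = {
    "development": "ANTHROPIC_API_KEY_DEV",
    "testing": "ANTHROPIC_API_KEY_TEST",
    "production": "ANTHROPIC_API_KEY_PROD",
}


def key_for_environment(app_env: str) -> str:
    """Hypothetical helper: return the key for one environment only."""
    if app_env not in KEY_VARIABLES:
        raise ValueError(f"unknown environment: {app_env}")
    variable = KEY_VARIABLES[app_env]
    value = os.getenv(variable)
    if not value:
        # Raise instead of falling back to another environment's key.
        raise RuntimeError(f"{variable} is not set")
    return value
```

Give each environment only its own key. An equally valid approach is to use the single name ANTHROPIC_API_KEY everywhere and set a different value in each environment's secret storage.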

6. Scan repositories for secrets

Regularly check your source control repositories for accidentally committed secrets.

By incorporating regular secret scanning into your development workflow, you can catch and prevent the accidental exposure of API keys and other sensitive information in your code repositories.
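
To illustrate the idea, the minimal sketch below searches the files in a directory for strings that look like API keys. The scan_for_keys helper is hypothetical, and it matches strings that start with the "sk-ant-" prefix.

```python
import re
import tempfile
from pathlib import Path

# Match "sk-ant-" followed by key-like characters.
KEY_PATTERN = re.compile(r"sk-ant-[A-Za-z0-9_-]+")


def scan_for_keys(root: str) -> list[tuple[str, int]]:
    """Hypothetical helper: return (file, line number) for each suspected key."""
    base = Path(root)
    findings = []
    for path in sorted(base.rglob("*")):
        relative = path.relative_to(base)
        # Skip directories and Git's internal files.
        if not path.is_file() or ".git" in relative.parts:
            continue
        text = path.read_text(encoding="utf-8", errors="ignore")
        for number, line in enumerate(text.splitlines(), start=1):
            if KEY_PATTERN.search(line):
                # Record the location only, so the report does not repeat the key.
                findings.append((relative.as_posix(), number))
    return findings


# Demonstrate with a fake key in a throwaway directory.
with tempfile.TemporaryDirectory() as repo:
    fake_key = "sk-ant-" + "x" * 24
    (Path(repo) / "app.py").write_text(f'import os\nKEY = "{fake_key}"\n', encoding="utf-8")
    print(scan_for_keys(repo))  # [('app.py', 2)]
```

This sketch checks only the current files (including ignored ones such as .env) and not the commit history, so a dedicated secret scanning tool is the better fit for real repositories.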

7. Use a secure Key Management System (KMS)

As organizations scale and the number of API keys and other secrets increases, managing these sensitive credentials securely becomes more challenging. This is where Key Management Systems (KMS) come into play. A KMS provides a centralized solution for storing, accessing, and managing secret keys, including API keys.

Benefits of using a KMS

  1. Centralized Security: Store all your secrets in one secure, encrypted location.

  2. Access Control: Implement fine-grained access controls to determine who can view or use specific keys.

  3. Audit Trails: Track all access and changes to your secrets for compliance and security purposes.

  4. Key Rotation: Easily rotate keys on a regular basis to enhance security.

  5. Integration: Many KMS solutions integrate with popular cloud platforms and development tools.
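
The access control, audit trail, and rotation benefits can be sketched with a toy in-memory model. Everything here (the ToySecretStore class, its methods, and the caller names) is hypothetical and does not reflect any real KMS API. It also omits encryption and authentication, so it is only meant to show how the pieces fit together.

```python
class ToySecretStore:
    """Hypothetical, unencrypted, in-memory model of a KMS. Not for real secrets."""

    def __init__(self) -> None:
        self._secrets: dict[str, str] = {}
        self._readers: dict[str, set[str]] = {}
        # Audit trail entries: (caller, action, secret name). Values are never logged.
        self.audit_log: list[tuple[str, str, str]] = []

    def put(self, caller: str, name: str, value: str, readers: set[str]) -> None:
        # Writing to an existing name is recorded as a rotation.
        action = "rotate" if name in self._secrets else "create"
        self._secrets[name] = value
        self._readers[name] = set(readers)
        self.audit_log.append((caller, action, name))

    def get(self, caller: str, name: str) -> str:
        # Access control: only listed readers can fetch the value.
        if caller not in self._readers.get(name, set()):
            self.audit_log.append((caller, "denied", name))
            raise PermissionError(f"{caller} cannot read {name}")
        self.audit_log.append((caller, "read", name))
        return self._secrets[name]


store = ToySecretStore()
store.put("admin", "claude-api-key", "old-dummy-value", readers={"web-app"})
store.put("admin", "claude-api-key", "new-dummy-value", readers={"web-app"})
print(store.get("web-app", "claude-api-key"))  # new-dummy-value
```

Because applications look secrets up by name, a rotated key takes effect on the next lookup without a code change.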

Anthropic's partnership with GitHub for API key protection

Anthropic has partnered directly with GitHub to provide an extra layer of protection for our users through GitHub's Secret scanning partner program. This partnership offers proactive security measures to prevent the misuse of accidentally exposed API keys:

  • GitHub actively scans public repositories for exposed Claude API keys.

  • If a Claude API key is detected in a public GitHub repository, GitHub immediately notifies Anthropic.

  • To prevent potential abuse, Anthropic automatically deactivates the exposed API key.

  • The affected user receives a detailed email notification from Anthropic about the incident. If you get this email, delete that key instead of turning it back on, create a new one, and update any apps that used it.
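
For apps that read the key from a local .env file, the update step might look like this minimal sketch. The replace_env_key helper is hypothetical and assumes plain NAME=value lines; keys held in cloud secret storage need to be updated through that provider instead.

```python
import tempfile
from pathlib import Path


def replace_env_key(env_path: str, new_key: str, name: str = "ANTHROPIC_API_KEY") -> None:
    """Hypothetical helper: drop the old entry and append the new one."""
    path = Path(env_path)
    lines = path.read_text(encoding="utf-8").splitlines() if path.exists() else []
    # Assumption: entries are written as NAME=value with no "export" prefix.
    kept = [line for line in lines if not line.startswith(f"{name}=")]
    kept.append(f"{name}={new_key}")
    path.write_text("\n".join(kept) + "\n", encoding="utf-8")


# Demonstrate with dummy values in a throwaway directory.
with tempfile.TemporaryDirectory() as folder:
    env_file = Path(folder) / ".env"
    env_file.write_text("ANTHROPIC_API_KEY=old-dummy\nDEBUG=1\n", encoding="utf-8")
    replace_env_key(str(env_file), "new-dummy")
    print(env_file.read_text(encoding="utf-8"))
```

To keep the new key out of your shell history, read it with getpass.getpass() rather than passing it as a command-line argument. Restart running apps so they load the new value.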

What should I do if I suspect my API key has been compromised?

If you suspect that your API key has been compromised, we recommend revoking it immediately. To do so, log in to your Claude Console account, go to the API keys page (platform.claude.com/settings/keys), click the menu (the three horizontal dots) next to the key in question, and select "Delete API key."

Refer to this article for more information: What should I do if I suspect my API key has been compromised?

API key security is an ongoing process that requires vigilance and regular review of your security measures. By following these best practices, you can significantly reduce the risk of API key leaks and unauthorized access.
