Can you delete data that I sent via Team and Enterprise plans?

This article is about our commercial products, such as Claude for Work and the Anthropic API. For our consumer products, such as Claude Free, Pro, and Max (including when accounts on those plans use Claude Code), see here.

On Team and Enterprise plans, your prompts and conversations are kept in the product so you can see your conversation history. You can delete your chats to remove them from your visible history.

We also retain data in our backend systems, as described here.

Read more here about deleting data sent via the API.

Enterprise plan customers can also set custom retention timelines for their organization’s data.
