Create and manage Workspaces in the Claude Console

This guide explains how to create, edit, and manage Workspaces in your Claude Console organization.

What are Workspaces?

Workspaces are collaborative spaces within Console organizations where teams can separate API resources by use case.

If you need a fully separate organization with its own members, billing, and Workspaces, see "Create a separate Console organization" below.

How to create a new Workspace

Note: Only Organization Admins can create new Workspaces.

  1. Log in to your Claude Console account.

  2. Go to the Workspaces page (platform.claude.com/settings/workspaces).

  3. Click "Create workspace." The Create workspace page opens (platform.claude.com/settings/workspaces/new).

  4. Enter a name for your new Workspace, and select a color. The color helps you identify your Workspace in the Claude Console.

  5. Click "Create workspace" to finalize the new Workspace.

Your new Workspace now appears in the list of Workspaces.

Note: Each organization is limited to 100 Workspaces.
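
The two creation rules in this section (Organization Admins only, at most 100 Workspaces) can be combined into one check. This is a minimal sketch of the rules, not Console code: the function name and the "admin" and "developer" role strings are hypothetical.

```python
MAX_WORKSPACES = 100  # per-organization limit stated in this article


def can_create_workspace(org_role: str, existing_count: int) -> bool:
    """Hypothetical helper: True only if both creation rules are satisfied."""
    # "admin" stands for the Organization Admin role.
    return org_role == "admin" and existing_count < MAX_WORKSPACES


print(can_create_workspace("admin", 99))     # True
print(can_create_workspace("admin", 100))    # False
print(can_create_workspace("developer", 3))  # False
```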

Edit Workspace settings

  1. From the Workspaces list, click the ellipsis next to the Workspace you want to edit.

  2. Select "Edit details."

  3. Change any of the following settings:

    • Workspace Name

    • Color

  4. After making your changes, click "Save" to apply them.

Note: You can’t rename the default Workspace or change its color, and you can’t archive or delete it.
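
The editing rules can be modeled as a small function that changes the name or color and rejects edits to the default Workspace. This is an illustrative sketch only; the Workspace class, its fields, and edit_details are hypothetical names, not part of the Console.

```python
from dataclasses import dataclass, replace
from typing import Optional


@dataclass(frozen=True)
class Workspace:
    """Hypothetical model of the settings that can be edited."""
    name: str
    color: str
    is_default: bool = False


def edit_details(ws: Workspace, name: Optional[str] = None,
                 color: Optional[str] = None) -> Workspace:
    """Hypothetical helper: return a copy with the new name and/or color."""
    if ws.is_default:
        raise ValueError("The default Workspace cannot be renamed or recolored")
    # Any setting left as None keeps its current value.
    return replace(
        ws,
        name=ws.name if name is None else name,
        color=ws.color if color is None else color,
    )


updated = edit_details(Workspace("Staging", "blue"), color="green")
print(updated.name, updated.color)  # Staging green
```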

Add members to a Workspace

Note: You must add members to your Console organization before you can add them to a Workspace.

  1. Go to the Members page (platform.claude.com/settings/members).

  2. Click "Add to workspace."

  3. Select the Workspace, the organization member to add, and their Workspace role.

  4. Click "Add to workspace" to confirm.
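
Access to a Workspace comes from two places: what the organization role grants automatically, and the Workspace role assigned in these steps. A minimal sketch of how the two might combine follows; the function name and all role and permission strings are hypothetical, and adding the two sources together is an assumption.

```python
from typing import Optional, Set


def workspace_access(org_role: Optional[str],
                     assigned_role: Optional[str] = None) -> Set[str]:
    """Hypothetical helper: what a person can do in one Workspace."""
    if org_role is None:
        # A person must belong to the organization first.
        raise ValueError("Add the person to the organization first")
    access = set()
    if org_role == "admin":
        access.add("workspace_admin")         # automatic on every Workspace
    if org_role == "billing":
        access.add("view_cost_usage_limits")  # automatic on every Workspace
    if assigned_role is not None:
        # Assumption: an assigned role adds to any automatic access.
        access.add(assigned_role)
    return access


print(workspace_access("admin"))      # {'workspace_admin'}
print(workspace_access("developer"))  # set()
```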

Note: Organization Admins are automatically added as Workspace Admin to every Workspace. Members with the organization Billing role can automatically see cost, usage, and limit values for all Workspaces, and can be upgraded to the Organization Admin role.

Remove members from a Workspace

  1. Go to the Members page (platform.claude.com/settings/members) and select the Workspace from the Workspace dropdown menu. If the menu shows "All," removing a member removes them from your organization instead.

  2. At the end of the member's row, open the "More actions" menu (three dots) and select "Remove member."

  3. Click "Remove" to confirm.
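
The dropdown selection decides what "Remove member" does, so it is worth checking before you confirm. The sketch below models that behavior; removal_target and the role strings are hypothetical, and it does not model any additional restrictions on removing someone from the organization.

```python
def removal_target(org_role: str, dropdown: str) -> str:
    """Hypothetical helper: where a removal would take effect."""
    if dropdown == "All":
        # With "All" selected, the member leaves the whole organization.
        # Assumption: no further organization-level checks are modeled here.
        return "organization"
    if org_role in {"admin", "billing"}:
        raise ValueError("Admin and Billing members stay in every Workspace")
    return dropdown  # the member leaves only the selected Workspace


print(removal_target("developer", "Staging"))  # Staging
print(removal_target("developer", "All"))      # organization
```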

Note: Organization members with the Admin or Billing role are automatically granted permissions on all Workspaces and cannot be removed from them.

Manage API keys in a Workspace

  1. Go to the API keys page (platform.claude.com/settings/keys).

  2. Select the Workspace from the Workspace dropdown menu to list only its keys.

  3. To create a new API key for this Workspace:

    • Click "Create key."

    • Give the key a descriptive name.

    • Click "Create key" again to confirm.

  4. To revoke an existing API key:

    • Find the key in the list.

    • Click the ellipsis next to it.

    • Select "Disable API key" or "Delete API key."

      • Note: Deleting an API key is permanent and cannot be undone.

    • Confirm the action.

Note: Workspace keys are legacy and work only in the Workspace where they were created. Personal and service account keys are scoped either to one Workspace or to the organization, and an organization-scoped key works in several Workspaces.
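
The scoping rules for the three key types can be sketched as follows. The ApiKey class, works_in, and the reachable parameter are hypothetical; this article does not say which Workspaces an organization-scoped key can use, so the sketch takes that set as an input.

```python
from dataclasses import dataclass
from typing import Optional, Set


@dataclass(frozen=True)
class ApiKey:
    """Hypothetical model of an API key's scope."""
    kind: str                 # "workspace", "personal", or "service_account"
    workspace: Optional[str]  # None means the key is organization-scoped

    def __post_init__(self) -> None:
        # Legacy Workspace keys are always tied to the Workspace that made them.
        if self.kind == "workspace" and self.workspace is None:
            raise ValueError("A Workspace key needs a Workspace")


def works_in(key: ApiKey, workspace: str, reachable: Set[str]) -> bool:
    """Hypothetical helper: can this key be used in the given Workspace?"""
    if key.workspace is not None:
        return workspace == key.workspace  # scoped to exactly one Workspace
    # Assumption: the caller supplies the Workspaces an org-scoped key can use.
    return workspace in reachable


reachable = {"Staging", "Production"}
print(works_in(ApiKey("workspace", "Staging"), "Production", reachable))  # False
print(works_in(ApiKey("personal", None), "Production", reachable))        # True
```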

Set Workspace rate limits

  1. Go to the Rate limits page (platform.claude.com/usage/limits) and select the Workspace from the Workspace dropdown menu.

  2. Click "Edit" next to a model to set its limits.

  3. Repeat for each model tier and limit type you want to set, clicking "Edit" next to each option.

  4. To reset a Workspace limit to the organization rate limit, select a model, leave all the fields blank in the Edit workspace rate limits modal, and click "Save."

Note: Anthropic evaluates all applicable limiters, at both the Workspace and organization levels, for every request. Organization limits therefore still apply even if Workspace limits are unset.
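
One way to picture this rule is that a request has to fit under both limits at once. The sketch below uses a simple usage counter as a stand-in, which is an assumption and not Anthropic's actual rate-limiting algorithm; the function, its parameters, and the numbers are hypothetical.

```python
from typing import Optional


def request_allowed(cost: int, org_used: int, org_limit: int,
                    ws_used: int, ws_limit: Optional[int] = None) -> bool:
    """Hypothetical helper: check one limit type at both levels."""
    # Assumption: usage is a plain counter for the current time window.
    if org_used + cost > org_limit:
        return False  # the organization limit always applies
    if ws_limit is not None and ws_used + cost > ws_limit:
        return False  # the Workspace limit applies only when it is set
    return True


# The Workspace has room (60 of 200), but the organization does not (1030 of 1000).
print(request_allowed(50, 980, 1000, 10, 200))  # False
# No Workspace limit is set, so only the organization limit is checked.
print(request_allowed(50, 500, 1000, 400))      # True
```

Under this model, a Workspace with spare capacity can still be limited when other Workspaces have used up the organization limit.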

Set Workspace spend limits or notifications

  1. Go to the Workspaces page (platform.claude.com/settings/workspaces) and select the Workspace.

  2. In the panel that opens, click "Spend limits."

  3. Choose one of the following:

    • Select "Change limit" under Monthly limit to set a specific spend limit for this Workspace.

      • Note: The Workspace spend limit must be lower than your organization's limit. If unset, it defaults to the organization's limit. You can't set a spend limit for the default Workspace.

    • Select "+ Add notification" under Email notification to set up an email notification when the Workspace spend reaches a specific amount.
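
The spend limit and notification rules can be sketched as two small functions. Both function names and all amounts are hypothetical, and the sketch assumes a notification is due once spend is equal to or greater than its amount.

```python
from typing import List, Optional


def effective_spend_limit(org_limit: float, ws_limit: Optional[float] = None,
                          is_default: bool = False) -> float:
    """Hypothetical helper: the monthly limit that applies to a Workspace."""
    if ws_limit is None:
        return org_limit  # an unset limit falls back to the organization's
    if is_default:
        raise ValueError("The default Workspace cannot have its own limit")
    if ws_limit >= org_limit:
        raise ValueError("The limit must be lower than the organization's")
    return ws_limit


def notifications_due(spend: float, amounts: List[float]) -> List[float]:
    """Hypothetical helper: notification amounts that spend has reached."""
    # Assumption: "reaches" includes spend exactly equal to the amount.
    return [amount for amount in sorted(amounts) if spend >= amount]


print(effective_spend_limit(1000, 250))         # 250
print(effective_spend_limit(1000))              # 1000
print(notifications_due(120, [200, 50, 100]))   # [50, 100]
```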

View Workspace usage and costs

Go to the Usage page (platform.claude.com/usage) or the Cost page (platform.claude.com/cost).

Archive a Workspace

If you no longer need a Workspace but want to retain its historical data:

  1. Go to the Workspaces page (platform.claude.com/settings/workspaces).

  2. Click the ellipsis next to the Workspace you want to archive and select the option to archive it.

  3. Confirm that you want to archive the Workspace.

Note: Archiving a Workspace also archives all of its API keys. This action cannot be undone.
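
Archiving affects the Workspace and its keys together, and it does not apply to the default Workspace. A minimal sketch of that effect follows; the Workspace class, the archive function, and the status strings are hypothetical.

```python
from dataclasses import dataclass, field
from typing import Dict


@dataclass
class Workspace:
    """Hypothetical model of a Workspace and the status of its API keys."""
    name: str
    is_default: bool = False
    archived: bool = False
    keys: Dict[str, str] = field(default_factory=dict)  # key name -> status


def archive(ws: Workspace) -> None:
    """Hypothetical helper; there is no unarchive because this is permanent."""
    if ws.is_default:
        raise ValueError("The default Workspace cannot be archived")
    ws.archived = True
    # Every key in the Workspace is archived along with it.
    ws.keys = {name: "archived" for name in ws.keys}


staging = Workspace("Staging", keys={"ci": "active"})
archive(staging)
print(staging.archived, staging.keys)  # True {'ci': 'archived'}
```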

Manage the default Workspace

Go to the API keys page (platform.claude.com/settings/keys) and select "Default" from the Workspace dropdown menu.


Create a separate Console organization

A single email address can create only one Console organization. If you've already created an organization with your email, signing up again routes you back to that organization instead of starting a new one. You can still be invited to other organizations and switch between them with the same email address.
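
In other words, signing up behaves like a lookup keyed on the email address. The sketch below illustrates that idea only; sign_up, the created_by mapping, the organization IDs, and the email addresses are hypothetical, and invitations are not modeled.

```python
from typing import Dict, Tuple


def sign_up(email: str, created_by: Dict[str, str]) -> Tuple[str, bool]:
    """Hypothetical helper: return (organization ID, whether it is new)."""
    if email in created_by:
        return created_by[email], False  # routed back to the existing one
    # Assumption: a placeholder ID scheme used only for this example.
    org_id = f"org-{len(created_by) + 1}"
    created_by[email] = org_id
    return org_id, True


orgs: Dict[str, str] = {}
print(sign_up("a@example.com", orgs))  # ('org-1', True)
print(sign_up("a@example.com", orgs))  # ('org-1', False)
print(sign_up("b@example.com", orgs))  # ('org-2', True)
```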

When you need a separate organization

You might need a fully separate organization for a different legal entity or for separate billing. A separate organization is independent of your existing one, with its own members, billing, and Workspaces.

To create a new organization, sign up with a work email address that isn't already registered with Anthropic.

How to create a new organization

The person who will own the new organization should complete these steps. Whoever signs up becomes the organization's Primary Owner.

  1. Sign up with a work email address, using "Continue with Google" or "Continue with email." If your domain uses single sign-on, you'll also see "Continue with SSO."

  2. Verify the email address using the link sent to that inbox.

  3. Complete the organization details form, including organization name, entity type, country, and intended use, then choose "Complete setup."

The new organization is created automatically with a default Workspace, and the person who signed up is taken to the Console for that organization.

After setup

The Primary Owner can:

  • Invite members and assign roles (such as Admin, Billing, and Developer) on the Members page (platform.claude.com/settings/members).

  • Add a payment method on the Billing page (platform.claude.com/settings/billing).
