# What is the Enterprise plan?

The **[Enterprise plan](https://claude.com/solutions/enterprise)** is designed for organizations that need advanced security, compliance controls, and scalable AI across their teams. It includes everything in the **[Team plan](https://support.claude.com/en/articles/9266767-what-is-the-team-plan)**, plus additional security and compliance features. Enterprise pricing works differently from Team plan pricing: the seat fee covers access only, and all usage is billed separately at API rates.

For more information on Enterprise plan pricing, refer to **[our pricing page](https://claude.com/pricing/enterprise)**.

Enterprise plans are available two ways:

- **[Self-serve](https://claude.ai/create/enterprise?utm_source=support&utm_medium=article&utm_content=enterprise-plan_self-serve_intro):** Purchase directly online without sales involvement.

- **[Sales-assisted](https://claude.com/contact-sales?utm_source=support&utm_medium=article&utm_content=enterprise-plan_contact-sales_intro):** Work with our Sales team for advanced options and dedicated support.

**Important:** If your organization currently uses **Chat** and **Chat + Claude Code** seats, or **Standard** and **Premium** seats, refer to the sections at the end of this article for information specific to your plan.

---

## What's included in the Enterprise plan?

Enterprise includes everything in the Team plan, plus the following:

- **Security features** to help keep your organization's data safe and compliant, including:

  - **Audit logs:** Capture key information about user actions, system events, and data access.

  - **System for Cross-domain Identity Management (SCIM)**

  - **Custom data retention controls**

  - **Compliance API:** Programmatically access Claude usage data, including activity logs, chat histories, and file content, and filter it by user and time range.

  - **Analytics API:** Programmatically access aggregated engagement and adoption metrics for your organization.

  - **Customer-managed encryption keys:** Provision an encryption key in your own cloud provider that your organization controls, and have Anthropic use it to protect your team's chats, projects, and files in Claude.

  - **US-only inference:** Keep your organization's inference within the United States.

- **Usage-based pricing**

  - The seat fee covers only access to the platform and doesn't include any usage. All usage across Claude, Claude Code, and Cowork is billed separately at standard API rates, based on what your team actually consumes. There are no per-seat usage limits and no included token allowance.

  - Admins can set spend limits at the organization and individual user levels to manage costs.

- **Connectors for workplace tools**

  - Connect Claude to Google Drive, Gmail, Google Calendar, GitHub, Microsoft 365, and Slack to search and retrieve context from your existing documents, emails, calendars, and team communications without manual uploads.

- **HIPAA-readiness**

  - Eligible organizations can enable a HIPAA-ready configuration and accept a Business Associate Agreement (BAA) from organization settings. Learn more about **[HIPAA-ready Enterprise plans](https://support.claude.com/en/articles/13296973-hipaa-ready-enterprise-plans)**.
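
To illustrate what filtering activity data by user and time range means, here is a minimal sketch that runs on local sample records. It does not call the Compliance API: the `filter_events` helper, the record fields (`user`, `timestamp`, `action`), the half-open time window, and the sample data are all hypothetical, and the real API's schema and parameters may differ.

```python
from datetime import datetime, timezone


def filter_events(events, user, start, end):
    """Hypothetical helper: keep one user's events with start <= timestamp < end."""
    return [
        event
        for event in events
        if event["user"] == user
        and start <= datetime.fromisoformat(event["timestamp"]) < end
    ]


# Hypothetical records; these field names are not the Compliance API schema.
events = [
    {"user": "alice", "timestamp": "2025-03-01T09:00:00+00:00", "action": "chat"},
    {"user": "bob", "timestamp": "2025-03-02T10:00:00+00:00", "action": "upload"},
    {"user": "alice", "timestamp": "2025-04-01T00:00:00+00:00", "action": "upload"},
]

march_start = datetime(2025, 3, 1, tzinfo=timezone.utc)
april_start = datetime(2025, 4, 1, tzinfo=timezone.utc)
alice_march = filter_events(events, "alice", march_start, april_start)
print([event["action"] for event in alice_march])  # prints ['chat']
```

Excluding the end of the window means back-to-back ranges, such as consecutive months, never count the same event twice.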

---

## Pricing

Enterprise uses a single seat type, priced per user per month and billed annually. The seat fee gives each user access to Claude on web, desktop, and mobile, plus Claude Code and Cowork.

**Usage isn't included in the seat fee.** Every token your team uses (in Chat, Claude Code, or Cowork) is billed at standard API rates on top of your seat cost. For full details on how usage billing works for your plan, see **[How am I billed for my Enterprise plan?](https://support.claude.com/en/articles/11526368-how-am-i-billed-for-my-enterprise-plan)**
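
As a rough sketch of how the seat fee and usage charges add up over a year, the example below keeps the two costs separate. The `annual_cost` helper and every number in it are hypothetical placeholders, not real prices, and it assumes a single input rate and a single output rate per million tokens, whereas actual API rates vary by model.

```python
from decimal import Decimal


def annual_cost(seats, seat_fee_per_month, input_tokens, output_tokens,
                input_rate, output_rate):
    """Hypothetical helper. Rates are assumed to be per million tokens."""
    # Seats are priced per user per month and billed annually.
    seat_total = seats * seat_fee_per_month * 12
    # No tokens are included with a seat, so every token is billable.
    usage_total = (input_tokens * input_rate + output_tokens * output_rate) / 1_000_000
    return {"seats": seat_total, "usage": usage_total, "total": seat_total + usage_total}


# Placeholder values for illustration only; these are not Anthropic's prices.
cost = annual_cost(
    seats=20,
    seat_fee_per_month=Decimal("10"),
    input_tokens=500_000_000,
    output_tokens=100_000_000,
    input_rate=Decimal("2"),
    output_rate=Decimal("8"),
)
print(cost["seats"], cost["usage"], cost["total"])  # prints 2400 1800 4200
```

The seat portion depends only on headcount, while the usage portion depends only on tokens consumed.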

Prices and plans are subject to change at Anthropic's discretion.

---

## Do Enterprise plans have any usage limits?

Usage-based Enterprise plans, including those on the single Enterprise seat described above, have **no plan-level or seat-level usage limits**. Usage is billed based on actual consumption rather than capped at a fixed amount.

If your organization is on a seat-based plan with Standard and Premium seats, usage limits do apply. See the **[Standard and Premium seats section](#h_f8351870fb)** below for details, including how to enable usage credits on those plans.

### How does usage apply across the team?

On usage-based Enterprise plans, there's no token allowance to divide up. Instead, every team member's usage is metered and billed to the organization at API rates. One person's heavy usage doesn't reduce what's available to anyone else, because nothing is allocated in the first place. If you need cost predictability, admins can set spend limits at the organization or user level.
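
The following is a simplified model of metered usage with optional spend limits. The `OrgMeter` class, the user names, and the amounts are hypothetical.

```python
from dataclasses import dataclass, field
from typing import Optional


@dataclass
class OrgMeter:
    """Hypothetical model: spend accumulates per user and is billed to the org."""

    org_limit_cents: Optional[int] = None
    user_limits_cents: dict = field(default_factory=dict)
    spend_cents: dict = field(default_factory=dict)

    def record(self, user, cost_cents):
        # Usage adds to a running total; there is no token allowance to divide up.
        self.spend_cents[user] = self.spend_cents.get(user, 0) + cost_cents

    def total_cents(self):
        return sum(self.spend_cents.values())

    def under_limits(self, user):
        # Checks whether spend is still below each configured limit.
        user_limit = self.user_limits_cents.get(user)
        if user_limit is not None and self.spend_cents.get(user, 0) >= user_limit:
            return False
        if self.org_limit_cents is not None and self.total_cents() >= self.org_limit_cents:
            return False
        return True


meter = OrgMeter(user_limits_cents={"alice": 50_000})
meter.record("alice", 50_000)
meter.record("bob", 1_000)
print(meter.total_cents())  # prints 51000
print(meter.under_limits("alice"), meter.under_limits("bob"))  # prints False True
```

In this model, a user-level limit affects only that user, while an organization-level limit applies to the combined total.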

---

## Self-serve vs. sales-assisted Enterprise

Both self-serve and sales-assisted Enterprise plans include the same features and the same seat pricing. The differences are in how you purchase, pay, and manage your plan:

|                             | **Self-serve**                                                                                                                       | **Sales-assisted**                                                                                                                                   |
| --------------------------- | ------------------------------------------------------------------------------------------------------------------------------------ | ---------------------------------------------------------------------------------------------------------------------------------------------------- |
| **How to purchase**         | **[Online](https://claude.ai/create/enterprise?utm_source=support&utm_medium=article&utm_content=enterprise-plan_self-serve_intro)** | Through our **[Sales team](https://claude.com/contact-sales?utm_source=support&utm_medium=article&utm_content=enterprise-plan_contact-sales_intro)** |
| **Minimum number of seats** | 20                                                                                                                                   | 50                                                                                                                                                   |
| **Payment methods**         | Credit card, ACH\*                                                                                                                   | Credit card†, ACH, invoicing                                                                                                                         |
| **Accepted currency**       | USD only                                                                                                                             | Multi-currency supported                                                                                                                             |
| **Usage billing**           | Credits purchased upfront                                                                                                            | Billed monthly in arrears                                                                                                                            |
| **HIPAA-readiness / BAA**   | Available                                                                                                                            | Available                                                                                                                                            |

\*New self-serve Enterprise organizations can choose ACH bank transfer, credit card, or debit card at signup. Organizations upgrading from a Team plan start on credit card and can switch to ACH bank transfer afterward in **[Organization settings > Billing](https://claude.ai/admin-settings/billing)**.

†For sales-assisted invoices of $50,000 or more, only bank transfer (ACH or wire) is available.

**When to contact Sales:** If your organization needs invoicing, dedicated customer success management, or payment in a currency other than USD, reach out to our **[Sales team](https://claude.com/contact-sales)** to set up a sales-assisted Enterprise plan.
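
The seat minimums and payment rules in this section can be sketched as a simple check. The function names and parameters are hypothetical, the sketch assumes the seat minimums are strict and that the $50,000 threshold is compared in USD, and it is not a substitute for confirming eligibility with Sales.

```python
SELF_SERVE_MIN_SEATS = 20
SALES_ASSISTED_MIN_SEATS = 50
BANK_TRANSFER_ONLY_USD = 50_000  # Assumption: the threshold is compared in USD.


def purchase_options(seats, currency="USD", needs_invoicing=False,
                     needs_success_manager=False):
    """Hypothetical helper: list the purchase paths that fit these needs."""
    # Any one of these needs rules out self-serve.
    needs_sales = needs_invoicing or needs_success_manager or currency != "USD"
    options = []
    if seats >= SELF_SERVE_MIN_SEATS and not needs_sales:
        options.append("self-serve")
    if seats >= SALES_ASSISTED_MIN_SEATS:
        options.append("sales-assisted")
    return options


def card_allowed_for_sales_invoice(amount_usd):
    """Hypothetical helper: invoices at or above the threshold need ACH or wire."""
    return amount_usd < BANK_TRANSFER_ONLY_USD


print(purchase_options(25))  # prints ['self-serve']
print(purchase_options(60, currency="EUR"))  # prints ['sales-assisted']
print(card_allowed_for_sales_invoice(50_000))  # prints False
```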

---

## How to get the Enterprise plan

### Self-serve Enterprise plans

Visit **[claude.ai/create/enterprise](https://claude.ai/create/enterprise)** to purchase an Enterprise plan directly. You can pay by credit card, debit card, or ACH bank transfer (USD only).

**About ACH bank transfers**

New self-serve Enterprise organizations can choose to pay by ACH bank transfer instead of by card. ACH is a push-based payment method, which means you initiate the transfer from your bank's interface to send funds to Anthropic's virtual bank account number (VBAN). You select your payment method when you create your organization, and you can switch among ACH bank transfer, credit card, and debit card at any time in **[Organization settings > Billing](https://claude.ai/admin-settings/billing)**.

Here's what to know about ACH payments:

- **Activation timing:** If you choose ACH as your payment method, your plan won't be activated until we receive the payment, which can take up to five business days.

- **No auto-reload for credits:** Auto-reload isn't available with ACH payments. To set up auto-reload for credits, you can add a credit card to your account.

- **Subscription and credits:** ACH organizations can pay both their subscription invoices and credit purchases via ACH. If you purchase credits with ACH, the credits won't be added to your account until the payment settles.

- **Adding seats:** If you increase your seat count, we'll generate an invoice for the additional seats, but the new seats are available to use right away.

- **Upgrading from Team:** Organizations upgrading from a Team plan pay by credit card during the upgrade. Once the upgrade is complete, you can switch to ACH in **Organization settings > Billing**.
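
To plan around the activation timing in the list above, this sketch estimates when a five-business-day window would end. The `add_business_days` helper and the sample date are hypothetical, and it assumes counting starts the day after you initiate the transfer and that only weekends (not bank holidays) are skipped.

```python
from datetime import date, timedelta


def add_business_days(start, days):
    """Hypothetical helper: step forward, counting Monday to Friday only."""
    current = start
    while days > 0:
        current += timedelta(days=1)
        # weekday() is 0 for Monday through 6 for Sunday; holidays are ignored.
        if current.weekday() < 5:
            days -= 1
    return current


transfer_initiated = date(2025, 3, 6)  # a Thursday, chosen for illustration
latest_estimate = add_business_days(transfer_initiated, 5)
print(latest_estimate)  # prints 2025-03-13
```

Because the window spans a weekend, five business days here works out to seven calendar days.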

### Sales-assisted Enterprise plans

**[Contact our Sales team](https://claude.com/contact-sales)** to discuss your organization's needs.

### AWS Marketplace

Enterprise is also available through the **[AWS Marketplace](https://aws.amazon.com/marketplace/pp/prodview-nnvi6wff6ef6m)**.

If your organization is on a Team plan and you're interested in upgrading to Enterprise, see **[Migrate your organization from Team to Enterprise](https://support.claude.com/en/articles/13779868-migrate-your-organization-from-team-to-enterprise)**.

---

## Information for organizations on Chat and Chat + Claude Code seats

**Note:** Organizations on usage-based Enterprise plans with Chat and Chat + Claude Code seats can't continue with this billing model past their next contract renewal.

Some existing usage-based Enterprise organizations have two seat types: **Chat** and **Chat + Claude Code**. If you see these seat types in **[Organization settings > Members](https://claude.ai/admin-settings/members)**, this section applies to you.

Your current seat types and pricing will remain in place until your next contract renewal. At renewal, your plan will automatically transition to the single Enterprise seat model described above. All users will move to the all-inclusive **Enterprise seat**, which is **priced per user per month** and includes Claude Code access.

For details on how seat management works on your current plan, see **[Purchase and manage seats on Enterprise plans](https://support.claude.com/en/articles/13393991-purchasing-and-managing-seats-on-enterprise-plans#h_2673e097fb)**.

---

## Information for organizations on seat-based Enterprise plans

**Note:** Organizations on seat-based Enterprise plans with Standard and Premium seats can't continue with this billing model past their next contract renewal.

Some Enterprise organizations are on older seat-based plans that use **Standard** and **Premium** seats with per-seat usage limits, rather than the usage-based model described above. If you see "Standard" and "Premium" seats when you navigate to **[Organization settings > Members](https://claude.ai/admin-settings/members)**, this section applies to you.

Seat-based Enterprise plans haven't changed; your seat types, usage limits, and usage credit options will remain as they are until you migrate to the current usage-based billing model. For details on how usage credits work on your plan, see **[Manage usage credits for Team and seat-based Enterprise plans](https://support.claude.com/en/articles/12005970-)**.

If you're interested in migrating to the current usage-based model, reach out to your Anthropic contact or **[our Sales team](https://claude.com/contact-sales)**.