# Usage limit best practices

For background on how usage limits work, see **[How do usage and length limits work?](https://support.claude.com/en/articles/11647753)**

The number of messages you can send depends on your Claude plan. For more information on your plan’s usage, refer to the following resources:

- **[Free Claude](https://support.claude.com/en/articles/8114491-getting-started-with-claude#h_57262af5ae)**

- **[Pro plan](https://support.claude.com/en/articles/8325606-what-is-the-pro-plan#h_62ccc00135)**

- **[Max plan](https://support.claude.com/en/articles/11049741-what-is-the-max-plan#h_cfd2904008)**

- **[Ultra plan](https://support.claude.com/en/articles/17154008)**

- **[Team plan](https://support.claude.com/en/articles/9266767-what-is-the-team-plan#h_b59203dff2)**

- **[Enterprise plan](https://support.claude.com/en/articles/9797531-what-is-the-enterprise-plan#h_8294bce903)**

Additional factors that affect your usage limits include:

- Message length

- File attachment size

- Current conversation length

- Tool usage (e.g., Research, web search)

- Model choice

- Effort level

- Artifact creation and usage

- Multi-step tasks, like running code, creating files, or browsing websites

Our system also includes caching that helps you get more out of your limits:

- Content in projects is cached and counts less against your limits when reused.

- Claude remembers context from earlier in the conversation, so you don't need to repeat it.

---

## 1. Start by planning your conversations

Before starting a conversation with Claude, consider the following:

- What specific information or assistance do you need?

- Can you combine multiple related questions into a single message?

- Is there any background information you can provide upfront?

Planning helps reduce the number of back-and-forth messages needed.

## 2. Be specific and concise

- Provide clear, detailed instructions or questions in each message.

- Avoid vague queries that may require clarification.

- Include relevant context so Claude can better understand your needs.

## 3. Use Claude's chat search and memory capabilities

- All users can follow these guidelines to take advantage of Claude's memory within a single chat:

  - Refer back to previous information instead of repeating it.

  - Use phrases like "As mentioned earlier" to build on earlier parts of the conversation.

- Users with paid plans (Pro, Max, Ultra, Team, and Enterprise) can prompt Claude to search previous conversations and reference relevant information in new chats. With access to this additional context, Claude doesn't need you to provide the same information repeatedly.

  - Learn more here: **[Searching past chats with Claude](https://support.claude.com/en/articles/11817273-using-claude-s-chat-search-and-memory-to-build-on-previous-context#h_89b670b004)**

- Users with paid plans (Pro, Max, Ultra, Team, and Enterprise) can use Claude's memory and project summaries to build context across conversations.

  - Learn more here: **[What is Claude's memory?](https://support.claude.com/en/articles/11817273-using-claude-s-chat-search-and-memory-to-build-on-previous-context#h_c1c0b33879)**

## 4. Batch similar requests in one message

If you have multiple related tasks or questions, group them in a single message. For example, instead of sending a separate message for each math problem, send all of the problems together.
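
If your tasks are already in a list, a short script can assemble them into one message to paste into Claude. This is a minimal sketch: the `batch_requests` helper, the numbered layout, and the sample problems are illustrative assumptions, not a required format.

```python
def batch_requests(instruction: str, tasks: list[str]) -> str:
    """Hypothetical helper: combine related tasks into one numbered message."""
    # Number each task so the answers can be matched back to it.
    numbered = [f"{i}. {task}" for i, task in enumerate(tasks, start=1)]
    return instruction + "\n\n" + "\n".join(numbered)


# Hypothetical sample problems.
problems = [
    "Solve 2x + 3 = 11 for x.",
    "Factor x^2 - 9.",
    "Find 15% of 240.",
]

message = batch_requests("Solve each problem and number your answers.", problems)
print(message)
```

Numbering the tasks also makes any follow-up shorter, since you can refer to "problem 2" instead of restating it.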

## 5. Review and edit your prompt before sending

Take a moment to check your message for clarity and completeness. This reduces the need for follow-up messages.

## 6. Use project knowledge bases effectively

Projects offer significant caching benefits:

- When you upload documents to a project, they're cached for future use.

- When you reference that content again while it’s still cached, the cached portions count less against your limits than new content does.

- This means you can work with the same documents repeatedly without using up your messages as quickly.

- Example: If you're working on a research paper and add all your reference materials to a project, you can ask multiple questions about those materials while using less of your limit than if you uploaded them each time.

- Caches expire after a period of inactivity. If you come back to a project after a long break, your first message counts that content in full again.

- Projects offer a Retrieval Augmented Generation (RAG) mode that expands project knowledge capacity.

  - Learn more here: **[Retrieval Augmented Generation (RAG) for projects](https://support.claude.com/en/articles/11473015-retrieval-augmented-generation-rag-for-projects)**

## 7. Monitor your consumption in Usage settings

- If you're using a Pro, Max, Ultra, Team, or seat-based Enterprise plan, you can navigate to **[Settings > Usage](https://claude.ai/settings/usage)** to view progress bars showing how much of your five-hour session and weekly usage limits you’ve consumed.

  - On the Ultra plan, verified accounts won’t see a five-hour session limit. **[Learn more](https://support.claude.com/en/articles/17728952-what-is-the-ultra-plan#h_ff4fcea367)**.

- The **Plan usage limits** section at the top shows your progress toward both your session and weekly limits.

  - **Current session:** How much of your plan’s five-hour session limit you’ve used so far, plus the time remaining in the session.

  - **Weekly limits:** When your plan’s weekly usage limit resets, both for all models and for Fable (if included in your plan).

- **Usage credits:** If you're using a Pro, Max, Ultra, Team, or seat-based Enterprise plan, your usage settings page also shows how much of your plan's limit you've used. To learn how to enable usage credits, refer to the article for your plan:

  - **[Manage usage credits for paid Claude plans](https://support.claude.com/en/articles/12429409-)**

  - **[Manage usage credits for Team and seat-based Enterprise plans](https://support.claude.com/en/articles/12005970-)**

- If your organization is on a usage-based Enterprise plan, you won’t have specific usage limits. Instead, you’ll be charged based on consumption, which you can also track in **[Settings > Usage](https://claude.ai/settings/usage)**.

## 8. Quick caching tips

- Use projects for anything you'll reference multiple times.

- Upload your core working documents to the project knowledge section when starting a project.

- The more you use the same content, the more benefit you get from caching.

---

## Best practices for specific use cases

### For coding tasks

- Provide complete context about your coding environment in your initial message.

- For reviews or debugging, include all relevant code snippets, in full, in one message.
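
One way to follow both tips is to gather your goal, environment details, and code into a single message. The sketch below assumes a Python project; the `build_review_message` helper, its layout, and the sample file `stats.py` are hypothetical.

```python
import platform


def build_review_message(
    goal: str, environment: dict[str, str], files: dict[str, str]
) -> str:
    """Hypothetical helper: put the goal, environment, and code in one message."""
    lines = [f"Goal: {goal}", "", "Environment:"]
    lines += [f"- {key}: {value}" for key, value in environment.items()]
    for name, source in files.items():
        # Label each file so it can be referred to by name later.
        lines += ["", f"--- {name} ---", source.rstrip()]
    return "\n".join(lines)


# Read the environment details from the current machine.
environment = {"OS": platform.system(), "Python": platform.python_version()}

# Hypothetical sample file that fails on an empty list.
files = {"stats.py": "def mean(xs):\n    return sum(xs) / len(xs)\n"}

message = build_review_message(
    "Fix the crash when mean() gets an empty list.", environment, files
)
print(message)
```

Adding library versions or the full error message to `environment` can head off further clarifying questions.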

### For writing assistance

- Fully outline your requirements, target audience, and key points.

- Send entire texts for editing in one message rather than breaking them up.

### For research and analysis

- Clearly define your research question and focus areas in your first message.

- Provide all relevant data in a single, well-structured message.

By following these best practices, you can make the most efficient use of your Claude plan's message allocation.