Why is Claude API usage billed separately from my paid Claude plan?

Claude paid plans and the Claude Console are separate products designed for different purposes:

  • Claude paid plans give subscribers access to Claude on the web, desktop, and mobile, along with enhanced features such as more usage and priority access during high-traffic periods.

  • The Claude Console is our developer platform providing API keys and access to Claude models for building applications and integrations.

A paid Claude subscription enhances your chat experience, while Claude API usage is billed separately through the Console. Claude Max, Ultra, and Team plans include monthly credits for the Claude API. Learn more about monthly API credits for Max, Ultra, and Team plans.

If you want both enhanced chat features and API access, you'll need to sign up for a paid Claude plan and separately set up Console access for API usage. You can then use each product for what it's designed for: the paid plan for chat, and the Console for building applications and integrations.

To learn more about Claude Console billing, refer to this article: How do I pay for my API usage?
