Add or update your paid Claude account’s tax or VAT ID

Add your tax or VAT ID during signup

Depending on your location, you may be able to enter your tax or VAT ID when you sign up for a Pro, Max, or Ultra subscription:

  1. During signup, enter your address.

  2. If your address is eligible, an optional field for your tax or VAT ID will appear.

  3. Enter your tax or VAT ID in that field.

  4. If the ID is entered correctly, you can continue with signup.

Important: If you're signing up for an individual paid account as a business and want your invoices to show a name other than the one tied to your payment method, check the "Use a different name on invoices" box when adding or updating your payment method in Settings > Billing. Then enter your company name in the "Bill to" field so that it appears correctly on your invoices.

Update your tax or VAT ID after signup

Note: Updates to your billing details apply only to future billing cycles. Invoices that have already been issued cannot be updated.

To add or update your tax or VAT ID after you've signed up, follow these steps:

  1. Log in to your Claude account.

  2. Click your initials or name in the lower-left corner and select "Settings" from the menu.

  3. Navigate to Settings > Billing.

  4. Click the "Update" button next to your payment method.

  5. In the payment update form, look for the tax or VAT ID field.

  6. Enter or edit your tax or VAT ID.

  7. Save your changes.

Note: Your billing address determines your tax jurisdiction. See "Understanding your billing address and tax calculation" for details on how to view or update your billing address.
