Add or update your Claude Console organization's tax or VAT ID

Add your tax or VAT ID during sign-up

When you create a Claude Console organization, you may have the option to enter your tax or VAT ID, depending on your location:

  1. During sign-up, enter your address information.

  2. If your address is eligible, an optional field for your tax or VAT ID will appear.

  3. Enter your tax or VAT ID in the provided field.

  4. If you entered the ID correctly, you can continue with sign-up.

Update your tax or VAT ID after sign-up

To add or update your tax or VAT ID after creating a Claude Console organization, follow these steps:

  1. Log in to your Claude Console account.

  2. Go to the Organization page (platform.claude.com/settings/organization).

  3. Enter or modify your tax or VAT ID as needed.

  4. Click "Save changes" when you're finished.

Note: Your billing address determines your tax jurisdiction. For details on how to view or update your billing address, see Understanding your billing address and tax calculation.
