Add or update your Team plan's tax or VAT ID

Add your tax or VAT ID during signup

Depending on your location, you may have the option to enter your tax or VAT ID when you sign up for a Team plan:

  1. During the signup process, enter your address information.

  2. If your address is eligible for tax purposes, an optional field for your tax or VAT ID will appear.

  3. Enter your tax or VAT ID in that field.

  4. If the ID is entered correctly, you can proceed with your signup.

Important: If you're signing up as a business and want your invoices to show a name other than the one tied to your payment method, an organization Owner should check the "Use a different name on invoices" box when adding or updating the payment method in Organization settings > Billing. The Owner should then enter your company name in the "Bill to" field so that it appears correctly on your invoices.

Update your tax or VAT ID after signup

Note: Updates to your billing details apply only to future billing cycles. Previously completed invoices cannot be updated retroactively.

To add or update your tax or VAT ID after you've signed up, follow these steps:

  1. Navigate to your Billing Settings.

  2. Click the "Update" button next to your payment method.

  3. In the payment update form, look for the tax or VAT ID field.

  4. Enter or edit your tax or VAT ID as needed.

  5. Save your changes.

Note: Your billing address determines your tax jurisdiction. See "Understanding your billing address and tax calculation" for details on how to view or update your billing address.
