Access audit logs

Audit logs are available for Enterprise organizations only.

Organization Owners and Primary Owners can export audit logs by going to Organization settings > Data and Privacy and clicking the "Export logs" button. The export aggregates all of the organization's audit logs from the past 180 days. The Owner who requested the export receives an email containing a download link, which is active for 24 hours. Because the logs must be aggregated first, there may be a delay between triggering the export and receiving the email.
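
If you archive exports on a schedule, the 180-day window determines how often you need to export to avoid missing events. The minimal sketch below works out that window. The function names are hypothetical, and the 180 days count back from the moment the export is triggered.

```python
from datetime import datetime, timedelta, timezone

LOG_WINDOW = timedelta(days=180)     # how far back one export reaches


def export_window_start(triggered_at: datetime) -> datetime:
    """Hypothetical helper: oldest timestamp an export should cover."""
    # The window is counted back from the trigger time.
    return triggered_at - LOG_WINDOW


def has_coverage_gap(previous_export: datetime, next_export: datetime) -> bool:
    """True if some period between two exports is covered by neither."""
    return export_window_start(next_export) > previous_export


previous = datetime(2025, 1, 1, tzinfo=timezone.utc)
current = datetime(2025, 7, 1, tzinfo=timezone.utc)
print(export_window_start(current).date())  # 2025-01-02
print(has_coverage_gap(previous, current))  # True
```

In this example the exports are 181 days apart, so one day of events falls outside both files.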

If your organization runs Claude Desktop on a third-party provider (3P) and manages it from the Enterprise Admin Console, the Data and Privacy page isn't available. Instead, open Organization settings, go to the Telemetry & updates page under Desktop 3P, and click the "Export logs" button under Compliance. In that case, the exported file leaves out some administrator changes, such as new API keys and saves of the Claude Desktop configuration and permission policies. The Compliance API's Activity Feed records these changes, starting when the Primary Owner turns on the Compliance API switch.

Audit logs don't include the titles or content of chats and projects; only their unique identifiers are exported. However, Primary Owners can export chat inputs and outputs via data exports.

Note:

  • You can’t export data using the "Export logs" button if your organization uses customer-managed encryption keys on an Enterprise plan. Audit log events are available in the Compliance API. For more information, refer to Access the Compliance API.

  • Audit log exports don't include the new version of projects (beta) or changes to its setting. The Compliance API's Activity Feed records projects on the new version under the same events as classic projects.
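
The rules above for where an Enterprise organization gets its audit events can be sketched as a single decision function. The function and parameter names are hypothetical.

```python
def audit_log_source(
    uses_customer_managed_keys: bool = False,
    desktop_3p: bool = False,
    needs_admin_changes: bool = False,
    needs_new_projects: bool = False,
) -> str:
    """Hypothetical helper: where to retrieve audit events from."""
    # "Export logs" can't be used with customer-managed encryption keys.
    if uses_customer_managed_keys:
        return "Compliance API"
    # Exports leave out the new version of projects (beta).
    if needs_new_projects:
        return "Compliance API"
    if desktop_3p:
        # The 3P export omits some administrator changes, such as new API keys.
        if needs_admin_changes:
            return "Compliance API"
        return "Organization settings > Desktop 3P > Telemetry & updates"
    return "Organization settings > Data and Privacy"


print(audit_log_source())  # Organization settings > Data and Privacy
print(audit_log_source(desktop_3p=True, needs_admin_changes=True))  # Compliance API
```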

Log Structure

Audit logs consist of the following columns:

| Column Name | Type | Description |
| --- | --- | --- |
| created_at | datetime | When the log was written. |
| actor_info | dict[str, Any] | Information on the actor, if available. |
| event | AuditEventType | Type of event. |
| event_info | dict[str, Any] | Other relevant information for a given event type. |
| entity_info | dict[str, Any] | Entity affected by the operation, if relevant. In general, the entity represents what is affected by the event. |
| ip_address | str \| None | IP address corresponding to the event, if available. |
| device_id | str \| None | Device ID corresponding to the event, if available. |
| user_agent | str \| None | User Agent header corresponding to the event, if available. Contains information detailing the program used to execute the event. |
| client_platform | str \| None | Client platform corresponding to the event, if available. Corresponds to mobile platforms, either iOS or Android. |

Entities

Entities are the objects that events can affect. The entity_info column follows this structure:

| Field Name | Field Type | Notes |
| --- | --- | --- |
| type | AuditEntityType | Type of the entity. |
| uuid | str | UUID for the entity. |
| name | str \| None | Name for the entity, when available. |
| metadata | dict[str, Any] \| None | Metadata related to the entity, when available. |
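
Since some events have no entity, and name and metadata are optional, code that reads entity info should handle missing values. The sketch below (Python 3.10 or later) shows one way to do that. The names EntityInfo and parse_entity and the sample values are hypothetical.

```python
from dataclasses import dataclass
from typing import Any


@dataclass(frozen=True)
class EntityInfo:  # hypothetical name; fields mirror the entity structure
    type: str  # AuditEntityType, kept as a plain string here
    uuid: str
    name: str | None = None
    metadata: dict[str, Any] | None = None


def parse_entity(raw: dict[str, Any]) -> EntityInfo | None:
    """Hypothetical helper: build an EntityInfo, or None if there is no entity."""
    if not raw:
        return None
    return EntityInfo(
        type=raw["type"],
        uuid=raw["uuid"],
        name=raw.get("name"),          # None when not available
        metadata=raw.get("metadata"),  # None when not available
    )


# Made-up values, for illustration only.
entity = parse_entity({"type": "file", "uuid": "00000000-0000-0000-0000-000000000001"})
print(entity.type, entity.name)  # file None
```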

The metadata fields depend on the entity type:

| AuditEntityType | Metadata | Description |
| --- | --- | --- |
| account | email_address: Email address on the account | User account. |
| invite | role: Role the invite is for | Invite to join a team or organization. |
| chat_project | is_private: The visibility of the project | Project consisting of chats. |
| chat_project_document | project_uuid: UUID of the project this document is related to | Document in the knowledge base of a chat project. |
| chat_conversation | project_uuid: UUID of the project this conversation is part of, if relevant | Chat conversation with Claude. Can be in a project or standalone. |
| file | n/a | File uploaded to Claude. |
| sso_connection | connection_type: Type of SSO connection; state: Connection state; domains: Domain(s) related to the SSO connection | SSO connection. |
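
Because documents and conversations carry a project_uuid in their metadata, they can be traced back to their project by identifier alone. The sketch below (Python 3.10 or later) groups them that way. The function name and sample identifiers are hypothetical, and it assumes a standalone conversation has a missing or null project_uuid.

```python
from collections import defaultdict
from typing import Any

# Entity types whose metadata includes project_uuid.
PROJECT_SCOPED = {"chat_project_document", "chat_conversation"}


def group_by_project(entities: list[dict[str, Any]]) -> dict[str | None, set[str]]:
    """Hypothetical helper: map each project UUID to its entity UUIDs."""
    groups = defaultdict(set)
    for entity in entities:
        if entity.get("type") not in PROJECT_SCOPED:
            continue
        metadata = entity.get("metadata") or {}  # metadata can be None
        # Assumption: standalone conversations have no project_uuid,
        # so they are collected under the None key.
        groups[metadata.get("project_uuid")].add(entity["uuid"])
    return dict(groups)


# Made-up short identifiers, for illustration only.
sample = [
    {"type": "chat_conversation", "uuid": "c1", "metadata": {"project_uuid": "p1"}},
    {"type": "chat_project_document", "uuid": "d1", "metadata": {"project_uuid": "p1"}},
    {"type": "chat_conversation", "uuid": "c2", "metadata": None},
    {"type": "file", "uuid": "f1", "metadata": None},
]
groups = group_by_project(sample)
print(sorted(groups["p1"]))  # ['c1', 'd1']
```

Sets are used so that an entity appearing in several events (for example, created and later renamed) is counted once.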

Recorded Events

| Event | Description | Event Info | Entity Type | Date added |
| --- | --- | --- | --- | --- |
| user_verified_phone_code | User verified using the sent phone code. | phone_number: The phone number used; channel: SMS or Call | n/a | 2024-09-04 |
| user_signed_out | User signed out from their account. | | n/a | 2024-09-04 |
| user_signed_in_sso | User signed in via SSO. | domain: The relevant SSO domain | n/a | 2024-09-04 |
| user_signed_in_google | User signed in via Google. | email_address: The email address used | n/a | 2024-09-04 |
| user_signed_in_apple | User signed in via Apple. | email_address: The email address used | n/a | 2024-09-04 |
| user_sent_phone_code | User sent a phone code. | phone_number: The phone number used; channel: SMS or Call | n/a | 2024-09-04 |
| user_requested_magic_link | User requested a magic link. | email_address: The email address the link is sent to; is_successful: Whether the request is successful or not | n/a | 2024-09-04 |
| user_name_changed | User changed the name on their account. | old_name: The previous name; new_name: The new name | n/a | 2024-09-04 |
| user_attempted_magic_link_verification | User attempted to verify using a magic link. | email_address: The email address the link is sent to; is_successful: Whether the verification is successful or not | n/a | 2024-09-04 |
| project_visibility_changed | The visibility of a project has been changed by a user. | updated_privacy: The new privacy/visibility of the project | chat_project | 2024-09-04 |
| project_renamed | A project has been renamed by a user. | | chat_project | 2024-09-04 |
| project_document_deleted | A document has been deleted from a project’s knowledge base. | | chat_project_document | 2024-09-04 |
| project_document_created | A document has been added to a project’s knowledge base. | | chat_project_document | 2024-09-04 |
| project_deleted | A project has been deleted by a user. | | chat_project | 2024-09-04 |
| project_created | A project has been created by a user. | | chat_project | 2024-09-04 |
| org_user_invite_sent | An invite was sent to the user to join the organization. | | chat_project | 2024-09-04 |
| org_user_invite_rejected | A previously sent invite to a user was rejected. | invited_role: Role that the invitation was for | invite | 2024-09-04 |
| org_user_invite_re_sent | An invite was re-sent to the user to join the organization. | invited_email_address: Email address the invite is sent to; invited_role: Role the invite is for; invite_uuid: UUID for the created invite | account | 2024-09-04 |
| org_user_invite_deleted | A previously sent invite to a user was deleted. | invited_email_address: Email address the invite is sent to; invited_role: Role the invite is for | invite | 2024-09-04 |
| org_user_invite_accepted | A previously sent invite to a user was accepted. | invited_role: Role the invite is for | invite | 2024-09-04 |
| org_user_deleted | A user was deleted from the organization. | | account | 2024-09-04 |
| org_sso_toggled | SSO connections for the organization have been toggled. | sso_enforced: Whether SSO is enforced or not | | 2024-09-04 |
| org_sso_connection_deleted | A previously existing SSO connection has been deleted. | | sso_connection | 2024-09-10 |
| org_sso_connection_deactivated | A previously existing SSO connection has been deactivated. | | sso_connection | 2024-09-10 |
| org_sso_connection_activated | A new SSO connection has been activated. | | sso_connection | 2024-09-10 |
| org_sso_add_initiated | An attempt to add SSO for this organization has been initiated. | | n/a | 2024-09-04 |
| org_sensitivity_label_unblocked | A sensitivity label was removed from the organization's blocked labels, including when its tenant was disconnected. | entra_tenant_id: ID of the Microsoft Entra tenant; label_id: ID of the sensitivity label | n/a | 2026-11-23 |
| org_sensitivity_label_blocked | A sensitivity label was added to the organization's blocked labels. | entra_tenant_id: ID of the Microsoft Entra tenant; label_id: ID of the sensitivity label; signer_oid_hash: Hash that identifies the Microsoft account that signed in; role_template_id: ID of that account's Microsoft Entra role | n/a | 2026-11-23 |
| org_jit_toggled | JIT for the organization has been toggled. | jit_provisioning_enabled: Whether this feature is enabled | n/a | 2024-09-04 |
| org_entra_tenant_unlinked | A Microsoft Entra tenant was disconnected from the organization. | entra_tenant_id: ID of the Microsoft Entra tenant | n/a | 2026-11-23 |
| org_entra_tenant_linked | A Microsoft Entra tenant was connected to the organization. | entra_tenant_id: ID of the Microsoft Entra tenant; signer_oid_hash: Hash that identifies the Microsoft account that signed in; role_template_id: ID of that account's Microsoft Entra role | n/a | 2026-11-23 |
| org_domain_verified | Domain capture was verified for this organization. | domain: Domain that has been verified | n/a | 2024-09-04 |
| org_domain_add_initiated | Domain capture was initiated for this organization. | | n/a | 2024-09-04 |
| org_data_export_started | Organization data export started. | export_type: All organization data; initiated_by_anthropic: Did Anthropic start the export (yes/no)? | n/a | 2025-07-15 |
| org_data_export_completed | Organization data export completed. | export_type: All organization data; initiated_by_anthropic: Did Anthropic start the export (yes/no)? | n/a | 2025-07-15 |
| file_uploaded | A file has been uploaded. | | file | 2024-09-04 |
| conversation_renamed | A conversation has been renamed. | new_name: New name for the conversation | chat_conversation | 2024-09-04 |
| conversation_deleted | A conversation has been deleted. | | chat_conversation | 2024-09-04 |
| conversation_created | A conversation has been created. | | chat_conversation | 2024-09-04 |
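
The event names and Event Info fields can be used to filter a log for review. The minimal sketch below counts failed magic link verifications per email address and picks out SSO configuration events. The function names and sample records are hypothetical, and it assumes each log is already loaded as a dict and that is_successful is a boolean.

```python
from collections import Counter
from typing import Any


def failed_magic_links(logs: list[dict[str, Any]]) -> Counter:
    """Hypothetical helper: count failed verifications per email address."""
    return Counter(
        log["event_info"]["email_address"]
        for log in logs
        if log["event"] == "user_attempted_magic_link_verification"
        # Assumption: is_successful is a boolean, not a string.
        and log["event_info"].get("is_successful") is False
    )


def sso_changes(logs: list[dict[str, Any]]) -> list[str]:
    """Hypothetical helper: list SSO configuration events in log order."""
    # The organization-level SSO events share the org_sso_ prefix.
    return [log["event"] for log in logs if log["event"].startswith("org_sso_")]


# Made-up records, for illustration only.
logs = [
    {"event": "user_attempted_magic_link_verification",
     "event_info": {"email_address": "a@example.com", "is_successful": False}},
    {"event": "user_attempted_magic_link_verification",
     "event_info": {"email_address": "a@example.com", "is_successful": False}},
    {"event": "user_attempted_magic_link_verification",
     "event_info": {"email_address": "b@example.com", "is_successful": True}},
    {"event": "user_signed_in_sso", "event_info": {"domain": "example.com"}},
    {"event": "org_sso_toggled", "event_info": {"sso_enforced": True}},
]
print(failed_magic_links(logs)["a@example.com"])  # 2
print(sso_changes(logs))  # ['org_sso_toggled']
```

Matching on the prefix leaves out user_signed_in_sso, which records a sign-in rather than a configuration change.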
